---
title: Set Connector Request Block
url: https://platform.claude.com/docs/en/api/beta/organization/connector_request_blocks/set
---

# Set Connector Request Block

**POST** `/v1/organizations/connector_request_blocks/{directory_connector_id}`

Block one directory connector for the organization, whether or not any member has
requested it.

Once the block is set, members can no longer request the connector, and every member
waiting on it is denied, just as with the Deny Connector Request endpoint. The block is
set regardless of the Connector Request's `status`. If a block is already present, it is
returned unchanged. This endpoint can block only a connector that the connector
directory lists and shows to the organization; any other connector returns `404`. To
block a connector that the directory no longer shows, deny its Connector Request with
`block`. A block on a connector that the organization has enabled takes effect once the
connector is removed.
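
Because an existing block is returned unchanged, repeating the call should be safe. The
following minimal sketch checks this by setting the block twice and comparing
`created_at`. The helper names (`set_block`, `created_at`, `block_is_stable`) are
hypothetical, and the sketch assumes `ANTHROPIC_API_KEY` holds an Admin API key with the
required scope.

```bash
# Hypothetical helper: sets the block on the connector ID in $1 and prints the body.
# Assumption: ANTHROPIC_API_KEY holds an Admin API key with the required scope.
set_block() {
  curl -sS --fail "https://api.anthropic.com/v1/organizations/connector_request_blocks/$1" \
    -X POST \
    -H 'Content-Length: 0' \
    -H 'anthropic-version: 2026-10-21' \
    -H 'anthropic-beta: ce-connectors-2026-09-16' \
    -H "Authorization: Bearer $ANTHROPIC_API_KEY"
}

# Hypothetical helper: prints the created_at value from a JSON body on stdin.
created_at() {
  sed -n 's/.*"created_at": *"\([^"]*\)".*/\1/p'
}

# Hypothetical helper: succeeds when two consecutive calls report the same created_at.
block_is_stable() {
  first=$(set_block "$1" | created_at)
  second=$(set_block "$1" | created_at)
  [ -n "$first" ] && [ "$first" = "$second" ]
}
```

The two values can still differ if an owner declines the connector with a block in
claude.ai between the calls.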

Setting a block happens in several steps, each of which takes effect on its own. A `503`
means the call may have stopped partway: members it already denied stay denied, no block
was recorded, and repeating the call finishes the work. A `503` with error code
`block_not_recorded` means that every waiting member was denied but the block was not
recorded; repeat the call to finish. If the directory has stopped showing the connector
in the meantime, the repeated call returns `404`; deny its Connector Request with
`block` to set the block instead.
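
A minimal sketch of this recovery flow retries on `503` and reports `404` separately so
the caller can fall back to denying the Connector Request. The function name
`set_block_with_retry`, its exit codes, the five-attempt limit, and the exponential
backoff are assumptions chosen for illustration, not requirements of the API.

```bash
# Hypothetical helper: sets the block on the connector ID in $1, retrying on 503.
# Assumed exit codes: 0 = block set, 2 = got 404, 1 = any other failure.
set_block_with_retry() {
  for attempt in 1 2 3 4 5; do  # Assumption: at most five attempts.
    # -w appends the HTTP status code as the last line of output.
    resp=$(curl -sS -w '\n%{http_code}' \
      "https://api.anthropic.com/v1/organizations/connector_request_blocks/$1" \
      -X POST \
      -H 'Content-Length: 0' \
      -H 'anthropic-version: 2026-10-21' \
      -H 'anthropic-beta: ce-connectors-2026-09-16' \
      -H "Authorization: Bearer $ANTHROPIC_API_KEY") || return 1
    code=$(printf '%s\n' "$resp" | tail -n 1)
    body=$(printf '%s\n' "$resp" | sed '$d')

    case $code in
      200)
        printf '%s\n' "$body"
        return 0 ;;
      503)
        # Assumption: back off 1, 2, 4, then 8 seconds between attempts.
        if [ "$attempt" -lt 5 ]; then sleep $((1 << (attempt - 1))); fi ;;
      404)
        echo "not shown in the directory: deny its Connector Request with block" >&2
        return 2 ;;
      *)
        printf 'HTTP %s: %s\n' "$code" "$body" >&2
        return 1 ;;
    esac
  done
  echo "still 503 after 5 attempts" >&2
  return 1
}
```

The sketch treats every `503` alike, with or without `block_not_recorded`, because
repeating the call is the remedy in both cases.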

**Accepted credentials:** an Admin API key with the `write:connector_requests` scope.

Every request must include the beta header `anthropic-beta: ce-connectors-2026-09-16`. A request without it returns `404`, exactly as if the endpoint did not exist.

The Connectors API is in beta and is available to Claude Enterprise organizations only. It is not available to Claude Platform (Claude Console) organizations, or to organizations with HIPAA readiness enabled.

## Path parameters

- `directory_connector_id: string`

  ID of the connector's listing in the connector directory (prefixed `mcpd_`), the same ID as `directory_connector.id` on Connector Requests and Connector Request Blocks.
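
The listing ID (`mcpd_`) is easy to confuse with the `mcpsrv_` ID of an enabled connector, so a client may want to check the prefix before calling. A minimal sketch, using a hypothetical `check_directory_connector_id` helper and assuming only the prefix needs checking:

```bash
# Hypothetical helper: succeeds only when $1 has the mcpd_ prefix and a non-empty suffix.
# Assumption: the format after the prefix is opaque, so it is not validated.
check_directory_connector_id() {
  case $1 in
    mcpd_?*)
      return 0 ;;
    mcpsrv_*)
      echo "$1 is an enabled connector's ID; pass directory_connector.id instead" >&2
      return 1 ;;
    *)
      echo "$1 does not look like a directory listing ID" >&2
      return 1 ;;
  esac
}
```

Passing this check does not guarantee success: the endpoint still returns `404` if the directory does not show the listing to the organization.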

## Headers

- `"anthropic-beta": array of AnthropicBeta`

  This endpoint is in beta: requests must send `ce-connectors-2026-09-16` in this header.

  - `string`

  - `"computer-use-2024-10-22"`

  - `"computer-use-2025-01-24"`

  - `"output-128k-2025-02-19"`

  - `"mcp-client-2025-04-04"`

  - `"mcp-client-2025-11-20"`

  - `"dev-full-thinking-2025-05-14"`

  - `"interleaved-thinking-2025-05-14"`

  - `"code-execution-2025-05-22"`

  - `"context-1m-2025-08-07"`

  - `"context-management-2025-06-27"`

  - `"model-context-window-exceeded-2025-08-26"`

  - `"fast-mode-2026-02-01"`

  - `"output-300k-2026-03-24"`

  - `"user-profiles-2026-03-24"`

  - `"user-profiles-2026-08-18"`

  - `"user-profiles-2026-09-04"`

  - `"advisor-tool-2026-03-01"`

  - `"managed-agents-2026-04-01"`

  - `"dreaming-2026-04-21"`

  - `"thinking-token-count-2026-05-13"`

  - `"server-side-fallback-2026-06-01"`

  - `"server-side-fallback-2026-07-01"`

  - `"fallback-credit-2026-06-01"`

  - `"fallback-credit-2026-07-01"`

  - `"agent-memory-2026-07-22"`

  - `"mid-conversation-tool-changes-2026-07-01"`

  - `"compact-2026-01-12"`

  - `"computer-use-2025-11-24"`

  - `"mcp-tunnels-2026-06-22"`

  - `"structured-outputs-2025-11-13"`

  - `"task-budgets-2026-03-13"`

  - `"thinking-display-updates-2026-08-18"`

  - `"mid-conversation-output-config-2026-07-01"`

  - `"thinking-binding-controls-2026-08-01"`

  - `"mid-conversation-system-clear-at-2026-08-21"`

  - `"compact-2026-09-04"`

  - `"inline-tools-2026-09-15"`

  - `"mcp-client-2026-09-15"`

  - `"ce-plugins-2026-09-01"`

  - `"spend-limit-reads-2026-09-26"`

  - `"telemetry-destinations-2026-08-11"`

  - `"webhooks-2026-10-07"`

  - `"admin-user-sign-out-2026-10-08"`

  - `"message-threads-2026-08-12"`

  - `"analytics-usage-cost-2026-08-24"`

  - `"experimental-claude-tag-2026-10-21"`

  - `"admin-ip-allowlist-2026-10-22"`

  - `"ce-claude-code-managed-settings-2026-10-06"`

  - `"ce-connectors-2026-09-16"`

  - `"ce-project-tags-2026-10-09"`

  - `"efs-2026-10-01"`

  - `"google-managed-data-controls-2026-09-01"`

  - `"mcp-client-2026-11-21"`

  - `"platform-efs-attestation-2026-11-05"`

  - `"resumption-2026-10-08"`

  - `"thinking-display-titles-2026-12-01"`

  - `"user-profiles-billing-2026-10-01"`

## Returns

- `BetaConnectorRequestBlock object`

  Stops the organization's members from asking for one directory connector. It has
  no ID of its own and is addressed by `directory_connector.id`.

  - `type: "connector_request_block"`

    Object type. Always `connector_request_block`.

    default: connector_request_block

  - `created_at: string`

    RFC 3339 datetime string: when the block was last set. Setting a block through this API when one is already present leaves this value unchanged; it is updated when an owner declines the connector with a block again in claude.ai.

    format: date-time

  - `directory_connector: BetaDirectoryConnector`

    The blocked directory connector. When the connector directory does not show the listing to the organization, only `id` is set.

    - `type: "directory_connector"`

      Object type. Always `directory_connector`.

      default: directory_connector

    - `id: string`

      Tagged ID of the directory listing (`mcpd_` prefix). The same for every organization; distinct from the `mcpsrv_` ID of an organization's enabled connector.

    - `description: string or null`

      The listing's one-line description; null when the listing gives none, or once delisted.

    - `directory_url: string or null`

      The listing's page in the connector directory on claude.ai; null when the listing has no page yet, or once delisted.

    - `name: string or null`

      The listing's display name as members see it; when the directory no longer lists the connector, the last name the directory gave it, or null.

    - `url: string or null`

      The origin (`scheme://host[:port]`) of the server's URL, never its path or query; null when the listing has no fixed URL (none, or one chosen at enable time), or once delisted.
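
Since `name` can be null while `id` is always set, a client that displays the blocked connector needs a fallback. A minimal sketch, using a hypothetical `connector_label` helper and a made-up ID (`mcpd_example`), and assuming the values contain no escaped quotes:

```bash
# Hypothetical helper: reads a response body on stdin and prints name, or id if name is null.
# Assumption: values contain no escaped quotes (sed is not a full JSON parser).
connector_label() {
  body=$(cat)
  # A null name has no opening quote, so the pattern does not match and name stays empty.
  name=$(printf '%s\n' "$body" | sed -n 's/.*"name": *"\([^"]*\)".*/\1/p')
  id=$(printf '%s\n' "$body" | sed -n 's/.*"id": *"\([^"]*\)".*/\1/p')
  printf '%s\n' "${name:-$id}"
}

# Hypothetical, abbreviated response body with a null name.
printf '%s\n' '{"directory_connector": {"id": "mcpd_example", "name": null}}' | connector_label
# prints mcpd_example
```

Where `jq` is available, `jq -r '.directory_connector | .name // .id'` applies the same fallback with a real JSON parser.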

## Errors

Any method can also return the general [HTTP errors](https://platform.claude.com/docs/en/api/errors?sdk=http).

Each code below is the value of `error.details.error_code` in the response body.

- `sandbox_egress_restricted` (HTTP status 403)

  The request came from a Claude sandbox with restricted network access, which is not allowed to make this request. Send it from outside the sandbox, or from a sandbox with unrestricted network access.

- `block_not_recorded` (HTTP status 503)

  The members waiting on the connector were denied, but the Connector Request Block could not be recorded. Repeat the request to finish.
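
One way to act on these errors is to branch on the HTTP status and `error.details.error_code` together. In this minimal sketch, the `next_step` helper and the action labels it prints are hypothetical, and the sample body is abbreviated to the one field the sketch reads.

```bash
# Hypothetical helper: $1 is the HTTP status, $2 is the response body.
# Prints an illustrative label (not an API value) for the suggested next step.
next_step() {
  # Assumption: error_code appears at most once in the body; empty if absent.
  error_code=$(printf '%s\n' "$2" | sed -n 's/.*"error_code": *"\([^"]*\)".*/\1/p')
  case "$1:$error_code" in
    403:sandbox_egress_restricted) echo "resend-outside-sandbox" ;;
    503:*)                         echo "repeat-request" ;;  # With or without block_not_recorded.
    *)                             echo "see-general-http-errors" ;;
  esac
}

next_step 503 '{"error": {"details": {"error_code": "block_not_recorded"}}}'
# prints repeat-request
```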

## Example

```bash
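# DIRECTORY_CONNECTOR_ID: the directory listing's ID (prefixed mcpd_)
# ANTHROPIC_API_KEY: an Admin API key with the write:connector_requests scope
curl "https://api.anthropic.com/v1/organizations/connector_request_blocks/$DIRECTORY_CONNECTOR_ID" \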
    -X POST \
    -H 'Content-Length: 0' \
    -H 'anthropic-version: 2026-10-21' \
    -H 'anthropic-beta: ce-connectors-2026-09-16' \
    -H "Authorization: Bearer $ANTHROPIC_API_KEY"
```

### Response (200)

```json
{
  "created_at": "2019-12-27T18:11:19.117Z",
  "directory_connector": {
    "id": "id",
    "description": "description",
    "directory_url": "directory_url",
    "name": "name",
    "type": "directory_connector",
    "url": "url"
  },
  "type": "connector_request_block"
}
```