---
title: Set Plugin Installation Setting
url: https://platform.claude.com/docs/en/api/beta/organization/plugins/installation_settings/update
---

# Set Plugin Installation Setting

**POST** `/v1/organizations/plugins/{plugin_id}/installation_settings/{target}`

Set or change an organization-owned Plugin's installation setting for the whole
organization or for one RBAC Group.

Writing a value that the target already holds as its own setting (not an inherited
one) changes nothing.

A member-owned Plugin has shares instead of installation settings, so this path
returns `404` for a member-owned Plugin.

Send a Plugin's installation-setting writes one at a time. If several writes for the
same Plugin arrive at the same time, the server handles them one after another and
can answer some of them with `503` instead of applying them. That `503` carries
`x-should-retry: true`, and the write is safe to repeat: wait a second or two, then
send it again.
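
The retry rule can be sketched as a small shell function that repeats a write only when the response is a `503` carrying `x-should-retry: true`. The function name, the five-attempt cap, and the fixed two-second wait are assumptions chosen for illustration; the URL and headers follow the example request on this page.

```bash
# Hypothetical helper: send one write, retrying on a retryable 503.
# Prints the final response body and succeeds only on HTTP 200.
set_installation_setting() {
  local plugin_id="$1" target="$2" preference="$3"
  local max_attempts=5 attempt=1   # assumption: the cap is not set by the API
  local headers body status
  headers=$(mktemp)
  body=$(mktemp)

  while :; do
    # -o saves the body, -D saves the response headers, -w prints the status code.
    status=$(curl -sS -o "$body" -D "$headers" -w '%{http_code}' \
      "https://api.anthropic.com/v1/organizations/plugins/$plugin_id/installation_settings/$target" \
      -H 'Content-Type: application/json' \
      -H 'anthropic-version: 2026-10-21' \
      -H "Authorization: Bearer $ANTHROPIC_API_KEY" \
      -d "{\"installation_preference\": \"$preference\"}")

    if [ "$status" = 503 ] \
      && grep -qi '^x-should-retry: *true' "$headers" \
      && [ "$attempt" -lt "$max_attempts" ]; then
      attempt=$((attempt + 1))
      sleep 2   # assumption: two seconds, within "a second or two"
    else
      break
    fi
  done

  cat "$body"
  rm -f "$headers" "$body"
  [ "$status" = 200 ]
}

# Usage: set_installation_setting "$PLUGIN_ID" organization required
```

Checking the header as well as the status keeps the loop from repeating a `503` that the server did not mark as retryable.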

**Accepted credentials:** an Admin API key with the `write:plugins` scope.

**Rate limit:** 60 requests per minute per organization, shared by all Plugins API requests that create, change, or delete something.
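
A budget of 60 requests per minute works out to one request per second. A minimal sketch of a batch that stays within it, assuming the script is the organization's only Plugins API writer at the time; the function name and the three-column input format are hypothetical.

```bash
# Hypothetical helper: read "plugin_id target preference" lines from stdin
# and send the writes sequentially, pausing one second after each.
apply_settings() {
  local plugin_id target preference
  while read -r plugin_id target preference; do
    curl -sS \
      "https://api.anthropic.com/v1/organizations/plugins/$plugin_id/installation_settings/$target" \
      -H 'Content-Type: application/json' \
      -H 'anthropic-version: 2026-10-21' \
      -H "Authorization: Bearer $ANTHROPIC_API_KEY" \
      -d "{\"installation_preference\": \"$preference\"}"
    echo      # end the response line
    sleep 1   # 60 seconds / 60 requests; assumes no other writers share the limit
  done
}

# Usage (settings.txt is a hypothetical input file):
#   apply_settings < settings.txt
```

Because the limit is shared across the organization, a longer pause is likely needed when other tools create, change, or delete Plugin resources at the same time.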

The `anthropic-beta: ce-plugins-2026-09-01` header is accepted but not required. A request without it must send `anthropic-version`.

The Plugins API is available to Claude Enterprise organizations only. It is not available to Claude Platform (Claude Console) organizations, or to organizations with HIPAA readiness enabled.
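
One way to read the header rule is that a request needs at least one of the two headers. The sketch below checks that on the client side before a request is sent; the function name is hypothetical, and it assumes header names are written in lowercase as on this page.

```bash
# Hypothetical helper: succeed if the header list includes either
# anthropic-version or the Plugins beta value. Assumes lowercase header names.
check_headers() {
  local header
  for header in "$@"; do
    case $header in
      'anthropic-version: '?*) return 0 ;;
      'anthropic-beta: '*ce-plugins-2026-09-01*) return 0 ;;
    esac
  done
  return 1
}

check_headers 'anthropic-beta: ce-plugins-2026-09-01' && echo ok   # prints "ok"
check_headers 'anthropic-version: 2026-10-21' && echo ok           # prints "ok"
check_headers 'Content-Type: application/json' || echo missing     # prints "missing"
```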

## Path parameters

- `plugin_id: string`

  ID of the Plugin (prefixed `plugin_`).

- `target: string`

  The target whose setting is written: the literal `organization` for the Plugin's organization-wide setting, or an RBAC Group's ID (prefixed `rbac_group_`) for that group's own setting. Writing the `organization` target stops the Plugin from inheriting its marketplace's default, even when the value written equals that default.
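
The two path parameters combine into the request URL. A minimal sketch that checks only the documented prefixes before building it; the function name and the ID `rbac_group_example` are hypothetical, and a matching prefix does not prove that an ID exists.

```bash
# Hypothetical helper: print the endpoint URL for a Plugin and a target.
setting_url() {
  case $1 in
    plugin_?*) ;;
    *) echo "plugin_id must start with plugin_" >&2; return 1 ;;
  esac
  case $2 in
    organization | rbac_group_?*) ;;
    *) echo "target must be organization or start with rbac_group_" >&2; return 1 ;;
  esac
  printf 'https://api.anthropic.com/v1/organizations/plugins/%s/installation_settings/%s\n' "$1" "$2"
}

# Organization-wide setting.
setting_url plugin_01JyHfbRkZvD1gW7oTqXc3Ne organization

# One group's own setting (rbac_group_example is a hypothetical ID).
setting_url plugin_01JyHfbRkZvD1gW7oTqXc3Ne rbac_group_example
```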

## Headers

- `"anthropic-version": optional string`

  The version of the Claude API you want to use. Required when the request does not send the `anthropic-beta: ce-plugins-2026-09-01` header.

  Read more about [versioning and our version history](https://platform.claude.com/docs/en/api/versioning?sdk=http).

- `"anthropic-beta": optional array of AnthropicBeta`

  Optional header to specify the beta version(s) you want to use.

  - `string`

  - `"computer-use-2024-10-22"`

  - `"computer-use-2025-01-24"`

  - `"output-128k-2025-02-19"`

  - `"mcp-client-2025-04-04"`

  - `"mcp-client-2025-11-20"`

  - `"dev-full-thinking-2025-05-14"`

  - `"interleaved-thinking-2025-05-14"`

  - `"code-execution-2025-05-22"`

  - `"context-1m-2025-08-07"`

  - `"context-management-2025-06-27"`

  - `"model-context-window-exceeded-2025-08-26"`

  - `"fast-mode-2026-02-01"`

  - `"output-300k-2026-03-24"`

  - `"user-profiles-2026-03-24"`

  - `"user-profiles-2026-08-18"`

  - `"user-profiles-2026-09-04"`

  - `"advisor-tool-2026-03-01"`

  - `"managed-agents-2026-04-01"`

  - `"dreaming-2026-04-21"`

  - `"thinking-token-count-2026-05-13"`

  - `"server-side-fallback-2026-06-01"`

  - `"server-side-fallback-2026-07-01"`

  - `"fallback-credit-2026-06-01"`

  - `"fallback-credit-2026-07-01"`

  - `"agent-memory-2026-07-22"`

  - `"mid-conversation-tool-changes-2026-07-01"`

  - `"compact-2026-01-12"`

  - `"computer-use-2025-11-24"`

  - `"mcp-tunnels-2026-06-22"`

  - `"structured-outputs-2025-11-13"`

  - `"task-budgets-2026-03-13"`

  - `"thinking-display-updates-2026-08-18"`

  - `"mid-conversation-output-config-2026-07-01"`

  - `"thinking-binding-controls-2026-08-01"`

  - `"mid-conversation-system-clear-at-2026-08-21"`

  - `"compact-2026-09-04"`

  - `"inline-tools-2026-09-15"`

  - `"mcp-client-2026-09-15"`

  - `"ce-plugins-2026-09-01"`

  - `"spend-limit-reads-2026-09-26"`

  - `"telemetry-destinations-2026-08-11"`

  - `"webhooks-2026-10-07"`

  - `"admin-user-sign-out-2026-10-08"`

  - `"message-threads-2026-08-12"`

  - `"analytics-usage-cost-2026-08-24"`

  - `"experimental-claude-tag-2026-10-21"`

  - `"admin-ip-allowlist-2026-10-22"`

  - `"ce-claude-code-managed-settings-2026-10-06"`

  - `"ce-connectors-2026-09-16"`

  - `"ce-project-tags-2026-10-09"`

  - `"efs-2026-10-01"`

  - `"google-managed-data-controls-2026-09-01"`

  - `"mcp-client-2026-11-21"`

  - `"platform-efs-attestation-2026-11-05"`

  - `"resumption-2026-10-08"`

  - `"thinking-display-titles-2026-12-01"`

  - `"user-profiles-billing-2026-10-01"`

## Body parameters

- `installation_preference: BetaPluginInstallationPreference`

  The installation setting to write for the target: one of `required`, `auto_install`, `available`, or `not_available`.

  - `"auto_install"`

  - `"available"`

  - `"not_available"`

  - `"required"`
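
The body is a JSON object with this one field. A minimal sketch that accepts only the four listed values before building it; the function name is hypothetical.

```bash
# Hypothetical helper: print the JSON body for one of the four listed values.
preference_body() {
  case $1 in
    required | auto_install | available | not_available)
      printf '{"installation_preference": "%s"}\n' "$1" ;;
    *)
      echo "unknown installation_preference: $1" >&2
      return 1 ;;
  esac
}

preference_body auto_install   # prints {"installation_preference": "auto_install"}
```

The output can be passed to `curl` with `-d "$(preference_body required)"`. Restricting the input to a fixed set also means the value never needs JSON escaping.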

## Returns

- `BetaPluginInstallationSetting object`

  The installation setting an organization-owned Plugin holds for one
  target. It has no ID of its own: it is addressed by the Plugin's ID and the
  target.

  - `type: "plugin_installation_setting"`

    Always `plugin_installation_setting`.

    default: plugin_installation_setting

  - `created_at: string`

    When the target was first given a setting for this Plugin.

    format: date-time

  - `installation_preference: BetaPluginInstallationPreference`

    The setting the target holds for this Plugin. One of `required`, `auto_install`, `available`, `not_available`; a value this API does not yet name is returned as stored.

    - `"auto_install"`

    - `"available"`

    - `"not_available"`

    - `"required"`

  - `plugin_id: string`

    The Plugin's ID.

  - `target: BetaPluginInstallationTarget`

    Whose setting this is: `organization` (the Plugin's own organization-wide setting) or `rbac_group` (one RBAC Group's own setting).

    - `BetaPluginTargetOrganization object`

      - `type: "organization"`

        Every member of the organization.

        default: organization

    - `BetaPluginTargetRBACGroup object`

      - `type: "rbac_group"`

        An RBAC Group.

        default: rbac_group

      - `rbac_group_id: string`

        The RBAC Group's ID.

  - `updated_at: string`

    When the target's setting for this Plugin last changed.

    format: date-time
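
A client reading this object has to handle both target shapes and a preference value it does not recognize. A rough sketch using `sed`, assuming the string values contain no whitespace or escaped quotes; the helper names and the abbreviated sample response (including `rbac_group_example`) are hypothetical.

```bash
# Hypothetical helper: print the value of a string field from JSON on stdin.
# Assumes the field name is unique and its value has no whitespace or escaped quotes.
json_field() {
  tr -d ' \t\r\n' | sed -n "s/.*\"$1\":\"\([^\"]*\)\".*/\1/p"
}

# Hypothetical helper: summarize a setting object as "target: preference".
describe_setting() {
  local json group preference
  json=$(cat)
  group=$(printf '%s' "$json" | json_field rbac_group_id)
  preference=$(printf '%s' "$json" | json_field installation_preference)

  # Values the API does not yet name are returned as stored, so flag them.
  case $preference in
    required | auto_install | available | not_available) ;;
    *) preference="$preference (unrecognized)" ;;
  esac

  # Only an rbac_group target carries rbac_group_id.
  printf '%s: %s\n' "${group:-organization}" "$preference"
}

# Abbreviated, hypothetical response; prints "rbac_group_example: available".
describe_setting <<'EOF'
{
  "installation_preference": "available",
  "target": { "type": "rbac_group", "rbac_group_id": "rbac_group_example" }
}
EOF
```

A real JSON parser such as `jq` is the sturdier choice outside a quick script.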

## Errors

Any method can also return the general [HTTP errors](https://platform.claude.com/docs/en/api/errors?sdk=http).

Each code below is the value of `error.details.error_code` in the response body.

- `sandbox_egress_restricted` (HTTP status 403)

  The request came from a Claude sandbox with restricted network access, which is not allowed to make this request. Send it from outside the sandbox, or from a sandbox with unrestricted network access.
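
A caller can branch on the HTTP status together with `error.details.error_code`. A minimal sketch covering the failures named on this page; the function name and messages are hypothetical, and the sample body is reduced to the one documented field path, so real error bodies likely carry more fields.

```bash
# Hypothetical helper: turn an HTTP status and error body into a short hint.
explain_failure() {
  local status="$1" body="$2" code
  # Assumes error_code appears once and contains no whitespace or escaped quotes.
  code=$(printf '%s' "$body" | tr -d ' \t\r\n' \
    | sed -n 's/.*"error_code":"\([^"]*\)".*/\1/p')

  case "$status:$code" in
    403:sandbox_egress_restricted) echo "send the request from outside the restricted sandbox" ;;
    404:*) echo "not found; a member-owned Plugin is one cause" ;;
    503:*) echo "retry if x-should-retry is true" ;;
    *)     echo "see the general HTTP errors (status $status)" ;;
  esac
}

# Reduced, hypothetical error body.
explain_failure 403 '{"error": {"details": {"error_code": "sandbox_egress_restricted"}}}'
# prints "send the request from outside the restricted sandbox"
```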

## Example

```bash
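# TARGET is `organization` or an RBAC Group ID (prefixed `rbac_group_`).
# ANTHROPIC_API_KEY must be an Admin API key with the `write:plugins` scope.
curl "https://api.anthropic.com/v1/organizations/plugins/$PLUGIN_ID/installation_settings/$TARGET" \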
    -H 'Content-Type: application/json' \
    -H 'anthropic-version: 2026-10-21' \
    -H "Authorization: Bearer $ANTHROPIC_API_KEY" \
    -d '{
          "installation_preference": "required"
        }'
```

### Response (200)

```json
{
  "created_at": "2026-03-14T09:26:53.589793Z",
  "installation_preference": "auto_install",
  "plugin_id": "plugin_01JyHfbRkZvD1gW7oTqXc3Ne",
  "target": {
    "type": "organization"
  },
  "type": "plugin_installation_setting",
  "updated_at": "2026-03-14T09:26:53.589793Z"
}
```