---
title: Set RBAC Group Claude Code Managed Settings
url: https://platform.claude.com/docs/en/api/beta/organization/claude_code/managed_settings/rbac_groups/set
---

# Set RBAC Group Claude Code Managed Settings

**POST** `/v1/organizations/claude_code/managed_settings/rbac_groups/{rbac_group_id}`

Create or replace an RBAC Group's Claude Code managed settings.

A group that gets settings for the first time joins the end of `rbac_group_order`, and a group whose settings are replaced keeps its place. Until a new group is moved up, its members who also belong to an earlier group keep the earlier group's settings.

In `organization` mode, a write changes no member's settings until the organization switches to `rbac_groups` mode. Once a group has settings, that switch no longer copies the organization settings into the default settings. Members who belong to no RBAC Group in `rbac_group_order` then receive no settings unless you set the default settings before the switch.
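
These rules can be modeled locally to predict which settings a member receives. The following is a minimal sketch, not the service's implementation. It assumes the earliest matching group in `rbac_group_order` wins. The function `settings_source`, its arguments, and the group IDs are hypothetical.

```bash
# Hypothetical local model of the precedence rules. It makes no API call.
# Usage: settings_source MODE "ORDER" "MEMBER_GROUPS" HAS_DEFAULT
# ORDER and MEMBER_GROUPS are space-separated IDs. HAS_DEFAULT is yes or no.
settings_source() {
  local mode="$1" order="$2" member_groups="$3" has_default="$4" group

  # In organization mode, group settings do not affect members.
  if [ "$mode" = organization ]; then
    echo organization
    return
  fi

  # Assumption: the first group in the order that the member belongs to wins.
  for group in $order; do
    case " $member_groups " in
      *" $group "*) echo "$group"; return ;;
    esac
  done

  # No group matched: use the default settings if they exist.
  if [ "$has_default" = yes ]; then echo default; else echo none; fi
}

# rbac_group_new was just added, so it is last in the order.
settings_source rbac_groups "rbac_group_old rbac_group_new" "rbac_group_new rbac_group_old" no
# prints rbac_group_old
settings_source rbac_groups "rbac_group_old rbac_group_new" "rbac_group_other" no
# prints none
```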

Get the group's ID from the RBAC Groups API. A single key can hold both the `read:rbac_groups` and `write:claude_code_managed_settings` scopes.

**Accepted credentials:** an organization-level Admin API key with the `write:claude_code_managed_settings` scope.

Every request must include the beta header `anthropic-beta: ce-claude-code-managed-settings-2026-10-06`. A request without it, or from an organization not enabled for this beta, returns `404`. The Claude Code Managed Settings API is in beta and is available to Claude Enterprise organizations only.

A write that returns `503` may still have been applied. Retrying it is safe.
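
One way to act on this is to resend the same request with exponential backoff. This is a minimal sketch: the endpoint and headers match the Example section, while `post_settings`, `retry_on_503`, `RETRY_DELAY`, the file names, and the five-attempt cap are assumptions.

```bash
# Hypothetical wrapper: POST the request body in file $2 for group $1.
# Saves the response body to response.json and prints the HTTP status.
post_settings() {
  curl -sS -o response.json -w '%{http_code}' \
    "https://api.anthropic.com/v1/organizations/claude_code/managed_settings/rbac_groups/$1" \
    -H 'Content-Type: application/json' \
    -H 'anthropic-version: 2026-10-21' \
    -H 'anthropic-beta: ce-claude-code-managed-settings-2026-10-06' \
    -H "Authorization: Bearer $ANTHROPIC_API_KEY" \
    --data-binary "@$2"
}

# Hypothetical helper: rerun a status-printing command while it prints 503.
retry_on_503() {
  local attempt=1 max_attempts=5 delay="${RETRY_DELAY:-1}" code
  while :; do
    code=$("$@") || true  # keep the printed status even if the command fails
    if [ "$code" != 503 ] || [ "$attempt" -ge "$max_attempts" ]; then
      echo "$code"
      return
    fi
    sleep "$delay"
    delay=$((delay * 2))  # double the wait before each retry
    attempt=$((attempt + 1))
  done
}

# Usage (sends a real request):
#   retry_on_503 post_settings "$RBAC_GROUP_ID" body.json
```

Because each write replaces the whole document, resending the same body stores the same settings whether or not the first attempt was applied.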

## Path parameters

- `rbac_group_id: string`

  The RBAC Group's ID, prefixed `rbac_group_`.

## Headers

- `"anthropic-version": optional string`

  The version of the Claude API you want to use.

  Read more about [versioning and version history](https://platform.claude.com/docs/en/api/versioning?sdk=http).

- `"anthropic-beta": array of AnthropicBeta`

  This endpoint is in beta: requests must send `ce-claude-code-managed-settings-2026-10-06` in this header.

  - `string`

  - `"computer-use-2024-10-22"`

  - `"computer-use-2025-01-24"`

  - `"output-128k-2025-02-19"`

  - `"mcp-client-2025-04-04"`

  - `"mcp-client-2025-11-20"`

  - `"dev-full-thinking-2025-05-14"`

  - `"interleaved-thinking-2025-05-14"`

  - `"code-execution-2025-05-22"`

  - `"context-1m-2025-08-07"`

  - `"context-management-2025-06-27"`

  - `"model-context-window-exceeded-2025-08-26"`

  - `"fast-mode-2026-02-01"`

  - `"output-300k-2026-03-24"`

  - `"user-profiles-2026-03-24"`

  - `"user-profiles-2026-08-18"`

  - `"user-profiles-2026-09-04"`

  - `"advisor-tool-2026-03-01"`

  - `"managed-agents-2026-04-01"`

  - `"dreaming-2026-04-21"`

  - `"thinking-token-count-2026-05-13"`

  - `"server-side-fallback-2026-06-01"`

  - `"server-side-fallback-2026-07-01"`

  - `"fallback-credit-2026-06-01"`

  - `"fallback-credit-2026-07-01"`

  - `"agent-memory-2026-07-22"`

  - `"mid-conversation-tool-changes-2026-07-01"`

  - `"compact-2026-01-12"`

  - `"computer-use-2025-11-24"`

  - `"mcp-tunnels-2026-06-22"`

  - `"structured-outputs-2025-11-13"`

  - `"task-budgets-2026-03-13"`

  - `"thinking-display-updates-2026-08-18"`

  - `"mid-conversation-output-config-2026-07-01"`

  - `"thinking-binding-controls-2026-08-01"`

  - `"mid-conversation-system-clear-at-2026-08-21"`

  - `"compact-2026-09-04"`

  - `"inline-tools-2026-09-15"`

  - `"mcp-client-2026-09-15"`

  - `"ce-plugins-2026-09-01"`

  - `"spend-limit-reads-2026-09-26"`

  - `"telemetry-destinations-2026-08-11"`

  - `"webhooks-2026-10-07"`

  - `"admin-user-sign-out-2026-10-08"`

  - `"message-threads-2026-08-12"`

  - `"analytics-usage-cost-2026-08-24"`

  - `"experimental-claude-tag-2026-10-21"`

  - `"admin-ip-allowlist-2026-10-22"`

  - `"ce-claude-code-managed-settings-2026-10-06"`

  - `"ce-connectors-2026-09-16"`

  - `"ce-project-tags-2026-10-09"`

  - `"efs-2026-10-01"`

  - `"google-managed-data-controls-2026-09-01"`

  - `"mcp-client-2026-11-21"`

  - `"platform-efs-attestation-2026-11-05"`

  - `"resumption-2026-10-08"`

  - `"thinking-display-titles-2026-12-01"`

  - `"user-profiles-billing-2026-10-01"`

## Body parameters

- `settings: map[unknown]`

  The whole settings document, as a JSON object of Claude Code managed settings. It replaces any stored document. The maximum size is 1 MiB, measured as compact JSON with non-ASCII characters written as Unicode escapes.
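
The file size on disk can differ from the measured size, because whitespace is dropped and each non-ASCII character expands to an escape. This sketch estimates the size before sending. It assumes `python3` is available and that its compact serialization is close to the server's. The functions `settings_size` and `fits_limit` and the `note` key are hypothetical.

```bash
# Hypothetical helper: read a settings document on stdin and print its size
# in bytes as compact JSON with non-ASCII characters escaped.
settings_size() {
  python3 -c 'import json, sys
doc = json.load(sys.stdin.buffer)
print(len(json.dumps(doc, separators=(",", ":"), ensure_ascii=True)))'
}

# Hypothetical helper: succeed if the document on stdin is at most 1 MiB.
fits_limit() {
  local size
  size=$(settings_size) || return 1
  [ "$size" -le $((1024 * 1024)) ]
}

# Serialized as {"note":"caf\u00e9"}, where the accented letter takes 6 bytes.
printf '%s' '{ "note": "café" }' | settings_size
# prints 20
```

Leave some margin near the limit, since the server's serialization may differ slightly from this estimate.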

## Returns

- `BetaClaudeCodeRBACGroupManagedSettings object`

  - `type: "claude_code_rbac_group_managed_settings"`

    Always `claude_code_rbac_group_managed_settings`.

    default: claude_code_rbac_group_managed_settings

  - `created_at: string`

    When the settings document this group uses was first stored, in RFC 3339 format. This can be earlier than when the group got its settings, and it changes if the group gets a different document.

    format: date-time

  - `rbac_group_id: string`

    The RBAC Group's ID, prefixed `rbac_group_`.

  - `rbac_group_status: BetaClaudeCodeRBACGroupStatus`

    Whether the group is still one of the organization's RBAC Groups. Its `type` is `active` if it is, `deleted` if it is not, and `unknown` if that cannot be checked right now. A deleted group's settings stay in `rbac_group_order` but match no member.

    - `BetaClaudeCodeRBACGroupStatusActive object`

      - `type: "active"`

        Always `active`.

        default: active

    - `BetaClaudeCodeRBACGroupStatusDeleted object`

      - `type: "deleted"`

        Always `deleted`.

        default: deleted

    - `BetaClaudeCodeRBACGroupStatusUnknown object`

      - `type: "unknown"`

        Always `unknown`.

        default: unknown

  - `settings: map[unknown] or null`

    The group's settings document, or `null` if it can no longer be read. Replacing the document makes it readable again.

  - `updated_at: string`

    When this group's settings or its position in the order last changed, in RFC 3339 format. Its position changes whenever the number of groups ahead of it changes.

    format: date-time
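
A `200` response does not by itself show that the settings can match members, so a client may want to inspect `rbac_group_status` and `settings`. This is a minimal sketch that assumes `python3` is available. The function `check_response`, its messages, and the trimmed sample body are hypothetical.

```bash
# Hypothetical helper: read a response body on stdin and summarize it.
check_response() {
  local fields group_status settings_state
  fields=$(python3 -c 'import json, sys
r = json.load(sys.stdin.buffer)
print(r["rbac_group_status"]["type"], "null" if r["settings"] is None else "present")') || return 1
  group_status="${fields% *}"    # text before the space
  settings_state="${fields#* }"  # text after the space

  case "$group_status" in
    active)  echo "active: settings can match members" ;;
    deleted) echo "deleted: settings match no member" ;;
    unknown) echo "unknown: check again later" ;;
    *)       echo "unrecognized status: $group_status" ;;
  esac

  # A null document can no longer be read and needs to be replaced.
  if [ "$settings_state" = null ]; then
    echo "settings unreadable: replace the document"
  fi
}

# Sample body trimmed to the two fields the helper reads.
printf '%s' '{"rbac_group_status": {"type": "deleted"}, "settings": {}}' | check_response
# prints deleted: settings match no member
```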

## Errors

Any method can also return the general [HTTP errors](https://platform.claude.com/docs/en/api/errors?sdk=http).

Each code below is the value of `error.details.error_code` in the response body.

- `cmek_feature_unsupported` (HTTP status 400)

  The stored settings document cannot currently be read or replaced. Contact support. If you no longer need these settings, you can instead delete the group's settings or clear the default settings.

- `cmek_key_disabled` (HTTP status 400)

  The workspace's customer-managed encryption key is disabled or revoked. Re-enable the key, then retry.

- `rbac_group_order_limit_exceeded` (HTTP status 400)

  The RBAC Group order already holds the maximum number of groups. Delete another group's settings first.

- `request_body_timeout` (HTTP status 400)

  The request body did not finish arriving in time, so nothing was changed. Send a smaller body, or send it over a faster connection.

- `settings_document_limit_exceeded` (HTTP status 400)

  The organization has reached its limit of settings documents, which counts unused ones. An owner can remove unused documents in claude.ai. Deleting a group's settings or clearing the default settings also frees a document if nothing else uses it. None of these remedies works once the organization has also reached its settings history limit.

- `settings_history_limit_exceeded` (HTTP status 400)

  The organization has reached its settings history limit, a cap on stored versions of its settings documents. Nothing in the API or claude.ai lowers the count, so contact support. Creating or deleting group settings, creating or clearing the default settings, and reordering are refused. Changing the mode still works, unless it would copy the organization settings into a new default.

- `sandbox_egress_restricted` (HTTP status 403)

  The request came from a Claude sandbox with restricted network access, and such sandboxes are not allowed to make this request. Send it from outside the sandbox, or from a sandbox with unrestricted network access.

- `rbac_group_not_found` (HTTP status 404)

  The RBAC Group is not one of the organization's groups.
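
Several of these codes share HTTP status `400`, so a client can branch on `error.details.error_code` instead of the status. This sketch maps each code to a short form of its remedy. It assumes `python3` is available. The functions `error_code` and `next_step`, their messages, and the trimmed sample body are hypothetical.

```bash
# Hypothetical helper: print error.details.error_code from a body on stdin,
# or an empty line if the field is absent.
error_code() {
  python3 -c 'import json, sys
err = json.load(sys.stdin.buffer).get("error") or {}
print((err.get("details") or {}).get("error_code") or "")'
}

# Hypothetical helper: print a suggested next step for error code $1.
next_step() {
  case "$1" in
    cmek_feature_unsupported)         echo "contact support, or delete the settings" ;;
    cmek_key_disabled)                echo "re-enable the key, then retry" ;;
    rbac_group_order_limit_exceeded)  echo "delete another group's settings" ;;
    request_body_timeout)             echo "send a smaller body or use a faster connection" ;;
    settings_document_limit_exceeded) echo "free an unused settings document" ;;
    settings_history_limit_exceeded)  echo "contact support" ;;
    sandbox_egress_restricted)        echo "send from outside the restricted sandbox" ;;
    rbac_group_not_found)             echo "check the group ID" ;;
    *)                                echo "handle as a general HTTP error" ;;
  esac
}

# Sample body trimmed to the path the helper reads.
body='{"error": {"details": {"error_code": "cmek_key_disabled"}}}'
next_step "$(printf '%s' "$body" | error_code)"
# prints re-enable the key, then retry
```

The fallback branch catches responses that carry none of these codes.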

## Example

```bash
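# ANTHROPIC_API_KEY must be an organization-level Admin API key with the
# write:claude_code_managed_settings scope. The -d flag makes this a POST.
curl "https://api.anthropic.com/v1/organizations/claude_code/managed_settings/rbac_groups/$RBAC_GROUP_ID" \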
    -H 'Content-Type: application/json' \
    -H 'anthropic-version: 2026-10-21' \
    -H 'anthropic-beta: ce-claude-code-managed-settings-2026-10-06' \
    -H "Authorization: Bearer $ANTHROPIC_API_KEY" \
    -d '{
          "settings": {
            "permissions": {
              "deny": [
                "Read(./.env)"
              ]
            }
          }
        }'
```

### Response (200)

```json
{
  "created_at": "2019-12-27T18:11:19.117Z",
  "rbac_group_id": "rbac_group_012rppKaSVsmTo6NqRDXQXNF",
  "rbac_group_status": {
    "type": "active"
  },
  "settings": {
    "foo": "bar"
  },
  "type": "claude_code_rbac_group_managed_settings",
  "updated_at": "2019-12-27T18:11:19.117Z"
}
```