---
title: Set Spend Limit
url: https://platform.claude.com/docs/en/api/beta/organization/spend_limits/set
---

# Set Spend Limit

**POST** `/v1/organizations/spend_limits`

Set a spend limit.

This endpoint is an upsert keyed on (`scope`, `period`): setting a limit that
already exists overwrites it in place. A Claude Enterprise organization sets
`user` limits; its seat-tier, group, and organization-level defaults are
configured in claude.ai. A Claude Console organization sets `organization` and
`workspace` limits, which are monthly and always carry an amount. Setting
`organization` and `workspace` limits through the API is in an early access
preview. To request access, contact your Anthropic account team.
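
The upsert behavior can be pictured with a small in-memory model. This is only a sketch, not the service's implementation: `limits`, `upsert_limit`, `get_limit`, and the member `user_A` are hypothetical, and it assumes a scope is identified by its type together with its ID. It needs Bash 4 or later for associative arrays.

```bash
# Hypothetical model: one stored amount per (scope, period) key.
declare -A limits=()

# upsert_limit SCOPE PERIOD AMOUNT: create the entry, or overwrite it if present.
# Assumption: SCOPE is written as "type:id".
upsert_limit() {
  limits["$1/$2"]=$3
}

# get_limit SCOPE PERIOD: print the stored amount.
get_limit() {
  echo "${limits["$1/$2"]}"
}

upsert_limit user:user_A monthly 50000  # new key
upsert_limit user:user_A daily 5000     # different period, so a second key
upsert_limit user:user_A monthly 75000  # same key, so it overwrites 50000

echo "${#limits[@]}"           # 2
get_limit user:user_A monthly  # 75000
get_limit user:user_A daily    # 5000
```

The third write replaces the monthly amount rather than adding a limit, and the daily limit is untouched.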

## Headers

- `"anthropic-version": optional string`

  The version of the Claude API you want to use.

  Read more about [versioning and our version history](https://platform.claude.com/docs/en/api/versioning?sdk=http).

- `"anthropic-beta": optional array of AnthropicBeta`

  Optional header to specify the beta version(s) you want to use.

  - `string`

  - `"computer-use-2024-10-22"`

  - `"computer-use-2025-01-24"`

  - `"output-128k-2025-02-19"`

  - `"mcp-client-2025-04-04"`

  - `"mcp-client-2025-11-20"`

  - `"dev-full-thinking-2025-05-14"`

  - `"interleaved-thinking-2025-05-14"`

  - `"code-execution-2025-05-22"`

  - `"context-1m-2025-08-07"`

  - `"context-management-2025-06-27"`

  - `"model-context-window-exceeded-2025-08-26"`

  - `"fast-mode-2026-02-01"`

  - `"output-300k-2026-03-24"`

  - `"user-profiles-2026-03-24"`

  - `"user-profiles-2026-08-18"`

  - `"user-profiles-2026-09-04"`

  - `"advisor-tool-2026-03-01"`

  - `"managed-agents-2026-04-01"`

  - `"dreaming-2026-04-21"`

  - `"thinking-token-count-2026-05-13"`

  - `"server-side-fallback-2026-06-01"`

  - `"server-side-fallback-2026-07-01"`

  - `"fallback-credit-2026-06-01"`

  - `"fallback-credit-2026-07-01"`

  - `"agent-memory-2026-07-22"`

  - `"mid-conversation-tool-changes-2026-07-01"`

  - `"compact-2026-01-12"`

  - `"computer-use-2025-11-24"`

  - `"mcp-tunnels-2026-06-22"`

  - `"structured-outputs-2025-11-13"`

  - `"task-budgets-2026-03-13"`

  - `"thinking-display-updates-2026-08-18"`

  - `"mid-conversation-output-config-2026-07-01"`

  - `"thinking-binding-controls-2026-08-01"`

  - `"mid-conversation-system-clear-at-2026-08-21"`

  - `"compact-2026-09-04"`

  - `"inline-tools-2026-09-15"`

  - `"mcp-client-2026-09-15"`

  - `"ce-plugins-2026-09-01"`

  - `"spend-limit-reads-2026-09-26"`

  - `"telemetry-destinations-2026-08-11"`

  - `"webhooks-2026-10-07"`

  - `"admin-user-sign-out-2026-10-08"`

  - `"message-threads-2026-08-12"`

  - `"analytics-usage-cost-2026-08-24"`

  - `"experimental-claude-tag-2026-10-21"`

  - `"admin-ip-allowlist-2026-10-22"`

  - `"ce-claude-code-managed-settings-2026-10-06"`

  - `"ce-connectors-2026-09-16"`

  - `"ce-project-tags-2026-10-09"`

  - `"efs-2026-10-01"`

  - `"google-managed-data-controls-2026-09-01"`

  - `"mcp-client-2026-11-21"`

  - `"platform-efs-attestation-2026-11-05"`

  - `"resumption-2026-10-08"`

  - `"thinking-display-titles-2026-12-01"`

  - `"user-profiles-billing-2026-10-01"`
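
Because `anthropic-beta` accepts an array, a request may need to carry several values. A minimal sketch, assuming the array is sent as one comma-separated header value: `beta_header` is a hypothetical helper, and the two beta names are taken from the list above purely for illustration, not because this endpoint requires them.

```bash
# beta_header NAME...: print an anthropic-beta header line (hypothetical helper).
# Assumption: multiple betas are joined with commas in a single header.
beta_header() {
  local IFS=,  # "$*" joins the arguments with the first character of IFS
  printf 'anthropic-beta: %s\n' "$*"
}

beta_header spend-limit-reads-2026-09-26 webhooks-2026-10-07
# anthropic-beta: spend-limit-reads-2026-09-26,webhooks-2026-10-07
```

The result can be passed to curl as `-H "$(beta_header NAME...)"`.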

## Body parameters

- `amount: string or null`

  Limit amount as a non-negative integer decimal string in the minor unit of the organization's billing currency (cents for USD): `"50000"` is $500.00. `null` sets an explicit no-limit override for this `scope` and `period` only. Each period resolves independently, so caps for other periods still apply.

- `scope: BetaSpendLimitUserScope or BetaSpendLimitOrganizationScope or BetaSpendLimitWorkspaceScope`

  What the limit applies to. Claude Enterprise organizations set `user` limits. Claude Console organizations set `organization` and `workspace` limits. Any other combination returns 400. Setting `organization` and `workspace` limits through the API is in an early access preview. To request access, contact your Anthropic account team.

  - `BetaSpendLimitUserScope object`

    Scope selecting a single member of the organization.

    - `type: "user"`

      Scope type. Always `user` for this scope.

      default: user

    - `user_id: string`

      Tagged ID of the member the spend limit applies to.

  - `BetaSpendLimitOrganizationScope object`

    - `type: "organization"`

      default: organization

  - `BetaSpendLimitWorkspaceScope object`

    Scope selecting one workspace of a Claude Console organization.

    - `type: "workspace"`

      Scope type. Always `workspace` for this scope.

      default: workspace

    - `workspace_id: string`

      Tagged ID of the workspace the spend limit applies to.

- `period: optional BetaSpendLimitPeriod`

  Length of the window the limit resets over. `organization` and `workspace` limits are monthly.

  - `"daily"`

  - `"monthly"`

  - `"weekly"`
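
The parameters above can be assembled into a request body as follows. This is a minimal sketch, assuming the billing currency is USD (two decimal places) and that tagged IDs need no JSON escaping. `usd_to_cents`, `limit_body`, and the `none` keyword are hypothetical names; the client-side checks only mirror the rules stated on this page.

```bash
# usd_to_cents AMOUNT: convert "500" or "19.99" to cents without floating point.
# Hypothetical helper; assumes a currency with two decimal places.
usd_to_cents() {
  [[ $1 =~ ^([0-9]+)(\.([0-9]{1,2}))?$ ]] || return 1
  local dollars=${BASH_REMATCH[1]} cents=${BASH_REMATCH[3]:-}00
  # 10# forces base 10 so leading zeros are not read as octal.
  echo $(( 10#$dollars * 100 + 10#${cents:0:2} ))
}

# limit_body TYPE ID PERIOD USD: print the JSON body (hypothetical helper).
# ID is ignored for organization; USD "none" maps to a null amount.
limit_body() {
  local type=$1 id=$2 period=$3 usd=$4 scope amount

  case $period in
    daily | weekly | monthly) ;;
    *) echo "unknown period: $period" >&2; return 1 ;;
  esac

  # Assumption: IDs contain no characters that need JSON escaping.
  case $type in
    user) scope="{\"type\":\"user\",\"user_id\":\"$id\"}" ;;
    workspace) scope="{\"type\":\"workspace\",\"workspace_id\":\"$id\"}" ;;
    organization) scope='{"type":"organization"}' ;;
    *) echo "unknown scope type: $type" >&2; return 1 ;;
  esac

  # organization and workspace limits are monthly and always carry an amount.
  if [[ $type != user && ( $period != monthly || $usd == none ) ]]; then
    echo "$type limits must be monthly and carry an amount" >&2
    return 1
  fi

  if [[ $usd == none ]]; then
    amount=null  # JSON null, unquoted
  else
    amount=$(usd_to_cents "$usd") || return 1
    amount="\"$amount\""  # the API expects a string, not a number
  fi

  printf '{"amount":%s,"scope":%s,"period":"%s"}\n' "$amount" "$scope" "$period"
}

limit_body organization - monthly 500
# {"amount":"50000","scope":{"type":"organization"},"period":"monthly"}
```

Working in integers avoids the rounding errors that multiplying a floating-point dollar amount by 100 can introduce.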

## Returns

- `BetaSpendLimit object`

  A configured spend limit: a cap on metered spend for one scope and period.

  - `type: "spend_limit"`

    Object type. Always `spend_limit`.

    default: spend_limit

  - `id: string`

    Unique tagged ID of the spend limit (`spl_...`).

  - `amount: string or null`

    Limit amount as a non-negative integer decimal string in the minor unit of `currency` (cents for USD): `"50000"` is $500.00. `null` means no numeric cap is configured at this scope; see the effective report for whether a limit applies.

  - `auto_raise: BetaSpendLimitAutoRaise or null`

    Read-only. The automatic raise on this limit, or `null` if it has none. Only a Claude Enterprise member's per-user limit can have one. The raise is set when the member's spend-limit increase request is approved automatically, and Anthropic reverts the limit some time after the raise's `expires_at`.

    Setting the limit to a different amount before the revert, through this API or in claude.ai, ends the raise for good: this field becomes `null` and the limit is not reverted, even if a later write sets the raised amount again. Setting the same amount leaves the raise in place, and the limit still reverts. A later period's automatic approval can start a new raise on the same limit.

    - `expires_at: string`

      RFC 3339 datetime at which the raise expires: the start of the limit's next period. The limit keeps the raised amount until Anthropic reverts it some time later, so this timestamp can be in the past.

      format: date-time

    - `reverts_to: BetaSpendLimitAutoRaiseRevertsTo`

      What the revert does: restore the member's earlier per-user amount, or remove this limit so an inherited one applies again.

      - `BetaSpendLimitAutoRaiseRevertsToAmount object`

        The member had a per-user limit before the raise. The revert restores
        this amount.

        - `type: "amount"`

          Always `amount` for this variant.

          default: amount

        - `amount: string`

          The per-user limit the member had before the raise, as a non-negative integer decimal string in the minor unit of the limit's `currency`.

      - `BetaSpendLimitAutoRaiseRevertsToInherited object`

        The member had no per-user limit for this period before the raise. The
        revert removes this limit, and any inherited limit applies again.

        - `type: "inherited"`

          Always `inherited` for this variant.

          default: inherited

    - `spend_limit_increase_request_id: string`

      Tagged ID (`slir_...`) of the spend-limit increase request whose automatic approval set this limit.

  - `created_at: string`

    RFC 3339 datetime at which the spend limit was created.

    format: date-time

  - `currency: string`

    ISO 4217 code of the organization's billing currency; the unit for `amount`.

  - `is_enabled: boolean`

    Read-only. For an `organization` limit, `false` when extra usage is switched off for this organization; `amount` is kept and applies again when extra usage is switched back on. Always `true` for other limits.

  - `period: BetaSpendLimitPeriod`

    Length of the window the limit resets over. `amount` caps spend within each period.

    - `"daily"`

    - `"monthly"`

    - `"weekly"`

  - `scope: BetaSpendLimitUserScope or BetaSpendLimitSeatTierScope or BetaSpendLimitRBACGroupScope or 4 more`

    What the limit applies to. A tagged union on `type`; each variant carries the identifier for its scope.

    - `BetaSpendLimitUserScope object`

      Scope selecting a single member of the organization.

      - `type: "user"`

        Scope type. Always `user` for this scope.

        default: user

      - `user_id: string`

        Tagged ID of the member the spend limit applies to.

    - `BetaSpendLimitSeatTierScope object`

      - `type: "seat_tier"`

        default: seat_tier

      - `seat_tier: string`

    - `BetaSpendLimitRBACGroupScope object`

      - `type: "rbac_group"`

        default: rbac_group

      - `rbac_group_id: string`

    - `BetaSpendLimitOrganizationServiceScope object`

      - `type: "organization_service"`

        default: organization_service

      - `service: string`

    - `BetaSpendLimitOrganizationScope object`

      - `type: "organization"`

        default: organization

    - `BetaSpendLimitWorkspaceScope object`

      Scope selecting one workspace of a Claude Console organization.

      - `type: "workspace"`

        Scope type. Always `workspace` for this scope.

        default: workspace

      - `workspace_id: string`

        Tagged ID of the workspace the spend limit applies to.

    - `BetaSpendLimitUsageTierScope object`

      Scope of the monthly spend cap Anthropic sets for a Claude Console
      organization from its usage tier, or a higher cap Anthropic granted the
      organization. Read-only; its `created_at` and `updated_at` are the
      organization's creation time, so `amount` can change while `updated_at` stays
      the same.

      - `type: "usage_tier"`

        Scope type. Always `usage_tier` for this scope.

        default: usage_tier

  - `updated_at: string`

    RFC 3339 datetime at which the spend limit was last modified.

    format: date-time
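
The `auto_raise` rules decide what a write does to a raised limit, and they can be sketched as a small decision function. `describe_write` and its arguments are hypothetical: the second argument condenses `auto_raise` into `none`, `inherited`, or the `reverts_to` amount. It assumes the write happens before the revert and that amounts can be compared as plain strings.

```bash
# describe_write CURRENT REVERTS_TO NEW: summarize the effect of a write.
# Hypothetical helper. REVERTS_TO is "none" (auto_raise is null),
# "inherited", or the earlier per-user amount.
# Assumption: amounts have no leading zeros, so string comparison is enough.
describe_write() {
  local current=$1 reverts_to=$2 new=$3
  if [[ $reverts_to == none ]]; then
    echo "no raise: limit is $new"
  elif [[ $new != "$current" ]]; then
    # A different amount ends the raise, and no revert follows.
    echo "raise ended: limit stays $new"
  elif [[ $reverts_to == inherited ]]; then
    echo "raise kept: limit is removed at revert"
  else
    echo "raise kept: limit reverts to $reverts_to"
  fi
}

describe_write 80000 50000 80000      # raise kept: limit reverts to 50000
describe_write 80000 50000 90000      # raise ended: limit stays 90000
describe_write 80000 inherited 80000  # raise kept: limit is removed at revert
```

One consequence: writing the raised amount again does not make it permanent, so check `auto_raise` in the response if you expect the limit to persist.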

## Errors

Each code below is the value of `error.details.error_code` in the response body. Any method can also return the general [HTTP errors](https://platform.claude.com/docs/en/api/errors?sdk=http).

- `sandbox_egress_restricted` (HTTP status 403)

  The request came from a Claude sandbox with restricted network access, and such sandboxes are not allowed to make this request. Send it from outside the sandbox, or from a sandbox with unrestricted network access.

- `spend_limits_admin_api_writes_not_enabled` (HTTP status 403)

  The organization cannot retrieve, set, or delete spend limits with an Admin API credential.
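
Both codes share HTTP status 403, so a client has to read `error.details.error_code` to tell them apart. A minimal sketch: `explain_error` is a hypothetical helper, and the sample body is cut down to that one field rather than being a real response. It assumes `error_code` appears once, on the same line as its value; a JSON parser would be more robust than `sed`.

```bash
# explain_error: read an error body on stdin and print a hint (hypothetical helper).
explain_error() {
  local code
  # Assumption: "error_code" occurs once, with its value on the same line.
  code=$(sed -n 's/.*"error_code"[[:space:]]*:[[:space:]]*"\([^"]*\)".*/\1/p')
  case $code in
    sandbox_egress_restricted)
      echo "send the request from outside the restricted sandbox" ;;
    spend_limits_admin_api_writes_not_enabled)
      echo "Admin API credentials cannot manage spend limits for this organization" ;;
    *)
      echo "not an endpoint-specific code; see the general HTTP errors" ;;
  esac
}

# Illustrative body containing only the field the helper reads.
echo '{"error": {"details": {"error_code": "sandbox_egress_restricted"}}}' | explain_error
# send the request from outside the restricted sandbox
```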

## Example

```bash
# Set a $500.00 monthly limit (50000 cents) for one member.
curl https://api.anthropic.com/v1/organizations/spend_limits \
    -H 'Content-Type: application/json' \
    -H 'anthropic-version: 2026-10-21' \
    -H "Authorization: Bearer $ANTHROPIC_API_KEY" \
    -d '{
          "amount": "50000",
          "scope": {
            "type": "user",
            "user_id": "user_01WxYzAbCdEfGhJkMnPqRsTu"
          },
          "period": "monthly"
        }'
```

### Response (200)

```json
{
  "id": "id",
  "amount": "50000",
  "auto_raise": {
    "expires_at": "2019-12-27T18:11:19.117Z",
    "reverts_to": {
      "amount": "50000",
      "type": "amount"
    },
    "spend_limit_increase_request_id": "spend_limit_increase_request_id"
  },
  "created_at": "2019-12-27T18:11:19.117Z",
  "currency": "USD",
  "is_enabled": true,
  "period": "daily",
  "scope": {
    "type": "user",
    "user_id": "user_01WxYzAbCdEfGhJkMnPqRsTu"
  },
  "type": "spend_limit",
  "updated_at": "2019-12-27T18:11:19.117Z"
}
```
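
### Other request shapes

The same call can cover a workspace limit and a no-limit override by changing only the body. A minimal sketch that reuses the URL and headers from the example request: `post_limit`, `set_workspace_limit`, and `lift_daily_cap` are hypothetical wrappers, and it assumes `ANTHROPIC_API_KEY` is set and that IDs need no JSON escaping.

```bash
# post_limit BODY: send BODY to the endpoint (hypothetical wrapper).
# Assumption: ANTHROPIC_API_KEY is set in the environment.
post_limit() {
  curl https://api.anthropic.com/v1/organizations/spend_limits \
      -H 'Content-Type: application/json' \
      -H 'anthropic-version: 2026-10-21' \
      -H "Authorization: Bearer $ANTHROPIC_API_KEY" \
      -d "$1"
}

# set_workspace_limit WORKSPACE_ID AMOUNT: Claude Console only, always monthly.
# AMOUNT is in the minor unit of the billing currency.
set_workspace_limit() {
  post_limit "{\"amount\": \"$2\", \"scope\": {\"type\": \"workspace\", \"workspace_id\": \"$1\"}, \"period\": \"monthly\"}"
}

# lift_daily_cap USER_ID: Claude Enterprise only; sets a null daily override.
# Weekly and monthly caps for the member still apply.
lift_daily_cap() {
  post_limit "{\"amount\": null, \"scope\": {\"type\": \"user\", \"user_id\": \"$1\"}, \"period\": \"daily\"}"
}
```

For example, `lift_daily_cap user_01WxYzAbCdEfGhJkMnPqRsTu` would set the daily no-limit override for that member.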