---
title: Set Up Slack Channel
url: https://platform.claude.com/docs/en/api/beta/organization/claude_tag/slack_channels/create
---

# Set Up Slack Channel

**POST** `/v1/organizations/claude_tag/slack_channels`

Set up a Slack channel for Claude Tag and return it with its identifier. If the channel is already set up, whether in claude.ai, by Claude's first use in it, or by an earlier request, the existing channel is returned, so the request is safe to repeat. `settings`, when sent, is applied the same way Update Slack Channel applies it.

Before a channel is set up, Claude's Slack app confirms with Slack that the channel is in the workspace, is not archived, and is visible to the app. A channel that fails this check returns 404.

Setting up the channel and applying `settings` are two separate steps. If the second step is refused, the response is that error, the channel stays set up with every setting unset, and the error's `details.slack_channel_id` holds the channel's identifier.
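
Because a refused request can still leave the channel set up, a caller may want the identifier from either kind of response. A minimal sketch, assuming a hypothetical helper `channel_id_from_response`, a made-up identifier `slch_example`, and an abbreviated error body that holds only the `details` fields named on this page:

```bash
# Hypothetical helper: print the channel's identifier from a response.
# $1 = HTTP status, $2 = response body.
channel_id_from_response() {
  if [ "$1" = 200 ]; then
    key='id'                # success: the channel object's own identifier
  else
    key='slack_channel_id'  # refusal: the identifier in the error's details
  fi
  # Naive extraction of the first "key": "value" pair; assumes the value
  # contains no escaped quotes. Prints nothing if the key is absent.
  printf '%s' "$2" | tr -d '\n' \
    | grep -o "\"$key\"[[:space:]]*:[[:space:]]*\"[^\"]*\"" \
    | head -n 1 \
    | sed 's/.*"\([^"]*\)"$/\1/'
}

# Assumed, abbreviated error body with a made-up identifier.
refused='{"error":{"details":{"error_code":"slack_channel_set_up_settings_refused","slack_channel_id":"slch_example"}}}'
channel_id_from_response 400 "$refused"  # prints slch_example
```

The text matching keeps the sketch free of dependencies; a real JSON parser is the safer choice in production code.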

## Headers

- `"anthropic-version": optional string`

  The version of the Claude API you want to use.

  Read more about [versioning and our version history](https://platform.claude.com/docs/en/api/versioning?sdk=http).

- `"anthropic-beta": optional array of AnthropicBeta`

  This endpoint is in beta: requests must send `experimental-claude-tag-2026-10-21` in this header.

  - `string`

  - `"computer-use-2024-10-22"`

  - `"computer-use-2025-01-24"`

  - `"output-128k-2025-02-19"`

  - `"mcp-client-2025-04-04"`

  - `"mcp-client-2025-11-20"`

  - `"dev-full-thinking-2025-05-14"`

  - `"interleaved-thinking-2025-05-14"`

  - `"code-execution-2025-05-22"`

  - `"context-1m-2025-08-07"`

  - `"context-management-2025-06-27"`

  - `"model-context-window-exceeded-2025-08-26"`

  - `"fast-mode-2026-02-01"`

  - `"output-300k-2026-03-24"`

  - `"user-profiles-2026-03-24"`

  - `"user-profiles-2026-08-18"`

  - `"user-profiles-2026-09-04"`

  - `"advisor-tool-2026-03-01"`

  - `"managed-agents-2026-04-01"`

  - `"dreaming-2026-04-21"`

  - `"thinking-token-count-2026-05-13"`

  - `"server-side-fallback-2026-06-01"`

  - `"server-side-fallback-2026-07-01"`

  - `"fallback-credit-2026-06-01"`

  - `"fallback-credit-2026-07-01"`

  - `"agent-memory-2026-07-22"`

  - `"mid-conversation-tool-changes-2026-07-01"`

  - `"compact-2026-01-12"`

  - `"computer-use-2025-11-24"`

  - `"mcp-tunnels-2026-06-22"`

  - `"structured-outputs-2025-11-13"`

  - `"task-budgets-2026-03-13"`

  - `"thinking-display-updates-2026-08-18"`

  - `"mid-conversation-output-config-2026-07-01"`

  - `"thinking-binding-controls-2026-08-01"`

  - `"mid-conversation-system-clear-at-2026-08-21"`

  - `"compact-2026-09-04"`

  - `"inline-tools-2026-09-15"`

  - `"mcp-client-2026-09-15"`

  - `"ce-plugins-2026-09-01"`

  - `"spend-limit-reads-2026-09-26"`

  - `"telemetry-destinations-2026-08-11"`

  - `"webhooks-2026-10-07"`

  - `"admin-user-sign-out-2026-10-08"`

  - `"message-threads-2026-08-12"`

  - `"analytics-usage-cost-2026-08-24"`

  - `"experimental-claude-tag-2026-10-21"`

  - `"admin-ip-allowlist-2026-10-22"`

  - `"ce-claude-code-managed-settings-2026-10-06"`

  - `"ce-connectors-2026-09-16"`

  - `"ce-project-tags-2026-10-09"`

  - `"efs-2026-10-01"`

  - `"google-managed-data-controls-2026-09-01"`

  - `"mcp-client-2026-11-21"`

  - `"platform-efs-attestation-2026-11-05"`

  - `"resumption-2026-10-08"`

  - `"thinking-display-titles-2026-12-01"`

  - `"user-profiles-billing-2026-10-01"`
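
The `anthropic-beta` header takes an array, but this endpoint always needs `experimental-claude-tag-2026-10-21` in it. A minimal sketch of building the header, assuming several beta names are sent as one comma-separated value; `beta_header` is a hypothetical helper:

```bash
# Hypothetical helper: print an anthropic-beta header that always carries
# the Claude Tag beta, followed by any extra beta names passed as arguments.
beta_header() {
  required='experimental-claude-tag-2026-10-21'
  value=$required
  for beta in "$@"; do
    # Skip the required name so it is not sent twice.
    if [ "$beta" != "$required" ]; then
      value="$value,$beta"  # assumption: names are joined with commas
    fi
  done
  printf 'anthropic-beta: %s\n' "$value"
}

beta_header  # prints anthropic-beta: experimental-claude-tag-2026-10-21
```

The output can be passed to curl as `-H "$(beta_header)"`.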

## Body parameters

- `slack: BetaClaudeTagSlackChannelIdentifiers`

  Slack's own identifiers for the channel to set up. The organization must own the workspace.

  - `channel_id: string`

    Slack's identifier for the channel, starting with `C` or `G`, such as `C0456EFGH`.

    minLength: 2, maxLength: 32

  - `workspace_id: string`

    Slack's identifier for the workspace the channel is in, starting with `T`, such as `T0123ABCD`.

    minLength: 2, maxLength: 32

- `settings: optional BetaClaudeTagSettingsCreate`

  Settings to store on the channel, applied the same way Update Slack Channel applies them.

  - `enabled: optional boolean or null`

    Whether Claude is on. Setting `true` on a channel turns Claude on there even when its workspace stores `false`. Null clears it.

  - `environment_id: optional string or null`

    The environment Claude's sessions run in: either the identifier of one of the organization's active environments, starting with `env_`, or the identifier of one of its self-hosted runner pools that every member may use, starting with `ccpool_`. Null clears it.

    minLength: 1, maxLength: 64

  - `guest_policy: optional BetaClaudeTagGuestPolicy or null`

    What Claude does in a channel while a Slack guest is in it. Null clears it.

    - `BetaClaudeTagGuestPolicyAllow object`

      Claude answers in the channel.

      - `type: "allow"`

    - `BetaClaudeTagGuestPolicyRestrict object`

      Claude does not answer in the channel.

      - `type: "restrict"`

    - `BetaClaudeTagGuestPolicyChannelOnly object`

      Claude answers with only the Bundles attached to the channel itself.

      - `type: "channel_only"`

  - `instructions: optional string or null`

    Instructions for Claude, up to 8,192 characters after leading and trailing white space is trimmed. Null or blank text clears them.

  - `model: optional string or null`

    The model Claude uses: the identifier of a model, or the name of a model line, that the organization is entitled to for Claude Tag. Null clears it.

    minLength: 1, maxLength: 128

  - `reply_mode: optional BetaClaudeTagReplyMode or null`

    How Claude takes part in the channel: `automatic`, `mention_only`, `always_awake`, or `thread`. Only a channel accepts a reply mode: a workspace update that sends a value is refused, and one that sends null changes nothing.

    Null never clears a reply mode, because a stored reply mode can be changed but never cleared. Sent to a channel that stores none, null changes nothing; sent to a channel that stores one, it is refused. To get Claude's default behavior, send `automatic`.

    - `BetaClaudeTagReplyModeAutomatic object`

      Claude reads along and joins in when it can help, and pauses on its own in quiet or busy channels.

      - `type: "automatic"`

    - `BetaClaudeTagReplyModeMentionOnly object`

      Claude replies only when it is @-mentioned.

      - `type: "mention_only"`

    - `BetaClaudeTagReplyModeAlwaysAwake object`

      Like `automatic`, but Claude never pauses on its own. Available where it is enabled for the channel.

      - `type: "always_awake"`

    - `BetaClaudeTagReplyModeThread object`

      Every new top-level message in the channel gets its own reply from Claude, in a thread under it. Available where it is enabled for the channel, and only once Claude has been used in the channel.

      - `type: "thread"`
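
`guest_policy` and `reply_mode` are objects with a `type` field, not bare strings. A minimal sketch that checks the inputs against the constraints above and builds a request body; `build_body` is a hypothetical helper, and the rule that Slack identifiers contain only letters and digits is an assumption:

```bash
# Hypothetical helper: print a request body, or fail on invalid input.
# $1 = channel_id, $2 = workspace_id, $3 = guest policy, $4 = reply mode.
build_body() {
  # Prefix check; "?*" also enforces the minimum length of 2.
  case $1 in [CG]?*) ;; *) echo 'channel_id must start with C or G' >&2; return 1 ;; esac
  case $2 in T?*) ;; *) echo 'workspace_id must start with T' >&2; return 1 ;; esac
  if [ "${#1}" -gt 32 ] || [ "${#2}" -gt 32 ]; then
    echo 'identifiers are limited to 32 characters' >&2
    return 1
  fi
  # Assumption: identifiers are alphanumeric, so they need no JSON escaping.
  case $1$2 in *[!A-Za-z0-9]*) echo 'unexpected character' >&2; return 1 ;; esac
  case $3 in allow|restrict|channel_only) ;; *) echo 'unknown guest policy' >&2; return 1 ;; esac
  case $4 in automatic|mention_only|always_awake|thread) ;; *) echo 'unknown reply mode' >&2; return 1 ;; esac

  printf '{"slack":{"channel_id":"%s","workspace_id":"%s"},"settings":{"guest_policy":{"type":"%s"},"reply_mode":{"type":"%s"}}}\n' \
    "$1" "$2" "$3" "$4"
}

build_body C0456EFGH T0123ABCD restrict mention_only
```

These checks only catch malformed input. Whether `always_awake` or `thread` is available still depends on the channel.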

## Returns

- `BetaClaudeTagSlackChannel object`

  A Slack channel set up for Claude Tag, with the settings it stores or, with `include_inherited`, the settings that apply in it.

  - `type: "slack_channel"`

  - `id: string`

    The channel's identifier, starting with `slch_`. It does not change while the channel is set up, with one exception: a channel that is not configured can get a new one. A channel that is removed and set up again also gets a new one. The old identifier keeps returning 404; look the channel up by its Slack identifiers to get the new one.

  - `created_at: string`

    Time the channel was set up, by any route. It does not change unless `id` changes.

    format: date-time

  - `settings: BetaClaudeTagSettings`

    The settings the channel itself stores or, with `include_inherited`, the settings that apply in it. `sources` says where each value comes from.

    - `enabled: boolean or null`

      Whether Claude is on. The value comes from the nearest settings level that sets one.

    - `environment_id: string or null`

      The identifier of the environment Claude's sessions run in, starting with `env_`, or of a self-hosted runner pool, starting with `ccpool_`. The value comes from the nearest settings level that sets one.

    - `guest_policy: BetaClaudeTagGuestPolicy or null`

      What Claude does in a channel while a Slack guest is in it. The value comes from the nearest settings level that sets one.

      - `BetaClaudeTagGuestPolicyAllow object`

        Claude answers in the channel.

        - `type: "allow"`

      - `BetaClaudeTagGuestPolicyRestrict object`

        Claude does not answer in the channel.

        - `type: "restrict"`

      - `BetaClaudeTagGuestPolicyChannelOnly object`

        Claude answers with only the Bundles attached to the channel itself.

        - `type: "channel_only"`

    - `instructions: string or null`

      Instructions for Claude. Instructions accumulate: the text from every settings level that sets them is joined, broadest level first.

    - `model: string or null`

      The model Claude uses: a model identifier or the name of a model line. The value comes from the nearest settings level that sets one. When no level does, Claude uses the product's default model.

    - `reply_mode: BetaClaudeTagReplyMode or null`

      How Claude takes part in the channel. Only a channel stores a reply mode, and it is never inherited from another settings level, so it is always null on a workspace. Null on a channel means the channel stores none yet: Claude then follows the reply mode chosen in Slack, or `automatic` if none was chosen. A stored reply mode can be changed but never cleared.

      - `BetaClaudeTagReplyModeAutomatic object`

        Claude reads along and joins in when it can help, and pauses on its own in quiet or busy channels.

        - `type: "automatic"`

      - `BetaClaudeTagReplyModeMentionOnly object`

        Claude replies only when it is @-mentioned.

        - `type: "mention_only"`

      - `BetaClaudeTagReplyModeAlwaysAwake object`

        Like `automatic`, but Claude never pauses on its own. Available where it is enabled for the channel.

        - `type: "always_awake"`

      - `BetaClaudeTagReplyModeThread object`

        Every new top-level message in the channel gets its own reply from Claude, in a thread under it. Available where it is enabled for the channel, and only once Claude has been used in the channel.

        - `type: "thread"`

  - `slack: BetaClaudeTagSlackChannelIdentifiers`

    Slack's own identifiers for the channel.

    - `channel_id: string`

      Slack's identifier for the channel, starting with `C` or `G`, such as `C0456EFGH`.

      minLength: 2, maxLength: 32

    - `workspace_id: string`

      Slack's identifier for the workspace the channel is in, starting with `T`, such as `T0123ABCD`.

      minLength: 2, maxLength: 32

  - `sources: BetaClaudeTagSettingSources`

    For each setting, the settings level that supplies its value in `settings`.

    - `enabled: BetaClaudeTagSettingSource or null`

      The settings level `enabled` comes from.

      - `BetaClaudeTagSlackChannelSettingSource object`

        The value comes from the addressed Slack channel itself.

        - `type: "slack_channel"`

        - `slack_channel_id: string`

          The channel's identifier, starting with `slch_`.

      - `BetaClaudeTagSlackWorkspaceSettingSource object`

        The value comes from a Slack workspace of the organization.

        - `type: "slack_workspace"`

        - `slack_workspace_id: string`

          The workspace's identifier, starting with `slws_`.

      - `BetaClaudeTagSlackParentChannelSettingSource object`

        The value comes from the channel that a code channel was started from. A parent channel contributes `instructions` and `environment_id` only.

        - `type: "slack_parent_channel"`

        - `slack_channel_id: string`

          The parent channel's identifier, starting with `slch_`.

      - `BetaClaudeTagSlackDefaultSettingSource object`

        The value comes from the organization's Slack defaults, which have no identifier.

        - `type: "slack_default"`

      - `BetaClaudeTagDefaultSettingSource object`

        No settings level sets a value, and the built-in default applies.

        - `type: "default"`

      - `BetaClaudeTagSlackGridChannelSettingSource object`

        The value comes from the addressed channel as it is set up under another workspace of its Enterprise Grid: a channel shared across the Grid keeps one Slack channel identifier in every workspace that sees it.

        - `type: "slack_grid_channel"`

        - `slack: BetaClaudeTagSlackChannelIdentifiers`

          Slack's own identifiers for the channel under that other workspace.

    - `environment_id: BetaClaudeTagSettingSource or null`

      The settings level `environment_id` comes from.

    - `guest_policy: BetaClaudeTagSettingSource or null`

      The settings level `guest_policy` comes from.

    - `instructions: array of BetaClaudeTagSettingSource`

      Every settings level that contributes text to `instructions`, in the order the text is joined (broadest first). Empty when no level contributes.

      - `BetaClaudeTagSlackChannelSettingSource object`

        The value comes from the addressed Slack channel itself.

      - `BetaClaudeTagSlackWorkspaceSettingSource object`

        The value comes from a Slack workspace of the organization.

      - `BetaClaudeTagSlackParentChannelSettingSource object`

        The value comes from the channel that a code channel was started from. A parent channel contributes `instructions` and `environment_id` only.

      - `BetaClaudeTagSlackDefaultSettingSource object`

        The value comes from the organization's Slack defaults, which have no identifier.

      - `BetaClaudeTagDefaultSettingSource object`

        No settings level sets a value, and the built-in default applies.

      - `BetaClaudeTagSlackGridChannelSettingSource object`

        The value comes from the addressed channel as it is set up under another workspace of its Enterprise Grid: a channel shared across the Grid keeps one Slack channel identifier in every workspace that sees it.

    - `model: BetaClaudeTagSettingSource or null`

      The settings level `model` comes from.

    - `reply_mode: BetaClaudeTagSettingSource or null`

      The settings level `reply_mode` comes from: the channel, when it stores one. With `include_inherited=true` and no stored mode, the source is `default`.

  - `updated_at: string`

    Time Claude Tag's record of the channel last changed. It advances on every change to a setting, and it can also advance when data that no response exposes changes. A later value therefore means the channel should be read again, not that a setting changed. Attaching or detaching a Bundle does not by itself advance it.

    format: date-time
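
The inherited settings follow two rules: most take the value from the nearest level that sets one, while `instructions` accumulates across levels. A minimal local model of those rules, not the service's implementation. It uses three levels ordered Slack defaults, workspace, channel, treats an empty string as unset, and lists the text of each level that contributes instructions; `nearest` and `joined` are hypothetical names:

```bash
# Both hypothetical helpers take one value per settings level, broadest first.
# Order: Slack defaults, workspace, channel. Empty string = unset.

# enabled, environment_id, guest_policy, model: the last level that is set wins.
nearest() {
  result=''
  for value in "$@"; do
    if [ -n "$value" ]; then result=$value; fi
  done
  printf '%s\n' "$result"
}

# instructions: keep every level that is set, broadest first.
joined() {
  for value in "$@"; do
    if [ -n "$value" ]; then printf '%s\n' "$value"; fi
  done
}

# The workspace stores false, but the channel stores true.
nearest '' false true  # prints true

# The workspace sets no instructions, so two levels contribute.
joined 'Be polite.' '' 'Keep replies short.'
```

`reply_mode` fits neither rule, since only the channel stores it.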

## Errors

Any method can also return the general [HTTP errors](https://platform.claude.com/docs/en/api/errors?sdk=http).

Each code below is the value of `error.details.error_code` in the response body.

- `slack_channel_set_up_settings_refused` (HTTP status 400)

  The request set up the channel, but `settings` was then refused. The channel stays set up with every setting unset.

- `api_key_scope_missing` (HTTP status 403)

  The API key lacks the scope the request needs: `read:claude_tag` for a read, `write:claude_tag` for a change.

- `claude_tag_writes_not_enabled` (HTTP status 403)

  Changes through the Claude Tag API are not enabled for the organization.

- `compliance_configuration_restricted` (HTTP status 403)

  The organization's compliance configuration does not let Claude Tag store anything new.

- `organization_level_scoped_api_key_required` (HTTP status 403)

  The credential is not a scoped API key bound at the organization level.

- `environment_not_found` (HTTP status 404)

  `settings.environment_id` does not name an environment the organization can reach.

- `slack_channel_set_up_environment_not_found` (HTTP status 404)

  `settings.environment_id` does not name an environment the organization can reach, and the request had already set up the channel. The channel stays set up with every setting unset.

- `slack_channel_set_up_settings_conflict` (HTTP status 409)

  The request set up the channel, but something else then changed or removed it. None of `settings` was stored.
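
Several codes share an HTTP status, so branching on `error.details.error_code` is more precise than branching on the status. A minimal sketch; the `next_step` helper, its labels, and the grouping are assumptions about how a caller might react, not guidance from the API:

```bash
# Hypothetical helper: map an error_code to a made-up action label.
next_step() {
  case $1 in
    slack_channel_set_up_settings_refused|slack_channel_set_up_environment_not_found)
      echo 'fix-settings-channel-exists' ;;  # channel stays set up, settings unset
    environment_not_found)
      echo 'fix-settings' ;;                 # correct settings.environment_id
    slack_channel_set_up_settings_conflict)
      echo 'retry' ;;                        # no settings stored; request can be repeated
    api_key_scope_missing|organization_level_scoped_api_key_required)
      echo 'fix-credential' ;;               # key has the wrong scope or binding
    claude_tag_writes_not_enabled|compliance_configuration_restricted)
      echo 'check-organization' ;;           # blocked by organization configuration
    *)
      echo 'general-error' ;;                # fall back to the general HTTP errors
  esac
}

next_step slack_channel_set_up_settings_conflict  # prints retry
```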

## Example

```bash
curl https://api.anthropic.com/v1/organizations/claude_tag/slack_channels \
    -H 'Content-Type: application/json' \
    -H 'anthropic-version: 2026-10-21' \
    -H 'anthropic-beta: experimental-claude-tag-2026-10-21' \
    -H "Authorization: Bearer $ANTHROPIC_API_KEY" \
    -d '{
          "slack": {
            "channel_id": "C0456EFGH",
            "workspace_id": "T0123ABCD"
          },
          "settings": {
            "enabled": true,
            "instructions": "Keep replies short."
          }
        }'
```
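
Since the request can be repeated, the same call can change settings on a channel that is already set up. A sketch that clears `model`, sets `reply_mode` to `automatic`, and separates the status from the body; `set_up_channel` is a hypothetical wrapper:

```bash
# Hypothetical wrapper: POST the JSON in $1, then print the body and,
# on the last line, the HTTP status.
set_up_channel() {
  curl -sS -w '\n%{http_code}\n' \
    https://api.anthropic.com/v1/organizations/claude_tag/slack_channels \
    -H 'Content-Type: application/json' \
    -H 'anthropic-version: 2026-10-21' \
    -H 'anthropic-beta: experimental-claude-tag-2026-10-21' \
    -H "Authorization: Bearer $ANTHROPIC_API_KEY" \
    -d "$1"
}

# Null clears model. A stored reply_mode cannot be cleared, so send automatic.
body='{
  "slack": {"channel_id": "C0456EFGH", "workspace_id": "T0123ABCD"},
  "settings": {"model": null, "reply_mode": {"type": "automatic"}}
}'

# Send the request only when a key is available.
if [ -n "${ANTHROPIC_API_KEY:-}" ]; then
  response=$(set_up_channel "$body")
  status=$(printf '%s\n' "$response" | tail -n 1)  # last line
  json=$(printf '%s\n' "$response" | sed '$d')     # everything before it
  printf 'HTTP %s\n%s\n' "$status" "$json"
fi
```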

### Response (200)

```json
{
  "id": "id",
  "created_at": "2019-12-27T18:11:19.117Z",
  "settings": {
    "enabled": true,
    "environment_id": "environment_id",
    "guest_policy": {
      "type": "allow"
    },
    "instructions": "instructions",
    "model": "model",
    "reply_mode": {
      "type": "automatic"
    }
  },
  "slack": {
    "channel_id": "C0456EFGH",
    "workspace_id": "T0123ABCD"
  },
  "sources": {
    "enabled": {
      "slack_channel_id": "slack_channel_id",
      "type": "slack_channel"
    },
    "environment_id": {
      "slack_channel_id": "slack_channel_id",
      "type": "slack_channel"
    },
    "guest_policy": {
      "slack_channel_id": "slack_channel_id",
      "type": "slack_channel"
    },
    "instructions": [
      {
        "slack_channel_id": "slack_channel_id",
        "type": "slack_channel"
      }
    ],
    "model": {
      "slack_channel_id": "slack_channel_id",
      "type": "slack_channel"
    },
    "reply_mode": {
      "slack_channel_id": "slack_channel_id",
      "type": "slack_channel"
    }
  },
  "type": "slack_channel",
  "updated_at": "2019-12-27T18:11:19.117Z"
}
```