---
title: Set Workspace Rate Limits
url: https://platform.claude.com/docs/en/api/beta/organization/workspaces/rate_limits/update
---

# Set Workspace Rate Limits

**POST** `/v1/organizations/workspaces/{workspace_id}/rate_limits/{rate_limit_id}`

Set or clear rate-limit overrides for one rate-limit group in a workspace.

Only the limiter types named in `limits` change: an integer `value` sets
that type's override and `null` clears it. Types not named keep their
current value. A value above the organization's own limit is stored, but
the organization limit still applies, so the lower of the two is
enforced.
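
A minimal sketch of this enforcement rule, modeled locally. `effective_limit` is a hypothetical helper, not part of the API, and the numbers are illustrative.

```bash
# Hypothetical helper: prints the limit expected to be enforced.
# Usage: effective_limit OVERRIDE ORG_LIMIT (OVERRIDE may be "null")
effective_limit() {
  override=$1
  org_limit=$2
  if [ "$override" = "null" ]; then
    # No override is stored, so the organization limit applies.
    echo "$org_limit"
  elif [ "$override" -lt "$org_limit" ]; then
    echo "$override"
  else
    # An override at or above the organization limit has no further effect.
    echo "$org_limit"
  fi
}

effective_limit 500 1000    # prints 500
effective_limit 5000 1000   # prints 1000
effective_limit null 1000   # prints 1000
```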

Returns the targeted group's entry with this request applied, in the same
shape that `GET /v1/organizations/workspaces/{workspace_id}/rate_limits` returns.
Changes take effect within about an hour.

## Path parameters

- `workspace_id: string`

  The ID of the workspace.

- `rate_limit_id: string`

  The `id` of the organization's rate-limit entry to set overrides for.

## Headers

- `"anthropic-version": optional string`

  The version of the Claude API you want to use.

  Read more about [versioning and our version history](https://platform.claude.com/docs/en/api/versioning?sdk=http).

## Body parameters

- `limits: array of BetaWorkspaceRateLimitUpdateValue`

  Limits to set or clear. Unspecified limit types are unchanged.

  minItems: 1, maxItems: 16

  - `type: BetaWorkspaceRateLimitType`

    Rate limiter type.

    `input_tokens_per_minute` counts every input token, cache reads included. `input_tokens_per_minute_cache_aware` does not count cache reads, and on current models the organization's input-token limit usually has this type.

    A workspace limit of either type applies alongside the organization's limit, not in place of it. Because cache reads count toward an `input_tokens_per_minute` limit, it can reject requests that read mostly from the cache while the organization's limit still has room.

    - `"fast_itpmca"`

    - `"fast_otpm"`

    - `"input_tokens_per_minute"`

    - `"input_tokens_per_minute_cache_aware"`

    - `"output_tokens_per_minute"`

    - `"requests_per_minute"`

    - `"tokens_per_day"`

    - `"tokens_per_minute"`

    - `"tool_uses_per_second"`

  - `value: number or null`

    New limit value, as an integer. Set to `null` to clear the workspace override and fall back to the organization limit.

    minimum: 0, maximum: 9007199254740991
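
The difference between the two input-token limiter types can be sketched with simple arithmetic. `counted_input_tokens` is a hypothetical helper and the token counts are made up; it models only the cache-read rule described for `type`, not the service's full accounting.

```bash
# Hypothetical helper: prints the input tokens counted toward a limiter type.
# Usage: counted_input_tokens TYPE OTHER_INPUT_TOKENS CACHE_READ_TOKENS
counted_input_tokens() {
  limiter=$1
  other_input=$2
  cache_read=$3
  case "$limiter" in
    input_tokens_per_minute)
      # Every input token counts, cache reads included.
      echo $((other_input + cache_read))
      ;;
    input_tokens_per_minute_cache_aware)
      # Cache reads are excluded.
      echo "$other_input"
      ;;
    *)
      echo "not an input-token limiter: $limiter" >&2
      return 1
      ;;
  esac
}

# Illustrative minute of traffic: 10,000 other input tokens, 90,000 cache reads.
counted_input_tokens input_tokens_per_minute 10000 90000               # prints 100000
counted_input_tokens input_tokens_per_minute_cache_aware 10000 90000   # prints 10000
```

With these numbers, a workspace `input_tokens_per_minute` limit of 50,000 would be exceeded, while a cache-aware organization limit of 80,000 would still have room.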

## Returns

- `BetaWorkspaceRateLimit object`

  - `type: "workspace_rate_limit"`

    Object type. Always `workspace_rate_limit` for workspace rate-limit entries.

    default: workspace_rate_limit

  - `group: BetaOrganizationRateLimitModelGroup or BetaOrganizationRateLimitBatchGroup or BetaOrganizationRateLimitTokenCountGroup or 3 more`

    The rate-limit group this entry's limits apply to.

    - `BetaOrganizationRateLimitModelGroup object`

      - `type: "model_group"`

        Always `model_group`: a family of models.

        default: model_group

      - `id: string`

        Opaque identifier of the rate-limit group (for example, `rlg_01VPTCmyiu5ZLsWkcxYG2pY8`). It is the same in every organization and never changes, unlike the entry's own identifier, which differs per organization.

      - `display_name: string`

        Human-readable name of the model group (for example, `Claude Sonnet 4.x`). For display only; it may change.

    - `BetaOrganizationRateLimitBatchGroup object`

      - `type: "batch"`

        Always `batch`: the Message Batches API.

        default: batch

      - `id: string`

        Opaque identifier of the rate-limit group (for example, `rlg_01VPTCmyiu5ZLsWkcxYG2pY8`). It is the same in every organization and never changes, unlike the entry's own identifier, which differs per organization.

    - `BetaOrganizationRateLimitTokenCountGroup object`

      - `type: "token_count"`

        Always `token_count`: the Token Count API.

        default: token_count

      - `id: string`

        Opaque identifier of the rate-limit group (for example, `rlg_01VPTCmyiu5ZLsWkcxYG2pY8`). It is the same in every organization and never changes, unlike the entry's own identifier, which differs per organization.

    - `BetaOrganizationRateLimitFilesGroup object`

      - `type: "files"`

        Always `files`: the Files API.

        default: files

      - `id: string`

        Opaque identifier of the rate-limit group (for example, `rlg_01VPTCmyiu5ZLsWkcxYG2pY8`). It is the same in every organization and never changes, unlike the entry's own identifier, which differs per organization.

    - `BetaOrganizationRateLimitSkillsGroup object`

      - `type: "skills"`

        Always `skills`: the Skills API.

        default: skills

      - `id: string`

        Opaque identifier of the rate-limit group (for example, `rlg_01VPTCmyiu5ZLsWkcxYG2pY8`). It is the same in every organization and never changes, unlike the entry's own identifier, which differs per organization.

    - `BetaOrganizationRateLimitWebSearchGroup object`

      - `type: "web_search"`

        Always `web_search`: the Messages API web search tool.

        default: web_search

      - `id: string`

        Opaque identifier of the rate-limit group (for example, `rlg_01VPTCmyiu5ZLsWkcxYG2pY8`). It is the same in every organization and never changes, unlike the entry's own identifier, which differs per organization.

  - `limits: array of BetaWorkspaceRateLimitValue`

    The workspace's limiter values for this group. By default only the limiter types with a workspace-level override are listed. With `include_inherited` set to `true`, the limiter types the workspace inherits from the organization are listed too, each marked by `source`.

    - `type: string`

      The limiter type (for example, `requests_per_minute` or `input_tokens_per_minute_cache_aware`).

    - `org_limit: number or null`

      The organization-level value for the same limiter type, for reference. `null` when the organization has no limit configured for this limiter type.

    - `source: BetaWorkspaceRateLimitWorkspaceSource or BetaWorkspaceRateLimitOrganizationSource`

      Where `value` comes from. `organization` values are listed only when `include_inherited` is `true`, and then `value` equals `org_limit`.

      - `BetaWorkspaceRateLimitWorkspaceSource object`

        - `type: "workspace"`

          Always `workspace`: a workspace-level override is stored.

          default: workspace

      - `BetaWorkspaceRateLimitOrganizationSource object`

        - `type: "organization"`

          Always `organization`: no workspace-level override is stored, so the organization's value applies.

          default: organization

    - `value: number`

      The workspace's value for this limiter type: the workspace-level override when `source.type` is `workspace`, otherwise the organization's value.

  - `models: array of string or null`

    Model names this entry's limits apply to, including aliases. `null` when `group.type` is not `"model_group"`. The list covers the models this workspace has access to, so it can differ between workspaces.

  - `rate_limit_id: string`

    The `id` of the organization's rate-limit entry that this entry applies to.

  - `workspace_id: string`

    The ID of the workspace this entry applies to.
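
One possible way to read the returned `limits` array, assuming `jq` is installed. `summarize_limits` is a hypothetical helper, and the sample is a trimmed, made-up response. The `enforced` column is computed locally as the lower of `value` and `org_limit`; it is not a response field.

```bash
# Hypothetical helper (assumes jq): reads a response on stdin and prints one
# line per limiter. A null org_limit is dropped before taking the minimum.
summarize_limits() {
  jq -r '.limits[]
    | "\(.type) source=\(.source.type) value=\(.value) enforced=\([.value, .org_limit] | map(select(. != null)) | min)"'
}

# Made-up response, trimmed to the fields the helper reads.
sample='{"limits":[
  {"type":"requests_per_minute","source":{"type":"workspace"},"value":500,"org_limit":1000},
  {"type":"output_tokens_per_minute","source":{"type":"workspace"},"value":9000,"org_limit":8000}
]}'

printf '%s\n' "$sample" | summarize_limits
# requests_per_minute source=workspace value=500 enforced=500
# output_tokens_per_minute source=workspace value=9000 enforced=8000
```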

## Errors

Each code below is the value of `error.details.error_code` in the response body. Like any method, this one can also return the general [HTTP errors](https://platform.claude.com/docs/en/api/errors?sdk=http).

- `sandbox_egress_restricted` (HTTP status 403)

  The request came from a Claude sandbox with restricted network access, which is not allowed to make this request. Send it from outside the sandbox, or from a sandbox with unrestricted network access.
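
A minimal sketch of branching on this error code. `describe_error` is a hypothetical helper, and the sample body is trimmed to the documented `error.details.error_code` path; other fields of a real error body are omitted. The `sed` match is a simplification that assumes `error_code` appears once in the body.

```bash
# Hypothetical helper. Usage: describe_error HTTP_STATUS RESPONSE_BODY
describe_error() {
  http_status=$1
  # Assumption: "error_code" occurs once, so a text match stands in for JSON parsing.
  code=$(printf '%s\n' "$2" |
    sed -n 's/.*"error_code"[[:space:]]*:[[:space:]]*"\([^"]*\)".*/\1/p')
  if [ "$http_status" = "403" ] && [ "$code" = "sandbox_egress_restricted" ]; then
    echo "resend from outside the restricted sandbox"
  else
    echo "HTTP $http_status: ${code:-no error_code}"
  fi
}

describe_error 403 '{"error":{"details":{"error_code":"sandbox_egress_restricted"}}}'
# prints: resend from outside the restricted sandbox
```

Checking the code as well as the status keeps this case separate from other 403 responses.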

## Example

```bash
curl "https://api.anthropic.com/v1/organizations/workspaces/$WORKSPACE_ID/rate_limits/$RATE_LIMIT_ID" \
    -H 'Content-Type: application/json' \
    -H 'anthropic-version: 2026-10-21' \
    -H "Authorization: Bearer $ANTHROPIC_API_KEY" \
    -d '{
          "limits": [
            {
              "type": "fast_itpmca",
              "value": 0
            }
          ]
        }'
```

### Response (200)

```json
{
  "group": {
    "id": "id",
    "display_name": "display_name",
    "type": "model_group"
  },
  "limits": [
    {
      "org_limit": 0,
      "source": {
        "type": "workspace"
      },
      "type": "type",
      "value": 0
    }
  ],
  "models": [
    "string"
  ],
  "rate_limit_id": "rate_limit_id",
  "type": "workspace_rate_limit",
  "workspace_id": "workspace_id"
}
```
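
A single request can set one override and clear another. This is a minimal sketch: `build_limits_body` and `update_limits` are hypothetical helpers, the value 500 is illustrative, and it assumes both limiter types apply to the targeted group. The URL and headers are copied from the request above.

```bash
# Hypothetical helper: turns TYPE=VALUE pairs into a request body.
# VALUE is an integer or the literal null; values are not validated here.
build_limits_body() {
  if [ "$#" -lt 1 ] || [ "$#" -gt 16 ]; then
    echo "limits must contain 1 to 16 items" >&2
    return 1
  fi
  sep=''
  printf '{"limits":['
  for pair in "$@"; do
    printf '%s{"type":"%s","value":%s}' "$sep" "${pair%%=*}" "${pair#*=}"
    sep=','
  done
  printf ']}\n'
}

# Hypothetical helper: sends the update. Expects WORKSPACE_ID, RATE_LIMIT_ID,
# and ANTHROPIC_API_KEY in the environment.
update_limits() {
  body=$(build_limits_body "$@") || return 1
  curl "https://api.anthropic.com/v1/organizations/workspaces/$WORKSPACE_ID/rate_limits/$RATE_LIMIT_ID" \
      -H 'Content-Type: application/json' \
      -H 'anthropic-version: 2026-10-21' \
      -H "Authorization: Bearer $ANTHROPIC_API_KEY" \
      -d "$body"
}

# Preview the body without sending a request.
build_limits_body requests_per_minute=500 input_tokens_per_minute=null
# {"limits":[{"type":"requests_per_minute","value":500},{"type":"input_tokens_per_minute","value":null}]}
```

Calling `update_limits` with the same arguments would send the request. Limiter types not passed as arguments keep their current value.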

## Example (Claude Platform on AWS)

```bash
curl "https://aws-external-anthropic.$AWS_REGION.api.aws/v1/organizations/workspaces/$WORKSPACE_ID/rate_limits/$RATE_LIMIT_ID" \
    -H 'Content-Type: application/json' \
    -H 'anthropic-version: 2026-10-21' \
    --aws-sigv4 "aws:amz:$AWS_REGION:aws-external-anthropic" \
    --user "$AWS_ACCESS_KEY_ID:$AWS_SECRET_ACCESS_KEY" \
    -H "x-amz-security-token: $AWS_SESSION_TOKEN" \
    -H "anthropic-workspace-id: $ANTHROPIC_AWS_WORKSPACE_ID" \
    -d '{
          "limits": [
            {
              "type": "fast_itpmca",
              "value": 0
            }
          ]
        }'
```