---
title: Shares
url: https://platform.claude.com/docs/en/api/beta/organization/plugins/shares
---

# Shares

## List Plugin Shares

**GET** `/v1/organizations/plugins/{plugin_id}/shares`

List the shares that the owner of a member-owned Plugin has given, most recently granted
first. A share goes to every member of the organization, to an RBAC Group, or to one member.

Shares are read-only in this API: members give and withdraw them in claude.ai. Every
share listed was given by the Plugin's `owner`. An organization-owned Plugin has installation
settings instead of shares, so this path returns a 404 for such a Plugin.
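
Because an organization-owned Plugin answers with a 404 rather than an empty list, a script may want to branch on the status code. The following is a minimal sketch: the `check_shares` helper and its messages are hypothetical, and the headers are copied from the example request on this page.

```bash
# Hypothetical helper: report whether a Plugin's shares can be listed.
# Usage: check_shares "$PLUGIN_ID"
check_shares() {
  # Discard the body and keep only the HTTP status code.
  status=$(curl -sS -o /dev/null -w '%{http_code}' \
    "https://api.anthropic.com/v1/organizations/plugins/$1/shares?limit=1" \
    -H 'anthropic-version: 2026-10-21' \
    -H "Authorization: Bearer $ANTHROPIC_API_KEY")
  case "$status" in
    200) echo "shares available" ;;
    404) echo "not found, possibly organization-owned" ;;
    *) echo "unexpected status $status" >&2; return 1 ;;
  esac
}
```

The sketch does not treat a 404 as proof of ownership, since the status alone does not say why the path was not found.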

**Accepted credentials:** an Admin API key with the `read:plugins` or `read:org_audit` scope, or a Compliance Access Key with the `read:compliance_org_data` scope. The `read:compliance_org_data` scope is accepted only while the Compliance API is enabled.

**Rate limit:** 300 requests per minute for the organization the key was created in (the parent organization, if the key has no organization of its own), shared by all Plugins API `GET` and validation requests.
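
A limit of 300 requests per minute averages out to 5 requests per second, or one every 0.2 seconds. The sketch below paces a loop over several Plugins at no more than that rate. It assumes this script is the only client drawing on the shared limit and that `sleep` accepts fractional seconds (GNU and BSD versions do). The `list_shares_paced` name is hypothetical.

```bash
# Hypothetical helper: fetch the first page of shares for each Plugin ID given.
# Usage: list_shares_paced "$PLUGIN_ID_1" "$PLUGIN_ID_2"
list_shares_paced() {
  for plugin_id in "$@"; do
    curl -sS "https://api.anthropic.com/v1/organizations/plugins/$plugin_id/shares" \
      -H 'anthropic-version: 2026-10-21' \
      -H "Authorization: Bearer $ANTHROPIC_API_KEY"
    echo # separate one response body from the next
    # 60 s / 300 requests = 0.2 s. Assumption: no other client shares the limit.
    sleep 0.2
  done
}
```

If other clients send Plugins API `GET` or validation requests for the same organization, a longer pause would leave room for them.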

The `anthropic-beta: ce-plugins-2026-09-01` header is accepted but not required. A request without it must send `anthropic-version`. The Plugins API is available to Claude Enterprise organizations only. It is not available to Claude Platform (Claude Console) organizations, or to organizations with HIPAA readiness enabled.
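
The header rule can be sketched as a choice between two request shapes. The `list_shares` helper and its `beta` argument are hypothetical, and the version value is the one used in the example request on this page.

```bash
# Hypothetical helper: send the version header, with or without the beta header.
# Usage: list_shares "$PLUGIN_ID" [beta]
list_shares() {
  if [ "${2:-}" = "beta" ]; then
    # The beta header is accepted but not required.
    beta_header=(-H 'anthropic-beta: ce-plugins-2026-09-01')
  else
    # Without the beta header, anthropic-version is required.
    beta_header=()
  fi
  curl -sS "https://api.anthropic.com/v1/organizations/plugins/$1/shares" \
    -H 'anthropic-version: 2026-10-21' \
    "${beta_header[@]}" \
    -H "Authorization: Bearer $ANTHROPIC_API_KEY"
}
```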

### Path parameters

- `plugin_id: string`

  ID of the Plugin (prefixed `plugin_`).

### Query parameters

- `limit: optional number`

  Number of items to return per page.

  Defaults to `20`. Ranges from `1` to `100`.

  default: 20, minimum: 1, maximum: 100

- `organization_id: optional string`

  The organization to read, given as its UUID or its `org_`-prefixed ID. A value in neither form returns a 400.

  A `read:org_audit` or `read:compliance_org_data` key created for all of a parent organization's linked organizations can pass a child organization of that parent, which is then read instead of the organization the key was created in. An organization that is not a child of the key's parent, or where the Plugins API is not available, returns a 404.

  Any other key may pass only its own organization's ID; another organization returns a 404. A key with no organization of its own must always pass `organization_id`.

- `page: optional string`

  Optionally set to the `next_page` token from the previous response.

  maxLength: 2048

- `target_type: optional "organization" or "organization_member" or "rbac_group"`

  Return only shares with this kind of target: `organization` (every member), `rbac_group` (one RBAC Group), or `organization_member` (one member).

  - `"organization"`

  - `"organization_member"`

  - `"rbac_group"`
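
The query parameters above can be combined in one request. This minimal sketch asks for RBAC Group shares only, at the maximum page size, in a given organization. It assumes a key that is allowed to read that organization, and the `list_group_shares` name is hypothetical.

```bash
# Hypothetical helper: list a Plugin's RBAC Group shares in one organization.
# Usage: list_group_shares "$PLUGIN_ID" "$ORGANIZATION_ID"
list_group_shares() {
  # -G sends the --data-urlencode values as the query string of a GET request.
  # Assumption: the key may read the organization passed as $2.
  curl -sS -G "https://api.anthropic.com/v1/organizations/plugins/$1/shares" \
    --data-urlencode "organization_id=$2" \
    --data-urlencode 'target_type=rbac_group' \
    --data-urlencode 'limit=100' \
    -H 'anthropic-version: 2026-10-21' \
    -H "Authorization: Bearer $ANTHROPIC_API_KEY"
}
```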

### Headers

- `"anthropic-version": optional string`

  The version of the Claude API you want to use.

  Read more about versioning and our version history [here](https://platform.claude.com/docs/en/api/versioning?sdk=http).

- `"anthropic-beta": optional array of AnthropicBeta`

  Optional header to specify the beta version(s) you want to use.

  - `string`

  - `"computer-use-2024-10-22"`

  - `"computer-use-2025-01-24"`

  - `"output-128k-2025-02-19"`

  - `"mcp-client-2025-04-04"`

  - `"mcp-client-2025-11-20"`

  - `"dev-full-thinking-2025-05-14"`

  - `"interleaved-thinking-2025-05-14"`

  - `"code-execution-2025-05-22"`

  - `"context-1m-2025-08-07"`

  - `"context-management-2025-06-27"`

  - `"model-context-window-exceeded-2025-08-26"`

  - `"fast-mode-2026-02-01"`

  - `"output-300k-2026-03-24"`

  - `"user-profiles-2026-03-24"`

  - `"user-profiles-2026-08-18"`

  - `"user-profiles-2026-09-04"`

  - `"advisor-tool-2026-03-01"`

  - `"managed-agents-2026-04-01"`

  - `"dreaming-2026-04-21"`

  - `"thinking-token-count-2026-05-13"`

  - `"server-side-fallback-2026-06-01"`

  - `"server-side-fallback-2026-07-01"`

  - `"fallback-credit-2026-06-01"`

  - `"fallback-credit-2026-07-01"`

  - `"agent-memory-2026-07-22"`

  - `"mid-conversation-tool-changes-2026-07-01"`

  - `"compact-2026-01-12"`

  - `"computer-use-2025-11-24"`

  - `"mcp-tunnels-2026-06-22"`

  - `"structured-outputs-2025-11-13"`

  - `"task-budgets-2026-03-13"`

  - `"thinking-display-updates-2026-08-18"`

  - `"mid-conversation-output-config-2026-07-01"`

  - `"thinking-binding-controls-2026-08-01"`

  - `"mid-conversation-system-clear-at-2026-08-21"`

  - `"compact-2026-09-04"`

  - `"inline-tools-2026-09-15"`

  - `"mcp-client-2026-09-15"`

  - `"ce-plugins-2026-09-01"`

  - `"spend-limit-reads-2026-09-26"`

  - `"telemetry-destinations-2026-08-11"`

  - `"webhooks-2026-10-07"`

  - `"admin-user-sign-out-2026-10-08"`

  - `"message-threads-2026-08-12"`

  - `"analytics-usage-cost-2026-08-24"`

  - `"experimental-claude-tag-2026-10-21"`

  - `"admin-ip-allowlist-2026-10-22"`

  - `"ce-claude-code-managed-settings-2026-10-06"`

  - `"ce-connectors-2026-09-16"`

  - `"ce-project-tags-2026-10-09"`

  - `"efs-2026-10-01"`

  - `"google-managed-data-controls-2026-09-01"`

  - `"mcp-client-2026-11-21"`

  - `"platform-efs-attestation-2026-11-05"`

  - `"resumption-2026-10-08"`

  - `"thinking-display-titles-2026-12-01"`

  - `"user-profiles-billing-2026-10-01"`

### Returns

- `data: array of BetaPluginShare`

  - `type: "plugin_share"`

    Always `plugin_share`.

    default: plugin_share

  - `granted_at: string`

    When the share was given. If a share's role is later changed in claude.ai, the share is re-granted and carries the time of that change.

    format: date-time

  - `plugin_id: string`

    The Plugin's ID.

  - `target: BetaPluginShareTarget`

    Who the Plugin is shared with: `organization` (every member), `rbac_group` (one RBAC Group), or `organization_member` (one member).

    - `BetaPluginTargetOrganization object`

      - `type: "organization"`

        Every member of the organization.

        default: organization

    - `BetaPluginTargetRBACGroup object`

      - `type: "rbac_group"`

        An RBAC Group.

        default: rbac_group

      - `rbac_group_id: string`

        The RBAC Group's ID.

    - `BetaPluginTargetOrganizationMember object`

      - `type: "organization_member"`

        One member of the organization.

        default: organization_member

      - `user_id: string`

        The member's User ID.

- `next_page: string or null`

  Token to pass as `page` in the subsequent request to retrieve the next page of data.
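
Reading every share means feeding `next_page` back in as `page` until no token is returned. The loop below is a minimal sketch, assuming `next_page` is `null` on the last page and that the token contains no double quotes. The `list_all_shares` name is hypothetical, and the `sed` extraction stands in for a real JSON parser to keep the sketch dependency-free.

```bash
# Hypothetical helper: print every page of shares for one Plugin.
# Usage: list_all_shares "$PLUGIN_ID"
list_all_shares() {
  plugin_id=$1
  page=''
  while :; do
    # Rebuild the query arguments; the first request has no page token.
    set -- --data-urlencode 'limit=100'
    if [ -n "$page" ]; then
      set -- "$@" --data-urlencode "page=$page"
    fi
    # -f makes curl fail on HTTP errors, which ends the loop with status 1.
    body=$(curl -fsS -G \
      "https://api.anthropic.com/v1/organizations/plugins/$plugin_id/shares" "$@" \
      -H 'anthropic-version: 2026-10-21' \
      -H "Authorization: Bearer $ANTHROPIC_API_KEY") || return 1
    printf '%s\n' "$body"
    # Matches only a string value, so a null token leaves page empty.
    # Assumption: null marks the last page.
    page=$(printf '%s\n' "$body" | sed -n 's/.*"next_page": *"\([^"]*\)".*/\1/p')
    [ -n "$page" ] || break
  done
}
```

The token is passed back unchanged and is not decoded or inspected.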

### Example

```bash
curl "https://api.anthropic.com/v1/organizations/plugins/$PLUGIN_ID/shares" \
    -H 'anthropic-version: 2026-10-21' \
    -H "Authorization: Bearer $ANTHROPIC_API_KEY"
```

#### Response (200)

```json
{
  "data": [
    {
      "granted_at": "2026-03-14T09:26:53.589793Z",
      "plugin_id": "plugin_01JyHfbRkZvD1gW7oTqXc3Ne",
      "target": {
        "type": "organization"
      },
      "type": "plugin_share"
    }
  ],
  "next_page": "page_MjAyNi0wOS0xNlQxNDowNTowOVo"
}
```

## Domain types

### Beta Plugin Share

- `BetaPluginShare object`

  One share the owner of a member-owned Plugin has given. Shares are
  read-only in this API and have no ID of their own. The Plugin's `owner` is
  the member who gave the share.

  - `type: "plugin_share"`

    Always `plugin_share`.

    default: plugin_share

  - `granted_at: string`

    When the share was given. If a share's role is later changed in claude.ai, the share is re-granted and carries the time of that change.

    format: date-time

  - `plugin_id: string`

    The Plugin's ID.

  - `target: BetaPluginShareTarget`

    Who the Plugin is shared with: `organization` (every member), `rbac_group` (one RBAC Group), or `organization_member` (one member).

    - `BetaPluginTargetOrganization object`

      - `type: "organization"`

        Every member of the organization.

        default: organization

    - `BetaPluginTargetRBACGroup object`

      - `type: "rbac_group"`

        An RBAC Group.

        default: rbac_group

      - `rbac_group_id: string`

        The RBAC Group's ID.

    - `BetaPluginTargetOrganizationMember object`

      - `type: "organization_member"`

        One member of the organization.

        default: organization_member

      - `user_id: string`

        The member's User ID.
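
Since a share has no ID of its own, a client that stores or compares shares needs some other key. One option, sketched below, joins `plugin_id` with the `target` fields and branches on the target's `type`. The helper names and the key format are hypothetical, and `sed` stands in for a real JSON parser.

```bash
# Hypothetical helper: print the string value of field $1 in JSON text $2.
string_field() {
  printf '%s\n' "$2" | sed -n "s/.*\"$1\": *\"\([^\"]*\)\".*/\1/p"
}

# Hypothetical helper: build a key for one BetaPluginShare object.
share_key() {
  share=$(printf '%s' "$1" | tr '\n' ' ') # flatten to one line for sed
  # Isolate target first, because the share has a "type" field of its own.
  target=$(printf '%s\n' "$share" | sed -n 's/.*"target": *{\([^}]*\)}.*/\1/p')
  plugin_id=$(string_field plugin_id "$share")
  target_type=$(string_field type "$target")
  case "$target_type" in
    organization) echo "${plugin_id}:organization" ;;
    rbac_group) echo "${plugin_id}:rbac_group:$(string_field rbac_group_id "$target")" ;;
    organization_member) echo "${plugin_id}:organization_member:$(string_field user_id "$target")" ;;
    *) echo "unknown target type: $target_type" >&2; return 1 ;;
  esac
}

share_key '{"plugin_id": "plugin_01JyHfbRkZvD1gW7oTqXc3Ne", "target": {"type": "organization"}, "type": "plugin_share"}'
# prints plugin_01JyHfbRkZvD1gW7oTqXc3Ne:organization
```

The key leaves out `granted_at` on purpose, because that value changes when a share is re-granted.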