---
title: Sign Out User
url: https://platform.claude.com/docs/en/api/beta/organization/users/sign_out
---

# Sign Out User

**POST** `/v1/organizations/users/{user_id}/sign_out`

Sign a member out of Claude everywhere, without removing them from the organization. This ends their sign-in sessions and removes their trusted devices wherever they use Claude, including other organizations and individual plans. It also ends the OAuth tokens issued to them for this organization, so apps such as Claude Code must sign in again.

A token almost always stops working immediately, but it can take up to an hour. The member keeps their role and can sign in again right away. To keep them out, remove them from the organization or, if your organization uses single sign-on, block them in your identity provider. Signing out does not end API keys, OAuth tokens that were not issued for this organization, or the member's Claude Code cloud sessions and routines.

You cannot sign out the organization's primary owner or the person your API key or token acts for. A request to sign out another owner, a member with owner permissions, or a membership admin may also be refused. A refused request returns a `400` or `403` error that says why. If the request returns `503`, send it again to finish the sign-out; anything already ended stays ended.
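
A minimal sketch of that retry behavior, using the URL and headers from the Example section. The function name `sign_out_with_retry`, the default limit of five attempts, and the doubling delay are illustrative assumptions, not requirements of the API.

```bash
# Hypothetical helper: resend the sign-out request while it returns 503.
# Prints the final HTTP status and succeeds only if that status is 200.
sign_out_with_retry() {
  user_id="$1"
  max_attempts="${2:-5}"  # Assumption: five attempts by default.
  attempt=1
  delay=1                 # Assumption: wait 1s, then 2s, 4s, and so on.

  while :; do
    # Discard the body and keep only the HTTP status code.
    http_status=$(curl -s -o /dev/null -w '%{http_code}' \
        "https://api.anthropic.com/v1/organizations/users/$user_id/sign_out" \
        -X POST \
        -H 'Content-Length: 0' \
        -H 'anthropic-version: 2026-10-21' \
        -H 'anthropic-beta: admin-user-sign-out-2026-10-08' \
        -H "Authorization: Bearer $ANTHROPIC_API_KEY")

    # Stop on any status other than 503, or once the attempts run out.
    if [ "$http_status" != 503 ] || [ "$attempt" -ge "$max_attempts" ]; then
      break
    fi

    sleep "$delay"
    delay=$((delay * 2))
    attempt=$((attempt + 1))
  done

  echo "$http_status"
  [ "$http_status" = 200 ]
}
```

Call it as `sign_out_with_retry "$USER_ID"`. Only `503` is retried, because a `400` or `403` refusal needs a change to the request, the credential, or the target member first.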

Every request must include the beta header `anthropic-beta: admin-user-sign-out-2026-10-08`; a request without it returns `400`. Sign-out is in beta for Claude Enterprise organizations. If the beta is not enabled for your organization, a request returns `400` with `error_code` set to `organization_not_enrolled_in_beta`. In a Claude Enterprise organization, an API key needs the `write:members` scope; a request made with a key that lacks it returns `403`.
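
These three setup requirements can be sketched as a lookup from HTTP status and `error_code` to a likely cause. The function name `diagnose_setup` is hypothetical. Treat its output as a hint and confirm it against the error message.

```bash
# Hypothetical helper: suggest a likely setup problem.
# Arguments: HTTP status, then error_code (empty if the response has none).
diagnose_setup() {
  case "$1:$2" in
    400:organization_not_enrolled_in_beta)
      echo "The beta is not enabled for this organization." ;;
    *:cannot_sign_out_*|*:sandbox_egress_restricted)
      echo "Not a known setup problem; see the Errors section." ;;
    400:*)
      # A request without the beta header returns 400.
      echo "Check the anthropic-beta header." ;;
    403:*)
      # In a Claude Enterprise organization, a key without the scope gets 403.
      echo "Check that the API key has the write:members scope." ;;
    *)
      echo "Not a known setup problem; see the Errors section." ;;
  esac
}

diagnose_setup 403 ""
# Prints: Check that the API key has the write:members scope.
```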

## Path parameters

- `user_id: string`

  ID of the User to sign out.

## Headers

- `"anthropic-version": optional string`

  The version of the Claude API you want to use.

  Read more about [versioning and our version history](https://platform.claude.com/docs/en/api/versioning?sdk=http).

- `"anthropic-beta": array of AnthropicBeta`

  This endpoint is in beta: requests must send `admin-user-sign-out-2026-10-08` in this header.

  - `string`

  - `"computer-use-2024-10-22"`

  - `"computer-use-2025-01-24"`

  - `"output-128k-2025-02-19"`

  - `"mcp-client-2025-04-04"`

  - `"mcp-client-2025-11-20"`

  - `"dev-full-thinking-2025-05-14"`

  - `"interleaved-thinking-2025-05-14"`

  - `"code-execution-2025-05-22"`

  - `"context-1m-2025-08-07"`

  - `"context-management-2025-06-27"`

  - `"model-context-window-exceeded-2025-08-26"`

  - `"fast-mode-2026-02-01"`

  - `"output-300k-2026-03-24"`

  - `"user-profiles-2026-03-24"`

  - `"user-profiles-2026-08-18"`

  - `"user-profiles-2026-09-04"`

  - `"advisor-tool-2026-03-01"`

  - `"managed-agents-2026-04-01"`

  - `"dreaming-2026-04-21"`

  - `"thinking-token-count-2026-05-13"`

  - `"server-side-fallback-2026-06-01"`

  - `"server-side-fallback-2026-07-01"`

  - `"fallback-credit-2026-06-01"`

  - `"fallback-credit-2026-07-01"`

  - `"agent-memory-2026-07-22"`

  - `"mid-conversation-tool-changes-2026-07-01"`

  - `"compact-2026-01-12"`

  - `"computer-use-2025-11-24"`

  - `"mcp-tunnels-2026-06-22"`

  - `"structured-outputs-2025-11-13"`

  - `"task-budgets-2026-03-13"`

  - `"thinking-display-updates-2026-08-18"`

  - `"mid-conversation-output-config-2026-07-01"`

  - `"thinking-binding-controls-2026-08-01"`

  - `"mid-conversation-system-clear-at-2026-08-21"`

  - `"compact-2026-09-04"`

  - `"inline-tools-2026-09-15"`

  - `"mcp-client-2026-09-15"`

  - `"ce-plugins-2026-09-01"`

  - `"spend-limit-reads-2026-09-26"`

  - `"telemetry-destinations-2026-08-11"`

  - `"webhooks-2026-10-07"`

  - `"admin-user-sign-out-2026-10-08"`

  - `"message-threads-2026-08-12"`

  - `"analytics-usage-cost-2026-08-24"`

  - `"experimental-claude-tag-2026-10-21"`

  - `"admin-ip-allowlist-2026-10-22"`

  - `"ce-claude-code-managed-settings-2026-10-06"`

  - `"ce-connectors-2026-09-16"`

  - `"ce-project-tags-2026-10-09"`

  - `"efs-2026-10-01"`

  - `"google-managed-data-controls-2026-09-01"`

  - `"mcp-client-2026-11-21"`

  - `"platform-efs-attestation-2026-11-05"`

  - `"resumption-2026-10-08"`

  - `"thinking-display-titles-2026-12-01"`

  - `"user-profiles-billing-2026-10-01"`

## Returns

- `BetaOrganizationUser object`

  - `type: "user"`

    Object type.

    For Users, this is always `"user"`.

    default: user

  - `id: string`

    ID of the User.

  - `added_at: string`

    RFC 3339 datetime string indicating when the User joined the Organization.

    format: date-time

  - `email: string`

    Email of the User.

  - `name: string`

    Name of the User.

  - `role: BetaOrganizationRole`

    Organization role of the User.

    - `"admin"`

    - `"billing"`

    - `"claude_code_user"`

    - `"developer"`

    - `"managed"`

    - `"membership_admin"`

    - `"owner"`

    - `"primary_owner"`

    - `"user"`
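
One way to use the returned object is to confirm who was signed out. This is a minimal sketch: `json_field` and `summarize_user` are hypothetical helpers, and the `sed` extraction assumes a flat object whose string values contain no escaped quotes. The sample values come from the example response on this page.

```bash
# Hypothetical helper: read one string field from a flat JSON object.
# Assumption: the value contains no escaped quotes.
json_field() {
  printf '%s' "$1" | tr -d '\n' |
    sed -n "s/.*\"$2\"[[:space:]]*:[[:space:]]*\"\([^\"]*\)\".*/\1/p"
}

# Hypothetical helper: check the object type, then print a one-line summary.
summarize_user() {
  if [ "$(json_field "$1" type)" != user ]; then
    echo "Response is not a User object." >&2
    return 1
  fi
  printf 'Signed out %s (%s), role: %s\n' \
    "$(json_field "$1" name)" "$(json_field "$1" email)" "$(json_field "$1" role)"
}

response='{
  "id": "user_01WxYzAbCdEfGhJkMnPqRsTu",
  "added_at": "2024-10-30T23:58:27.427722Z",
  "email": "user@example.com",
  "name": "Jane Doe",
  "role": "admin",
  "type": "user"
}'

summarize_user "$response"
# Prints: Signed out Jane Doe (user@example.com), role: admin
```

A dedicated JSON parser such as `jq` is more robust for production scripts; `sed` is used here only to avoid an extra dependency.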

## Errors

Like any method, this one can also return the general [HTTP errors](https://platform.claude.com/docs/en/api/errors?sdk=http).

Each code below is the value of `error.details.error_code` in the response body.

- `cannot_sign_out_primary_owner` (HTTP status 400)

  The member is the organization's primary owner, whom no API key or token can sign out.

- `cannot_sign_out_self` (HTTP status 400)

  The member is the user the API key or token belongs to.

- `organization_not_enrolled_in_beta` (HTTP status 400)

  The beta that the endpoint requires is not enabled for the organization. The message names the beta value.

- `cannot_sign_out_managed_member` (HTTP status 403)

  The member has the `managed` role, and this API key or token cannot sign them out. The error message says which keys and tokens can.

- `cannot_sign_out_membership_admin` (HTTP status 403)

  The member is a membership admin, and the person the API key or token belongs to is not allowed to sign out membership admins.

- `cannot_sign_out_owner` (HTTP status 403)

  The member is an owner or has owner permissions, and this API key or token cannot sign them out. In a Claude Enterprise organization, an API key with the `write:members` scope can sign them out.

- `cannot_sign_out_privileged_member` (HTTP status 403)

  This OAuth token cannot sign out a membership admin or a member whose roles grant owner, user management, or identity and access management permissions.

- `sandbox_egress_restricted` (HTTP status 403)

  The request came from a Claude sandbox with restricted network access, which is not allowed to make this request. Send it from outside the sandbox, or from a sandbox with unrestricted network access.
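
A script can branch on these codes, as in this minimal sketch. The helpers `read_error_code` and `next_step` are hypothetical, the suggested actions paraphrase the descriptions above, and the sample body is trimmed to the `error.details.error_code` field, so a real response likely has more fields.

```bash
# Hypothetical helper: extract error_code from an error response body.
# Assumption: the key "error_code" appears at most once in the body.
read_error_code() {
  printf '%s' "$1" | tr -d '\n' |
    sed -n 's/.*"error_code"[[:space:]]*:[[:space:]]*"\([^"]*\)".*/\1/p'
}

# Hypothetical helper: map an error_code to a suggested next step.
next_step() {
  case "$1" in
    cannot_sign_out_primary_owner)
      echo "Stop: no API key or token can sign out the primary owner." ;;
    cannot_sign_out_self)
      echo "Use a key or token that belongs to a different user." ;;
    organization_not_enrolled_in_beta)
      echo "The beta named in the message is not enabled for the organization." ;;
    cannot_sign_out_managed_member)
      echo "Use one of the keys or tokens the error message names." ;;
    cannot_sign_out_membership_admin|cannot_sign_out_privileged_member)
      echo "Use a key or token that is allowed to sign out this member." ;;
    cannot_sign_out_owner)
      echo "In Claude Enterprise, use an API key with the write:members scope." ;;
    sandbox_egress_restricted)
      echo "Resend from outside the restricted sandbox." ;;
    *)
      # No code, or one not listed on this page.
      echo "See the general HTTP errors." ;;
  esac
}

# Trimmed sample body (assumption: other fields omitted for brevity).
body='{"error": {"details": {"error_code": "cannot_sign_out_self"}}}'

next_step "$(read_error_code "$body")"
# Prints: Use a key or token that belongs to a different user.
```

Branching on `error_code` rather than on the status alone matters because several different refusals share `400` or `403`.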

## Example

```bash
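# Set USER_ID to the member's ID and ANTHROPIC_API_KEY to your credential first.
# The request has no body, so Content-Length is 0.
curl "https://api.anthropic.com/v1/organizations/users/$USER_ID/sign_out" \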
    -X POST \
    -H 'Content-Length: 0' \
    -H 'anthropic-version: 2026-10-21' \
    -H 'anthropic-beta: admin-user-sign-out-2026-10-08' \
    -H "Authorization: Bearer $ANTHROPIC_API_KEY"
```

### Response (200)

```json
{
  "id": "user_01WxYzAbCdEfGhJkMnPqRsTu",
  "added_at": "2024-10-30T23:58:27.427722Z",
  "email": "user@example.com",
  "name": "Jane Doe",
  "role": "admin",
  "type": "user"
}
```