---
title: Skills
url: https://platform.claude.com/docs/en/api/beta/skills
---

# Skills

## Create Skill

**POST** `/v1/skills`

Creates a Skill from a set of uploaded files.

### Headers

- `"anthropic-version": optional string`

  The version of the Claude API you want to use.

  See [versioning](https://platform.claude.com/docs/en/api/versioning?sdk=http) for details and the version history.

- `"anthropic-beta": optional array of AnthropicBeta`

  Optional header to specify the beta version(s) you want to use.

  - `string`

  - `"computer-use-2024-10-22"`

  - `"computer-use-2025-01-24"`

  - `"output-128k-2025-02-19"`

  - `"mcp-client-2025-04-04"`

  - `"mcp-client-2025-11-20"`

  - `"dev-full-thinking-2025-05-14"`

  - `"interleaved-thinking-2025-05-14"`

  - `"code-execution-2025-05-22"`

  - `"context-1m-2025-08-07"`

  - `"context-management-2025-06-27"`

  - `"model-context-window-exceeded-2025-08-26"`

  - `"fast-mode-2026-02-01"`

  - `"output-300k-2026-03-24"`

  - `"user-profiles-2026-03-24"`

  - `"user-profiles-2026-08-18"`

  - `"user-profiles-2026-09-04"`

  - `"advisor-tool-2026-03-01"`

  - `"managed-agents-2026-04-01"`

  - `"dreaming-2026-04-21"`

  - `"thinking-token-count-2026-05-13"`

  - `"server-side-fallback-2026-06-01"`

  - `"server-side-fallback-2026-07-01"`

  - `"fallback-credit-2026-06-01"`

  - `"fallback-credit-2026-07-01"`

  - `"agent-memory-2026-07-22"`

  - `"mid-conversation-tool-changes-2026-07-01"`

  - `"compact-2026-01-12"`

  - `"computer-use-2025-11-24"`

  - `"mcp-tunnels-2026-06-22"`

  - `"structured-outputs-2025-11-13"`

  - `"task-budgets-2026-03-13"`

  - `"thinking-display-updates-2026-08-18"`

  - `"mid-conversation-output-config-2026-07-01"`

  - `"thinking-binding-controls-2026-08-01"`

  - `"mid-conversation-system-clear-at-2026-08-21"`

  - `"compact-2026-09-04"`

  - `"inline-tools-2026-09-15"`

  - `"mcp-client-2026-09-15"`

  - `"ce-plugins-2026-09-01"`

  - `"spend-limit-reads-2026-09-26"`

  - `"telemetry-destinations-2026-08-11"`

  - `"webhooks-2026-10-07"`

  - `"admin-user-sign-out-2026-10-08"`

  - `"message-threads-2026-08-12"`

  - `"analytics-usage-cost-2026-08-24"`

  - `"experimental-claude-tag-2026-10-21"`

  - `"admin-ip-allowlist-2026-10-22"`

  - `"ce-claude-code-managed-settings-2026-10-06"`

  - `"ce-connectors-2026-09-16"`

  - `"ce-project-tags-2026-10-09"`

  - `"efs-2026-10-01"`

  - `"google-managed-data-controls-2026-09-01"`

  - `"mcp-client-2026-11-21"`

  - `"platform-efs-attestation-2026-11-05"`

  - `"resumption-2026-10-08"`

  - `"thinking-display-titles-2026-12-01"`

  - `"user-profiles-billing-2026-10-01"`

- `"anthropic-workspace-id": optional string`

  Optional header to select the Workspace for this request. The value is a Workspace ID (for example, `wrkspc_011CZkZaBF1tNoB5wlCeusgy`).

  Only needed for credentials that can act on more than one Workspace. A credential that belongs to a specific Workspace may omit it; if sent, it must match that Workspace.
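
The headers above can be assembled in one place so the optional ones are sent only when needed. This is a minimal sketch: the function name `skills_api` and the variables `ANTHROPIC_BETAS` and `ANTHROPIC_WORKSPACE_ID` are hypothetical, and sending several betas as one comma-separated value is an assumption.

```bash
# Hypothetical helper: call the API with optional beta and Workspace headers.
# Usage: skills_api API_PATH [extra curl arguments...]
skills_api() {
  local api_path="$1"
  shift
  # Assumption: several betas can be sent as one comma-separated header value.
  if [ -n "${ANTHROPIC_BETAS:-}" ]; then
    set -- -H "anthropic-beta: $ANTHROPIC_BETAS" "$@"
  fi
  # Needed only for credentials that can act on more than one Workspace.
  if [ -n "${ANTHROPIC_WORKSPACE_ID:-}" ]; then
    set -- -H "anthropic-workspace-id: $ANTHROPIC_WORKSPACE_ID" "$@"
  fi
  curl -sS "https://api.anthropic.com$api_path" \
    -H 'anthropic-version: 2026-10-21' \
    -H "Authorization: Bearer $ANTHROPIC_API_KEY" \
    "$@"
}
```

Leaving `ANTHROPIC_WORKSPACE_ID` unset omits the header entirely, which avoids a mismatch when the credential already belongs to a specific Workspace.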

### Body parameters (form-data)

- `"files[]": array of file`

  Files to upload for the skill.

  All files must be in the same top-level directory, and that directory must contain a `SKILL.md` file at its root.

- `display_name: optional string or null`

  Human-readable, single-line label for the Skill. Maximum 255 characters. When omitted, it is derived from the `SKILL.md` frontmatter `name`. Not unique.
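
The body parameters above can be built from a local directory. This is a minimal sketch: the function name `create_skill` is hypothetical, and it assumes the API reads each file's place in the directory from the multipart `filename` value. It also assumes file names contain no newlines, commas, semicolons, or quotes.

```bash
# Hypothetical helper: upload every file in DIR as a new Skill.
# Usage: create_skill DIR [DISPLAY_NAME]
create_skill() {
  local dir display parent name file
  dir=$(cd "$1" && pwd) || return 1
  display=${2:-}

  # SKILL.md must sit at the root of the top-level directory.
  if [ ! -f "$dir/SKILL.md" ]; then
    echo "missing $dir/SKILL.md" >&2
    return 1
  fi
  if [ "${#display}" -gt 255 ]; then
    echo 'display_name exceeds 255 characters' >&2
    return 1
  fi

  parent=$(dirname "$dir")
  name=$(basename "$dir")
  set --
  # Assumption: filename= carries the path relative to the parent directory,
  # so every part starts with the same top-level directory name.
  while IFS= read -r file; do
    set -- "$@" -F "files[]=@$parent/$file;filename=$file"
  done <<EOF
$(cd "$parent" && find "$name" -type f | sort)
EOF

  # --form-string sends the value literally, even if it starts with @ or <.
  if [ -n "$display" ]; then
    set -- "$@" --form-string "display_name=$display"
  fi

  curl -sS https://api.anthropic.com/v1/skills \
    -H 'anthropic-version: 2026-10-21' \
    -H "Authorization: Bearer $ANTHROPIC_API_KEY" \
    "$@"
}
```

Without an explicit `filename`, curl sends only each file's base name, which drops the directory structure. curl also sets the multipart `Content-Type` header itself when `-F` is used.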

### Returns

- `BetaSkill object`

  - `type: "skill"`

    Object type.

    For Skills, this is always `"skill"`.

    default: skill

  - `id: string`

    Unique identifier for the skill.

    The format and length of IDs may change over time.

  - `created_at: string`

    ISO 8601 timestamp of when the skill was created.

    format: date-time

  - `display_name: string`

    Human-readable, single-line label for the Skill. Maximum 255 characters. Always set: when omitted at creation, it is derived from the `SKILL.md` frontmatter `name`. Not unique.

  - `latest_version_id: string`

    ID of the newest Skill Version, which is what `latest` references resolve to. Always set, because a Skill holds at least one version.

  - `source: BetaSkillSource`

    Where the Skill comes from.

    - `type: "custom" or "anthropic" or "anthropic_example" or "plugin"`

      Where the Skill comes from.

      Possible values:

      * `"custom"`: authored by the platform user; private to their workspace
      * `"anthropic"`: published by Anthropic; shared and read-only
      * `"anthropic_example"`: Anthropic-published sample Skill
      * `"plugin"`: resolved from an installed plugin

      - `"custom"`

      - `"anthropic"`

      - `"anthropic_example"`

      - `"plugin"`

  - `updated_at: string`

    ISO 8601 timestamp of when the skill was last updated.

    format: date-time

### Errors

Any method can also return the general [HTTP errors](https://platform.claude.com/docs/en/api/errors?sdk=http).

Each code below is the value of `error.details.error_code` in the response body.

- `claude_code_key_creator_not_member` (HTTP status 400)

  The API key belongs to the Claude Code workspace, and the user who created it is no longer a member of the organization or of that workspace.

- `cmek_key_disabled` (HTTP status 400)

  The workspace's customer-managed encryption key is disabled or revoked. Re-enable the key, then retry.

- `cmek_key_network_blocked` (HTTP status 400)

  The key management service's network access controls blocked the request to the workspace's customer-managed encryption key. The key itself may be healthy.

- `organization_on_hold` (HTTP status 400)

  Anthropic has disabled the organization for trust and safety reasons. An organization disabled for any other reason, such as billing, does not get this code. `appeal_url`, when present, is where the organization can appeal.

- `storage_quota_exceeded` (HTTP status 400)

  The organization's file storage quota is exhausted. Delete files to free up space, then retry the upload.

- `cmek_context_unavailable` (HTTP status 503)

  The workspace's encryption settings could not be read, so the request was refused. Retry in a few minutes.
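
A client can branch on these codes to decide what to do next. This is a minimal sketch: the function name `skill_error_action` and its action labels are hypothetical, and the `sed` extraction stands in for a real JSON parser.

```bash
# Hypothetical helper: map an error response body to a follow-up action label.
skill_error_action() {
  local code
  # Extract error_code; the result is empty when the field is absent.
  code=$(printf '%s' "$1" | tr -d '\n' |
    sed -n 's/.*"error_code"[[:space:]]*:[[:space:]]*"\([^"]*\)".*/\1/p')
  case $code in
    cmek_context_unavailable) echo 'retry-later' ;;
    cmek_key_disabled) echo 'reenable-key' ;;
    storage_quota_exceeded) echo 'free-storage' ;;
    organization_on_hold) echo 'check-appeal-url' ;;
    # No remedy is stated above for the next two codes.
    cmek_key_network_blocked) echo 'no-stated-remedy' ;;
    claude_code_key_creator_not_member) echo 'no-stated-remedy' ;;
    *) echo 'general-http-error' ;;
  esac
}

skill_error_action '{"error": {"details": {"error_code": "cmek_context_unavailable"}}}'
# prints: retry-later
```

Among these codes, only `cmek_context_unavailable` (HTTP status 503) calls for a plain retry; the others describe a condition that must change first.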

### Example

```bash
curl https://api.anthropic.com/v1/skills \
    -H 'Content-Type: multipart/form-data' \
    -H 'anthropic-version: 2026-10-21' \
    -H "Authorization: Bearer $ANTHROPIC_API_KEY" \
    -F 'files[]=@/path/to/file'
```

#### Response (200)

```json
{
  "id": "skill_01JAbcdefghijklmnopqrstuvw",
  "created_at": "2024-10-30T23:58:27.427722Z",
  "display_name": "display_name",
  "latest_version_id": "latest_version_id",
  "source": {
    "type": "custom"
  },
  "type": "skill",
  "updated_at": "2024-10-30T23:58:27.427722Z"
}
```

### Example (Claude Platform on AWS)

```bash
curl https://aws-external-anthropic.$AWS_REGION.api.aws/v1/skills \
    -H 'Content-Type: multipart/form-data' \
    -H 'anthropic-version: 2026-10-21' \
    -H "Authorization: Bearer $ANTHROPIC_AWS_API_KEY" \
    -H "anthropic-workspace-id: $ANTHROPIC_AWS_WORKSPACE_ID" \
    -F 'files[]=@/path/to/file'
```

### Example (Google Cloud, Anthropic managed)

```bash
curl https://claude.googleapis.com/v1/projects/$ANTHROPIC_GOOGLE_CLOUD_PROJECT/locations/global/workspaces/$ANTHROPIC_GOOGLE_CLOUD_WORKSPACE_ID/invoke/v1/skills \
    -H 'Content-Type: multipart/form-data' \
    -H 'anthropic-version: 2026-10-21' \
    -H "Authorization: Bearer $(gcloud auth application-default print-access-token)" \
    -F 'files[]=@/path/to/file'
```

### Example (Microsoft Foundry)

```bash
curl https://$ANTHROPIC_FOUNDRY_RESOURCE.services.ai.azure.com/anthropic/v1/skills \
    -H 'Content-Type: multipart/form-data' \
    -H 'anthropic-version: 2026-10-21' \
    -H "api-key: $ANTHROPIC_FOUNDRY_API_KEY" \
    -F 'files[]=@/path/to/file'
```

## List Skills

**GET** `/v1/skills`

Returns a paginated list of Skills, optionally filtered by source.

### Query parameters

- `limit: optional number`

  Number of results to return per page.

  Ranges from `1` to `1000`. Defaults to `20`.

  default: 20, minimum: 1, maximum: 1000

- `page: optional string`

  Pagination token for fetching a specific page of results.

  Pass the value from a previous response's `next_page` field to get the next page of results.

- `source: optional string`

  Filter skills by source.

  If provided, only skills from the specified source are returned:

  * `"custom"`: only return user-created skills
  * `"anthropic"`: only return Anthropic-created skills
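
The three query parameters above can be combined in a single request. This is a minimal sketch; the function name `list_skills` and its argument order are hypothetical, and the range check simply mirrors the documented bounds on `limit`.

```bash
# Hypothetical helper: fetch one page of skills.
# Usage: list_skills [LIMIT] [SOURCE] [PAGE]
list_skills() {
  local limit="${1:-20}" skill_source="${2:-}" page="${3:-}"

  # limit must be an integer from 1 to 1000.
  case $limit in
    *[!0-9]*) echo 'limit must be an integer' >&2; return 1 ;;
  esac
  if [ "$limit" -lt 1 ] || [ "$limit" -gt 1000 ]; then
    echo 'limit must be between 1 and 1000' >&2
    return 1
  fi

  # Send optional parameters only when they are set.
  set -- --data-urlencode "limit=$limit"
  if [ -n "$skill_source" ]; then
    set -- "$@" --data-urlencode "source=$skill_source"
  fi
  if [ -n "$page" ]; then
    set -- "$@" --data-urlencode "page=$page"
  fi

  # --get appends the encoded values to the URL as a query string.
  curl -sS --get https://api.anthropic.com/v1/skills \
    -H 'anthropic-version: 2026-10-21' \
    -H "Authorization: Bearer $ANTHROPIC_API_KEY" \
    "$@"
}
```

For example, `list_skills 50 custom` requests up to 50 user-created skills.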

### Headers

- `"anthropic-version": optional string`

  The version of the Claude API you want to use.

  See [versioning](https://platform.claude.com/docs/en/api/versioning?sdk=http) for details and the version history.

- `"anthropic-beta": optional array of AnthropicBeta`

  Optional header to specify the beta version(s) you want to use.

  - `string`

  - `"computer-use-2024-10-22"`

  - `"computer-use-2025-01-24"`

  - `"output-128k-2025-02-19"`

  - `"mcp-client-2025-04-04"`

  - `"mcp-client-2025-11-20"`

  - `"dev-full-thinking-2025-05-14"`

  - `"interleaved-thinking-2025-05-14"`

  - `"code-execution-2025-05-22"`

  - `"context-1m-2025-08-07"`

  - `"context-management-2025-06-27"`

  - `"model-context-window-exceeded-2025-08-26"`

  - `"fast-mode-2026-02-01"`

  - `"output-300k-2026-03-24"`

  - `"user-profiles-2026-03-24"`

  - `"user-profiles-2026-08-18"`

  - `"user-profiles-2026-09-04"`

  - `"advisor-tool-2026-03-01"`

  - `"managed-agents-2026-04-01"`

  - `"dreaming-2026-04-21"`

  - `"thinking-token-count-2026-05-13"`

  - `"server-side-fallback-2026-06-01"`

  - `"server-side-fallback-2026-07-01"`

  - `"fallback-credit-2026-06-01"`

  - `"fallback-credit-2026-07-01"`

  - `"agent-memory-2026-07-22"`

  - `"mid-conversation-tool-changes-2026-07-01"`

  - `"compact-2026-01-12"`

  - `"computer-use-2025-11-24"`

  - `"mcp-tunnels-2026-06-22"`

  - `"structured-outputs-2025-11-13"`

  - `"task-budgets-2026-03-13"`

  - `"thinking-display-updates-2026-08-18"`

  - `"mid-conversation-output-config-2026-07-01"`

  - `"thinking-binding-controls-2026-08-01"`

  - `"mid-conversation-system-clear-at-2026-08-21"`

  - `"compact-2026-09-04"`

  - `"inline-tools-2026-09-15"`

  - `"mcp-client-2026-09-15"`

  - `"ce-plugins-2026-09-01"`

  - `"spend-limit-reads-2026-09-26"`

  - `"telemetry-destinations-2026-08-11"`

  - `"webhooks-2026-10-07"`

  - `"admin-user-sign-out-2026-10-08"`

  - `"message-threads-2026-08-12"`

  - `"analytics-usage-cost-2026-08-24"`

  - `"experimental-claude-tag-2026-10-21"`

  - `"admin-ip-allowlist-2026-10-22"`

  - `"ce-claude-code-managed-settings-2026-10-06"`

  - `"ce-connectors-2026-09-16"`

  - `"ce-project-tags-2026-10-09"`

  - `"efs-2026-10-01"`

  - `"google-managed-data-controls-2026-09-01"`

  - `"mcp-client-2026-11-21"`

  - `"platform-efs-attestation-2026-11-05"`

  - `"resumption-2026-10-08"`

  - `"thinking-display-titles-2026-12-01"`

  - `"user-profiles-billing-2026-10-01"`

- `"anthropic-workspace-id": optional string`

  Optional header to select the Workspace for this request. The value is a Workspace ID (for example, `wrkspc_011CZkZaBF1tNoB5wlCeusgy`).

  Only needed for credentials that can act on more than one Workspace. A credential that belongs to a specific Workspace may omit it; if sent, it must match that Workspace.

### Returns

- `data: array of BetaSkill`

  List of skills.

  - `type: "skill"`

    Object type.

    For Skills, this is always `"skill"`.

    default: skill

  - `id: string`

    Unique identifier for the skill.

    The format and length of IDs may change over time.

  - `created_at: string`

    ISO 8601 timestamp of when the skill was created.

    format: date-time

  - `display_name: string`

    Human-readable, single-line label for the Skill. Maximum 255 characters. Always set: when omitted at creation, it is derived from the `SKILL.md` frontmatter `name`. Not unique.

  - `latest_version_id: string`

    ID of the newest Skill Version, which is what `latest` references resolve to. Always set, because a Skill holds at least one version.

  - `source: BetaSkillSource`

    Where the Skill comes from.

    - `type: "custom" or "anthropic" or "anthropic_example" or "plugin"`

      Where the Skill comes from.

      Possible values:

      * `"custom"`: authored by the platform user; private to their workspace
      * `"anthropic"`: published by Anthropic; shared and read-only
      * `"anthropic_example"`: Anthropic-published sample Skill
      * `"plugin"`: resolved from an installed plugin

      - `"custom"`

      - `"anthropic"`

      - `"anthropic_example"`

      - `"plugin"`

  - `updated_at: string`

    ISO 8601 timestamp of when the skill was last updated.

    format: date-time

- `next_page: string or null`

  Token for fetching the next page of results.

  Pass this value as the `page` parameter of the next request. If `null`, there are no more results.
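
To read every result, follow `next_page` until it is `null`. This is a minimal sketch: the function name `list_all_skills` is hypothetical, and the `sed` extraction assumes the token contains no JSON escape sequences (a JSON parser such as `jq` is more robust).

```bash
# Hypothetical helper: print each page's response body until none remain.
list_all_skills() {
  local page='' body
  while :; do
    set -- --data-urlencode 'limit=1000'
    # The first request has no token; later ones pass the previous next_page.
    if [ -n "$page" ]; then
      set -- "$@" --data-urlencode "page=$page"
    fi
    body=$(curl -sS --fail --get https://api.anthropic.com/v1/skills \
      -H 'anthropic-version: 2026-10-21' \
      -H "Authorization: Bearer $ANTHROPIC_API_KEY" \
      "$@") || return 1
    printf '%s\n' "$body"

    # Assumption: the token has no escaped characters.
    # A null value does not match the quoted pattern, so page becomes empty.
    page=$(printf '%s' "$body" | tr -d '\n' |
      sed -n 's/.*"next_page"[[:space:]]*:[[:space:]]*"\([^"]*\)".*/\1/p')
    [ -n "$page" ] || break
  done
}
```

Using the maximum `limit` of `1000` keeps the number of requests low, and `--fail` stops the loop on an HTTP error instead of treating the error body as the last page.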

### Errors

Any method can also return the general [HTTP errors](https://platform.claude.com/docs/en/api/errors?sdk=http).

Each code below is the value of `error.details.error_code` in the response body.

- `claude_code_key_creator_not_member` (HTTP status 400)

  The API key belongs to the Claude Code workspace, and the user who created it is no longer a member of the organization or of that workspace.

- `organization_on_hold` (HTTP status 400)

  Anthropic has disabled the organization for trust and safety reasons. An organization disabled for any other reason, such as billing, does not get this code. `appeal_url`, when present, is where the organization can appeal.

### Example

```bash
curl https://api.anthropic.com/v1/skills \
    -H 'anthropic-version: 2026-10-21' \
    -H "Authorization: Bearer $ANTHROPIC_API_KEY"
```

#### Response (200)

```json
{
  "data": [
    {
      "id": "skill_01JAbcdefghijklmnopqrstuvw",
      "created_at": "2024-10-30T23:58:27.427722Z",
      "display_name": "display_name",
      "latest_version_id": "latest_version_id",
      "source": {
        "type": "custom"
      },
      "type": "skill",
      "updated_at": "2024-10-30T23:58:27.427722Z"
    }
  ],
  "next_page": "next_page"
}
```

### Example (Claude Platform on AWS)

```bash
curl https://aws-external-anthropic.$AWS_REGION.api.aws/v1/skills \
    -H 'anthropic-version: 2026-10-21' \
    --aws-sigv4 "aws:amz:$AWS_REGION:aws-external-anthropic" \
    --user "$AWS_ACCESS_KEY_ID:$AWS_SECRET_ACCESS_KEY" \
    -H "x-amz-security-token: $AWS_SESSION_TOKEN" \
    -H "anthropic-workspace-id: $ANTHROPIC_AWS_WORKSPACE_ID"
```

### Example (Google Cloud, Anthropic managed)

```bash
curl https://claude.googleapis.com/v1/projects/$ANTHROPIC_GOOGLE_CLOUD_PROJECT/locations/global/workspaces/$ANTHROPIC_GOOGLE_CLOUD_WORKSPACE_ID/invoke/v1/skills \
    -H 'anthropic-version: 2026-10-21' \
    -H "Authorization: Bearer $(gcloud auth application-default print-access-token)"
```

### Example (Microsoft Foundry)

```bash
curl https://$ANTHROPIC_FOUNDRY_RESOURCE.services.ai.azure.com/anthropic/v1/skills \
    -H 'anthropic-version: 2026-10-21' \
    -H "api-key: $ANTHROPIC_FOUNDRY_API_KEY"
```

## Get Skill

**GET** `/v1/skills/{skill_id}`

Returns a single Skill by ID.

### Path parameters

- `skill_id: string`

  Unique identifier for the skill.

  The format and length of IDs may change over time.

### Headers

- `"anthropic-version": optional string`

  The version of the Claude API you want to use.

  See [versioning](https://platform.claude.com/docs/en/api/versioning?sdk=http) for details and the version history.

- `"anthropic-beta": optional array of AnthropicBeta`

  Optional header to specify the beta version(s) you want to use.

  - `string`

  - `"computer-use-2024-10-22"`

  - `"computer-use-2025-01-24"`

  - `"output-128k-2025-02-19"`

  - `"mcp-client-2025-04-04"`

  - `"mcp-client-2025-11-20"`

  - `"dev-full-thinking-2025-05-14"`

  - `"interleaved-thinking-2025-05-14"`

  - `"code-execution-2025-05-22"`

  - `"context-1m-2025-08-07"`

  - `"context-management-2025-06-27"`

  - `"model-context-window-exceeded-2025-08-26"`

  - `"fast-mode-2026-02-01"`

  - `"output-300k-2026-03-24"`

  - `"user-profiles-2026-03-24"`

  - `"user-profiles-2026-08-18"`

  - `"user-profiles-2026-09-04"`

  - `"advisor-tool-2026-03-01"`

  - `"managed-agents-2026-04-01"`

  - `"dreaming-2026-04-21"`

  - `"thinking-token-count-2026-05-13"`

  - `"server-side-fallback-2026-06-01"`

  - `"server-side-fallback-2026-07-01"`

  - `"fallback-credit-2026-06-01"`

  - `"fallback-credit-2026-07-01"`

  - `"agent-memory-2026-07-22"`

  - `"mid-conversation-tool-changes-2026-07-01"`

  - `"compact-2026-01-12"`

  - `"computer-use-2025-11-24"`

  - `"mcp-tunnels-2026-06-22"`

  - `"structured-outputs-2025-11-13"`

  - `"task-budgets-2026-03-13"`

  - `"thinking-display-updates-2026-08-18"`

  - `"mid-conversation-output-config-2026-07-01"`

  - `"thinking-binding-controls-2026-08-01"`

  - `"mid-conversation-system-clear-at-2026-08-21"`

  - `"compact-2026-09-04"`

  - `"inline-tools-2026-09-15"`

  - `"mcp-client-2026-09-15"`

  - `"ce-plugins-2026-09-01"`

  - `"spend-limit-reads-2026-09-26"`

  - `"telemetry-destinations-2026-08-11"`

  - `"webhooks-2026-10-07"`

  - `"admin-user-sign-out-2026-10-08"`

  - `"message-threads-2026-08-12"`

  - `"analytics-usage-cost-2026-08-24"`

  - `"experimental-claude-tag-2026-10-21"`

  - `"admin-ip-allowlist-2026-10-22"`

  - `"ce-claude-code-managed-settings-2026-10-06"`

  - `"ce-connectors-2026-09-16"`

  - `"ce-project-tags-2026-10-09"`

  - `"efs-2026-10-01"`

  - `"google-managed-data-controls-2026-09-01"`

  - `"mcp-client-2026-11-21"`

  - `"platform-efs-attestation-2026-11-05"`

  - `"resumption-2026-10-08"`

  - `"thinking-display-titles-2026-12-01"`

  - `"user-profiles-billing-2026-10-01"`

- `"anthropic-workspace-id": optional string`

  Optional header to select the Workspace for this request. The value is a Workspace ID (for example, `wrkspc_011CZkZaBF1tNoB5wlCeusgy`).

  Only needed for credentials that can act on more than one Workspace. A credential that belongs to a specific Workspace may omit it; if sent, it must match that Workspace.

### Returns

- `BetaSkill object`

  - `type: "skill"`

    Object type.

    For Skills, this is always `"skill"`.

    default: skill

  - `id: string`

    Unique identifier for the skill.

    The format and length of IDs may change over time.

  - `created_at: string`

    ISO 8601 timestamp of when the skill was created.

    format: date-time

  - `display_name: string`

    Human-readable, single-line label for the Skill. Maximum 255 characters. Always set: when omitted at creation, it is derived from the `SKILL.md` frontmatter `name`. Not unique.

  - `latest_version_id: string`

    ID of the newest Skill Version, which is what `latest` references resolve to. Always set, because a Skill holds at least one version.

  - `source: BetaSkillSource`

    Where the Skill comes from.

    - `type: "custom" or "anthropic" or "anthropic_example" or "plugin"`

      Where the Skill comes from.

      Possible values:

      * `"custom"`: authored by the platform user; private to their workspace
      * `"anthropic"`: published by Anthropic; shared and read-only
      * `"anthropic_example"`: Anthropic-published sample Skill
      * `"plugin"`: resolved from an installed plugin

      - `"custom"`

      - `"anthropic"`

      - `"anthropic_example"`

      - `"plugin"`

  - `updated_at: string`

    ISO 8601 timestamp of when the skill was last updated.

    format: date-time
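
One use of this response is to see which version `latest` currently resolves to. This is a minimal sketch: the function name `get_latest_version_id` is hypothetical, and the `sed` extraction assumes the ID contains no JSON escape sequences.

```bash
# Hypothetical helper: print a Skill's latest_version_id.
# Usage: get_latest_version_id SKILL_ID
get_latest_version_id() {
  local body version_id
  body=$(curl -sS --fail "https://api.anthropic.com/v1/skills/$1" \
    -H 'anthropic-version: 2026-10-21' \
    -H "Authorization: Bearer $ANTHROPIC_API_KEY") || return 1

  # Assumption: the ID has no escaped characters.
  version_id=$(printf '%s' "$body" | tr -d '\n' |
    sed -n 's/.*"latest_version_id"[[:space:]]*:[[:space:]]*"\([^"]*\)".*/\1/p')

  # The field is always set, so an empty result means an unexpected response.
  if [ -z "$version_id" ]; then
    echo 'latest_version_id not found' >&2
    return 1
  fi
  printf '%s\n' "$version_id"
}
```

The sketch treats IDs as opaque strings rather than checking their format or length.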

### Errors

Any method can also return the general [HTTP errors](https://platform.claude.com/docs/en/api/errors?sdk=http).

Each code below is the value of `error.details.error_code` in the response body.

- `claude_code_key_creator_not_member` (HTTP status 400)

  The API key belongs to the Claude Code workspace, and the user who created it is no longer a member of the organization or of that workspace.

- `organization_on_hold` (HTTP status 400)

  Anthropic has disabled the organization for trust and safety reasons. An organization disabled for any other reason, such as billing, does not get this code. `appeal_url`, when present, is where the organization can appeal.

### Example

```bash
curl https://api.anthropic.com/v1/skills/$SKILL_ID \
    -H 'anthropic-version: 2026-10-21' \
    -H "Authorization: Bearer $ANTHROPIC_API_KEY"
```

#### Response (200)

```json
{
  "id": "skill_01JAbcdefghijklmnopqrstuvw",
  "created_at": "2024-10-30T23:58:27.427722Z",
  "display_name": "display_name",
  "latest_version_id": "latest_version_id",
  "source": {
    "type": "custom"
  },
  "type": "skill",
  "updated_at": "2024-10-30T23:58:27.427722Z"
}
```

### Example (Claude Platform on AWS)

```bash
curl https://aws-external-anthropic.$AWS_REGION.api.aws/v1/skills/$SKILL_ID \
    -H 'anthropic-version: 2026-10-21' \
    --aws-sigv4 "aws:amz:$AWS_REGION:aws-external-anthropic" \
    --user "$AWS_ACCESS_KEY_ID:$AWS_SECRET_ACCESS_KEY" \
    -H "x-amz-security-token: $AWS_SESSION_TOKEN" \
    -H "anthropic-workspace-id: $ANTHROPIC_AWS_WORKSPACE_ID"
```

### Example (Google Cloud, Anthropic managed)

```bash
curl https://claude.googleapis.com/v1/projects/$ANTHROPIC_GOOGLE_CLOUD_PROJECT/locations/global/workspaces/$ANTHROPIC_GOOGLE_CLOUD_WORKSPACE_ID/invoke/v1/skills/$SKILL_ID \
    -H 'anthropic-version: 2026-10-21' \
    -H "Authorization: Bearer $(gcloud auth application-default print-access-token)"
```

### Example (Microsoft Foundry)

```bash
curl https://$ANTHROPIC_FOUNDRY_RESOURCE.services.ai.azure.com/anthropic/v1/skills/$SKILL_ID \
    -H 'anthropic-version: 2026-10-21' \
    -H "api-key: $ANTHROPIC_FOUNDRY_API_KEY"
```

## Delete Skill

**DELETE** `/v1/skills/{skill_id}`

Deletes a Skill by ID.

### Path parameters

- `skill_id: string`

  Unique identifier for the skill.

  The format and length of IDs may change over time.

### Headers

- `"anthropic-version": optional string`

  The version of the Claude API you want to use.

  See [versioning](https://platform.claude.com/docs/en/api/versioning?sdk=http) for details and the version history.

- `"anthropic-beta": optional array of AnthropicBeta`

  Optional header to specify the beta version(s) you want to use.

  - `string`

  - `"computer-use-2024-10-22"`

  - `"computer-use-2025-01-24"`

  - `"output-128k-2025-02-19"`

  - `"mcp-client-2025-04-04"`

  - `"mcp-client-2025-11-20"`

  - `"dev-full-thinking-2025-05-14"`

  - `"interleaved-thinking-2025-05-14"`

  - `"code-execution-2025-05-22"`

  - `"context-1m-2025-08-07"`

  - `"context-management-2025-06-27"`

  - `"model-context-window-exceeded-2025-08-26"`

  - `"fast-mode-2026-02-01"`

  - `"output-300k-2026-03-24"`

  - `"user-profiles-2026-03-24"`

  - `"user-profiles-2026-08-18"`

  - `"user-profiles-2026-09-04"`

  - `"advisor-tool-2026-03-01"`

  - `"managed-agents-2026-04-01"`

  - `"dreaming-2026-04-21"`

  - `"thinking-token-count-2026-05-13"`

  - `"server-side-fallback-2026-06-01"`

  - `"server-side-fallback-2026-07-01"`

  - `"fallback-credit-2026-06-01"`

  - `"fallback-credit-2026-07-01"`

  - `"agent-memory-2026-07-22"`

  - `"mid-conversation-tool-changes-2026-07-01"`

  - `"compact-2026-01-12"`

  - `"computer-use-2025-11-24"`

  - `"mcp-tunnels-2026-06-22"`

  - `"structured-outputs-2025-11-13"`

  - `"task-budgets-2026-03-13"`

  - `"thinking-display-updates-2026-08-18"`

  - `"mid-conversation-output-config-2026-07-01"`

  - `"thinking-binding-controls-2026-08-01"`

  - `"mid-conversation-system-clear-at-2026-08-21"`

  - `"compact-2026-09-04"`

  - `"inline-tools-2026-09-15"`

  - `"mcp-client-2026-09-15"`

  - `"ce-plugins-2026-09-01"`

  - `"spend-limit-reads-2026-09-26"`

  - `"telemetry-destinations-2026-08-11"`

  - `"webhooks-2026-10-07"`

  - `"admin-user-sign-out-2026-10-08"`

  - `"message-threads-2026-08-12"`

  - `"analytics-usage-cost-2026-08-24"`

  - `"experimental-claude-tag-2026-10-21"`

  - `"admin-ip-allowlist-2026-10-22"`

  - `"ce-claude-code-managed-settings-2026-10-06"`

  - `"ce-connectors-2026-09-16"`

  - `"ce-project-tags-2026-10-09"`

  - `"efs-2026-10-01"`

  - `"google-managed-data-controls-2026-09-01"`

  - `"mcp-client-2026-11-21"`

  - `"platform-efs-attestation-2026-11-05"`

  - `"resumption-2026-10-08"`

  - `"thinking-display-titles-2026-12-01"`

  - `"user-profiles-billing-2026-10-01"`

- `"anthropic-workspace-id": optional string`

  Optional header to select the Workspace for this request. The value is a Workspace ID (for example, `wrkspc_011CZkZaBF1tNoB5wlCeusgy`).

  Only needed for credentials that can act on more than one Workspace. A credential that belongs to a specific Workspace may omit it; if sent, it must match that Workspace.

### Returns

- `BetaDeletedSkill object`

  - `type: "skill_deleted"`

    Deleted object type.

    For Skills, this is always `"skill_deleted"`.

    default: skill_deleted

  - `skill_id: string`

    ID of the deleted Skill.

  - `id: string`

    **Deprecated**: Use `skill_id` instead; `id` always has the same value.

    Unique identifier for the skill.

    The format and length of IDs may change over time.
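
A caller can confirm the deletion by reading `skill_id` rather than the deprecated `id`. This is a minimal sketch: the function name `delete_skill` and its output message are hypothetical, and the `sed` extraction assumes the ID contains no JSON escape sequences.

```bash
# Hypothetical helper: delete a Skill and confirm the response names it.
# Usage: delete_skill SKILL_ID
delete_skill() {
  local body deleted
  body=$(curl -sS --fail -X DELETE "https://api.anthropic.com/v1/skills/$1" \
    -H 'anthropic-version: 2026-10-21' \
    -H "Authorization: Bearer $ANTHROPIC_API_KEY") || return 1

  # Read skill_id instead of the deprecated id field.
  # Assumption: the ID has no escaped characters.
  deleted=$(printf '%s' "$body" | tr -d '\n' |
    sed -n 's/.*"skill_id"[[:space:]]*:[[:space:]]*"\([^"]*\)".*/\1/p')

  if [ "$deleted" != "$1" ]; then
    echo "unexpected response: $body" >&2
    return 1
  fi
  printf 'deleted %s\n' "$deleted"
}
```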

### Errors

Any method can also return the general [HTTP errors](https://platform.claude.com/docs/en/api/errors?sdk=http).

Each code below is the value of `error.details.error_code` in the response body.

- `claude_code_key_creator_not_member` (HTTP status 400)

  The API key belongs to the Claude Code workspace, and the user who created it is no longer a member of the organization or of that workspace.

- `organization_on_hold` (HTTP status 400)

  Anthropic has disabled the organization for trust and safety reasons. An organization disabled for any other reason, such as billing, does not get this code. `appeal_url`, when present, is where the organization can appeal.

### Example

```bash
curl https://api.anthropic.com/v1/skills/$SKILL_ID \
    -X DELETE \
    -H 'anthropic-version: 2026-10-21' \
    -H "Authorization: Bearer $ANTHROPIC_API_KEY"
```

#### Response (200)

```json
{
  "id": "skill_01JAbcdefghijklmnopqrstuvw",
  "skill_id": "skill_01JAbcdefghijklmnopqrstuvw",
  "type": "skill_deleted"
}
```

### Example (Claude Platform on AWS)

```bash
curl https://aws-external-anthropic.$AWS_REGION.api.aws/v1/skills/$SKILL_ID \
    -X DELETE \
    -H 'anthropic-version: 2026-10-21' \
    --aws-sigv4 "aws:amz:$AWS_REGION:aws-external-anthropic" \
    --user "$AWS_ACCESS_KEY_ID:$AWS_SECRET_ACCESS_KEY" \
    -H "x-amz-security-token: $AWS_SESSION_TOKEN" \
    -H "anthropic-workspace-id: $ANTHROPIC_AWS_WORKSPACE_ID"
```

### Example (Google Cloud, Anthropic managed)

```bash
curl https://claude.googleapis.com/v1/projects/$ANTHROPIC_GOOGLE_CLOUD_PROJECT/locations/global/workspaces/$ANTHROPIC_GOOGLE_CLOUD_WORKSPACE_ID/invoke/v1/skills/$SKILL_ID \
    -X DELETE \
    -H 'anthropic-version: 2026-10-21' \
    -H "Authorization: Bearer $(gcloud auth application-default print-access-token)"
```

### Example (Microsoft Foundry)

```bash
curl https://$ANTHROPIC_FOUNDRY_RESOURCE.services.ai.azure.com/anthropic/v1/skills/$SKILL_ID \
    -X DELETE \
    -H 'anthropic-version: 2026-10-21' \
    -H "api-key: $ANTHROPIC_FOUNDRY_API_KEY"
```

## Domain types

### Beta Deleted Skill

- `BetaDeletedSkill object`

  - `type: "skill_deleted"`

    Deleted object type.

    For Skills, this is always `"skill_deleted"`.

    default: skill_deleted

  - `skill_id: string`

    ID of the deleted Skill.

  - `id: string`

    **Deprecated**: Use `skill_id` instead; `id` always has the same value.

    Unique identifier for the skill.

    The format and length of IDs may change over time.

### Beta Skill

- `BetaSkill object`

  - `type: "skill"`

    Object type.

    For Skills, this is always `"skill"`.

    default: skill

  - `id: string`

    Unique identifier for the skill.

    The format and length of IDs may change over time.

  - `created_at: string`

    ISO 8601 timestamp of when the skill was created.

    format: date-time

  - `display_name: string`

    Human-readable, single-line label for the Skill. Maximum 255 characters. Always set: when omitted at creation, it is derived from the `SKILL.md` frontmatter `name`. Not unique.

  - `latest_version_id: string`

    ID of the newest Skill Version, which is what `latest` references resolve to. Always set, because a Skill holds at least one version.

  - `source: BetaSkillSource`

    Where the Skill comes from.

    - `type: "custom" or "anthropic" or "anthropic_example" or "plugin"`

      Where the Skill comes from.

      Possible values:

      * `"custom"`: authored by the platform user; private to their workspace
      * `"anthropic"`: published by Anthropic; shared and read-only
      * `"anthropic_example"`: Anthropic-published sample Skill
      * `"plugin"`: resolved from an installed plugin

      - `"custom"`

      - `"anthropic"`

      - `"anthropic_example"`

      - `"plugin"`

  - `updated_at: string`

    ISO 8601 timestamp of when the skill was last updated.

    format: date-time

### Beta Skill Source

- `BetaSkillSource object`

  - `type: "custom" or "anthropic" or "anthropic_example" or "plugin"`

    Where the Skill comes from.

    Possible values:

    * `"custom"`: authored by the platform user; private to their workspace
    * `"anthropic"`: published by Anthropic; shared and read-only
    * `"anthropic_example"`: Anthropic-published sample Skill
    * `"plugin"`: resolved from an installed plugin

    - `"custom"`

    - `"anthropic"`

    - `"anthropic_example"`

    - `"plugin"`

## Skills › Versions

### Create Skill Version

**POST** `/v1/skills/{skill_id}/versions`

Creates a new version of an existing Skill from a set of uploaded files.

#### Path parameters

- `skill_id: string`

  Unique identifier for the skill.

  The format and length of IDs may change over time.

#### Headers

- `"anthropic-version": optional string`

  The version of the Claude API you want to use.

  See [versioning](https://platform.claude.com/docs/en/api/versioning?sdk=http) for details and the version history.

- `"anthropic-beta": optional array of AnthropicBeta`

  Optional header to specify the beta version(s) you want to use.

  - `string`

  - `"computer-use-2024-10-22"`

  - `"computer-use-2025-01-24"`

  - `"output-128k-2025-02-19"`

  - `"mcp-client-2025-04-04"`

  - `"mcp-client-2025-11-20"`

  - `"dev-full-thinking-2025-05-14"`

  - `"interleaved-thinking-2025-05-14"`

  - `"code-execution-2025-05-22"`

  - `"context-1m-2025-08-07"`

  - `"context-management-2025-06-27"`

  - `"model-context-window-exceeded-2025-08-26"`

  - `"fast-mode-2026-02-01"`

  - `"output-300k-2026-03-24"`

  - `"user-profiles-2026-03-24"`

  - `"user-profiles-2026-08-18"`

  - `"user-profiles-2026-09-04"`

  - `"advisor-tool-2026-03-01"`

  - `"managed-agents-2026-04-01"`

  - `"dreaming-2026-04-21"`

  - `"thinking-token-count-2026-05-13"`

  - `"server-side-fallback-2026-06-01"`

  - `"server-side-fallback-2026-07-01"`

  - `"fallback-credit-2026-06-01"`

  - `"fallback-credit-2026-07-01"`

  - `"agent-memory-2026-07-22"`

  - `"mid-conversation-tool-changes-2026-07-01"`

  - `"compact-2026-01-12"`

  - `"computer-use-2025-11-24"`

  - `"mcp-tunnels-2026-06-22"`

  - `"structured-outputs-2025-11-13"`

  - `"task-budgets-2026-03-13"`

  - `"thinking-display-updates-2026-08-18"`

  - `"mid-conversation-output-config-2026-07-01"`

  - `"thinking-binding-controls-2026-08-01"`

  - `"mid-conversation-system-clear-at-2026-08-21"`

  - `"compact-2026-09-04"`

  - `"inline-tools-2026-09-15"`

  - `"mcp-client-2026-09-15"`

  - `"ce-plugins-2026-09-01"`

  - `"spend-limit-reads-2026-09-26"`

  - `"telemetry-destinations-2026-08-11"`

  - `"webhooks-2026-10-07"`

  - `"admin-user-sign-out-2026-10-08"`

  - `"message-threads-2026-08-12"`

  - `"analytics-usage-cost-2026-08-24"`

  - `"experimental-claude-tag-2026-10-21"`

  - `"admin-ip-allowlist-2026-10-22"`

  - `"ce-claude-code-managed-settings-2026-10-06"`

  - `"ce-connectors-2026-09-16"`

  - `"ce-project-tags-2026-10-09"`

  - `"efs-2026-10-01"`

  - `"google-managed-data-controls-2026-09-01"`

  - `"mcp-client-2026-11-21"`

  - `"platform-efs-attestation-2026-11-05"`

  - `"resumption-2026-10-08"`

  - `"thinking-display-titles-2026-12-01"`

  - `"user-profiles-billing-2026-10-01"`

- `"anthropic-workspace-id": optional string`

  Optional header to select the Workspace for this request. The value is a Workspace ID (for example, `wrkspc_011CZkZaBF1tNoB5wlCeusgy`).

  Only needed for credentials that can act on more than one Workspace. A credential that belongs to a specific Workspace may omit it; if sent, it must match that Workspace.
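
A minimal sketch of sending the optional headers only when they apply. The wrapper `skills_api` and the variables `ANTHROPIC_BETAS` and `ANTHROPIC_WORKSPACE_ID` are hypothetical names, and passing several betas as one comma-separated value is an assumption.

```bash
# Hypothetical wrapper: skills_api <path> [extra curl arguments...]
skills_api() {
  local endpoint="$1"
  shift

  # Assumption: multiple betas are joined with commas, e.g. "beta-a,beta-b".
  if [ -n "${ANTHROPIC_BETAS:-}" ]; then
    set -- -H "anthropic-beta: $ANTHROPIC_BETAS" "$@"
  fi

  # Send the Workspace header only when a Workspace ID is configured.
  if [ -n "${ANTHROPIC_WORKSPACE_ID:-}" ]; then
    set -- -H "anthropic-workspace-id: $ANTHROPIC_WORKSPACE_ID" "$@"
  fi

  curl "https://api.anthropic.com$endpoint" \
      -H 'anthropic-version: 2026-10-21' \
      -H "Authorization: Bearer $ANTHROPIC_API_KEY" \
      "$@"
}
```

For example, `skills_api "/v1/skills/$SKILL_ID/versions"` sends neither optional header when both variables are unset.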

#### Body parameters (form-data)

- `"files[]": array of file`

  Files to upload for the skill.

  All files must share the same top-level directory, and that directory must contain a `SKILL.md` file at its root.
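
By default, curl sends only the base name of each file passed with `-F`, which drops the directory structure. The sketch below sets each part's `filename` to a path under the top-level directory. The helper `upload_skill_version` is hypothetical, and the sketch assumes that the API reads the layout from these filenames and that paths contain no newlines, commas, semicolons, or quotes.

```bash
# Hypothetical helper: upload_skill_version <skill_id> <directory>
upload_skill_version() {
  local skill_id="$1" dir="${2%/}" top file

  if [ ! -f "$dir/SKILL.md" ]; then
    echo "SKILL.md not found at the root of $dir" >&2
    return 1
  fi
  top=$(basename "$(cd "$dir" && pwd)")

  # Build one -F argument per file, named <top>/<relative path>.
  # Assumption: the API derives the directory layout from these filenames.
  set --
  while IFS= read -r file; do
    set -- "$@" -F "files[]=@$file;filename=$top/${file#"$dir"/}"
  done <<EOF
$(find "$dir" -type f | sort)
EOF

  curl "https://api.anthropic.com/v1/skills/$skill_id/versions" \
      -H 'anthropic-version: 2026-10-21' \
      -H "Authorization: Bearer $ANTHROPIC_API_KEY" \
      "$@"
}
```

With a hypothetical `./my-skill` directory, `upload_skill_version "$SKILL_ID" ./my-skill` sends `SKILL.md` as `my-skill/SKILL.md`.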

#### Returns

- `BetaSkillVersion object`

  - `type: "skill_version"`

    Object type.

    For Skill Versions, this is always `"skill_version"`.

    default: skill_version

  - `id: string`

    Unique identifier for this Skill Version. The id addresses the version in
    paths and pins it in references.

  - `created_at: string`

    ISO 8601 timestamp of when the skill was created.

    format: date-time

  - `description: string`

    Description of the skill version.

    This is extracted from the `SKILL.md` file in the skill upload.

  - `name: string`

    The Skill's immutable kebab-case slug, set at creation from the `name` in
    the first upload's `SKILL.md` frontmatter (or from its enclosing directory).
    Every later upload must resolve to the same value. The slug is also the
    top-level directory of the Skill's mounted files and the base name of a
    downloaded archive.

  - `skill_id: string`

    Unique identifier for the skill.

    The format and length of IDs may change over time.
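
Because every later upload must resolve to the same `name`, it can help to check the value locally first. This sketch uses the hypothetical helpers `resolve_skill_name` and `check_skill_name`. It reads an unquoted `name` from `---` delimited frontmatter.

```bash
# Hypothetical helper: print the frontmatter name of a skill directory.
resolve_skill_name() {
  local dir="${1%/}" name
  # Read an unquoted `name:` from the leading frontmatter block only.
  name=$(awk '
    NR == 1 && $0 != "---" { exit }
    NR > 1 && $0 == "---" { exit }
    /^name:/ { sub(/^name:[ \t]*/, ""); print; exit }
  ' "$dir/SKILL.md")
  echo "$name"
}

# Hypothetical helper: check_skill_name <directory> <existing name>
check_skill_name() {
  local actual
  actual=$(resolve_skill_name "$1")
  if [ "$actual" != "$2" ]; then
    echo "name mismatch: got $actual, expected $2" >&2
    return 1
  fi
}
```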

#### Errors

Any method can also return the general [HTTP errors](https://platform.claude.com/docs/en/api/errors?sdk=http).

Each code below is the value of `error.details.error_code` in the response body.

- `claude_code_key_creator_not_member` (HTTP status 400)

  The API key belongs to the Claude Code workspace, and the user who created it is no longer a member of the organization or of that workspace.

- `cmek_key_disabled` (HTTP status 400)

  The workspace's customer-managed encryption key is disabled or revoked. Re-enable the key, then retry.

- `cmek_key_network_blocked` (HTTP status 400)

  The key management service's network access controls blocked the request to the workspace's customer-managed encryption key. The key itself may be healthy.

- `organization_on_hold` (HTTP status 400)

  Anthropic has disabled the organization for trust and safety reasons. An organization disabled for any other reason, such as billing, does not get this code. `appeal_url`, when present, is where the organization can appeal.

- `storage_quota_exceeded` (HTTP status 400)

  The organization's file storage quota is exhausted. Delete files to free up space, then retry the upload.

- `cmek_context_unavailable` (HTTP status 503)

  The workspace's encryption settings could not be read, so the request was refused. Retry in a few minutes.
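
One way to act on these codes is to map each to a next step. In this sketch, `next_step` and the labels it prints are hypothetical, and the `sed` extraction assumes `error_code` appears once in the body (a JSON parser such as `jq` is sturdier).

```bash
# Hypothetical helper: read an error body on stdin, print a suggested action.
next_step() {
  local code
  code=$(sed -n 's/.*"error_code"[[:space:]]*:[[:space:]]*"\([^"]*\)".*/\1/p')
  case "$code" in
    cmek_context_unavailable) echo "retry-later" ;;
    cmek_key_disabled) echo "reenable-key-then-retry" ;;
    storage_quota_exceeded) echo "free-space-then-retry" ;;
    organization_on_hold) echo "appeal-if-offered" ;;
    # No remedy is stated above for the next two codes.
    cmek_key_network_blocked) echo "no-stated-remedy" ;;
    claude_code_key_creator_not_member) echo "no-stated-remedy" ;;
    *) echo "see-http-errors" ;;
  esac
}

echo '{"error":{"details":{"error_code":"cmek_context_unavailable"}}}' | next_step
# retry-later
```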

#### Example

```bash
curl https://api.anthropic.com/v1/skills/$SKILL_ID/versions \
    -H 'Content-Type: multipart/form-data' \
    -H 'anthropic-version: 2026-10-21' \
    -H "Authorization: Bearer $ANTHROPIC_API_KEY" \
    -F 'files[]=@/path/to/file'
```

##### Response (200)

```json
{
  "id": "id",
  "created_at": "2024-10-30T23:58:27.427722Z",
  "description": "description",
  "name": "name",
  "skill_id": "skill_01JAbcdefghijklmnopqrstuvw",
  "type": "skill_version"
}
```

#### Example (Claude Platform on AWS)

```bash
curl https://aws-external-anthropic.$AWS_REGION.api.aws/v1/skills/$SKILL_ID/versions \
    -H 'Content-Type: multipart/form-data' \
    -H 'anthropic-version: 2026-10-21' \
    -H "Authorization: Bearer $ANTHROPIC_AWS_API_KEY" \
    -H "anthropic-workspace-id: $ANTHROPIC_AWS_WORKSPACE_ID" \
    -F 'files[]=@/path/to/file'
```

#### Example (Google Cloud, Anthropic managed)

```bash
curl https://claude.googleapis.com/v1/projects/$ANTHROPIC_GOOGLE_CLOUD_PROJECT/locations/global/workspaces/$ANTHROPIC_GOOGLE_CLOUD_WORKSPACE_ID/invoke/v1/skills/$SKILL_ID/versions \
    -H 'Content-Type: multipart/form-data' \
    -H 'anthropic-version: 2026-10-21' \
    -H "Authorization: Bearer $(gcloud auth application-default print-access-token)" \
    -F 'files[]=@/path/to/file'
```

#### Example (Microsoft Foundry)

```bash
curl https://$ANTHROPIC_FOUNDRY_RESOURCE.services.ai.azure.com/anthropic/v1/skills/$SKILL_ID/versions \
    -H 'Content-Type: multipart/form-data' \
    -H 'anthropic-version: 2026-10-21' \
    -H "api-key: $ANTHROPIC_FOUNDRY_API_KEY" \
    -F 'files[]=@/path/to/file'
```

### List Skill Versions

**GET** `/v1/skills/{skill_id}/versions`

List the versions of a skill, one page at a time.

#### Path parameters

- `skill_id: string`

  Unique identifier for the skill.

  The format and length of IDs may change over time.

#### Query parameters

- `limit: optional number`

  Number of results to return per page.

  Ranges from `1` to `1000`. Defaults to `20`.

  default: 20, minimum: 1, maximum: 1000

- `page: optional string`

  Optionally set to the `next_page` token from the previous response.

#### Headers

- `"anthropic-version": optional string`

  The version of the Claude API you want to use.

  Read more about versioning and our version history [here](https://platform.claude.com/docs/en/api/versioning?sdk=http).

- `"anthropic-beta": optional array of AnthropicBeta`

  Optional header to specify the beta version(s) you want to use.

  - `string`

  - `"computer-use-2024-10-22"`

  - `"computer-use-2025-01-24"`

  - `"output-128k-2025-02-19"`

  - `"mcp-client-2025-04-04"`

  - `"mcp-client-2025-11-20"`

  - `"dev-full-thinking-2025-05-14"`

  - `"interleaved-thinking-2025-05-14"`

  - `"code-execution-2025-05-22"`

  - `"context-1m-2025-08-07"`

  - `"context-management-2025-06-27"`

  - `"model-context-window-exceeded-2025-08-26"`

  - `"fast-mode-2026-02-01"`

  - `"output-300k-2026-03-24"`

  - `"user-profiles-2026-03-24"`

  - `"user-profiles-2026-08-18"`

  - `"user-profiles-2026-09-04"`

  - `"advisor-tool-2026-03-01"`

  - `"managed-agents-2026-04-01"`

  - `"dreaming-2026-04-21"`

  - `"thinking-token-count-2026-05-13"`

  - `"server-side-fallback-2026-06-01"`

  - `"server-side-fallback-2026-07-01"`

  - `"fallback-credit-2026-06-01"`

  - `"fallback-credit-2026-07-01"`

  - `"agent-memory-2026-07-22"`

  - `"mid-conversation-tool-changes-2026-07-01"`

  - `"compact-2026-01-12"`

  - `"computer-use-2025-11-24"`

  - `"mcp-tunnels-2026-06-22"`

  - `"structured-outputs-2025-11-13"`

  - `"task-budgets-2026-03-13"`

  - `"thinking-display-updates-2026-08-18"`

  - `"mid-conversation-output-config-2026-07-01"`

  - `"thinking-binding-controls-2026-08-01"`

  - `"mid-conversation-system-clear-at-2026-08-21"`

  - `"compact-2026-09-04"`

  - `"inline-tools-2026-09-15"`

  - `"mcp-client-2026-09-15"`

  - `"ce-plugins-2026-09-01"`

  - `"spend-limit-reads-2026-09-26"`

  - `"telemetry-destinations-2026-08-11"`

  - `"webhooks-2026-10-07"`

  - `"admin-user-sign-out-2026-10-08"`

  - `"message-threads-2026-08-12"`

  - `"analytics-usage-cost-2026-08-24"`

  - `"experimental-claude-tag-2026-10-21"`

  - `"admin-ip-allowlist-2026-10-22"`

  - `"ce-claude-code-managed-settings-2026-10-06"`

  - `"ce-connectors-2026-09-16"`

  - `"ce-project-tags-2026-10-09"`

  - `"efs-2026-10-01"`

  - `"google-managed-data-controls-2026-09-01"`

  - `"mcp-client-2026-11-21"`

  - `"platform-efs-attestation-2026-11-05"`

  - `"resumption-2026-10-08"`

  - `"thinking-display-titles-2026-12-01"`

  - `"user-profiles-billing-2026-10-01"`

- `"anthropic-workspace-id": optional string`

  Optional header to select the Workspace for this request. The value is a Workspace ID (for example, `wrkspc_011CZkZaBF1tNoB5wlCeusgy`).

  Only needed for credentials that can act on more than one Workspace. A credential that belongs to a specific Workspace may omit it; if sent, it must match that Workspace.

#### Returns

- `data: array of BetaSkillVersion`

  List of skill versions.

  - `type: "skill_version"`

    Object type.

    For Skill Versions, this is always `"skill_version"`.

    default: skill_version

  - `id: string`

    Unique identifier for this Skill Version. The id addresses the version in
    paths and pins it in references.

  - `created_at: string`

    ISO 8601 timestamp of when the skill was created.

    format: date-time

  - `description: string`

    Description of the skill version.

    This is extracted from the `SKILL.md` file in the skill upload.

  - `name: string`

    The Skill's immutable kebab-case slug, set at creation from the `name` in
    the first upload's `SKILL.md` frontmatter (or from its enclosing directory).
    Every later upload must resolve to the same value. The slug is also the
    top-level directory of the Skill's mounted files and the base name of a
    downloaded archive.

  - `skill_id: string`

    Unique identifier for the skill.

    The format and length of IDs may change over time.

- `next_page: string or null`

  Token for fetching the next page of results.

  Pass this value as the `page` parameter of the next request to get the next page. If `null`, there are no more results.
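
A minimal sketch of walking every page: request a page, print its version IDs, and repeat with `next_page` until it is `null`. The helper `list_version_ids` is hypothetical, and the `grep`/`sed` extraction assumes plain string values without escaped quotes (a JSON parser such as `jq` is sturdier).

```bash
# Hypothetical helper: print every version ID of a skill, one per line.
list_version_ids() {
  local skill_id="$1" page="" body
  while :; do
    # Use the largest documented page size; add `page` after the first request.
    set -- --data-urlencode "limit=1000"
    if [ -n "$page" ]; then
      set -- "$@" --data-urlencode "page=$page"
    fi

    # -G moves the encoded parameters into the query string.
    body=$(curl -fsS -G "https://api.anthropic.com/v1/skills/$skill_id/versions" \
        -H 'anthropic-version: 2026-10-21' \
        -H "Authorization: Bearer $ANTHROPIC_API_KEY" \
        "$@") || return 1

    printf '%s\n' "$body" |
      grep -o '"id"[[:space:]]*:[[:space:]]*"[^"]*"' | cut -d '"' -f 4

    # A null token does not match the quoted pattern, so `page` becomes empty.
    page=$(printf '%s\n' "$body" |
      sed -n 's/.*"next_page"[[:space:]]*:[[:space:]]*"\([^"]*\)".*/\1/p')
    [ -n "$page" ] || break
  done
}
```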

#### Errors

Any method can also return the general [HTTP errors](https://platform.claude.com/docs/en/api/errors?sdk=http).

Each code below is the value of `error.details.error_code` in the response body.

- `claude_code_key_creator_not_member` (HTTP status 400)

  The API key belongs to the Claude Code workspace, and the user who created it is no longer a member of the organization or of that workspace.

- `organization_on_hold` (HTTP status 400)

  Anthropic has disabled the organization for trust and safety reasons. An organization disabled for any other reason, such as billing, does not get this code. `appeal_url`, when present, is where the organization can appeal.

#### Example

```bash
curl https://api.anthropic.com/v1/skills/$SKILL_ID/versions \
    -H 'anthropic-version: 2026-10-21' \
    -H "Authorization: Bearer $ANTHROPIC_API_KEY"
```

##### Response (200)

```json
{
  "data": [
    {
      "id": "id",
      "created_at": "2024-10-30T23:58:27.427722Z",
      "description": "description",
      "name": "name",
      "skill_id": "skill_01JAbcdefghijklmnopqrstuvw",
      "type": "skill_version"
    }
  ],
  "next_page": "next_page"
}
```

#### Example (Claude Platform on AWS)

```bash
curl https://aws-external-anthropic.$AWS_REGION.api.aws/v1/skills/$SKILL_ID/versions \
    -H 'anthropic-version: 2026-10-21' \
    --aws-sigv4 "aws:amz:$AWS_REGION:aws-external-anthropic" \
    --user "$AWS_ACCESS_KEY_ID:$AWS_SECRET_ACCESS_KEY" \
    -H "x-amz-security-token: $AWS_SESSION_TOKEN" \
    -H "anthropic-workspace-id: $ANTHROPIC_AWS_WORKSPACE_ID"
```

#### Example (Google Cloud, Anthropic managed)

```bash
curl https://claude.googleapis.com/v1/projects/$ANTHROPIC_GOOGLE_CLOUD_PROJECT/locations/global/workspaces/$ANTHROPIC_GOOGLE_CLOUD_WORKSPACE_ID/invoke/v1/skills/$SKILL_ID/versions \
    -H 'anthropic-version: 2026-10-21' \
    -H "Authorization: Bearer $(gcloud auth application-default print-access-token)"
```

#### Example (Microsoft Foundry)

```bash
curl https://$ANTHROPIC_FOUNDRY_RESOURCE.services.ai.azure.com/anthropic/v1/skills/$SKILL_ID/versions \
    -H 'anthropic-version: 2026-10-21' \
    -H "api-key: $ANTHROPIC_FOUNDRY_API_KEY"
```

### Download Skill Version Content

**GET** `/v1/skills/{skill_id}/versions/{version}/content`

Download a skill version's content as a zip archive.

#### Path parameters

- `skill_id: string`

  Unique identifier for the skill.

  The format and length of IDs may change over time.

- `version: string`

  Identifies the skill version by its version ID.

  Requests carrying the `skills-2025-10-02` beta header address versions by their Unix epoch timestamp instead (e.g., "1759178010641129").
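
The sample timestamp has 16 digits, which suggests microseconds rather than seconds; the unit is an assumption, since it is not stated above. Under that assumption, the hypothetical helper below converts such a value to a readable UTC time using GNU `date`.

```bash
# Hypothetical helper: format a timestamp-style version as UTC.
version_timestamp_to_iso() {
  # Assumption: the value counts microseconds; integer division drops the fraction.
  date -u -d "@$(($1 / 1000000))" +%Y-%m-%dT%H:%M:%SZ
}

version_timestamp_to_iso 1759178010641129
# 2025-09-29T20:33:30Z
```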

#### Headers

- `"anthropic-version": optional string`

  The version of the Claude API you want to use.

  Read more about versioning and our version history [here](https://platform.claude.com/docs/en/api/versioning?sdk=http).

- `"anthropic-beta": optional array of AnthropicBeta`

  Optional header to specify the beta version(s) you want to use.

  - `string`

  - `"computer-use-2024-10-22"`

  - `"computer-use-2025-01-24"`

  - `"output-128k-2025-02-19"`

  - `"mcp-client-2025-04-04"`

  - `"mcp-client-2025-11-20"`

  - `"dev-full-thinking-2025-05-14"`

  - `"interleaved-thinking-2025-05-14"`

  - `"code-execution-2025-05-22"`

  - `"context-1m-2025-08-07"`

  - `"context-management-2025-06-27"`

  - `"model-context-window-exceeded-2025-08-26"`

  - `"fast-mode-2026-02-01"`

  - `"output-300k-2026-03-24"`

  - `"user-profiles-2026-03-24"`

  - `"user-profiles-2026-08-18"`

  - `"user-profiles-2026-09-04"`

  - `"advisor-tool-2026-03-01"`

  - `"managed-agents-2026-04-01"`

  - `"dreaming-2026-04-21"`

  - `"thinking-token-count-2026-05-13"`

  - `"server-side-fallback-2026-06-01"`

  - `"server-side-fallback-2026-07-01"`

  - `"fallback-credit-2026-06-01"`

  - `"fallback-credit-2026-07-01"`

  - `"agent-memory-2026-07-22"`

  - `"mid-conversation-tool-changes-2026-07-01"`

  - `"compact-2026-01-12"`

  - `"computer-use-2025-11-24"`

  - `"mcp-tunnels-2026-06-22"`

  - `"structured-outputs-2025-11-13"`

  - `"task-budgets-2026-03-13"`

  - `"thinking-display-updates-2026-08-18"`

  - `"mid-conversation-output-config-2026-07-01"`

  - `"thinking-binding-controls-2026-08-01"`

  - `"mid-conversation-system-clear-at-2026-08-21"`

  - `"compact-2026-09-04"`

  - `"inline-tools-2026-09-15"`

  - `"mcp-client-2026-09-15"`

  - `"ce-plugins-2026-09-01"`

  - `"spend-limit-reads-2026-09-26"`

  - `"telemetry-destinations-2026-08-11"`

  - `"webhooks-2026-10-07"`

  - `"admin-user-sign-out-2026-10-08"`

  - `"message-threads-2026-08-12"`

  - `"analytics-usage-cost-2026-08-24"`

  - `"experimental-claude-tag-2026-10-21"`

  - `"admin-ip-allowlist-2026-10-22"`

  - `"ce-claude-code-managed-settings-2026-10-06"`

  - `"ce-connectors-2026-09-16"`

  - `"ce-project-tags-2026-10-09"`

  - `"efs-2026-10-01"`

  - `"google-managed-data-controls-2026-09-01"`

  - `"mcp-client-2026-11-21"`

  - `"platform-efs-attestation-2026-11-05"`

  - `"resumption-2026-10-08"`

  - `"thinking-display-titles-2026-12-01"`

  - `"user-profiles-billing-2026-10-01"`

- `"anthropic-workspace-id": optional string`

  Optional header to select the Workspace for this request. The value is a Workspace ID (for example, `wrkspc_011CZkZaBF1tNoB5wlCeusgy`).

  Only needed for credentials that can act on more than one Workspace. A credential that belongs to a specific Workspace may omit it; if sent, it must match that Workspace.

#### Example

```bash
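# Save the binary zip archive to a file; the output name is arbitrary.
curl https://api.anthropic.com/v1/skills/$SKILL_ID/versions/$VERSION/content \
    --output skill-version.zip \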
    -H 'anthropic-version: 2026-10-21' \
    -H "Authorization: Bearer $ANTHROPIC_API_KEY"
```
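
A sketch of downloading and unpacking in one step, assuming `unzip` is installed. The helper `fetch_skill_version` is hypothetical. The `-f` flag makes curl fail on an HTTP error, so an error body is never passed to `unzip`.

```bash
# Hypothetical helper: fetch_skill_version <skill_id> <version> <destination>
fetch_skill_version() {
  local skill_id="$1" version="$2" dest="$3" archive rc=0
  archive=$(mktemp) || return 1

  # Extract only if the download succeeded.
  curl -fsS "https://api.anthropic.com/v1/skills/$skill_id/versions/$version/content" \
      -H 'anthropic-version: 2026-10-21' \
      -H "Authorization: Bearer $ANTHROPIC_API_KEY" \
      --output "$archive" &&
    mkdir -p "$dest" &&
    unzip -q -o "$archive" -d "$dest" || rc=1

  # Remove the temporary archive on both success and failure.
  rm -f "$archive"
  return "$rc"
}
```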

#### Example (Claude Platform on AWS)

```bash
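# Save the binary zip archive to a file; the output name is arbitrary.
curl https://aws-external-anthropic.$AWS_REGION.api.aws/v1/skills/$SKILL_ID/versions/$VERSION/content \
    --output skill-version.zip \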
    -H 'anthropic-version: 2026-10-21' \
    --aws-sigv4 "aws:amz:$AWS_REGION:aws-external-anthropic" \
    --user "$AWS_ACCESS_KEY_ID:$AWS_SECRET_ACCESS_KEY" \
    -H "x-amz-security-token: $AWS_SESSION_TOKEN" \
    -H "anthropic-workspace-id: $ANTHROPIC_AWS_WORKSPACE_ID"
```

#### Example (Google Cloud, Anthropic managed)

```bash
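# Save the binary zip archive to a file; the output name is arbitrary.
curl https://claude.googleapis.com/v1/projects/$ANTHROPIC_GOOGLE_CLOUD_PROJECT/locations/global/workspaces/$ANTHROPIC_GOOGLE_CLOUD_WORKSPACE_ID/invoke/v1/skills/$SKILL_ID/versions/$VERSION/content \
    --output skill-version.zip \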
    -H 'anthropic-version: 2026-10-21' \
    -H "Authorization: Bearer $(gcloud auth application-default print-access-token)"
```

#### Example (Microsoft Foundry)

```bash
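# Save the binary zip archive to a file; the output name is arbitrary.
curl https://$ANTHROPIC_FOUNDRY_RESOURCE.services.ai.azure.com/anthropic/v1/skills/$SKILL_ID/versions/$VERSION/content \
    --output skill-version.zip \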
    -H 'anthropic-version: 2026-10-21' \
    -H "api-key: $ANTHROPIC_FOUNDRY_API_KEY"
```

### Get Skill Version

**GET** `/v1/skills/{skill_id}/versions/{version}`

Retrieve a single version of a skill.

#### Path parameters

- `skill_id: string`

  Unique identifier for the skill.

  The format and length of IDs may change over time.

- `version: string`

  Identifies the skill version: a version ID, or the literal `latest` for the skill's most recent version.

  Requests carrying the `skills-2025-10-02` beta header address versions by their Unix epoch timestamp instead (e.g., "1759178010641129").

#### Headers

- `"anthropic-version": optional string`

  The version of the Claude API you want to use.

  Read more about versioning and our version history [here](https://platform.claude.com/docs/en/api/versioning?sdk=http).

- `"anthropic-beta": optional array of AnthropicBeta`

  Optional header to specify the beta version(s) you want to use.

  - `string`

  - `"computer-use-2024-10-22"`

  - `"computer-use-2025-01-24"`

  - `"output-128k-2025-02-19"`

  - `"mcp-client-2025-04-04"`

  - `"mcp-client-2025-11-20"`

  - `"dev-full-thinking-2025-05-14"`

  - `"interleaved-thinking-2025-05-14"`

  - `"code-execution-2025-05-22"`

  - `"context-1m-2025-08-07"`

  - `"context-management-2025-06-27"`

  - `"model-context-window-exceeded-2025-08-26"`

  - `"fast-mode-2026-02-01"`

  - `"output-300k-2026-03-24"`

  - `"user-profiles-2026-03-24"`

  - `"user-profiles-2026-08-18"`

  - `"user-profiles-2026-09-04"`

  - `"advisor-tool-2026-03-01"`

  - `"managed-agents-2026-04-01"`

  - `"dreaming-2026-04-21"`

  - `"thinking-token-count-2026-05-13"`

  - `"server-side-fallback-2026-06-01"`

  - `"server-side-fallback-2026-07-01"`

  - `"fallback-credit-2026-06-01"`

  - `"fallback-credit-2026-07-01"`

  - `"agent-memory-2026-07-22"`

  - `"mid-conversation-tool-changes-2026-07-01"`

  - `"compact-2026-01-12"`

  - `"computer-use-2025-11-24"`

  - `"mcp-tunnels-2026-06-22"`

  - `"structured-outputs-2025-11-13"`

  - `"task-budgets-2026-03-13"`

  - `"thinking-display-updates-2026-08-18"`

  - `"mid-conversation-output-config-2026-07-01"`

  - `"thinking-binding-controls-2026-08-01"`

  - `"mid-conversation-system-clear-at-2026-08-21"`

  - `"compact-2026-09-04"`

  - `"inline-tools-2026-09-15"`

  - `"mcp-client-2026-09-15"`

  - `"ce-plugins-2026-09-01"`

  - `"spend-limit-reads-2026-09-26"`

  - `"telemetry-destinations-2026-08-11"`

  - `"webhooks-2026-10-07"`

  - `"admin-user-sign-out-2026-10-08"`

  - `"message-threads-2026-08-12"`

  - `"analytics-usage-cost-2026-08-24"`

  - `"experimental-claude-tag-2026-10-21"`

  - `"admin-ip-allowlist-2026-10-22"`

  - `"ce-claude-code-managed-settings-2026-10-06"`

  - `"ce-connectors-2026-09-16"`

  - `"ce-project-tags-2026-10-09"`

  - `"efs-2026-10-01"`

  - `"google-managed-data-controls-2026-09-01"`

  - `"mcp-client-2026-11-21"`

  - `"platform-efs-attestation-2026-11-05"`

  - `"resumption-2026-10-08"`

  - `"thinking-display-titles-2026-12-01"`

  - `"user-profiles-billing-2026-10-01"`

- `"anthropic-workspace-id": optional string`

  Optional header to select the Workspace for this request. The value is a Workspace ID (for example, `wrkspc_011CZkZaBF1tNoB5wlCeusgy`).

  Only needed for credentials that can act on more than one Workspace. A credential that belongs to a specific Workspace may omit it; if sent, it must match that Workspace.

#### Returns

- `BetaSkillVersion object`

  - `type: "skill_version"`

    Object type.

    For Skill Versions, this is always `"skill_version"`.

    default: skill_version

  - `id: string`

    Unique identifier for this Skill Version. The id addresses the version in
    paths and pins it in references.

  - `created_at: string`

    ISO 8601 timestamp of when the skill was created.

    format: date-time

  - `description: string`

    Description of the skill version.

    This is extracted from the `SKILL.md` file in the skill upload.

  - `name: string`

    The Skill's immutable kebab-case slug, set at creation from the `name` in
    the first upload's `SKILL.md` frontmatter (or from its enclosing directory).
    Every later upload must resolve to the same value. The slug is also the
    top-level directory of the Skill's mounted files and the base name of a
    downloaded archive.

  - `skill_id: string`

    Unique identifier for the skill.

    The format and length of IDs may change over time.

#### Errors

Any method can also return the general [HTTP errors](https://platform.claude.com/docs/en/api/errors?sdk=http).

Each code below is the value of `error.details.error_code` in the response body.

- `claude_code_key_creator_not_member` (HTTP status 400)

  The API key belongs to the Claude Code workspace, and the user who created it is no longer a member of the organization or of that workspace.

- `organization_on_hold` (HTTP status 400)

  Anthropic has disabled the organization for trust and safety reasons. An organization disabled for any other reason, such as billing, does not get this code. `appeal_url`, when present, is where the organization can appeal.

#### Example

```bash
curl https://api.anthropic.com/v1/skills/$SKILL_ID/versions/$VERSION \
    -H 'anthropic-version: 2026-10-21' \
    -H "Authorization: Bearer $ANTHROPIC_API_KEY"
```

##### Response (200)

```json
{
  "id": "id",
  "created_at": "2024-10-30T23:58:27.427722Z",
  "description": "description",
  "name": "name",
  "skill_id": "skill_01JAbcdefghijklmnopqrstuvw",
  "type": "skill_version"
}
```
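
Since `latest` tracks the most recent version, a script that needs a stable target can resolve it once and reuse the returned `id`. The helper `resolve_latest_version` is hypothetical, and the `sed` extraction assumes the response has the flat shape shown above.

```bash
# Hypothetical helper: print the version ID that `latest` currently refers to.
resolve_latest_version() {
  local body
  body=$(curl -fsS "https://api.anthropic.com/v1/skills/$1/versions/latest" \
      -H 'anthropic-version: 2026-10-21' \
      -H "Authorization: Bearer $ANTHROPIC_API_KEY") || return 1

  # The opening quote in the pattern keeps "skill_id" from matching.
  printf '%s\n' "$body" |
    sed -n 's/.*"id"[[:space:]]*:[[:space:]]*"\([^"]*\)".*/\1/p'
}
```

For example, `VERSION=$(resolve_latest_version "$SKILL_ID")` pins `$VERSION` for later requests.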

#### Example (Claude Platform on AWS)

```bash
curl https://aws-external-anthropic.$AWS_REGION.api.aws/v1/skills/$SKILL_ID/versions/$VERSION \
    -H 'anthropic-version: 2026-10-21' \
    --aws-sigv4 "aws:amz:$AWS_REGION:aws-external-anthropic" \
    --user "$AWS_ACCESS_KEY_ID:$AWS_SECRET_ACCESS_KEY" \
    -H "x-amz-security-token: $AWS_SESSION_TOKEN" \
    -H "anthropic-workspace-id: $ANTHROPIC_AWS_WORKSPACE_ID"
```

#### Example (Google Cloud, Anthropic managed)

```bash
curl https://claude.googleapis.com/v1/projects/$ANTHROPIC_GOOGLE_CLOUD_PROJECT/locations/global/workspaces/$ANTHROPIC_GOOGLE_CLOUD_WORKSPACE_ID/invoke/v1/skills/$SKILL_ID/versions/$VERSION \
    -H 'anthropic-version: 2026-10-21' \
    -H "Authorization: Bearer $(gcloud auth application-default print-access-token)"
```

#### Example (Microsoft Foundry)

```bash
curl https://$ANTHROPIC_FOUNDRY_RESOURCE.services.ai.azure.com/anthropic/v1/skills/$SKILL_ID/versions/$VERSION \
    -H 'anthropic-version: 2026-10-21' \
    -H "api-key: $ANTHROPIC_FOUNDRY_API_KEY"
```

### Delete Skill Version

**DELETE** `/v1/skills/{skill_id}/versions/{version}`

Delete a single version of a skill.

#### Path parameters

- `skill_id: string`

  Unique identifier for the skill.

  The format and length of IDs may change over time.

- `version: string`

  Identifies the skill version by its version ID.

  Requests carrying the `skills-2025-10-02` beta header address versions by their Unix epoch timestamp instead (e.g., "1759178010641129").

#### Headers

- `"anthropic-version": optional string`

  The version of the Claude API you want to use.

  Read more about versioning and our version history [here](https://platform.claude.com/docs/en/api/versioning?sdk=http).

- `"anthropic-beta": optional array of AnthropicBeta`

  Optional header to specify the beta version(s) you want to use.

  - `string`

  - `"computer-use-2024-10-22"`

  - `"computer-use-2025-01-24"`

  - `"output-128k-2025-02-19"`

  - `"mcp-client-2025-04-04"`

  - `"mcp-client-2025-11-20"`

  - `"dev-full-thinking-2025-05-14"`

  - `"interleaved-thinking-2025-05-14"`

  - `"code-execution-2025-05-22"`

  - `"context-1m-2025-08-07"`

  - `"context-management-2025-06-27"`

  - `"model-context-window-exceeded-2025-08-26"`

  - `"fast-mode-2026-02-01"`

  - `"output-300k-2026-03-24"`

  - `"user-profiles-2026-03-24"`

  - `"user-profiles-2026-08-18"`

  - `"user-profiles-2026-09-04"`

  - `"advisor-tool-2026-03-01"`

  - `"managed-agents-2026-04-01"`

  - `"dreaming-2026-04-21"`

  - `"thinking-token-count-2026-05-13"`

  - `"server-side-fallback-2026-06-01"`

  - `"server-side-fallback-2026-07-01"`

  - `"fallback-credit-2026-06-01"`

  - `"fallback-credit-2026-07-01"`

  - `"agent-memory-2026-07-22"`

  - `"mid-conversation-tool-changes-2026-07-01"`

  - `"compact-2026-01-12"`

  - `"computer-use-2025-11-24"`

  - `"mcp-tunnels-2026-06-22"`

  - `"structured-outputs-2025-11-13"`

  - `"task-budgets-2026-03-13"`

  - `"thinking-display-updates-2026-08-18"`

  - `"mid-conversation-output-config-2026-07-01"`

  - `"thinking-binding-controls-2026-08-01"`

  - `"mid-conversation-system-clear-at-2026-08-21"`

  - `"compact-2026-09-04"`

  - `"inline-tools-2026-09-15"`

  - `"mcp-client-2026-09-15"`

  - `"ce-plugins-2026-09-01"`

  - `"spend-limit-reads-2026-09-26"`

  - `"telemetry-destinations-2026-08-11"`

  - `"webhooks-2026-10-07"`

  - `"admin-user-sign-out-2026-10-08"`

  - `"message-threads-2026-08-12"`

  - `"analytics-usage-cost-2026-08-24"`

  - `"experimental-claude-tag-2026-10-21"`

  - `"admin-ip-allowlist-2026-10-22"`

  - `"ce-claude-code-managed-settings-2026-10-06"`

  - `"ce-connectors-2026-09-16"`

  - `"ce-project-tags-2026-10-09"`

  - `"efs-2026-10-01"`

  - `"google-managed-data-controls-2026-09-01"`

  - `"mcp-client-2026-11-21"`

  - `"platform-efs-attestation-2026-11-05"`

  - `"resumption-2026-10-08"`

  - `"thinking-display-titles-2026-12-01"`

  - `"user-profiles-billing-2026-10-01"`

- `"anthropic-workspace-id": optional string`

  Optional header to select the Workspace for this request. The value is a Workspace ID (for example, `wrkspc_011CZkZaBF1tNoB5wlCeusgy`).

  Only needed for credentials that can act on more than one Workspace. A credential that belongs to a specific Workspace may omit it; if sent, it must match that Workspace.

#### Returns

- `BetaDeletedSkillVersion object`

  - `type: "skill_version_deleted"`

    Deleted object type.

    For Skill Versions, this is always `"skill_version_deleted"`.

    default: skill_version_deleted

  - `skill_version_id: string`

    ID of the deleted Skill Version.

  - `id: string`

    **Deprecated**: Use `skill_version_id` instead; `id` always has the same value.

    Unique identifier for this Skill Version. This ID addresses the version in
    request paths and pins it in references.
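
A small sketch of reading the preferred field. The helper `deleted_version_id` is hypothetical.

```bash
# Hypothetical helper: read a delete response on stdin, print the version ID.
deleted_version_id() {
  local body value
  body=$(cat)
  value=$(printf '%s\n' "$body" |
    sed -n 's/.*"skill_version_id"[[:space:]]*:[[:space:]]*"\([^"]*\)".*/\1/p')
  echo "$value"
}
```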

#### Errors

Any method can also return the general [HTTP errors](https://platform.claude.com/docs/en/api/errors?sdk=http).

Each code below is the value of `error.details.error_code` in the response body.

- `claude_code_key_creator_not_member` (HTTP status 400)

  The API key belongs to the Claude Code workspace, and the user who created it is no longer a member of the organization or of that workspace.

- `organization_on_hold` (HTTP status 400)

  Anthropic has disabled the organization for trust and safety reasons. An organization disabled for any other reason, such as billing, does not get this code. `appeal_url`, when present, is where the organization can appeal.

#### Example

```bash
curl https://api.anthropic.com/v1/skills/$SKILL_ID/versions/$VERSION \
    -X DELETE \
    -H 'anthropic-version: 2026-10-21' \
    -H "Authorization: Bearer $ANTHROPIC_API_KEY"
```

##### Response (200)

```json
{
  "id": "id",
  "skill_version_id": "skill_version_id",
  "type": "skill_version_deleted"
}
```
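
This endpoint documents `version` as a version ID and does not list `latest`, so one approach is to look up the ID with Get Skill Version first. The helper `delete_latest_version` is hypothetical.

```bash
# Hypothetical helper: delete the most recent version of a skill.
delete_latest_version() {
  local base="https://api.anthropic.com/v1/skills/$1/versions" body version

  # Step 1: resolve `latest` to a concrete version ID.
  body=$(curl -fsS "$base/latest" \
      -H 'anthropic-version: 2026-10-21' \
      -H "Authorization: Bearer $ANTHROPIC_API_KEY") || return 1
  version=$(printf '%s\n' "$body" |
    sed -n 's/.*"id"[[:space:]]*:[[:space:]]*"\([^"]*\)".*/\1/p')

  # Stop if no ID was found rather than sending DELETE to an incomplete path.
  [ -n "$version" ] || return 1

  # Step 2: delete by ID.
  curl -fsS "$base/$version" \
      -X DELETE \
      -H 'anthropic-version: 2026-10-21' \
      -H "Authorization: Bearer $ANTHROPIC_API_KEY"
}
```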

#### Example (Claude Platform on AWS)

```bash
curl https://aws-external-anthropic.$AWS_REGION.api.aws/v1/skills/$SKILL_ID/versions/$VERSION \
    -X DELETE \
    -H 'anthropic-version: 2026-10-21' \
    --aws-sigv4 "aws:amz:$AWS_REGION:aws-external-anthropic" \
    --user "$AWS_ACCESS_KEY_ID:$AWS_SECRET_ACCESS_KEY" \
    -H "x-amz-security-token: $AWS_SESSION_TOKEN" \
    -H "anthropic-workspace-id: $ANTHROPIC_AWS_WORKSPACE_ID"
```

#### Example (Google Cloud, Anthropic managed)

```bash
curl https://claude.googleapis.com/v1/projects/$ANTHROPIC_GOOGLE_CLOUD_PROJECT/locations/global/workspaces/$ANTHROPIC_GOOGLE_CLOUD_WORKSPACE_ID/invoke/v1/skills/$SKILL_ID/versions/$VERSION \
    -X DELETE \
    -H 'anthropic-version: 2026-10-21' \
    -H "Authorization: Bearer $(gcloud auth application-default print-access-token)"
```

#### Example (Microsoft Foundry)

```bash
curl https://$ANTHROPIC_FOUNDRY_RESOURCE.services.ai.azure.com/anthropic/v1/skills/$SKILL_ID/versions/$VERSION \
    -X DELETE \
    -H 'anthropic-version: 2026-10-21' \
    -H "api-key: $ANTHROPIC_FOUNDRY_API_KEY"
```