---
title: Skills
url: https://platform.claude.com/docs/en/api/beta/organization/analytics/skills
---

# Skills

## Get Skill Usage

**GET** `/v1/organizations/analytics/skills`

Get per-skill usage for a given day or date range, with cursor-based pagination.

Returns skill usage metrics for the organization, sorted by skill name by default.
Use `group_by[]` to break usage out per member, per RBAC group, or per
product surface, and `filter[]` to scope results; the parameter
descriptions list the supported dimensions. Available to organizations
on a Claude Enterprise plan. Requires an API key with the
`read:analytics` scope.
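
As a minimal sketch of combining both parameters, the request below breaks one day out per member and scopes it to one RBAC group on two products. The function name `skill_usage_by_user` and its arguments are hypothetical; the URL and headers are copied from the Example section, and `ANTHROPIC_API_KEY` is assumed to hold a key with the `read:analytics` scope.

```bash
# Hypothetical helper. $1: UTC day (YYYY-MM-DD), $2: RBAC group id.
# -G sends the --data-urlencode pairs as a GET query string.
# The two product filters share a dimension (OR); the group filter is ANDed.
skill_usage_by_user() {
  curl -sS -G https://api.anthropic.com/v1/organizations/analytics/skills \
    -H 'anthropic-version: 2026-10-21' \
    -H "Authorization: Bearer $ANTHROPIC_API_KEY" \
    --data-urlencode "date=$1" \
    --data-urlencode 'group_by[]=user_id' \
    --data-urlencode 'filter[]=product:claude_code' \
    --data-urlencode 'filter[]=product:cowork' \
    --data-urlencode "filter[]=rbac_group_id:$2"
}
```

Calling `skill_usage_by_user 2026-03-01 "$GROUP_ID"` (with a placeholder `GROUP_ID`) should return rows that carry a `user_id` field.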

### Query parameters

- `date: optional string`

  UTC date in YYYY-MM-DD format. The day to get skill usage for. Data is typically available with a 1-day lag (varies by query; the error for a too-recent date names the latest available day) and may be revised by a few percent over the following days. No earlier than 2026-01-01.

  format: date

- `ending_date: optional string`

  UTC date in YYYY-MM-DD format. End of the date range (exclusive); only valid with `starting_date`. Data is typically available with a 1-day lag (varies by query; the error for a too-recent date names the latest available day), so this can be at most today. When omitted, it defaults to today; that default is resolved once, when the first page is served, and reused for the rest of the pagination sequence. At most 366 days after `starting_date`.

  format: date

- `"filter[]": optional array of string`

  Filters as `dimension:value`, e.g. `filter[]=rbac_group_id:{id}`. Repeat the parameter to combine filters: values within one dimension are ORed, and different dimensions are ANDed. Supported dimensions on this endpoint: `product`, `rbac_group_id`, `share_status`, `skill_name`, `user_id`. An unsupported dimension returns 400. At most 100 entries.

  Value forms:

  - `product` is one of `chat_cowork_unified`, `chat`, `claude_code`, `cowork`, or `office_agent`. `chat_cowork_unified` is accepted only where Chat and Cowork unified is available.

  - `rbac_group_id` takes the tagged id (`rbac_group_...`, as emitted in responses and by the spend-limits API) or a bare group UUID, and matches users who held the group at any point during each covered UTC day (time-of-usage attribution).

  - `share_status` is one of `organization`, `private`, or `public`.

  - `skill_name` matches case-insensitively.

  - `user_id` takes a tagged user id (`user_...`), as emitted in responses.

  maxItems: 100

- `"group_by[]": optional array of BetaAnalyticsSkillGroupBy`

  Dimensions to break results out by (e.g. `group_by[]=user_id`). Supported on this endpoint: `product`, `rbac_group_id`, `user_id`. Grouped rows carry the requested dimension values as additional fields and paginate like ungrouped responses via `next_page`; an unsupported dimension returns 400. `rbac_group_id` attributes a user to every group they held at any point during each covered UTC day, so grouped rows are not an exclusive partition and can sum above org-level totals. At most 100 entries.

  maxItems: 100

  - `"product"`

  - `"rbac_group_id"`

  - `"user_id"`

- `limit: optional number`

  Number of results per page (1-1000, default 100).

  minimum: 1, maximum: 1000

- `order: optional BetaAnalyticsOrder`

  Sort direction: `asc` or `desc`. Applies to `order_by`, or to the endpoint's default sort field (`skill_name`) when `order_by` is omitted. Defaults to `asc` for the default sort field and to `desc` when `order_by` names a metric (a top-N ranking).

  - `"asc"`

  - `"desc"`

- `order_by: optional string`

  Sort field. Supported on this endpoint: `skill_name`, `attributed_list_price`, `distinct_user_count`, `estimated_overage_spend`, `invocation_count`. An unsupported value returns 400. The default is `skill_name`. Sending it, or `order` without `order_by`, returns 400 if the request also has `group_by[]` or a filter on `product`, `rbac_group_id`, or `user_id`.

- `page: optional string`

  Opaque cursor from a previous response's `next_page` field.

- `starting_date: optional string`

  UTC date in YYYY-MM-DD format. Start of a date range (inclusive). Use either `date` or `starting_date`, not both. Data is typically available with a 1-day lag (varies by query; the error for a too-recent date names the latest available day) and may be revised by a few percent over the following days. No earlier than 2026-01-01.

  Enables rollup mode: one row per entity, aggregated over the whole range. Addable counters are summed across days. A distinct count is never summed where summing could double-count; its range value is either recomputed exactly over the window, approximated (typical error under 2%), or null. The exception is the creation-event counts, whose per-day values cannot overlap, so their per-day sum is itself exact. Each field's own description says which case applies.

  format: date
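
Several of these parameters constrain each other. The sketch below collects three of those rules into a client-side check that can run before a request is sent. The function `check_skill_params` and its messages are hypothetical, and it covers only these three rules, so the server's response remains authoritative.

```bash
# Hypothetical preflight check. Arguments are unencoded key=value pairs.
# Returns 0 if none of the three rules is violated, 1 otherwise.
check_skill_params() {
  local has_date=0 has_start=0 has_end=0 has_order=0 has_order_by=0 has_sort=0 has_cut=0 arg
  for arg in "$@"; do
    case "$arg" in
      date=*) has_date=1 ;;
      starting_date=*) has_start=1 ;;
      ending_date=*) has_end=1 ;;
      order=*) has_order=1 ;;
      order_by=skill_name) has_order_by=1; has_sort=1 ;;
      order_by=*) has_order_by=1 ;;
      # Grouping and these three filter dimensions rule out order_by=skill_name and order without order_by.
      'group_by[]='* | 'filter[]=product:'* | 'filter[]=rbac_group_id:'* | 'filter[]=user_id:'*)
        has_cut=1 ;;
    esac
  done
  if [ "$has_order" = 1 ] && [ "$has_order_by" = 0 ]; then
    has_sort=1
  fi
  if [ "$has_date" = 1 ] && [ "$has_start" = 1 ]; then
    echo 'use either date or starting_date, not both' >&2
    return 1
  fi
  if [ "$has_end" = 1 ] && [ "$has_start" = 0 ]; then
    echo 'ending_date requires starting_date' >&2
    return 1
  fi
  if [ "$has_sort" = 1 ] && [ "$has_cut" = 1 ]; then
    echo 'order_by=skill_name, or order without order_by, cannot be combined with this grouping or filter' >&2
    return 1
  fi
}

# A share_status filter does not block sorting, so this prints "ok".
check_skill_params 'starting_date=2026-01-01' 'order_by=invocation_count' \
  'filter[]=share_status:public' && echo ok
```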

### Headers

- `"anthropic-version": optional string`

  The version of the Claude API you want to use.

  Read more about [versioning and our version history](https://platform.claude.com/docs/en/api/versioning?sdk=http).

### Returns

- `data: array of BetaAnalyticsSkillActivity`

  - `attributed_list_price: string or null`

    List-price (rate-card) value of the member requests attributed to this skill, as a decimal string in the minor unit of `currency` (cents for USD), from Claude Code, Cowork, and Office Agent request-level attribution. This is the value of requests that involved the skill, not the skill's incremental cost. Unlike `estimated_overage_spend`, it reflects usage value regardless of how the usage was funded (seat-covered usage counts), but it is undiscounted and does not tie to billed spend or the organization's spend reporting.

    claude.ai chat usage carries no request-level attribution and contributes nothing: the field is null on `chat` product rows, and on ungrouped rows it covers the Claude Code + Cowork + Office Agent share only (null when no attributable usage exists). It is also null under the same conditions as `estimated_overage_spend`: when spend reporting is not enabled for this organization, and on `office_agent` product cuts dated before 2026-06-18 (the Office Agent attribution data-start). "0" means attributable usage existed but none was attributed to this skill.

    Addable across days: date-range rollup mode returns the window's sum. On `group_by[]` and `filter[]` requests, this amount and `estimated_overage_spend` can both total below the ungrouped value for the same skill over the same date or range, because spend attributed to a member–skill pair with no counted usage on that day is excluded from those cuts.

  - `chat_metrics: BetaAnalyticsSkillChatMetrics`

    Claude.ai activity metrics for a single skill on a given day.

    - `distinct_conversation_skill_used_count: number or null`

      Number of distinct conversations in which the skill was used. A skill counts as used only when it is explicitly activated — the model (or the user, via the skill's slash command) invokes it, reading its instructions into context as part of that activation. Skills that are merely installed or listed as available, or whose content reaches the context without an activation (preloaded, hook-injected, or read as a plain file), are not counted. Approximate (typical error <2%) in date-range mode. Null on aggregated rows where a distinct count cannot be computed.

  - `claude_code_metrics: BetaAnalyticsSkillClaudeCodeMetrics`

    Claude Code activity metrics for a single skill on a given day.

    - `distinct_session_skill_used_count: number or null`

      Number of distinct Claude Code sessions in which the skill was used. A skill counts as used only when it is explicitly activated — the model (or the user, via the skill's slash command) invokes it, reading its instructions into context as part of that activation. Skills that are merely installed or listed as available, or whose content reaches the context without an activation (preloaded, hook-injected, or read as a plain file), are not counted. Approximate (typical error <2%) in date-range mode. Null on aggregated rows where a distinct count cannot be computed.

  - `cowork_metrics: BetaAnalyticsSkillCoworkMetrics`

    Cowork activity metrics for a single skill on a given day.

    - `distinct_session_skill_used_count: number or null`

      Number of distinct Cowork sessions in which the skill was used. A skill counts as used only when it is explicitly activated — the model (or the user, via the skill's slash command) invokes it, reading its instructions into context as part of that activation. Skills that are merely installed or listed as available, or whose content reaches the context without an activation (preloaded, hook-injected, or read as a plain file), are not counted. Approximate (typical error <2%) in date-range mode. Null on aggregated rows where a distinct count cannot be computed.

  - `currency: string or null`

    Currency for this row's monetary fields (`estimated_overage_spend` and `attributed_list_price`), as an uppercase ISO-4217 code. Always "USD" when either amount is populated; null whenever both amounts are null.

  - `distinct_user_count: number`

    Number of distinct users who used the skill on the requested day or, in date-range mode, over the requested window. The range value is recomputed as an exact distinct count over the window, never a sum of per-day values. A skill counts as used only when it is explicitly activated: the model (or the user, via the skill's slash command) invokes it, reading its instructions into context as part of that activation. Skills that are merely installed or listed as available, or whose content reaches the context without an activation (preloaded, hook-injected, or read as a plain file), are not counted.

  - `enable_count: number or null`

    Number of distinct accounts that enabled this skill on the requested day (claude.ai only; the skill analog of plugin `install_count`). Null when enable reporting is not enabled for this organization. The count is org-wide, so it is also null when the request scopes to `user_id`, `rbac_group_id`, or `product` via `group_by[]` or `filter[]` (an org-wide count would be misleading on per-cut rows). It is a distinct count, not an event count: summing across days double-counts members who enable the skill on more than one day, so it is null in date-range rollup mode (`starting_date`/`ending_date`) as well.

  - `estimated_overage_spend: string or null`

    Estimated overage spend attributed to this skill, as a decimal string in the minor unit of `currency` (cents for USD; "1250" is $12.50, and fractional cents are possible). The figure allocates each member's daily post-discount, pre-credit metered overage spend across the skills the member used. It has the same cost basis as the organization's spend reporting and the Cost & Usage API, so per-skill figures are directly comparable. Spend with no skill attribution, including any member-day without skill invocations, is not represented, so skill rows sum to at most those totals.

    Overage only: usage covered by included seat allowances bills nothing and allocates $0 here (see `attributed_list_price` for the funding-independent usage value). Claude Code, Cowork, and Office Agent spend use request-level skill attribution; claude.ai chat spend is approximated proportionally to skill-invoking messages. This is an estimate, not a billing number. It is the cost of the requests or messages that involved the skill, not the skill's incremental cost (the same request would still have cost something without the skill active).

    "0" means no overage spend was attributed. Null when spend reporting is not enabled for this organization, and on `office_agent` product cuts dated before 2026-06-18 (the Office Agent attribution data-start). Addable across days: date-range rollup mode (`starting_date`/`ending_date`) returns the window's sum. With `group_by[]=user_id`, each row carries the user's own attributed spend. On `group_by[]` and `filter[]` requests, this amount and `attributed_list_price` can both total below the ungrouped value for the same skill over the same date or range, because spend attributed to a member–skill pair with no counted usage on that day is excluded from those cuts.

  - `invocation_count: number or null`

    Total number of times this skill was invoked on the requested day (the skill analog of plugin `invocation_count`). Unlike `distinct_user_count`, which counts users, this counts uses. A skill counts as used only when it is explicitly activated: the model (or the user, via the skill's slash command) invokes it, reading its instructions into context as part of that activation. Skills that are merely installed or listed as available, or whose content reaches the context without an activation (preloaded, hook-injected, or read as a plain file), are not counted. Null when invocation reporting is not enabled for this organization. Addable across days: date-range rollup mode (`starting_date`/`ending_date`) returns the total uses in the window directly.

  - `office_metrics: BetaAnalyticsSkillOfficeMetrics`

    Office Agent activity metrics for a single skill on a given day, broken out by Office product.

    - `excel: BetaAnalyticsSkillOfficeProductMetrics`

      Office Agent activity metrics for a single skill on a given day within one Office product.

      - `distinct_session_skill_used_count: number or null`

        Number of distinct Office Agent sessions in which the skill was used. A skill counts as used only when it is explicitly activated — the model (or the user, via the skill's slash command) invokes it, reading its instructions into context as part of that activation. Skills that are merely installed or listed as available, or whose content reaches the context without an activation (preloaded, hook-injected, or read as a plain file), are not counted. Approximate (typical error <2%) in date-range mode. Null on aggregated rows where a distinct count cannot be computed.

    - `outlook: BetaAnalyticsSkillOfficeProductMetrics`

      Office Agent activity metrics for a single skill on a given day within one Office product.

    - `powerpoint: BetaAnalyticsSkillOfficeProductMetrics`

      Office Agent activity metrics for a single skill on a given day within one Office product.

    - `word: BetaAnalyticsSkillOfficeProductMetrics`

      Office Agent activity metrics for a single skill on a given day within one Office product.

  - `plugin_id: string or null`

    ID of the plugin that the skill came from, as the Plugins API returns it. Null if that isn't known, and for Anthropic's plugins.

  - `share_status: "organization" or "private" or "public" or null`

    Skill share status (claude.ai only): one of `private`, `organization`, or `public`. Null for skills used only in Claude Code or Office (no per-skill share-status concept) and when share-status reporting is not yet available for the organization. Filterable via `filter[]=share_status:{value}`.

    - `"organization"`

    - `"private"`

    - `"public"`

  - `skill_display_name: string or null`

    Human-readable display name for rows whose `skill_name` is an opaque skill id (user and organization skill types and plugin-delivered skills, whose user-defined names are generally withheld from usage reports). Organization-shared skills and skills delivered by the organization's own plugins (its plugin marketplaces and its library) resolve to a name; plugin skill names are shown without their `plugin:` prefix. The literal `unknown` bucket row gets a fixed "Unknown skill" label.

    For a member's own skill (private or personal-plugin) the field is null, unless the skill's owner used it from Claude Code or Cowork in the requested period, in which case it shows the name that client reported at the time. Apart from that case, the names of members' own skills are not disclosed to analytics-key holders.

    Also null for Anthropic-provided plugin skills (not resolved), for an organization skill or plugin whose name can no longer be found (for example, one since deleted), when `skill_name` is already a display name, or when display-name resolution is not enabled for this organization.

  - `skill_name: string`

    Name of the skill. For some skill types this is an opaque skill id; see `skill_display_name`.

  - `chat_cowork_unified_metrics: optional BetaAnalyticsSkillChatCoworkUnifiedMetrics or null`

    Skill use recorded while members had Chat and Cowork unified (Cowork's features inside claude.ai chat) turned on, split into chat conversations and Cowork sessions. A count is null in date-range mode where it cannot be computed. Omitted from the response where Chat and Cowork unified is not available.

    - `chat: BetaAnalyticsSkillChatCoworkUnifiedChatMetrics`

      A skill's use in chat conversations recorded while members had
      Chat and Cowork unified turned on.

      - `distinct_conversation_skill_used_count: number or null`

        Same measure as `chat_metrics.distinct_conversation_skill_used_count`, for activity recorded while members had Chat and Cowork unified turned on. Approximate (typical error <2%) in date-range mode. Null on aggregated rows where a distinct count cannot be computed.

    - `sessions: BetaAnalyticsSkillChatCoworkUnifiedSessionsMetrics`

      A skill's use in Cowork sessions recorded while members had Chat
      and Cowork unified turned on.

      - `distinct_session_skill_used_count: number or null`

        Same measure as `cowork_metrics.distinct_session_skill_used_count`, for activity recorded while members had Chat and Cowork unified turned on. Approximate (typical error <2%) in date-range mode. Null on aggregated rows where a distinct count cannot be computed.

  - `product: optional string or null`

    Product that produced this row's activity: one of `chat`, `claude_code`, `cowork`, `office_agent`, or `chat_cowork_unified` (Chat and Cowork unified). These are the canonical Cost & Usage product names; an `office_agent` row's per-surface breakdown is in its `office_metrics`. On `/plugins` only `cowork`, `claude_code` and `chat_cowork_unified` occur (the only surfaces with plugin attribution); on `/artifacts` only `chat`, `claude_code`, `cowork` and `chat_cowork_unified` occur (the surfaces that create artifacts); `/apps/chat/projects` does not support the product dimension (a `product` entry in `group_by[]` or `filter[]` there is rejected). Present only when the request grouped by `product`.

  - `rbac_group_id: optional string or null`

    Tagged RBAC group identifier (`rbac_group_...`), matching the spend-limits API spelling. Present only when the request grouped by `rbac_group_id`.

  - `rbac_group_name: optional string or null`

    Resolved RBAC group display name, alongside `rbac_group_id` when name resolution is available. Null if the group has been deleted or its name could not be resolved; `rbac_group_id` remains the stable key.

  - `user_id: optional string or null`

    Tagged user identifier (e.g. `user_...`). Present only when the request grouped by `user_id`.

- `next_page: string or null`

  Opaque cursor for the next page, or null if there are no more results.
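
The two monetary fields are cent-denominated strings in which null and "0" mean different things. The sketch below totals such values for display while keeping that distinction. The helper `total_usd`, its `n/a` label, and the sample amounts other than "1250" are hypothetical, and it assumes one unquoted value per input line with `currency` equal to "USD".

```bash
# Hypothetical helper: read cent amounts on stdin, print a dollar total.
# Assumes one unquoted value per line, with JSON null written as the word null.
total_usd() {
  LC_ALL=C awk '
    NF == 0 || $1 == "null" { next }  # no value reported: skip the line
    { cents += $1; seen = 1 }         # sum in cents, including fractions
    END { if (seen) printf "$%.2f\n", cents / 100; else print "n/a" }
  '
}

printf '%s\n' 1250 | total_usd                # prints $12.50
printf '%s\n' 1250 0 null 300.25 | total_usd  # prints $15.50
printf '%s\n' null null | total_usd           # prints n/a
```

Summing in cents and rounding once avoids accumulating per-row rounding error, though awk uses floating point, so this suits display rather than accounting. Summing across days is valid for the addable fields only, not for `distinct_user_count` or `enable_count`.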

### Example

```bash
curl https://api.anthropic.com/v1/organizations/analytics/skills \
    -H 'anthropic-version: 2026-10-21' \
    -H "Authorization: Bearer $ANTHROPIC_API_KEY"
```
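
A variation on this request, as a sketch, ranks the ten most-invoked skills over a date range in rollup mode. The function name `top_skills_for_range` is hypothetical, and the ranking assumes invocation reporting is enabled for the organization, since `invocation_count` is null otherwise.

```bash
# Hypothetical helper. $1: starting_date (inclusive), $2: ending_date (exclusive).
# No group_by[] or product/rbac_group_id/user_id filter: those reject sorting.
top_skills_for_range() {
  curl -sS -G https://api.anthropic.com/v1/organizations/analytics/skills \
    -H 'anthropic-version: 2026-10-21' \
    -H "Authorization: Bearer $ANTHROPIC_API_KEY" \
    --data-urlencode "starting_date=$1" \
    --data-urlencode "ending_date=$2" \
    --data-urlencode 'order_by=invocation_count' \
    --data-urlencode 'order=desc' \
    --data-urlencode 'limit=10'
}
```

Because `ending_date` is exclusive, `top_skills_for_range 2026-01-01 2026-02-01` covers all of January 2026.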

#### Response (200)

```json
{
  "data": [
    {
      "attributed_list_price": "attributed_list_price",
      "chat_metrics": {
        "distinct_conversation_skill_used_count": 0
      },
      "claude_code_metrics": {
        "distinct_session_skill_used_count": 0
      },
      "cowork_metrics": {
        "distinct_session_skill_used_count": 0
      },
      "currency": "currency",
      "distinct_user_count": 0,
      "enable_count": 0,
      "estimated_overage_spend": "estimated_overage_spend",
      "invocation_count": 0,
      "office_metrics": {
        "excel": {
          "distinct_session_skill_used_count": 0
        },
        "outlook": {
          "distinct_session_skill_used_count": 0
        },
        "powerpoint": {
          "distinct_session_skill_used_count": 0
        },
        "word": {
          "distinct_session_skill_used_count": 0
        }
      },
      "plugin_id": "plugin_id",
      "share_status": "organization",
      "skill_display_name": "skill_display_name",
      "skill_name": "skill_name",
      "chat_cowork_unified_metrics": {
        "chat": {
          "distinct_conversation_skill_used_count": 0
        },
        "sessions": {
          "distinct_session_skill_used_count": 0
        }
      },
      "product": "product",
      "rbac_group_id": "rbac_group_id",
      "rbac_group_name": "rbac_group_name",
      "user_id": "user_id"
    }
  ],
  "next_page": "next_page"
}
```
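
When `next_page` is not null, more rows remain. The loop below is a minimal sketch of following the cursor. The function name `fetch_all_skill_pages` is hypothetical, and it makes two assumptions: the original query parameters are repeated alongside `page`, and the cursor contains no JSON escape sequences, so a simple `sed` match can extract it.

```bash
# Hypothetical helper: print every response body for one UTC day ($1).
fetch_all_skill_pages() {
  local day="$1" cursor="" body
  while :; do
    # Assumption: the same parameters are resent with each cursor.
    set -- --data-urlencode "date=$day" --data-urlencode 'limit=1000'
    if [ -n "$cursor" ]; then
      set -- "$@" --data-urlencode "page=$cursor"
    fi
    # --fail makes curl exit non-zero on HTTP errors such as 400.
    body=$(curl -sS --fail -G \
      https://api.anthropic.com/v1/organizations/analytics/skills \
      -H 'anthropic-version: 2026-10-21' \
      -H "Authorization: Bearer $ANTHROPIC_API_KEY" \
      "$@") || return 1
    printf '%s\n' "$body"
    # Assumption: no escapes in the cursor. A null next_page does not match.
    cursor=$(printf '%s\n' "$body" |
      sed -n 's/.*"next_page"[[:space:]]*:[[:space:]]*"\([^"]*\)".*/\1/p')
    [ -n "$cursor" ] || break
  done
}
```

The cursor is opaque, so the loop passes it back unchanged. Where `jq` is installed, `jq -r '.next_page // empty'` is a sturdier replacement for the `sed` step.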