---
title: Slack Channels
url: https://platform.claude.com/docs/en/api/beta/organization/claude_tag/slack_channels
---

# Slack Channels

## Set Up Slack Channel

**POST** `/v1/organizations/claude_tag/slack_channels`

Set up a Slack channel for Claude Tag and return it with its identifier. The request can be repeated: if the channel is already set up, whether in claude.ai, by Claude's first use in it, or by an earlier request, the existing channel is returned. When `settings` is sent, it is applied the same way an update applies it.

Before a channel is set up, Claude's Slack app confirms with Slack that the channel is in the workspace, is not archived, and is visible to the app. A channel that fails the confirmation returns 404.

Setting up the channel and applying `settings` are two separate steps. When the second step is refused, the response is that refusal, the channel stays set up with every setting unset, and the error's `details.slack_channel_id` holds the channel's identifier.
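
Because a refused `settings` step still leaves the channel set up, a caller can recover the identifier from either outcome. A minimal sketch, assuming `curl` and `jq` are installed and that the identifier sits at `error.details.slack_channel_id` in the error body; `set_up_channel` and the `applied` and `refused` labels are hypothetical names.

```bash
# Hypothetical helper. Usage: set_up_channel WORKSPACE_ID CHANNEL_ID SETTINGS_JSON
# Prints "applied <id>" or "refused <id>"; fails when the response holds no identifier.
set_up_channel() {
  local body response
  # Build the request body with jq so the values are escaped correctly.
  body=$(jq -n --arg w "$1" --arg c "$2" --argjson s "$3" \
    '{slack: {workspace_id: $w, channel_id: $c}, settings: $s}') || return 1

  # No --fail here: the body of an error response is needed too.
  response=$(curl -sS https://api.anthropic.com/v1/organizations/claude_tag/slack_channels \
    -H 'Content-Type: application/json' \
    -H 'anthropic-version: 2026-10-21' \
    -H 'anthropic-beta: experimental-claude-tag-2026-10-21' \
    -H "Authorization: Bearer $ANTHROPIC_API_KEY" \
    -d "$body") || return 1

  # Assumption: a refusal carries the identifier under error.details.
  printf '%s' "$response" | jq -er '
    if .type == "slack_channel" then "applied \(.id)"
    elif .error.details.slack_channel_id then "refused \(.error.details.slack_channel_id)"
    else empty end'
}
```

For example, `set_up_channel T0123ABCD C0456EFGH '{"enabled": true}'` sends one request and reports which of the two outcomes occurred.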

### Headers

- `"anthropic-version": optional string`

  The version of the Claude API you want to use.

  Read more about versioning and our version history [here](https://platform.claude.com/docs/en/api/versioning?sdk=http).

- `"anthropic-beta": optional array of AnthropicBeta`

  This endpoint is in beta: requests must send `experimental-claude-tag-2026-10-21` in this header.

  - `string`

  - `"computer-use-2024-10-22"`

  - `"computer-use-2025-01-24"`

  - `"output-128k-2025-02-19"`

  - `"mcp-client-2025-04-04"`

  - `"mcp-client-2025-11-20"`

  - `"dev-full-thinking-2025-05-14"`

  - `"interleaved-thinking-2025-05-14"`

  - `"code-execution-2025-05-22"`

  - `"context-1m-2025-08-07"`

  - `"context-management-2025-06-27"`

  - `"model-context-window-exceeded-2025-08-26"`

  - `"fast-mode-2026-02-01"`

  - `"output-300k-2026-03-24"`

  - `"user-profiles-2026-03-24"`

  - `"user-profiles-2026-08-18"`

  - `"user-profiles-2026-09-04"`

  - `"advisor-tool-2026-03-01"`

  - `"managed-agents-2026-04-01"`

  - `"dreaming-2026-04-21"`

  - `"thinking-token-count-2026-05-13"`

  - `"server-side-fallback-2026-06-01"`

  - `"server-side-fallback-2026-07-01"`

  - `"fallback-credit-2026-06-01"`

  - `"fallback-credit-2026-07-01"`

  - `"agent-memory-2026-07-22"`

  - `"mid-conversation-tool-changes-2026-07-01"`

  - `"compact-2026-01-12"`

  - `"computer-use-2025-11-24"`

  - `"mcp-tunnels-2026-06-22"`

  - `"structured-outputs-2025-11-13"`

  - `"task-budgets-2026-03-13"`

  - `"thinking-display-updates-2026-08-18"`

  - `"mid-conversation-output-config-2026-07-01"`

  - `"thinking-binding-controls-2026-08-01"`

  - `"mid-conversation-system-clear-at-2026-08-21"`

  - `"compact-2026-09-04"`

  - `"inline-tools-2026-09-15"`

  - `"mcp-client-2026-09-15"`

  - `"ce-plugins-2026-09-01"`

  - `"spend-limit-reads-2026-09-26"`

  - `"telemetry-destinations-2026-08-11"`

  - `"webhooks-2026-10-07"`

  - `"admin-user-sign-out-2026-10-08"`

  - `"message-threads-2026-08-12"`

  - `"analytics-usage-cost-2026-08-24"`

  - `"experimental-claude-tag-2026-10-21"`

  - `"admin-ip-allowlist-2026-10-22"`

  - `"ce-claude-code-managed-settings-2026-10-06"`

  - `"ce-connectors-2026-09-16"`

  - `"ce-project-tags-2026-10-09"`

  - `"efs-2026-10-01"`

  - `"google-managed-data-controls-2026-09-01"`

  - `"mcp-client-2026-11-21"`

  - `"platform-efs-attestation-2026-11-05"`

  - `"resumption-2026-10-08"`

  - `"thinking-display-titles-2026-12-01"`

  - `"user-profiles-billing-2026-10-01"`

### Body parameters

- `slack: BetaClaudeTagSlackChannelIdentifiers`

  Slack's own identifiers for the channel to set up. The organization must own the workspace.

  - `channel_id: string`

    Slack's identifier for the channel, starting with `C` or `G`, such as `C0456EFGH`.

    minLength: 2, maxLength: 32

  - `workspace_id: string`

    Slack's identifier for the workspace the channel is in, starting with `T`, such as `T0123ABCD`.

    minLength: 2, maxLength: 32

- `settings: optional BetaClaudeTagSettingsCreate`

  Settings to store on the channel, applied the same way Update Slack Channel applies them.

  - `enabled: optional boolean or null`

    Whether Claude is on. `true` on a channel turns Claude on in it even when its workspace stores `false`. Null clears it.

  - `environment_id: optional string or null`

    The environment Claude's sessions run in: the identifier of an active environment of the organization, starting with `env_`, or of a self-hosted runner pool of the organization that every member may use, starting with `ccpool_`. Null clears it.

    minLength: 1, maxLength: 64

  - `guest_policy: optional BetaClaudeTagGuestPolicy or null`

    What Claude does in a channel while a Slack guest is in it. Null clears it.

    - `BetaClaudeTagGuestPolicyAllow object`

      Claude answers in the channel.

      - `type: "allow"`

    - `BetaClaudeTagGuestPolicyRestrict object`

      Claude does not answer in the channel.

      - `type: "restrict"`

    - `BetaClaudeTagGuestPolicyChannelOnly object`

      Claude answers with only the Bundles attached to the channel itself.

      - `type: "channel_only"`

  - `instructions: optional string or null`

    Instructions for Claude, up to 8,192 characters after leading and trailing white space is trimmed. Null or blank text clears them.

  - `model: optional string or null`

    The model Claude uses: the identifier of a model, or the name of a model line, that the organization is entitled to for Claude Tag. Null clears it.

    minLength: 1, maxLength: 128

  - `reply_mode: optional BetaClaudeTagReplyMode or null`

    How Claude takes part in the channel: `automatic`, `mention_only`, `always_awake` or `thread`. Only a channel accepts a reply mode: a workspace update that sends a value is refused, and one that sends null changes nothing. A stored reply mode can be changed but never cleared, so null changes nothing on a channel that stores none and is refused on a channel that stores one. To get Claude's default behavior, send `automatic`.

    - `BetaClaudeTagReplyModeAutomatic object`

      Claude reads along and joins in when it can help, and pauses on its own in quiet or busy channels.

      - `type: "automatic"`

    - `BetaClaudeTagReplyModeMentionOnly object`

      Claude replies only when it is @-mentioned.

      - `type: "mention_only"`

    - `BetaClaudeTagReplyModeAlwaysAwake object`

      Like `automatic`, but Claude never pauses on its own. Available where it is enabled for the channel.

      - `type: "always_awake"`

    - `BetaClaudeTagReplyModeThread object`

      Every new top-level message in the channel gets its own reply from Claude, in a thread under it. Available where it is enabled for the channel, and only once Claude has been used in the channel.

      - `type: "thread"`
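
`reply_mode` treats null differently from the other settings, so its rules can be easier to follow as a decision function. A minimal sketch of those rules as a client-side model, not the server's logic; `next_reply_mode` is a hypothetical name, and the availability conditions on `always_awake` and `thread` are left out.

```bash
# Hypothetical helper. Usage: next_reply_mode TARGET STORED SENT
# TARGET is "channel" or "workspace"; STORED and SENT are a mode name or "null".
# Prints the mode stored afterwards, or "refused".
# Covers only a sent mode that is available for the channel.
next_reply_mode() {
  local target=$1 stored=$2 sent=$3
  if [ "$target" = workspace ]; then
    # A workspace never stores a mode: a value is refused, null changes nothing.
    if [ "$sent" = null ]; then echo null; else echo refused; fi
  elif [ "$sent" != null ]; then
    # A channel's reply mode can be changed.
    echo "$sent"
  elif [ "$stored" = null ]; then
    # Null on a channel that stores none changes nothing.
    echo null
  else
    # Null cannot clear a stored mode.
    echo refused
  fi
}

next_reply_mode channel mention_only null       # prints: refused
next_reply_mode channel mention_only automatic  # prints: automatic
```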

### Returns

- `BetaClaudeTagSlackChannel object`

  A Slack channel set up for Claude Tag, with the settings it stores or, with `include_inherited`, the settings that apply in it.

  - `type: "slack_channel"`

  - `id: string`

    The channel's identifier, starting with `slch_`. It stays the same while the channel is set up, with one exception: a channel that is not configured can get a new identifier. A channel that is removed and set up again also gets a new one. The old identifier keeps returning 404; look the channel up by its Slack identifiers to find the new one.

  - `created_at: string`

    Time the channel was set up, by whichever route. It stays the same as long as `id` does.

    format: date-time

  - `settings: BetaClaudeTagSettings`

    What the channel itself stores or, with `include_inherited`, what applies in it. `sources` says which.

    - `enabled: boolean or null`

      Whether Claude is on. The nearest settings level that sets it decides.

    - `environment_id: string or null`

      The environment Claude's sessions run in, starting with `env_`, or the identifier of a self-hosted runner pool, starting with `ccpool_`. The nearest settings level that sets it decides.

    - `guest_policy: BetaClaudeTagGuestPolicy or null`

      What Claude does in a channel while a Slack guest is in it. The nearest settings level that sets it decides.

      - `BetaClaudeTagGuestPolicyAllow object`

        Claude answers in the channel.

        - `type: "allow"`

      - `BetaClaudeTagGuestPolicyRestrict object`

        Claude does not answer in the channel.

        - `type: "restrict"`

      - `BetaClaudeTagGuestPolicyChannelOnly object`

        Claude answers with only the Bundles attached to the channel itself.

        - `type: "channel_only"`

    - `instructions: string or null`

      Instructions for Claude. Instructions add up: the text from every settings level that sets them is joined, broadest first.

    - `model: string or null`

      The model Claude uses: a model identifier or the name of a model line. The nearest settings level that sets it decides. When none does, Claude uses the product's default model.

    - `reply_mode: BetaClaudeTagReplyMode or null`

      How Claude takes part in the channel. Only a channel stores a reply mode, and no settings level passes one on, so it is always null on a workspace. Null on a channel means the channel stores none yet: Claude then follows the reply mode chosen in Slack, or `automatic` if none was chosen. A stored reply mode can be changed but never cleared.

      - `BetaClaudeTagReplyModeAutomatic object`

        Claude reads along and joins in when it can help, and pauses on its own in quiet or busy channels.

        - `type: "automatic"`

      - `BetaClaudeTagReplyModeMentionOnly object`

        Claude replies only when it is @-mentioned.

        - `type: "mention_only"`

      - `BetaClaudeTagReplyModeAlwaysAwake object`

        Like `automatic`, but Claude never pauses on its own. Available where it is enabled for the channel.

        - `type: "always_awake"`

      - `BetaClaudeTagReplyModeThread object`

        Every new top-level message in the channel gets its own reply from Claude, in a thread under it. Available where it is enabled for the channel, and only once Claude has been used in the channel.

        - `type: "thread"`

  - `slack: BetaClaudeTagSlackChannelIdentifiers`

    Slack's own identifiers for the channel.

    - `channel_id: string`

      Slack's identifier for the channel, starting with `C` or `G`, such as `C0456EFGH`.

      minLength: 2, maxLength: 32

    - `workspace_id: string`

      Slack's identifier for the workspace the channel is in, starting with `T`, such as `T0123ABCD`.

      minLength: 2, maxLength: 32

  - `sources: BetaClaudeTagSettingSources`

    For each setting, the settings level its value in `settings` comes from.

    - `enabled: BetaClaudeTagSettingSource or null`

      The settings level `enabled` comes from.

      - `BetaClaudeTagSlackChannelSettingSource object`

        The value comes from the addressed Slack channel itself.

        - `type: "slack_channel"`

        - `slack_channel_id: string`

          The channel's identifier, starting with `slch_`.

      - `BetaClaudeTagSlackWorkspaceSettingSource object`

        The value comes from a Slack workspace of the organization.

        - `type: "slack_workspace"`

        - `slack_workspace_id: string`

          The workspace's identifier, starting with `slws_`.

      - `BetaClaudeTagSlackParentChannelSettingSource object`

        The value comes from the channel that a code channel was started from. A parent channel contributes `instructions` and `environment_id` only.

        - `type: "slack_parent_channel"`

        - `slack_channel_id: string`

          The parent channel's identifier, starting with `slch_`.

      - `BetaClaudeTagSlackDefaultSettingSource object`

        The value comes from the organization's Slack defaults, which have no identifier.

        - `type: "slack_default"`

      - `BetaClaudeTagDefaultSettingSource object`

        No settings level sets a value, and the built-in default applies.

        - `type: "default"`

      - `BetaClaudeTagSlackGridChannelSettingSource object`

        The value comes from the addressed channel as it is set up under another workspace of its Enterprise Grid: a channel shared across the Grid keeps one Slack channel identifier in every workspace that sees it.

        - `type: "slack_grid_channel"`

        - `slack: BetaClaudeTagSlackChannelIdentifiers`

          Slack's own identifiers for the channel under that other workspace.

    - `environment_id: BetaClaudeTagSettingSource or null`

      The settings level `environment_id` comes from.

    - `guest_policy: BetaClaudeTagSettingSource or null`

      The settings level `guest_policy` comes from.

    - `instructions: array of BetaClaudeTagSettingSource`

      Every settings level that contributes text to `instructions`, broadest first, in the order their text is joined. Empty when none does.

      - `BetaClaudeTagSlackChannelSettingSource object`

        The value comes from the addressed Slack channel itself.

      - `BetaClaudeTagSlackWorkspaceSettingSource object`

        The value comes from a Slack workspace of the organization.

      - `BetaClaudeTagSlackParentChannelSettingSource object`

        The value comes from the channel that a code channel was started from. A parent channel contributes `instructions` and `environment_id` only.

      - `BetaClaudeTagSlackDefaultSettingSource object`

        The value comes from the organization's Slack defaults, which have no identifier.

      - `BetaClaudeTagDefaultSettingSource object`

        No settings level sets a value, and the built-in default applies.

      - `BetaClaudeTagSlackGridChannelSettingSource object`

        The value comes from the addressed channel as it is set up under another workspace of its Enterprise Grid: a channel shared across the Grid keeps one Slack channel identifier in every workspace that sees it.

    - `model: BetaClaudeTagSettingSource or null`

      The settings level `model` comes from.

    - `reply_mode: BetaClaudeTagSettingSource or null`

      The settings level `reply_mode` comes from: the channel, when it stores one. With `include_inherited=true` and no stored mode, it is `default`.

  - `updated_at: string`

    Time Claude Tag's record of the channel last changed. It moves on every change to a setting, and can also move when data that no response includes changes. A later value therefore means the channel should be read again, not that a setting changed. Attaching or detaching a Bundle does not by itself move it.

    format: date-time
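
The settings above resolve in two ways: for most, the nearest settings level that sets a value decides, while `instructions` joins the text of every level. A minimal sketch of both rules, which lists the instruction texts one per line in the order they are joined; both function names are hypothetical.

```bash
# Hypothetical helpers. Arguments are one value per settings level, nearest first,
# with "null" for a level that does not set the value.

# Prints the first value that is set, or "null" when no level sets one.
nearest_value() {
  local value
  for value in "$@"; do
    if [ "$value" != null ]; then
      printf '%s\n' "$value"
      return
    fi
  done
  echo null
}

# Lists the text of every level that sets it, broadest first.
join_instructions() {
  local texts=() text
  for text in "$@"; do
    if [ "$text" != null ]; then
      # Prepend, so broader levels end up first.
      texts=("$text" "${texts[@]}")
    fi
  done
  printf '%s\n' "${texts[@]:-null}"
}

nearest_value true false null  # prints: true
join_instructions "Keep replies short." null "Be polite."
# prints:
# Be polite.
# Keep replies short.
```

The first call mirrors the `enabled` case: `true` on the channel wins over `false` on its workspace.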

### Errors

Any method can also return the general [HTTP errors](https://platform.claude.com/docs/en/api/errors?sdk=http).

Each code below is the value of `error.details.error_code` in the response body.

- `slack_channel_set_up_settings_refused` (HTTP status 400)

  The request set the channel up, and `settings` was then refused. The channel stays set up with every setting unset.

- `api_key_scope_missing` (HTTP status 403)

  The API key lacks the scope the request needs: `read:claude_tag` for a read, `write:claude_tag` for a change.

- `claude_tag_writes_not_enabled` (HTTP status 403)

  Changes through the Claude Tag API are not enabled for the organization.

- `compliance_configuration_restricted` (HTTP status 403)

  The organization's compliance configuration does not let Claude Tag store anything new.

- `organization_level_scoped_api_key_required` (HTTP status 403)

  The credential is not a scoped API key that is bound at the organization level.

- `environment_not_found` (HTTP status 404)

  `settings.environment_id` names no Environment within the organization's reach.

- `slack_channel_set_up_environment_not_found` (HTTP status 404)

  `settings.environment_id` names no Environment within the organization's reach, and the request had already set the channel up. The channel stays set up with every setting unset.

- `slack_channel_set_up_settings_conflict` (HTTP status 409)

  The request set the channel up, and something else then changed or removed the channel. No part of `settings` was stored.
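
Several of these codes share an HTTP status, so a caller gets more from branching on `error.details.error_code`. One possible grouping, sketched under the assumption that these follow-up actions suit the caller; `next_step` and the action labels are hypothetical.

```bash
# Hypothetical helper. Usage: next_step ERROR_CODE
# Prints an assumed follow-up action for each documented code.
next_step() {
  case $1 in
    slack_channel_set_up_settings_refused | slack_channel_set_up_environment_not_found)
      # The channel exists with every setting unset: correct the settings and resend.
      echo resend_settings ;;
    slack_channel_set_up_settings_conflict)
      # The channel was changed or removed: read its current state first.
      echo read_again ;;
    environment_not_found)
      echo fix_environment_id ;;
    api_key_scope_missing | organization_level_scoped_api_key_required)
      echo fix_credential ;;
    claude_tag_writes_not_enabled | compliance_configuration_restricted)
      echo check_organization ;;
    *)
      # Any other code: fall back to general HTTP error handling.
      echo unknown ;;
  esac
}

next_step slack_channel_set_up_settings_conflict  # prints: read_again
```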

### Example

```bash
curl https://api.anthropic.com/v1/organizations/claude_tag/slack_channels \
    -H 'Content-Type: application/json' \
    -H 'anthropic-version: 2026-10-21' \
    -H 'anthropic-beta: experimental-claude-tag-2026-10-21' \
    -H "Authorization: Bearer $ANTHROPIC_API_KEY" \
    -d '{
          "slack": {
            "channel_id": "C0456EFGH",
            "workspace_id": "T0123ABCD"
          },
          "settings": {
            "enabled": true,
            "instructions": "Keep replies short."
          }
        }'
```

#### Response (200)

```json
{
  "id": "id",
  "created_at": "2019-12-27T18:11:19.117Z",
  "settings": {
    "enabled": true,
    "environment_id": "environment_id",
    "guest_policy": {
      "type": "allow"
    },
    "instructions": "instructions",
    "model": "model",
    "reply_mode": {
      "type": "automatic"
    }
  },
  "slack": {
    "channel_id": "C0456EFGH",
    "workspace_id": "T0123ABCD"
  },
  "sources": {
    "enabled": {
      "slack_channel_id": "slack_channel_id",
      "type": "slack_channel"
    },
    "environment_id": {
      "slack_channel_id": "slack_channel_id",
      "type": "slack_channel"
    },
    "guest_policy": {
      "slack_channel_id": "slack_channel_id",
      "type": "slack_channel"
    },
    "instructions": [
      {
        "slack_channel_id": "slack_channel_id",
        "type": "slack_channel"
      }
    ],
    "model": {
      "slack_channel_id": "slack_channel_id",
      "type": "slack_channel"
    },
    "reply_mode": {
      "slack_channel_id": "slack_channel_id",
      "type": "slack_channel"
    }
  },
  "type": "slack_channel",
  "updated_at": "2019-12-27T18:11:19.117Z"
}
```
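
The example request sends only `enabled` and `instructions`. `guest_policy` and `reply_mode` are objects with a `type` member rather than plain strings, as this sketch shows; `set_up_support_channel` and the environment identifier `env_example` are hypothetical, so substitute an active environment of your organization.

```bash
# Hypothetical helper that sets up one channel with object-valued settings.
set_up_support_channel() {
  # env_example is a placeholder, not a real environment identifier.
  curl -sS https://api.anthropic.com/v1/organizations/claude_tag/slack_channels \
    -H 'Content-Type: application/json' \
    -H 'anthropic-version: 2026-10-21' \
    -H 'anthropic-beta: experimental-claude-tag-2026-10-21' \
    -H "Authorization: Bearer $ANTHROPIC_API_KEY" \
    -d '{
          "slack": {
            "channel_id": "C0456EFGH",
            "workspace_id": "T0123ABCD"
          },
          "settings": {
            "enabled": true,
            "environment_id": "env_example",
            "guest_policy": {"type": "channel_only"},
            "reply_mode": {"type": "mention_only"}
          }
        }'
}
```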

## List Slack Channels

**GET** `/v1/organizations/claude_tag/slack_channels`

List the Slack channels that are set up in one Slack workspace, newest first by `created_at`. A channel that is not set up is not listed; Slack holds the full list of a workspace's channels. A workspace that the organization owns only through a Slack Enterprise Grid returns 404 until it is set up.

To look up one channel by its Slack identifiers, also pass `slack_channel_id`. `data` then holds that channel, or is empty when the channel is not set up, and `limit` and `page` are ignored.

With `include_inherited=true`, each channel's `settings` holds what applies in it, and the request fails with 503 rather than resolve against a settings level that could not be read. A `page` cursor resumes only a request with the same `include_inherited` value.
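
The single-channel lookup is the way to turn Slack's identifiers into the channel's current `slch_` identifier. A minimal sketch, assuming `curl` and `jq` are installed; `lookup_channel_id` is a hypothetical name.

```bash
# Hypothetical helper. Usage: lookup_channel_id WORKSPACE_ID CHANNEL_ID
# Prints the channel's identifier, or nothing when the channel is not set up.
lookup_channel_id() {
  local response
  # -G sends the encoded data as query parameters; --fail turns HTTP errors into a failure.
  response=$(curl -sS --fail -G https://api.anthropic.com/v1/organizations/claude_tag/slack_channels \
    -H 'anthropic-version: 2026-10-21' \
    -H 'anthropic-beta: experimental-claude-tag-2026-10-21' \
    -H "Authorization: Bearer $ANTHROPIC_API_KEY" \
    --data-urlencode "slack_workspace_id=$1" \
    --data-urlencode "slack_channel_id=$2") || return 1

  # data holds one channel or is empty.
  printf '%s' "$response" | jq -r '.data[0].id // empty'
}
```

A failed request returns a non-zero status, while a channel that is not set up returns zero with empty output, so the two cases stay distinct.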

### Query parameters

- `slack_workspace_id: string`

  The Slack workspace whose channels to list: Slack's identifier for it, as in the channel object's `slack.workspace_id`, not the workspace object's `id`.

- `include_inherited: optional boolean`

  When `true`, `settings` holds what applies in each channel once the settings levels above it are taken into account, and every member of `sources` names the level a value comes from. When `false` or left out, `settings` holds what each channel itself stores.

- `limit: optional number`

  Number of items to return per page, between 1 and 100. Defaults to 20.

  format: int32, maximum: 100

- `page: optional string`

  Opaque cursor from a previous response's `next_page`.

- `slack_channel_id: optional string`

  Slack's identifier for one channel of that workspace, as in the channel object's `slack.channel_id`, not the channel object's `id`. When it is sent, `data` holds only that channel, or nothing when the channel is not set up.
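
`limit` and `page` work together to walk a workspace one page at a time. A minimal sketch of that loop, assuming `curl` and `jq` are installed; `list_all_channel_ids` is a hypothetical name. It sends the same `include_inherited` value on every page, since a cursor resumes only a matching request.

```bash
# Hypothetical helper. Usage: list_all_channel_ids WORKSPACE_ID INCLUDE_INHERITED
# Prints one channel identifier per line, across all pages.
list_all_channel_ids() {
  local workspace=$1 inherited=$2 page="" response
  while :; do
    # The page parameter is added only once a cursor exists.
    response=$(curl -sS --fail -G https://api.anthropic.com/v1/organizations/claude_tag/slack_channels \
      -H 'anthropic-version: 2026-10-21' \
      -H 'anthropic-beta: experimental-claude-tag-2026-10-21' \
      -H "Authorization: Bearer $ANTHROPIC_API_KEY" \
      --data-urlencode "slack_workspace_id=$workspace" \
      --data-urlencode "include_inherited=$inherited" \
      --data-urlencode "limit=100" \
      ${page:+--data-urlencode "page=$page"}) || return 1

    printf '%s' "$response" | jq -r '.data[].id'

    # next_page is null on the last page, which ends the loop.
    page=$(printf '%s' "$response" | jq -r '.next_page // empty')
    [ -n "$page" ] || break
  done
}
```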

### Headers

- `"anthropic-version": optional string`

  The version of the Claude API you want to use.

  Read more about versioning and our version history [here](https://platform.claude.com/docs/en/api/versioning?sdk=http).

- `"anthropic-beta": optional array of AnthropicBeta`

  This endpoint is in beta: requests must send `experimental-claude-tag-2026-10-21` in this header.

  - `string`

  - `"computer-use-2024-10-22"`

  - `"computer-use-2025-01-24"`

  - `"output-128k-2025-02-19"`

  - `"mcp-client-2025-04-04"`

  - `"mcp-client-2025-11-20"`

  - `"dev-full-thinking-2025-05-14"`

  - `"interleaved-thinking-2025-05-14"`

  - `"code-execution-2025-05-22"`

  - `"context-1m-2025-08-07"`

  - `"context-management-2025-06-27"`

  - `"model-context-window-exceeded-2025-08-26"`

  - `"fast-mode-2026-02-01"`

  - `"output-300k-2026-03-24"`

  - `"user-profiles-2026-03-24"`

  - `"user-profiles-2026-08-18"`

  - `"user-profiles-2026-09-04"`

  - `"advisor-tool-2026-03-01"`

  - `"managed-agents-2026-04-01"`

  - `"dreaming-2026-04-21"`

  - `"thinking-token-count-2026-05-13"`

  - `"server-side-fallback-2026-06-01"`

  - `"server-side-fallback-2026-07-01"`

  - `"fallback-credit-2026-06-01"`

  - `"fallback-credit-2026-07-01"`

  - `"agent-memory-2026-07-22"`

  - `"mid-conversation-tool-changes-2026-07-01"`

  - `"compact-2026-01-12"`

  - `"computer-use-2025-11-24"`

  - `"mcp-tunnels-2026-06-22"`

  - `"structured-outputs-2025-11-13"`

  - `"task-budgets-2026-03-13"`

  - `"thinking-display-updates-2026-08-18"`

  - `"mid-conversation-output-config-2026-07-01"`

  - `"thinking-binding-controls-2026-08-01"`

  - `"mid-conversation-system-clear-at-2026-08-21"`

  - `"compact-2026-09-04"`

  - `"inline-tools-2026-09-15"`

  - `"mcp-client-2026-09-15"`

  - `"ce-plugins-2026-09-01"`

  - `"spend-limit-reads-2026-09-26"`

  - `"telemetry-destinations-2026-08-11"`

  - `"webhooks-2026-10-07"`

  - `"admin-user-sign-out-2026-10-08"`

  - `"message-threads-2026-08-12"`

  - `"analytics-usage-cost-2026-08-24"`

  - `"experimental-claude-tag-2026-10-21"`

  - `"admin-ip-allowlist-2026-10-22"`

  - `"ce-claude-code-managed-settings-2026-10-06"`

  - `"ce-connectors-2026-09-16"`

  - `"ce-project-tags-2026-10-09"`

  - `"efs-2026-10-01"`

  - `"google-managed-data-controls-2026-09-01"`

  - `"mcp-client-2026-11-21"`

  - `"platform-efs-attestation-2026-11-05"`

  - `"resumption-2026-10-08"`

  - `"thinking-display-titles-2026-12-01"`

  - `"user-profiles-billing-2026-10-01"`

### Returns

- `data: array of BetaClaudeTagSlackChannel`

  Channels on this page, newest first.

  - `type: "slack_channel"`

  - `id: string`

    The channel's identifier, starting with `slch_`. It stays the same while the channel is set up, with one exception: a channel that is not configured can get a new identifier. A channel that is removed and set up again also gets a new one. The old identifier keeps returning 404; look the channel up by its Slack identifiers to find the new one.

  - `created_at: string`

    Time the channel was set up, by whichever route. It stays the same as long as `id` does.

    format: date-time

  - `settings: BetaClaudeTagSettings`

    What the channel itself stores or, with `include_inherited`, what applies in it. `sources` says which.

    - `enabled: boolean or null`

      Whether Claude is on. The nearest settings level that sets it decides.

    - `environment_id: string or null`

      The environment Claude's sessions run in, starting with `env_`, or the identifier of a self-hosted runner pool, starting with `ccpool_`. The nearest settings level that sets it decides.

    - `guest_policy: BetaClaudeTagGuestPolicy or null`

      What Claude does in a channel while a Slack guest is in it. The nearest settings level that sets it decides.

      - `BetaClaudeTagGuestPolicyAllow object`

        Claude answers in the channel.

        - `type: "allow"`

      - `BetaClaudeTagGuestPolicyRestrict object`

        Claude does not answer in the channel.

        - `type: "restrict"`

      - `BetaClaudeTagGuestPolicyChannelOnly object`

        Claude answers with only the Bundles attached to the channel itself.

        - `type: "channel_only"`

    - `instructions: string or null`

      Instructions for Claude. Instructions add up: the text from every settings level that sets them is joined, broadest first.

    - `model: string or null`

      The model Claude uses: a model identifier or the name of a model line. The nearest settings level that sets it decides. When none does, Claude uses the product's default model.

    - `reply_mode: BetaClaudeTagReplyMode or null`

      How Claude takes part in the channel. Only a channel stores a reply mode, and no settings level passes one on, so it is always null on a workspace. Null on a channel means the channel stores none yet: Claude then follows the reply mode chosen in Slack, or `automatic` if none was chosen. A stored reply mode can be changed but never cleared.

      - `BetaClaudeTagReplyModeAutomatic object`

        Claude reads along and joins in when it can help, and pauses on its own in quiet or busy channels.

        - `type: "automatic"`

      - `BetaClaudeTagReplyModeMentionOnly object`

        Claude replies only when it is @-mentioned.

        - `type: "mention_only"`

      - `BetaClaudeTagReplyModeAlwaysAwake object`

        Like `automatic`, but Claude never pauses on its own. Available where it is enabled for the channel.

        - `type: "always_awake"`

      - `BetaClaudeTagReplyModeThread object`

        Every new top-level message in the channel gets its own reply from Claude, in a thread under it. Available where it is enabled for the channel, and only once Claude has been used in the channel.

        - `type: "thread"`

  - `slack: BetaClaudeTagSlackChannelIdentifiers`

    Slack's own identifiers for the channel.

    - `channel_id: string`

      Slack's identifier for the channel, starting with `C` or `G`, such as `C0456EFGH`.

      minLength: 2, maxLength: 32

    - `workspace_id: string`

      Slack's identifier for the workspace the channel is in, starting with `T`, such as `T0123ABCD`.

      minLength: 2, maxLength: 32

  - `sources: BetaClaudeTagSettingSources`

    For each setting, the settings level its value in `settings` comes from.

    - `enabled: BetaClaudeTagSettingSource or null`

      The settings level `enabled` comes from.

      - `BetaClaudeTagSlackChannelSettingSource object`

        The value comes from the addressed Slack channel itself.

        - `type: "slack_channel"`

        - `slack_channel_id: string`

          The channel's identifier, starting with `slch_`.

      - `BetaClaudeTagSlackWorkspaceSettingSource object`

        The value comes from a Slack workspace of the organization.

        - `type: "slack_workspace"`

        - `slack_workspace_id: string`

          The workspace's identifier, starting with `slws_`.

      - `BetaClaudeTagSlackParentChannelSettingSource object`

        The value comes from the channel that a code channel was started from. A parent channel contributes `instructions` and `environment_id` only.

        - `type: "slack_parent_channel"`

        - `slack_channel_id: string`

          The parent channel's identifier, starting with `slch_`.

      - `BetaClaudeTagSlackDefaultSettingSource object`

        The value comes from the organization's Slack defaults, which have no identifier.

        - `type: "slack_default"`

      - `BetaClaudeTagDefaultSettingSource object`

        No settings level sets a value, and the built-in default applies.

        - `type: "default"`

      - `BetaClaudeTagSlackGridChannelSettingSource object`

        The value comes from the addressed channel as it is set up under another workspace of its Enterprise Grid: a channel shared across the Grid keeps one Slack channel identifier in every workspace that sees it.

        - `type: "slack_grid_channel"`

        - `slack: BetaClaudeTagSlackChannelIdentifiers`

          Slack's own identifiers for the channel under that other workspace.

    - `environment_id: BetaClaudeTagSettingSource or null`

      The settings level `environment_id` comes from.

    - `guest_policy: BetaClaudeTagSettingSource or null`

      The settings level `guest_policy` comes from.

    - `instructions: array of BetaClaudeTagSettingSource`

      Every settings level that contributes text to `instructions`, broadest first, in the order their text is joined. Empty when none does.

      - `BetaClaudeTagSlackChannelSettingSource object`

        The value comes from the addressed Slack channel itself.

      - `BetaClaudeTagSlackWorkspaceSettingSource object`

        The value comes from a Slack workspace of the organization.

      - `BetaClaudeTagSlackParentChannelSettingSource object`

        The value comes from the channel that a code channel was started from. A parent channel contributes `instructions` and `environment_id` only.

      - `BetaClaudeTagSlackDefaultSettingSource object`

        The value comes from the organization's Slack defaults, which have no identifier.

      - `BetaClaudeTagDefaultSettingSource object`

        No settings level sets a value, and the built-in default applies.

      - `BetaClaudeTagSlackGridChannelSettingSource object`

        The value comes from the addressed channel as it is set up under another workspace of its Enterprise Grid: a channel shared across the Grid keeps one Slack channel identifier in every workspace that sees it.

    - `model: BetaClaudeTagSettingSource or null`

      The settings level `model` comes from.

    - `reply_mode: BetaClaudeTagSettingSource or null`

      The settings level `reply_mode` comes from: the channel, when it stores one. With `include_inherited=true` and no stored mode, it is `default`.

  - `updated_at: string`

    Time Claude Tag's record of the channel last changed. It moves on every change to a setting, and can also move when data that no response includes changes. A later value therefore means the channel should be read again, not that a setting changed. Attaching or detaching a Bundle does not by itself move it.

    format: date-time

- `next_page: string or null`

  Cursor for the next page. Null on the last page.
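
One way to use `updated_at` is to compare a saved list response with a fresh one and pick out the channels worth reading again. A minimal sketch, assuming `jq` is installed, both files hold a list response of the shape above, and any differing timestamp counts as later; `channels_to_reread` is a hypothetical name.

```bash
# Hypothetical helper. Usage: channels_to_reread OLD_RESPONSE_FILE NEW_RESPONSE_FILE
# Prints the id of every channel that is new or whose updated_at differs.
channels_to_reread() {
  jq -rn --slurpfile old "$1" --slurpfile new "$2" '
    # Map each previously seen id to its updated_at.
    ($old[0].data | map({key: .id, value: .updated_at}) | from_entries) as $seen
    | $new[0].data[]
    # Assumption: a different timestamp is treated as a later one.
    | select($seen[.id] != .updated_at)
    | .id'
}
```

The output does not prove that a setting changed, and it misses Bundles being attached or detached.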

### Errors

Any method can also return the general [HTTP errors](https://platform.claude.com/docs/en/api/errors?sdk=http).

Each code below is the value of `error.details.error_code` in the response body.

- `api_key_scope_missing` (HTTP status 403)

  The API key lacks the scope the request needs: `read:claude_tag` for a read, `write:claude_tag` for a change.

- `claude_tag_writes_not_enabled` (HTTP status 403)

  Changes through the Claude Tag API are not enabled for the organization.

- `compliance_configuration_restricted` (HTTP status 403)

  The organization's compliance configuration does not let Claude Tag store anything new.

- `organization_level_scoped_api_key_required` (HTTP status 403)

  The credential is not a scoped API key that is bound at the organization level.

### Example

```bash
curl -G https://api.anthropic.com/v1/organizations/claude_tag/slack_channels \
    -H 'anthropic-version: 2026-10-21' \
    -H 'anthropic-beta: experimental-claude-tag-2026-10-21' \
    -H "Authorization: Bearer $ANTHROPIC_API_KEY" \
    -d 'slack_workspace_id=slack_workspace_id'
```

#### Response (200)

```json
{
  "data": [
    {
      "id": "id",
      "created_at": "2019-12-27T18:11:19.117Z",
      "settings": {
        "enabled": true,
        "environment_id": "environment_id",
        "guest_policy": {
          "type": "allow"
        },
        "instructions": "instructions",
        "model": "model",
        "reply_mode": {
          "type": "automatic"
        }
      },
      "slack": {
        "channel_id": "C0456EFGH",
        "workspace_id": "T0123ABCD"
      },
      "sources": {
        "enabled": {
          "slack_channel_id": "slack_channel_id",
          "type": "slack_channel"
        },
        "environment_id": {
          "slack_channel_id": "slack_channel_id",
          "type": "slack_channel"
        },
        "guest_policy": {
          "slack_channel_id": "slack_channel_id",
          "type": "slack_channel"
        },
        "instructions": [
          {
            "slack_channel_id": "slack_channel_id",
            "type": "slack_channel"
          }
        ],
        "model": {
          "slack_channel_id": "slack_channel_id",
          "type": "slack_channel"
        },
        "reply_mode": {
          "slack_channel_id": "slack_channel_id",
          "type": "slack_channel"
        }
      },
      "type": "slack_channel",
      "updated_at": "2019-12-27T18:11:19.117Z"
    }
  ],
  "next_page": "next_page"
}
```

## Get Slack Channel

**GET** `/v1/organizations/claude_tag/slack_channels/{id}`

Get one Slack channel and its settings. By default, `settings` holds what the channel itself stores: a null setting is not set on the channel and is inherited. With `include_inherited=true`, `settings` holds what applies in the channel once the settings levels above it are taken into account; if one of those levels cannot be read, the request fails with 503 rather than resolving against it.

Either way, `sources` names the settings level each value comes from. Use a value's source, not whether the value is null, to tell the channel's own value from an inherited one.
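
One way to make that distinction is to branch on the `type` of the setting's entry in `sources`. A minimal sketch; the helper `setting_origin` and its labels are hypothetical.

```bash
# Hypothetical helper: classify a setting by the `type` of its entry in `sources`.
setting_origin() {
  case "$1" in
    slack_channel)
      echo "own" ;;               # stored on the addressed channel
    slack_workspace|slack_parent_channel|slack_default)
      echo "inherited" ;;
    slack_grid_channel)
      # The addressed channel as set up under another workspace of its Enterprise Grid.
      echo "grid channel" ;;
    default)
      echo "built-in default" ;;  # no settings level sets a value
    *)
      echo "no source" ;;         # null entry or an unrecognized type
  esac
}

setting_origin slack_workspace  # prints "inherited"
```

If `jq` is available, `jq -r '.sources.model.type'` supplies the argument for `model`. `sources.instructions` is an array, so each of its entries is classified separately.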

### Path parameters

- `id: string`

  The channel's identifier, starting with `slch_`.

### Query parameters

- `include_inherited: optional boolean`

  When `true`, `settings` holds what applies in the channel once the settings levels above it are taken into account, and every member of `sources` names the level a value comes from. When `false` or left out, `settings` holds what the channel itself stores.
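
A read of the settings that apply in a channel might look like the sketch below, which keeps the 503 case apart from other failures. The helper `get_effective_channel` and its exit codes are hypothetical.

```bash
# Hypothetical helper: print channel $1 with inherited settings resolved.
# Exit codes (chosen for this sketch): 0 on 200, 75 on 503, 1 otherwise.
get_effective_channel() {
  # -w appends the HTTP status code on a final line of its own.
  response=$(curl -sS -G \
    "https://api.anthropic.com/v1/organizations/claude_tag/slack_channels/$1" \
    -H 'anthropic-version: 2026-10-21' \
    -H 'anthropic-beta: experimental-claude-tag-2026-10-21' \
    -H "Authorization: Bearer $ANTHROPIC_API_KEY" \
    -d 'include_inherited=true' \
    -w '\n%{http_code}') || return 1
  code=$(printf '%s\n' "$response" | tail -n 1)
  body=$(printf '%s\n' "$response" | sed '$d')

  case "$code" in
    200) printf '%s\n' "$body" ;;
    # A settings level could not be read.
    503) return 75 ;;
    *)   printf '%s\n' "$body" >&2; return 1 ;;
  esac
}
```

Call it as `get_effective_channel "$ID"`, where `$ID` is the channel's `slch_` identifier.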

### Headers

- `"anthropic-version": optional string`

  The version of the Claude API you want to use.

  Read more about versioning and our version history [here](https://platform.claude.com/docs/en/api/versioning?sdk=http).

- `"anthropic-beta": optional array of AnthropicBeta`

  This endpoint is in beta: requests must send `experimental-claude-tag-2026-10-21` in this header.

  - `string`

  - `"computer-use-2024-10-22"`

  - `"computer-use-2025-01-24"`

  - `"output-128k-2025-02-19"`

  - `"mcp-client-2025-04-04"`

  - `"mcp-client-2025-11-20"`

  - `"dev-full-thinking-2025-05-14"`

  - `"interleaved-thinking-2025-05-14"`

  - `"code-execution-2025-05-22"`

  - `"context-1m-2025-08-07"`

  - `"context-management-2025-06-27"`

  - `"model-context-window-exceeded-2025-08-26"`

  - `"fast-mode-2026-02-01"`

  - `"output-300k-2026-03-24"`

  - `"user-profiles-2026-03-24"`

  - `"user-profiles-2026-08-18"`

  - `"user-profiles-2026-09-04"`

  - `"advisor-tool-2026-03-01"`

  - `"managed-agents-2026-04-01"`

  - `"dreaming-2026-04-21"`

  - `"thinking-token-count-2026-05-13"`

  - `"server-side-fallback-2026-06-01"`

  - `"server-side-fallback-2026-07-01"`

  - `"fallback-credit-2026-06-01"`

  - `"fallback-credit-2026-07-01"`

  - `"agent-memory-2026-07-22"`

  - `"mid-conversation-tool-changes-2026-07-01"`

  - `"compact-2026-01-12"`

  - `"computer-use-2025-11-24"`

  - `"mcp-tunnels-2026-06-22"`

  - `"structured-outputs-2025-11-13"`

  - `"task-budgets-2026-03-13"`

  - `"thinking-display-updates-2026-08-18"`

  - `"mid-conversation-output-config-2026-07-01"`

  - `"thinking-binding-controls-2026-08-01"`

  - `"mid-conversation-system-clear-at-2026-08-21"`

  - `"compact-2026-09-04"`

  - `"inline-tools-2026-09-15"`

  - `"mcp-client-2026-09-15"`

  - `"ce-plugins-2026-09-01"`

  - `"spend-limit-reads-2026-09-26"`

  - `"telemetry-destinations-2026-08-11"`

  - `"webhooks-2026-10-07"`

  - `"admin-user-sign-out-2026-10-08"`

  - `"message-threads-2026-08-12"`

  - `"analytics-usage-cost-2026-08-24"`

  - `"experimental-claude-tag-2026-10-21"`

  - `"admin-ip-allowlist-2026-10-22"`

  - `"ce-claude-code-managed-settings-2026-10-06"`

  - `"ce-connectors-2026-09-16"`

  - `"ce-project-tags-2026-10-09"`

  - `"efs-2026-10-01"`

  - `"google-managed-data-controls-2026-09-01"`

  - `"mcp-client-2026-11-21"`

  - `"platform-efs-attestation-2026-11-05"`

  - `"resumption-2026-10-08"`

  - `"thinking-display-titles-2026-12-01"`

  - `"user-profiles-billing-2026-10-01"`

### Returns

- `BetaClaudeTagSlackChannel object`

  A Slack channel set up for Claude Tag, with the settings it stores or, with `include_inherited`, the settings that apply in it.

  - `type: "slack_channel"`

  - `id: string`

    The channel's identifier, starting with `slch_`. It does not change for as long as the channel is set up, with one exception: a channel that is not configured can get a new identifier. A channel that is removed and set up again also gets a new identifier. The old identifier keeps returning 404; look the channel up by its Slack identifiers to find the new one.

  - `created_at: string`

    Time the channel was set up, by whichever route. It stays the same for as long as `id` does.

    format: date-time

  - `settings: BetaClaudeTagSettings`

    What the channel itself stores or, with `include_inherited`, what applies in it. `sources` says which.

    - `enabled: boolean or null`

      Whether Claude is on. The nearest settings level that sets it decides.

    - `environment_id: string or null`

      The environment Claude's sessions run in: the identifier of an environment, starting with `env_`, or of a self-hosted runner pool, starting with `ccpool_`. The nearest settings level that sets it decides.

    - `guest_policy: BetaClaudeTagGuestPolicy or null`

      What Claude does in a channel while a Slack guest is in it. The nearest settings level that sets it decides.

      - `BetaClaudeTagGuestPolicyAllow object`

        Claude answers in the channel.

        - `type: "allow"`

      - `BetaClaudeTagGuestPolicyRestrict object`

        Claude does not answer in the channel.

        - `type: "restrict"`

      - `BetaClaudeTagGuestPolicyChannelOnly object`

        Claude answers with only the Bundles attached to the channel itself.

        - `type: "channel_only"`

    - `instructions: string or null`

      Instructions for Claude. Instructions add up: the text from every settings level that sets them is joined, broadest first.

    - `model: string or null`

      The model Claude uses: a model identifier or the name of a model line. The nearest settings level that sets it decides. When none does, Claude uses the product's default model.

    - `reply_mode: BetaClaudeTagReplyMode or null`

      How Claude takes part in the channel. Only a channel stores a reply mode, and no settings level passes one on, so it is always null on a workspace. Null on a channel means the channel stores none yet: Claude then follows the reply mode chosen in Slack if there is one, and `automatic` otherwise. A stored reply mode can be changed but never cleared.

      - `BetaClaudeTagReplyModeAutomatic object`

        Claude reads along and joins in when it can help, and pauses on its own in quiet or busy channels.

        - `type: "automatic"`

      - `BetaClaudeTagReplyModeMentionOnly object`

        Claude replies only when it is @-mentioned.

        - `type: "mention_only"`

      - `BetaClaudeTagReplyModeAlwaysAwake object`

        Like `automatic`, but Claude never pauses on its own. Available where it is enabled for the channel.

        - `type: "always_awake"`

      - `BetaClaudeTagReplyModeThread object`

        Every new top-level message in the channel gets its own reply from Claude, in a thread under it. Available where it is enabled for the channel, and only once Claude has been used in the channel.

        - `type: "thread"`

  - `slack: BetaClaudeTagSlackChannelIdentifiers`

    Slack's own identifiers for the channel.

    - `channel_id: string`

      Slack's identifier for the channel, starting with `C` or `G`, such as `C0456EFGH`.

      minLength: 2, maxLength: 32

    - `workspace_id: string`

      Slack's identifier for the workspace the channel is in, starting with `T`, such as `T0123ABCD`.

      minLength: 2, maxLength: 32

  - `sources: BetaClaudeTagSettingSources`

    For each setting, the settings level its value in `settings` comes from.

    - `enabled: BetaClaudeTagSettingSource or null`

      The settings level `enabled` comes from.

      - `BetaClaudeTagSlackChannelSettingSource object`

        The value comes from the addressed Slack channel itself.

        - `type: "slack_channel"`

        - `slack_channel_id: string`

          The channel's identifier, starting with `slch_`.

      - `BetaClaudeTagSlackWorkspaceSettingSource object`

        The value comes from a Slack workspace of the organization.

        - `type: "slack_workspace"`

        - `slack_workspace_id: string`

          The workspace's identifier, starting with `slws_`.

      - `BetaClaudeTagSlackParentChannelSettingSource object`

        The value comes from the channel that a code channel was started from. A parent channel contributes `instructions` and `environment_id` only.

        - `type: "slack_parent_channel"`

        - `slack_channel_id: string`

          The parent channel's identifier, starting with `slch_`.

      - `BetaClaudeTagSlackDefaultSettingSource object`

        The value comes from the organization's Slack defaults, which have no identifier.

        - `type: "slack_default"`

      - `BetaClaudeTagDefaultSettingSource object`

        No settings level sets a value, and the built-in default applies.

        - `type: "default"`

      - `BetaClaudeTagSlackGridChannelSettingSource object`

        The value comes from the addressed channel as it is set up under another workspace of its Enterprise Grid: a channel shared across the Grid keeps one Slack channel identifier in every workspace that sees it.

        - `type: "slack_grid_channel"`

        - `slack: BetaClaudeTagSlackChannelIdentifiers`

          Slack's own identifiers for the channel under that other workspace.

    - `environment_id: BetaClaudeTagSettingSource or null`

      The settings level `environment_id` comes from.

    - `guest_policy: BetaClaudeTagSettingSource or null`

      The settings level `guest_policy` comes from.

    - `instructions: array of BetaClaudeTagSettingSource`

      Every settings level that contributes text to `instructions`, broadest first, in the order their text is joined. Empty when none does.

      - `BetaClaudeTagSlackChannelSettingSource object`

        The value comes from the addressed Slack channel itself.

      - `BetaClaudeTagSlackWorkspaceSettingSource object`

        The value comes from a Slack workspace of the organization.

      - `BetaClaudeTagSlackParentChannelSettingSource object`

        The value comes from the channel that a code channel was started from. A parent channel contributes `instructions` and `environment_id` only.

      - `BetaClaudeTagSlackDefaultSettingSource object`

        The value comes from the organization's Slack defaults, which have no identifier.

      - `BetaClaudeTagDefaultSettingSource object`

        No settings level sets a value, and the built-in default applies.

      - `BetaClaudeTagSlackGridChannelSettingSource object`

        The value comes from the addressed channel as it is set up under another workspace of its Enterprise Grid: a channel shared across the Grid keeps one Slack channel identifier in every workspace that sees it.

    - `model: BetaClaudeTagSettingSource or null`

      The settings level `model` comes from.

    - `reply_mode: BetaClaudeTagSettingSource or null`

      The settings level `reply_mode` comes from: the channel, when it stores one. With `include_inherited=true` and no stored mode, the source is `default`.

  - `updated_at: string`

    Time Claude Tag's record of the channel last changed. It moves on every change to a setting, and it can also move when data that no response includes changes. A later value therefore means the channel should be read again, not that a setting changed. Attaching or detaching a Bundle does not by itself move it.

    format: date-time
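
The fields above combine settings levels in two ways: most settings take the nearest level that sets them, while `instructions` joins every level's text, broadest first. A minimal model of both rules, shown for a workspace and a channel, with an empty string for null and the instruction texts listed one per line in the order they are joined; both helpers are hypothetical and only illustrate what `include_inherited=true` resolves on the server.

```bash
# Both hypothetical helpers take one value per level, broadest first.
# The calls below pass a workspace, then a channel; "" stands for null.

# Nearest level wins: keep the last non-empty value.
nearest_value() {
  result=""
  for value in "$@"; do
    if [ -n "$value" ]; then result=$value; fi
  done
  printf '%s\n' "$result"
}

# Instructions add up: emit every non-empty value in order.
join_instructions() {
  for value in "$@"; do
    if [ -n "$value" ]; then printf '%s\n' "$value"; fi
  done
}

nearest_value false ""    # prints "false": the workspace decides
nearest_value false true  # prints "true": the channel decides
join_instructions "Be concise." "Link the ticket."
```

`reply_mode` follows neither rule, because no settings level passes it on.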

### Errors

Any method can also return the general [HTTP errors](https://platform.claude.com/docs/en/api/errors?sdk=http).

Each code below is the value of `error.details.error_code` in the response body.

- `api_key_scope_missing` (HTTP status 403)

  The API key lacks the scope the request needs: `read:claude_tag` for a read, `write:claude_tag` for a change.

- `claude_tag_writes_not_enabled` (HTTP status 403)

  Changes through the Claude Tag API are not enabled for the organization.

- `compliance_configuration_restricted` (HTTP status 403)

  The organization's compliance configuration does not let Claude Tag store anything new.

- `organization_level_scoped_api_key_required` (HTTP status 403)

  The credential is not a scoped API key that is bound at the organization level.

### Example

```bash
curl "https://api.anthropic.com/v1/organizations/claude_tag/slack_channels/$ID" \
    -H 'anthropic-version: 2026-10-21' \
    -H 'anthropic-beta: experimental-claude-tag-2026-10-21' \
    -H "Authorization: Bearer $ANTHROPIC_API_KEY"
```

#### Response (200)

```json
{
  "id": "id",
  "created_at": "2019-12-27T18:11:19.117Z",
  "settings": {
    "enabled": true,
    "environment_id": "environment_id",
    "guest_policy": {
      "type": "allow"
    },
    "instructions": "instructions",
    "model": "model",
    "reply_mode": {
      "type": "automatic"
    }
  },
  "slack": {
    "channel_id": "C0456EFGH",
    "workspace_id": "T0123ABCD"
  },
  "sources": {
    "enabled": {
      "slack_channel_id": "slack_channel_id",
      "type": "slack_channel"
    },
    "environment_id": {
      "slack_channel_id": "slack_channel_id",
      "type": "slack_channel"
    },
    "guest_policy": {
      "slack_channel_id": "slack_channel_id",
      "type": "slack_channel"
    },
    "instructions": [
      {
        "slack_channel_id": "slack_channel_id",
        "type": "slack_channel"
      }
    ],
    "model": {
      "slack_channel_id": "slack_channel_id",
      "type": "slack_channel"
    },
    "reply_mode": {
      "slack_channel_id": "slack_channel_id",
      "type": "slack_channel"
    }
  },
  "type": "slack_channel",
  "updated_at": "2019-12-27T18:11:19.117Z"
}
```

## Update Slack Channel

**POST** `/v1/organizations/claude_tag/slack_channels/{id}`

Change the settings a Slack channel stores. The update is partial: a setting left out is unchanged, and a setting sent as null is cleared, so the channel inherits it. The exception is `reply_mode`, which null never clears. If any value is refused, no setting in the request is stored. A group direct message takes no settings and returns 400.
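
A single request can set one value, clear another and leave the rest alone. A minimal sketch; the helpers `update_channel_settings` and `enable_and_inherit_model` are hypothetical names.

```bash
# Hypothetical helper: send the JSON object $2 as the `settings` of channel $1.
update_channel_settings() {
  curl -sS "https://api.anthropic.com/v1/organizations/claude_tag/slack_channels/$1" \
    -H 'Content-Type: application/json' \
    -H 'anthropic-version: 2026-10-21' \
    -H 'anthropic-beta: experimental-claude-tag-2026-10-21' \
    -H "Authorization: Bearer $ANTHROPIC_API_KEY" \
    -d "{\"settings\": $2}"
}

# Hypothetical helper showing the three cases of a partial update:
#   enabled: true  -> stored on the channel
#   model: null    -> cleared, so the channel inherits it
#   anything else  -> left out, so unchanged
enable_and_inherit_model() {
  update_channel_settings "$1" '{"enabled": true, "model": null}'
}
```

Call it as `enable_and_inherit_model "$ID"`. Sending both changes in one request means neither is stored if either is refused.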

### Path parameters

- `id: string`

  The channel's identifier, starting with `slch_`.

### Headers

- `"anthropic-version": optional string`

  The version of the Claude API you want to use.

  Read more about versioning and our version history [here](https://platform.claude.com/docs/en/api/versioning?sdk=http).

- `"anthropic-beta": optional array of AnthropicBeta`

  This endpoint is in beta: requests must send `experimental-claude-tag-2026-10-21` in this header.

  - `string`

  - `"computer-use-2024-10-22"`

  - `"computer-use-2025-01-24"`

  - `"output-128k-2025-02-19"`

  - `"mcp-client-2025-04-04"`

  - `"mcp-client-2025-11-20"`

  - `"dev-full-thinking-2025-05-14"`

  - `"interleaved-thinking-2025-05-14"`

  - `"code-execution-2025-05-22"`

  - `"context-1m-2025-08-07"`

  - `"context-management-2025-06-27"`

  - `"model-context-window-exceeded-2025-08-26"`

  - `"fast-mode-2026-02-01"`

  - `"output-300k-2026-03-24"`

  - `"user-profiles-2026-03-24"`

  - `"user-profiles-2026-08-18"`

  - `"user-profiles-2026-09-04"`

  - `"advisor-tool-2026-03-01"`

  - `"managed-agents-2026-04-01"`

  - `"dreaming-2026-04-21"`

  - `"thinking-token-count-2026-05-13"`

  - `"server-side-fallback-2026-06-01"`

  - `"server-side-fallback-2026-07-01"`

  - `"fallback-credit-2026-06-01"`

  - `"fallback-credit-2026-07-01"`

  - `"agent-memory-2026-07-22"`

  - `"mid-conversation-tool-changes-2026-07-01"`

  - `"compact-2026-01-12"`

  - `"computer-use-2025-11-24"`

  - `"mcp-tunnels-2026-06-22"`

  - `"structured-outputs-2025-11-13"`

  - `"task-budgets-2026-03-13"`

  - `"thinking-display-updates-2026-08-18"`

  - `"mid-conversation-output-config-2026-07-01"`

  - `"thinking-binding-controls-2026-08-01"`

  - `"mid-conversation-system-clear-at-2026-08-21"`

  - `"compact-2026-09-04"`

  - `"inline-tools-2026-09-15"`

  - `"mcp-client-2026-09-15"`

  - `"ce-plugins-2026-09-01"`

  - `"spend-limit-reads-2026-09-26"`

  - `"telemetry-destinations-2026-08-11"`

  - `"webhooks-2026-10-07"`

  - `"admin-user-sign-out-2026-10-08"`

  - `"message-threads-2026-08-12"`

  - `"analytics-usage-cost-2026-08-24"`

  - `"experimental-claude-tag-2026-10-21"`

  - `"admin-ip-allowlist-2026-10-22"`

  - `"ce-claude-code-managed-settings-2026-10-06"`

  - `"ce-connectors-2026-09-16"`

  - `"ce-project-tags-2026-10-09"`

  - `"efs-2026-10-01"`

  - `"google-managed-data-controls-2026-09-01"`

  - `"mcp-client-2026-11-21"`

  - `"platform-efs-attestation-2026-11-05"`

  - `"resumption-2026-10-08"`

  - `"thinking-display-titles-2026-12-01"`

  - `"user-profiles-billing-2026-10-01"`

### Body parameters

- `settings: BetaClaudeTagSettingsUpdate`

  The settings to change.

  - `enabled: optional boolean or null`

    Whether Claude is on. `true` on a channel turns Claude on in it even when its workspace stores `false`. Null clears it.

  - `environment_id: optional string or null`

    The environment Claude's sessions run in: the identifier of an active environment of the organization, starting with `env_`, or of a self-hosted runner pool of the organization that every member may use, starting with `ccpool_`. Null clears it.

    minLength: 1, maxLength: 64

  - `guest_policy: optional BetaClaudeTagGuestPolicy or null`

    What Claude does in a channel while a Slack guest is in it. Null clears it.

    - `BetaClaudeTagGuestPolicyAllow object`

      Claude answers in the channel.

      - `type: "allow"`

    - `BetaClaudeTagGuestPolicyRestrict object`

      Claude does not answer in the channel.

      - `type: "restrict"`

    - `BetaClaudeTagGuestPolicyChannelOnly object`

      Claude answers with only the Bundles attached to the channel itself.

      - `type: "channel_only"`

  - `instructions: optional string or null`

    Instructions for Claude, up to 8,192 characters after leading and trailing white space is trimmed. Null or blank text clears them.

  - `model: optional string or null`

    The model Claude uses: the identifier of a model, or the name of a model line, that the organization is entitled to for Claude Tag. Null clears it.

    minLength: 1, maxLength: 128

  - `reply_mode: optional BetaClaudeTagReplyMode or null`

    How Claude takes part in the channel: `automatic`, `mention_only`, `always_awake` or `thread`. Only a channel takes a reply mode: a workspace update that sends a value is refused, and one that sends null changes nothing.

    A stored reply mode can be changed but never cleared. Null sent to a channel that stores no reply mode changes nothing, and null sent to a channel that stores one is refused. To get Claude's default behavior, send `automatic`.

    - `BetaClaudeTagReplyModeAutomatic object`

      Claude reads along and joins in when it can help, and pauses on its own in quiet or busy channels.

      - `type: "automatic"`

    - `BetaClaudeTagReplyModeMentionOnly object`

      Claude replies only when it is @-mentioned.

      - `type: "mention_only"`

    - `BetaClaudeTagReplyModeAlwaysAwake object`

      Like `automatic`, but Claude never pauses on its own. Available where it is enabled for the channel.

      - `type: "always_awake"`

    - `BetaClaudeTagReplyModeThread object`

      Every new top-level message in the channel gets its own reply from Claude, in a thread under it. Available where it is enabled for the channel, and only once Claude has been used in the channel.

      - `type: "thread"`
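
The rules for `reply_mode` differ from those of the other settings and can be summarized as a decision function. A minimal sketch; the helper `reply_mode_outcome` is hypothetical, and it assumes the mode sent is available for the channel, ignoring the conditions on `always_awake` and `thread`.

```bash
# Hypothetical helper: predict what an update does with `reply_mode`.
#   $1: "channel" or "workspace"
#   $2: the stored mode, or "" when none is stored
#   $3: the mode sent, or "null"
# Assumption: the mode sent is available for the channel.
reply_mode_outcome() {
  target=$1
  stored=$2
  sent=$3
  if [ "$sent" = "null" ]; then
    # Null never clears: it is refused only by a channel that stores a mode.
    if [ "$target" = "channel" ] && [ -n "$stored" ]; then
      echo "refused"
    else
      echo "unchanged"
    fi
  elif [ "$target" = "workspace" ]; then
    echo "refused"  # only a channel takes a reply mode
  else
    echo "stored"
  fi
}

reply_mode_outcome channel mention_only null       # prints "refused"
reply_mode_outcome channel mention_only automatic  # prints "stored"
```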

### Returns

- `BetaClaudeTagSlackChannel object`

  A Slack channel set up for Claude Tag, with the settings it stores or, with `include_inherited`, the settings that apply in it.

  - `type: "slack_channel"`

  - `id: string`

    The channel's identifier, starting with `slch_`. It does not change for as long as the channel is set up, with one exception: a channel that is not configured can get a new identifier. A channel that is removed and set up again also gets a new identifier. The old identifier keeps returning 404; look the channel up by its Slack identifiers to find the new one.

  - `created_at: string`

    Time the channel was set up, by whichever route. It stays the same for as long as `id` does.

    format: date-time

  - `settings: BetaClaudeTagSettings`

    What the channel itself stores or, with `include_inherited`, what applies in it. `sources` says which.

    - `enabled: boolean or null`

      Whether Claude is on. The nearest settings level that sets it decides.

    - `environment_id: string or null`

      The environment Claude's sessions run in: the identifier of an environment, starting with `env_`, or of a self-hosted runner pool, starting with `ccpool_`. The nearest settings level that sets it decides.

    - `guest_policy: BetaClaudeTagGuestPolicy or null`

      What Claude does in a channel while a Slack guest is in it. The nearest settings level that sets it decides.

      - `BetaClaudeTagGuestPolicyAllow object`

        Claude answers in the channel.

        - `type: "allow"`

      - `BetaClaudeTagGuestPolicyRestrict object`

        Claude does not answer in the channel.

        - `type: "restrict"`

      - `BetaClaudeTagGuestPolicyChannelOnly object`

        Claude answers with only the Bundles attached to the channel itself.

        - `type: "channel_only"`

    - `instructions: string or null`

      Instructions for Claude. Instructions add up: the text from every settings level that sets them is joined, broadest first.

    - `model: string or null`

      The model Claude uses: a model identifier or the name of a model line. The nearest settings level that sets it decides. When none does, Claude uses the product's default model.

    - `reply_mode: BetaClaudeTagReplyMode or null`

      How Claude takes part in the channel. Only a channel stores a reply mode, and no settings level passes one on, so it is always null on a workspace. Null on a channel means the channel stores none yet: Claude then follows the reply mode chosen in Slack if there is one, and `automatic` otherwise. A stored reply mode can be changed but never cleared.

      - `BetaClaudeTagReplyModeAutomatic object`

        Claude reads along and joins in when it can help, and pauses on its own in quiet or busy channels.

        - `type: "automatic"`

      - `BetaClaudeTagReplyModeMentionOnly object`

        Claude replies only when it is @-mentioned.

        - `type: "mention_only"`

      - `BetaClaudeTagReplyModeAlwaysAwake object`

        Like `automatic`, but Claude never pauses on its own. Available where it is enabled for the channel.

        - `type: "always_awake"`

      - `BetaClaudeTagReplyModeThread object`

        Every new top-level message in the channel gets its own reply from Claude, in a thread under it. Available where it is enabled for the channel, and only once Claude has been used in the channel.

        - `type: "thread"`

  - `slack: BetaClaudeTagSlackChannelIdentifiers`

    Slack's own identifiers for the channel.

    - `channel_id: string`

      Slack's identifier for the channel, starting with `C` or `G`, such as `C0456EFGH`.

      minLength: 2, maxLength: 32

    - `workspace_id: string`

      Slack's identifier for the workspace the channel is in, starting with `T`, such as `T0123ABCD`.

      minLength: 2, maxLength: 32

  - `sources: BetaClaudeTagSettingSources`

    For each setting, the settings level its value in `settings` comes from.

    - `enabled: BetaClaudeTagSettingSource or null`

      The settings level `enabled` comes from.

      - `BetaClaudeTagSlackChannelSettingSource object`

        The value comes from the addressed Slack channel itself.

        - `type: "slack_channel"`

        - `slack_channel_id: string`

          The channel's identifier, starting with `slch_`.

      - `BetaClaudeTagSlackWorkspaceSettingSource object`

        The value comes from a Slack workspace of the organization.

        - `type: "slack_workspace"`

        - `slack_workspace_id: string`

          The workspace's identifier, starting with `slws_`.

      - `BetaClaudeTagSlackParentChannelSettingSource object`

        The value comes from the channel that a code channel was started from. A parent channel contributes `instructions` and `environment_id` only.

        - `type: "slack_parent_channel"`

        - `slack_channel_id: string`

          The parent channel's identifier, starting with `slch_`.

      - `BetaClaudeTagSlackDefaultSettingSource object`

        The value comes from the organization's Slack defaults, which have no identifier.

        - `type: "slack_default"`

      - `BetaClaudeTagDefaultSettingSource object`

        No settings level sets a value, and the built-in default applies.

        - `type: "default"`

      - `BetaClaudeTagSlackGridChannelSettingSource object`

        The value comes from the addressed channel as it is set up under another workspace of its Enterprise Grid: a channel shared across the Grid keeps one Slack channel identifier in every workspace that sees it.

        - `type: "slack_grid_channel"`

        - `slack: BetaClaudeTagSlackChannelIdentifiers`

          Slack's own identifiers for the channel under that other workspace.

    - `environment_id: BetaClaudeTagSettingSource or null`

      The settings level `environment_id` comes from.

    - `guest_policy: BetaClaudeTagSettingSource or null`

      The settings level `guest_policy` comes from.

    - `instructions: array of BetaClaudeTagSettingSource`

      Every settings level that contributes text to `instructions`, broadest first, in the order their text is joined. Empty when none does.

      - `BetaClaudeTagSlackChannelSettingSource object`

        The value comes from the addressed Slack channel itself.

      - `BetaClaudeTagSlackWorkspaceSettingSource object`

        The value comes from a Slack workspace of the organization.

      - `BetaClaudeTagSlackParentChannelSettingSource object`

        The value comes from the channel that a code channel was started from. A parent channel contributes `instructions` and `environment_id` only.

      - `BetaClaudeTagSlackDefaultSettingSource object`

        The value comes from the organization's Slack defaults, which have no identifier.

      - `BetaClaudeTagDefaultSettingSource object`

        No settings level sets a value, and the built-in default applies.

      - `BetaClaudeTagSlackGridChannelSettingSource object`

        The value comes from the addressed channel as it is set up under another workspace of its Enterprise Grid: a channel shared across the Grid keeps one Slack channel identifier in every workspace that sees it.

    - `model: BetaClaudeTagSettingSource or null`

      The settings level `model` comes from.

    - `reply_mode: BetaClaudeTagSettingSource or null`

      The settings level `reply_mode` comes from: the channel, when it stores one. With `include_inherited=true` and no stored mode, the source is `default`.

  - `updated_at: string`

    Time Claude Tag's record of the channel last changed. It moves on every change to a setting, and it can also move when data that no response includes changes. A later value therefore means the channel should be read again, not that a setting changed. Attaching or detaching a Bundle does not by itself move it.

    format: date-time
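
Because `updated_at` can move without any setting changing, a caller that tracks changes would compare `settings` as well. A minimal sketch, assuming both reads left `include_inherited` out and both `settings` objects were serialized the same way; the helper `classify_change` is hypothetical.

```bash
# Hypothetical helper: compare two reads of the same channel.
#   $1, $2: old and new updated_at
#   $3, $4: old and new settings
# Assumption: both settings values are serialized identically (same key order).
classify_change() {
  if [ "$1" = "$2" ]; then
    echo "record unchanged"
  elif [ "$3" = "$4" ]; then
    echo "record moved, settings unchanged"
  else
    echo "settings changed"
  fi
}

# Illustrative values only.
classify_change 2019-12-27T18:11:19.117Z 2019-12-28T09:00:00.000Z \
  '{"enabled":true}' '{"enabled":true}'  # prints "record moved, settings unchanged"
```

If `jq` is available, `jq -cS '.settings'` gives a compact form with sorted keys that is safe to compare as a string.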

### Errors

Any method can also return the general [HTTP errors](https://platform.claude.com/docs/en/api/errors?sdk=http).

Each code below is the value of `error.details.error_code` in the response body.

- `api_key_scope_missing` (HTTP status 403)

  The API key lacks the scope the request needs: `read:claude_tag` for a read, `write:claude_tag` for a change.

- `claude_tag_writes_not_enabled` (HTTP status 403)

  Changes through the Claude Tag API are not enabled for the organization.

- `compliance_configuration_restricted` (HTTP status 403)

  The organization's compliance configuration does not let Claude Tag store anything new.

- `organization_level_scoped_api_key_required` (HTTP status 403)

  The credential is not a scoped API key that is bound at the organization level.

- `environment_not_found` (HTTP status 404)

  `settings.environment_id` names no environment within the organization's reach.

- `slack_channel_set_up_environment_not_found` (HTTP status 404)

  `settings.environment_id` names no environment within the organization's reach, and the request had already set the channel up. The channel stays set up with every setting unset.

- `slack_channel_set_up_settings_conflict` (HTTP status 409)

  The request set the channel up, and something else then changed or removed it. None of `settings` was stored.
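
The last three codes leave the channel in different states, so the next request differs for each. A minimal sketch; the helper `recovery_step` and the steps it suggests are assumptions drawn from the descriptions above, not prescribed behavior.

```bash
# Hypothetical helper: suggest the next step after a refused write.
# Assumption: the steps below are one reasonable reading of each code.
recovery_step() {
  case "$1" in
    environment_not_found)
      echo "fix environment_id and resend" ;;
    slack_channel_set_up_environment_not_found)
      # The channel now exists with every setting unset.
      echo "fix environment_id and update the channel" ;;
    slack_channel_set_up_settings_conflict)
      # The channel may have been changed or removed in the meantime.
      echo "read the channel again before resending" ;;
    *)
      echo "no specific recovery step" ;;
  esac
}

recovery_step slack_channel_set_up_settings_conflict  # prints "read the channel again before resending"
```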

### Example

```bash
curl "https://api.anthropic.com/v1/organizations/claude_tag/slack_channels/$ID" \
    -H 'Content-Type: application/json' \
    -H 'anthropic-version: 2026-10-21' \
    -H 'anthropic-beta: experimental-claude-tag-2026-10-21' \
    -H "Authorization: Bearer $ANTHROPIC_API_KEY" \
    -d '{
          "settings": {}
        }'
```

#### Response (200)

```json
{
  "id": "id",
  "created_at": "2019-12-27T18:11:19.117Z",
  "settings": {
    "enabled": true,
    "environment_id": "environment_id",
    "guest_policy": {
      "type": "allow"
    },
    "instructions": "instructions",
    "model": "model",
    "reply_mode": {
      "type": "automatic"
    }
  },
  "slack": {
    "channel_id": "C0456EFGH",
    "workspace_id": "T0123ABCD"
  },
  "sources": {
    "enabled": {
      "slack_channel_id": "slack_channel_id",
      "type": "slack_channel"
    },
    "environment_id": {
      "slack_channel_id": "slack_channel_id",
      "type": "slack_channel"
    },
    "guest_policy": {
      "slack_channel_id": "slack_channel_id",
      "type": "slack_channel"
    },
    "instructions": [
      {
        "slack_channel_id": "slack_channel_id",
        "type": "slack_channel"
      }
    ],
    "model": {
      "slack_channel_id": "slack_channel_id",
      "type": "slack_channel"
    },
    "reply_mode": {
      "slack_channel_id": "slack_channel_id",
      "type": "slack_channel"
    }
  },
  "type": "slack_channel",
  "updated_at": "2019-12-27T18:11:19.117Z"
}
```

## Remove Slack Channel

**DELETE** `/v1/organizations/claude_tag/slack_channels/{id}`

Remove a Slack channel from Claude Tag. This immediately deletes the channel's stored settings and its Bundle Targets, and then deletes, in the background, the channel's sessions and their transcripts, its memory, its routines and the artifacts published from it. None of this can be restored. The channel in Slack and its messages are unchanged.

While `enabled` resolves to `true` for the channel (the value a read with `include_inherited=true` returns), the request is refused with 400 and `error.details.error_code` `slack_channel_enabled`: set `enabled` to `false` on the channel first. This check guards against removing a channel in use by mistake. It is not a way to keep Claude out: the removal deletes the channel's own `enabled: false` along with its other settings, so the channel inherits again, and Claude's next use of it can set it up anew with a new identifier.

The identifier returns 404 as soon as the request returns, so a repeated removal returns 404. A group direct message returns 400, and so does a channel that holds configuration this API does not manage.
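
Removing a channel where Claude is on therefore takes two requests: an update, then the removal. A minimal sketch that stops if the update fails; the helpers `claude_tag_curl` and `remove_channel` are hypothetical names.

```bash
# Hypothetical helper: curl with the shared headers.
# --fail makes curl exit non-zero on an HTTP status of 400 or above.
claude_tag_curl() {
  curl -sS --fail \
    -H 'anthropic-version: 2026-10-21' \
    -H 'anthropic-beta: experimental-claude-tag-2026-10-21' \
    -H "Authorization: Bearer $ANTHROPIC_API_KEY" \
    "$@"
}

# Hypothetical helper: turn Claude off in channel $1, then remove the channel.
remove_channel() {
  url="https://api.anthropic.com/v1/organizations/claude_tag/slack_channels/$1"

  # Step 1: store enabled: false so the removal is not refused with slack_channel_enabled.
  claude_tag_curl "$url" \
    -H 'Content-Type: application/json' \
    -d '{"settings": {"enabled": false}}' > /dev/null || return 1

  # Step 2: remove the channel. This cannot be undone.
  claude_tag_curl -X DELETE "$url"
}
```

Call it as `remove_channel "$ID"`. Chaining the two requests bypasses the guard against removing a channel in use, so a script would likely ask for confirmation first.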

### Path parameters

- `id: string`

  The channel's identifier, starting with `slch_`.

### Headers

- `"anthropic-version": optional string`

  The version of the Claude API you want to use.

  Read more about versioning and our version history [here](https://platform.claude.com/docs/en/api/versioning?sdk=http).

- `"anthropic-beta": optional array of AnthropicBeta`

  This endpoint is in beta: requests must send `experimental-claude-tag-2026-10-21` in this header.

  - `string`

  - `"computer-use-2024-10-22"`

  - `"computer-use-2025-01-24"`

  - `"output-128k-2025-02-19"`

  - `"mcp-client-2025-04-04"`

  - `"mcp-client-2025-11-20"`

  - `"dev-full-thinking-2025-05-14"`

  - `"interleaved-thinking-2025-05-14"`

  - `"code-execution-2025-05-22"`

  - `"context-1m-2025-08-07"`

  - `"context-management-2025-06-27"`

  - `"model-context-window-exceeded-2025-08-26"`

  - `"fast-mode-2026-02-01"`

  - `"output-300k-2026-03-24"`

  - `"user-profiles-2026-03-24"`

  - `"user-profiles-2026-08-18"`

  - `"user-profiles-2026-09-04"`

  - `"advisor-tool-2026-03-01"`

  - `"managed-agents-2026-04-01"`

  - `"dreaming-2026-04-21"`

  - `"thinking-token-count-2026-05-13"`

  - `"server-side-fallback-2026-06-01"`

  - `"server-side-fallback-2026-07-01"`

  - `"fallback-credit-2026-06-01"`

  - `"fallback-credit-2026-07-01"`

  - `"agent-memory-2026-07-22"`

  - `"mid-conversation-tool-changes-2026-07-01"`

  - `"compact-2026-01-12"`

  - `"computer-use-2025-11-24"`

  - `"mcp-tunnels-2026-06-22"`

  - `"structured-outputs-2025-11-13"`

  - `"task-budgets-2026-03-13"`

  - `"thinking-display-updates-2026-08-18"`

  - `"mid-conversation-output-config-2026-07-01"`

  - `"thinking-binding-controls-2026-08-01"`

  - `"mid-conversation-system-clear-at-2026-08-21"`

  - `"compact-2026-09-04"`

  - `"inline-tools-2026-09-15"`

  - `"mcp-client-2026-09-15"`

  - `"ce-plugins-2026-09-01"`

  - `"spend-limit-reads-2026-09-26"`

  - `"telemetry-destinations-2026-08-11"`

  - `"webhooks-2026-10-07"`

  - `"admin-user-sign-out-2026-10-08"`

  - `"message-threads-2026-08-12"`

  - `"analytics-usage-cost-2026-08-24"`

  - `"experimental-claude-tag-2026-10-21"`

  - `"admin-ip-allowlist-2026-10-22"`

  - `"ce-claude-code-managed-settings-2026-10-06"`

  - `"ce-connectors-2026-09-16"`

  - `"ce-project-tags-2026-10-09"`

  - `"efs-2026-10-01"`

  - `"google-managed-data-controls-2026-09-01"`

  - `"mcp-client-2026-11-21"`

  - `"platform-efs-attestation-2026-11-05"`

  - `"resumption-2026-10-08"`

  - `"thinking-display-titles-2026-12-01"`

  - `"user-profiles-billing-2026-10-01"`

### Returns

- `BetaClaudeTagDeletedSlackChannel object`

  Confirms that a Slack channel was removed from Claude Tag.

  - `type: "slack_channel_deleted"`

  - `slack_channel_id: string`

    The removed channel's identifier, starting with `slch_`.

  - `id: string`

    **Deprecated**: Use `slack_channel_id` instead, which always has the same value as `id`.

    The removed channel's identifier.

### Errors

Any method can also return the general [HTTP errors](https://platform.claude.com/docs/en/api/errors?sdk=http).

Each code below is the value of `error.details.error_code` in the response body.

- `api_key_scope_missing` (HTTP status 403)

  The API key lacks the scope the request needs: `read:claude_tag` for a read, `write:claude_tag` for a change.

- `claude_tag_writes_not_enabled` (HTTP status 403)

  Changes through the Claude Tag API are not enabled for the organization.

- `compliance_configuration_restricted` (HTTP status 403)

  The organization's compliance configuration does not let Claude Tag store anything new.

- `organization_level_scoped_api_key_required` (HTTP status 403)

  The credential is not a scoped API key that is bound at the organization level.

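- `slack_channel_enabled` (HTTP status 400)

  `enabled` resolves to `true` for the channel. Set `enabled` to `false` on the channel before removing it.

- `slack_channel_set_up_settings_conflict` (HTTP status 409)

  The request set the channel up, and something else then changed or removed it. None of `settings` was stored.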
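One way a script could turn the 403 codes above into a next step is sketched here. The function name `explain_error` and its messages are hypothetical, and the `sed` expression assumes `error_code` appears once in the body as a plain string; a JSON parser is the sturdier choice in production.

```bash
# Hypothetical helper, not part of the API. Usage: explain_error "$body"
explain_error() {
  # Assumption: "error_code" occurs once, with an unescaped string value.
  code=$(printf '%s\n' "$1" |
    sed -n 's/.*"error_code"[[:space:]]*:[[:space:]]*"\([^"]*\)".*/\1/p')

  case "$code" in
    api_key_scope_missing)
      echo "use a key with the write:claude_tag scope" ;;
    claude_tag_writes_not_enabled)
      echo "API changes are not enabled for the organization" ;;
    compliance_configuration_restricted)
      echo "check the organization's compliance configuration" ;;
    organization_level_scoped_api_key_required)
      echo "use a scoped API key bound at the organization level" ;;
    "")
      echo "no error_code: handle as a general HTTP error" ;;
    *)
      echo "other error_code: $code" ;;
  esac
}

explain_error '{"error":{"details":{"error_code":"api_key_scope_missing"}}}'
# prints: use a key with the write:claude_tag scope
```

Branching on the code rather than the status matters here because four different causes share the 403 status.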

### Example

```bash
# $ID is the channel's identifier, starting with slch_.
curl "https://api.anthropic.com/v1/organizations/claude_tag/slack_channels/$ID" \
    -X DELETE \
    -H 'anthropic-version: 2026-10-21' \
    -H 'anthropic-beta: experimental-claude-tag-2026-10-21' \
    -H "Authorization: Bearer $ANTHROPIC_API_KEY"
```

#### Response (200)

```json
{
  "id": "id",
  "slack_channel_id": "slack_channel_id",
  "type": "slack_channel_deleted"
}
```
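A small sketch of checking this response against the identifier that was sent, reading `slack_channel_id` rather than the deprecated `id`. The helpers `json_string` and `confirm_removed` and the sample identifier are hypothetical, and the `sed` extraction assumes a flat object with plain string values, as in the response above.

```bash
# Hypothetical helper: print the string value of key $2 in the JSON text $1.
# Assumption: a flat object whose values contain no escaped quotes.
json_string() {
  printf '%s\n' "$1" |
    sed -n "s/.*\"$2\"[[:space:]]*:[[:space:]]*\"\([^\"]*\)\".*/\1/p"
}

# Hypothetical helper: succeed only if body $1 confirms removal of channel $2.
confirm_removed() {
  [ "$(json_string "$1" type)" = "slack_channel_deleted" ] &&
    [ "$(json_string "$1" slack_channel_id)" = "$2" ]
}

# "slch_example" is a made-up identifier.
body='{"id":"slch_example","slack_channel_id":"slch_example","type":"slack_channel_deleted"}'
if confirm_removed "$body" slch_example; then echo "confirmed"; fi  # prints confirmed
```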

## Domain types

### Beta Claude Tag Deleted Slack Channel

- `BetaClaudeTagDeletedSlackChannel object`

  Confirms that a Slack channel was removed from Claude Tag.

  - `type: "slack_channel_deleted"`

  - `slack_channel_id: string`

    The removed channel's identifier, starting with `slch_`.

  - `id: string`

    **Deprecated**: Use `slack_channel_id` instead, which always has the same value as `id`.

    The removed channel's identifier.

### Beta Claude Tag Slack Channel

- `BetaClaudeTagSlackChannel object`

  A Slack channel set up for Claude Tag, with the settings it stores or, with `include_inherited`, the settings that apply in it.

  - `type: "slack_channel"`

  - `id: string`

    The channel's identifier, starting with `slch_`. It stays the same for as long as the channel is set up, with one exception: a channel that is not configured can get a new one. A channel that is removed and set up again also gets a new identifier. The old identifier keeps returning 404; to find the new one, look the channel up by its Slack identifiers.

  - `created_at: string`

    Time the channel was set up, by whichever route. It stays the same for as long as `id` does.

    format: date-time

  - `settings: BetaClaudeTagSettings`

    The settings the channel itself stores or, with `include_inherited`, the settings that apply in it. `sources` says which settings level each value comes from.

    - `enabled: boolean or null`

      Whether Claude is on. The nearest settings level that sets it decides.

    - `environment_id: string or null`

      The environment Claude's sessions run in, starting with `env_`, or the identifier of a self-hosted runner pool, starting with `ccpool_`. The nearest settings level that sets it decides.

    - `guest_policy: BetaClaudeTagGuestPolicy or null`

      What Claude does in a channel while a Slack guest is in it. The nearest settings level that sets it decides.

      - `BetaClaudeTagGuestPolicyAllow object`

        Claude answers in the channel.

        - `type: "allow"`

      - `BetaClaudeTagGuestPolicyRestrict object`

        Claude does not answer in the channel.

        - `type: "restrict"`

      - `BetaClaudeTagGuestPolicyChannelOnly object`

        Claude answers with only the Bundles attached to the channel itself.

        - `type: "channel_only"`

    - `instructions: string or null`

      Instructions for Claude. Instructions add up: the text from every settings level that sets them is joined, broadest first.

    - `model: string or null`

      The model Claude uses: a model identifier or the name of a model line. The nearest settings level that sets it decides. When none does, Claude uses the product's default model.

    - `reply_mode: BetaClaudeTagReplyMode or null`

      How Claude takes part in the channel. Only a channel stores a reply mode, and no settings level passes one on, so it is always null on a workspace. Null on a channel means the channel does not store one yet: Claude then follows the reply mode chosen in Slack if there is one, and `automatic` otherwise. A stored reply mode can be changed but never cleared.

      - `BetaClaudeTagReplyModeAutomatic object`

        Claude reads along and joins in when it can help, and pauses on its own in quiet or busy channels.

        - `type: "automatic"`

      - `BetaClaudeTagReplyModeMentionOnly object`

        Claude replies only when it is @-mentioned.

        - `type: "mention_only"`

      - `BetaClaudeTagReplyModeAlwaysAwake object`

        Like `automatic`, but Claude never pauses on its own. Available where it is enabled for the channel.

        - `type: "always_awake"`

      - `BetaClaudeTagReplyModeThread object`

        Every new top-level message in the channel gets its own reply from Claude, in a thread under it. Available where it is enabled for the channel, and only once Claude has been used in the channel.

        - `type: "thread"`

  - `slack: BetaClaudeTagSlackChannelIdentifiers`

    Slack's own identifiers for the channel.

    - `channel_id: string`

      Slack's identifier for the channel, starting with `C` or `G`, such as `C0456EFGH`.

      minLength: 2, maxLength: 32

    - `workspace_id: string`

      Slack's identifier for the workspace the channel is in, starting with `T`, such as `T0123ABCD`.

      minLength: 2, maxLength: 32

  - `sources: BetaClaudeTagSettingSources`

    For each setting, the settings level its value in `settings` comes from.

    - `enabled: BetaClaudeTagSettingSource or null`

      The settings level `enabled` comes from.

      - `BetaClaudeTagSlackChannelSettingSource object`

        The value comes from the addressed Slack channel itself.

        - `type: "slack_channel"`

        - `slack_channel_id: string`

          The channel's identifier, starting with `slch_`.

      - `BetaClaudeTagSlackWorkspaceSettingSource object`

        The value comes from a Slack workspace of the organization.

        - `type: "slack_workspace"`

        - `slack_workspace_id: string`

          The workspace's identifier, starting with `slws_`.

      - `BetaClaudeTagSlackParentChannelSettingSource object`

        The value comes from the channel that a code channel was started from. A parent channel contributes `instructions` and `environment_id` only.

        - `type: "slack_parent_channel"`

        - `slack_channel_id: string`

          The parent channel's identifier, starting with `slch_`.

      - `BetaClaudeTagSlackDefaultSettingSource object`

        The value comes from the organization's Slack defaults, which have no identifier.

        - `type: "slack_default"`

      - `BetaClaudeTagDefaultSettingSource object`

        No settings level sets a value, and the built-in default applies.

        - `type: "default"`

      - `BetaClaudeTagSlackGridChannelSettingSource object`

        The value comes from the addressed channel as it is set up under another workspace of its Enterprise Grid: a channel shared across the Grid keeps one Slack channel identifier in every workspace that sees it.

        - `type: "slack_grid_channel"`

        - `slack: BetaClaudeTagSlackChannelIdentifiers`

          Slack's own identifiers for the channel under that other workspace.

    - `environment_id: BetaClaudeTagSettingSource or null`

      The settings level `environment_id` comes from.

    - `guest_policy: BetaClaudeTagSettingSource or null`

      The settings level `guest_policy` comes from.

    - `instructions: array of BetaClaudeTagSettingSource`

      Every settings level that contributes text to `instructions`, broadest first, in the order their text is joined. Empty when none does.

      - `BetaClaudeTagSlackChannelSettingSource object`

        The value comes from the addressed Slack channel itself.

      - `BetaClaudeTagSlackWorkspaceSettingSource object`

        The value comes from a Slack workspace of the organization.

      - `BetaClaudeTagSlackParentChannelSettingSource object`

        The value comes from the channel that a code channel was started from. A parent channel contributes `instructions` and `environment_id` only.

      - `BetaClaudeTagSlackDefaultSettingSource object`

        The value comes from the organization's Slack defaults, which have no identifier.

      - `BetaClaudeTagDefaultSettingSource object`

        No settings level sets a value, and the built-in default applies.

      - `BetaClaudeTagSlackGridChannelSettingSource object`

        The value comes from the addressed channel as it is set up under another workspace of its Enterprise Grid: a channel shared across the Grid keeps one Slack channel identifier in every workspace that sees it.

    - `model: BetaClaudeTagSettingSource or null`

      The settings level `model` comes from.

    - `reply_mode: BetaClaudeTagSettingSource or null`

      The settings level `reply_mode` comes from: the channel, when it stores one. With `include_inherited=true` and no stored mode, it is `default`.

  - `updated_at: string`

    Time Claude Tag's record of the channel last changed. It moves on every change to a setting, and it can also move when data that no response exposes changes. A later value is therefore a signal to read the channel again, not proof that a setting changed. Attaching or detaching a Bundle does not by itself move it.

    format: date-time
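The fields above follow three rules: the nearest level decides, `instructions` add up, and `reply_mode` has its own fallback. The sketch below models them locally; it is an illustration, not the service's implementation. The function names are hypothetical, the order Slack defaults, workspace, channel leaves out parent and Grid channels, an empty string stands in for an unset value, and a blank line separates each level's text in instructions.

```bash
# Hypothetical model of the rules. Arguments are one value per settings level,
# broadest first (Slack defaults, workspace, channel). "" means unset.

# enabled, environment_id, guest_policy, model: the nearest set value wins.
resolve_nearest() {
  value=""
  for level in "$@"; do
    if [ -n "$level" ]; then value=$level; fi
  done
  printf '%s\n' "$value"
}

# instructions: every set value is joined, broadest first.
join_instructions() {
  sep='

'  # a blank line separates the levels' text
  joined=""
  for text in "$@"; do
    if [ -n "$text" ]; then joined="${joined:+$joined$sep}$text"; fi
  done
  printf '%s\n' "$joined"
}

# reply_mode: not inherited. $1 is the stored mode, $2 the mode chosen in Slack.
resolve_reply_mode() {
  printf '%s\n' "${1:-${2:-automatic}}"
}

resolve_nearest true "" false   # prints false: the channel's own value wins
resolve_nearest true "" ""      # prints true: the channel inherits
resolve_reply_mode "" ""        # prints automatic
```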