---
title: Slack Workspaces
url: https://platform.claude.com/docs/en/api/beta/organization/claude_tag/slack_workspaces
---

# Slack Workspaces

## List Slack Workspaces

**GET** `/v1/organizations/claude_tag/slack_workspaces`

List the Slack workspaces the organization owns and has set up, newest first by `created_at`.

Pass `slack_workspace_id` to look up one workspace by its Slack identifier: `data` then holds that workspace, or is empty when the workspace is not set up. A workspace that belongs to a Slack Enterprise Grid the organization has connected returns 404 until it is set up.

With `include_inherited=true`, each workspace's `settings` holds what applies in that workspace. If a settings level cannot be read, the request fails with 503 rather than resolving against it. A `page` cursor resumes only a request that sends the same `include_inherited` value.
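
A lookup by Slack identifier can return the workspace, an empty `data` array, or a 404. The following minimal sketch separates those outcomes, assuming `curl` and `jq` are installed. The function name `find_workspace_id` and its exit codes are hypothetical.

```bash
# Hypothetical helper: print the slws_ id for a Slack identifier such as T0123ABCD.
# Exit status (our own convention): 0 found, 1 not set up, 2 any other failure.
find_workspace_id() {
  local response code body id
  # -w appends the HTTP status code on its own line after the body.
  response=$(curl -sS -G -w '\n%{http_code}' \
      https://api.anthropic.com/v1/organizations/claude_tag/slack_workspaces \
      --data-urlencode "slack_workspace_id=$1" \
      -H 'anthropic-version: 2026-10-21' \
      -H 'anthropic-beta: experimental-claude-tag-2026-10-21' \
      -H "Authorization: Bearer $ANTHROPIC_API_KEY") || return 2
  code=$(printf '%s\n' "$response" | tail -n 1)
  body=$(printf '%s\n' "$response" | sed '$d')

  case "$code" in
    200)
      # An empty data array yields an empty string here.
      id=$(printf '%s\n' "$body" | jq -r '.data[0].id // empty') || return 2
      [ -n "$id" ] || return 1
      printf '%s\n' "$id"
      ;;
    404) return 1 ;;  # A workspace of a connected Grid returns 404 until it is set up.
    *) return 2 ;;
  esac
}
```

For example, `ID=$(find_workspace_id T0123ABCD)` stores the workspace's `slws_` identifier in `ID`.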

### Query parameters

- `include_inherited: optional boolean`

  When `true`, `settings` holds what applies in each workspace once the organization's Slack defaults are taken into account, and every member of `sources` names the level its value comes from. When `false` or omitted, `settings` holds what each workspace itself stores.

- `limit: optional number`

  Number of items to return per page, between 1 and 100. Defaults to 20.

  format: int32, maximum: 100

- `page: optional string`

  Opaque cursor from a previous response's `next_page`.

- `slack_workspace_id: optional string`

  Slack's identifier for one workspace: the value of the workspace object's `slack.workspace_id`, not its `id`. When set, `data` holds only that workspace, or is empty when the workspace is not set up.
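
The `limit`, `page`, and `include_inherited` parameters combine into a pagination loop. This is a minimal sketch, assuming `curl` and `jq` are installed; the function name `list_all_workspaces` is hypothetical.

```bash
# Hypothetical helper: print every workspace as one compact JSON object per line.
# $1 is the include_inherited value (true or false); it defaults to false.
list_all_workspaces() {
  local inherited="${1:-false}" page='' body
  while :; do
    # Send the same include_inherited on every page, or the cursor does not resume.
    set -- -d limit=100 -d "include_inherited=$inherited"
    if [ -n "$page" ]; then
      set -- "$@" --data-urlencode "page=$page"
    fi
    # -G moves the -d values into the query string; -f fails on HTTP errors.
    body=$(curl -sSf -G \
        https://api.anthropic.com/v1/organizations/claude_tag/slack_workspaces \
        "$@" \
        -H 'anthropic-version: 2026-10-21' \
        -H 'anthropic-beta: experimental-claude-tag-2026-10-21' \
        -H "Authorization: Bearer $ANTHROPIC_API_KEY") || return 1
    printf '%s\n' "$body" | jq -c '.data[]' || return 1
    # next_page is null on the last page, which leaves page empty.
    page=$(printf '%s\n' "$body" | jq -r '.next_page // empty') || return 1
    [ -n "$page" ] || return 0
  done
}
```

Because the cursor is opaque, the loop URL-encodes it and passes it back unchanged instead of parsing it.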

### Headers

- `"anthropic-version": optional string`

  The version of the Claude API you want to use.

  Read more about [versioning and our version history](https://platform.claude.com/docs/en/api/versioning?sdk=http).

- `"anthropic-beta": optional array of AnthropicBeta`

  This endpoint is in beta: requests must send `experimental-claude-tag-2026-10-21` in this header.

  - `string`

  - `"computer-use-2024-10-22"`

  - `"computer-use-2025-01-24"`

  - `"output-128k-2025-02-19"`

  - `"mcp-client-2025-04-04"`

  - `"mcp-client-2025-11-20"`

  - `"dev-full-thinking-2025-05-14"`

  - `"interleaved-thinking-2025-05-14"`

  - `"code-execution-2025-05-22"`

  - `"context-1m-2025-08-07"`

  - `"context-management-2025-06-27"`

  - `"model-context-window-exceeded-2025-08-26"`

  - `"fast-mode-2026-02-01"`

  - `"output-300k-2026-03-24"`

  - `"user-profiles-2026-03-24"`

  - `"user-profiles-2026-08-18"`

  - `"user-profiles-2026-09-04"`

  - `"advisor-tool-2026-03-01"`

  - `"managed-agents-2026-04-01"`

  - `"dreaming-2026-04-21"`

  - `"thinking-token-count-2026-05-13"`

  - `"server-side-fallback-2026-06-01"`

  - `"server-side-fallback-2026-07-01"`

  - `"fallback-credit-2026-06-01"`

  - `"fallback-credit-2026-07-01"`

  - `"agent-memory-2026-07-22"`

  - `"mid-conversation-tool-changes-2026-07-01"`

  - `"compact-2026-01-12"`

  - `"computer-use-2025-11-24"`

  - `"mcp-tunnels-2026-06-22"`

  - `"structured-outputs-2025-11-13"`

  - `"task-budgets-2026-03-13"`

  - `"thinking-display-updates-2026-08-18"`

  - `"mid-conversation-output-config-2026-07-01"`

  - `"thinking-binding-controls-2026-08-01"`

  - `"mid-conversation-system-clear-at-2026-08-21"`

  - `"compact-2026-09-04"`

  - `"inline-tools-2026-09-15"`

  - `"mcp-client-2026-09-15"`

  - `"ce-plugins-2026-09-01"`

  - `"spend-limit-reads-2026-09-26"`

  - `"telemetry-destinations-2026-08-11"`

  - `"webhooks-2026-10-07"`

  - `"admin-user-sign-out-2026-10-08"`

  - `"message-threads-2026-08-12"`

  - `"analytics-usage-cost-2026-08-24"`

  - `"experimental-claude-tag-2026-10-21"`

  - `"admin-ip-allowlist-2026-10-22"`

  - `"ce-claude-code-managed-settings-2026-10-06"`

  - `"ce-connectors-2026-09-16"`

  - `"ce-project-tags-2026-10-09"`

  - `"efs-2026-10-01"`

  - `"google-managed-data-controls-2026-09-01"`

  - `"mcp-client-2026-11-21"`

  - `"platform-efs-attestation-2026-11-05"`

  - `"resumption-2026-10-08"`

  - `"thinking-display-titles-2026-12-01"`

  - `"user-profiles-billing-2026-10-01"`

### Returns

- `data: array of BetaClaudeTagSlackWorkspace`

  Workspaces on this page, newest first.

  - `type: "slack_workspace"`

  - `id: string`

    The workspace's identifier, starting with `slws_`. It stays the same for as long as the workspace is set up. A workspace that is removed and set up again gets a new identifier, and the old one keeps returning 404; to find the new one, look up the workspace by its Slack identifier.

  - `created_at: string`

    Time the workspace was set up, regardless of how it was set up. It stays the same for as long as `id` does.

    format: date-time

  - `settings: BetaClaudeTagSettings`

    What the workspace itself stores or, with `include_inherited=true`, what applies in it. `sources` names the settings level each value comes from.

    - `enabled: boolean or null`

      Whether Claude is on. The nearest settings level that sets it decides.

    - `environment_id: string or null`

      The environment Claude's sessions run in, starting with `env_`, or the identifier of a self-hosted runner pool, starting with `ccpool_`. The nearest settings level that sets it decides.

    - `guest_policy: BetaClaudeTagGuestPolicy or null`

      What Claude does in a channel while a Slack guest is in it. The nearest settings level that sets it decides.

      - `BetaClaudeTagGuestPolicyAllow object`

        Claude answers in the channel.

        - `type: "allow"`

      - `BetaClaudeTagGuestPolicyRestrict object`

        Claude does not answer in the channel.

        - `type: "restrict"`

      - `BetaClaudeTagGuestPolicyChannelOnly object`

        Claude answers using only the Bundles attached to the channel itself.

        - `type: "channel_only"`

    - `instructions: string or null`

      Instructions for Claude. Instructions accumulate: the text from every settings level that sets them is joined, broadest level first.

    - `model: string or null`

      The model Claude uses: a model identifier or the name of a model line. The nearest settings level that sets it decides. When none does, Claude uses the product's default model.

    - `reply_mode: BetaClaudeTagReplyMode or null`

      How Claude takes part in the channel. Only a channel stores a reply mode, and no settings level passes one on, so it is always null on a workspace. Null on a channel means the channel does not store one yet: Claude then follows the reply mode chosen in Slack, or `automatic` if none was chosen. A stored reply mode can be changed but never cleared.

      - `BetaClaudeTagReplyModeAutomatic object`

        Claude reads along and joins in when it can help, and pauses on its own in quiet or busy channels.

        - `type: "automatic"`

      - `BetaClaudeTagReplyModeMentionOnly object`

        Claude replies only when it is @-mentioned.

        - `type: "mention_only"`

      - `BetaClaudeTagReplyModeAlwaysAwake object`

        Like `automatic`, but Claude never pauses on its own. Available where it is enabled for the channel.

        - `type: "always_awake"`

      - `BetaClaudeTagReplyModeThread object`

        Every new top-level message in the channel gets its own reply from Claude, in a thread under it. Available where it is enabled for the channel, and only once Claude has been used in the channel.

        - `type: "thread"`

  - `slack: BetaClaudeTagSlackWorkspaceIdentifiers`

    Slack's own identifier for the workspace.

    - `workspace_id: string`

      Slack's identifier for the workspace, starting with `T`, such as `T0123ABCD`.

  - `sources: BetaClaudeTagSettingSources`

    For each setting, the settings level its value in `settings` comes from.

    - `enabled: BetaClaudeTagSettingSource or null`

      The settings level `enabled` comes from.

      - `BetaClaudeTagSlackChannelSettingSource object`

        The value comes from the addressed Slack channel itself.

        - `type: "slack_channel"`

        - `slack_channel_id: string`

          The channel's identifier, starting with `slch_`.

      - `BetaClaudeTagSlackWorkspaceSettingSource object`

        The value comes from a Slack workspace of the organization.

        - `type: "slack_workspace"`

        - `slack_workspace_id: string`

          The workspace's identifier, starting with `slws_`.

      - `BetaClaudeTagSlackParentChannelSettingSource object`

        The value comes from the channel that a code channel was started from. A parent channel contributes `instructions` and `environment_id` only.

        - `type: "slack_parent_channel"`

        - `slack_channel_id: string`

          The parent channel's identifier, starting with `slch_`.

      - `BetaClaudeTagSlackDefaultSettingSource object`

        The value comes from the organization's Slack defaults, which have no identifier.

        - `type: "slack_default"`

      - `BetaClaudeTagDefaultSettingSource object`

        No settings level sets a value, and the built-in default applies.

        - `type: "default"`

      - `BetaClaudeTagSlackGridChannelSettingSource object`

        The value comes from the addressed channel as it is set up under another workspace of its Enterprise Grid: a channel shared across the Grid keeps one Slack channel identifier in every workspace that sees it.

        - `type: "slack_grid_channel"`

        - `slack: BetaClaudeTagSlackChannelIdentifiers`

          Slack's own identifiers for the channel under that other workspace.

          - `channel_id: string`

            Slack's identifier for the channel, starting with `C` or `G`, such as `C0456EFGH`.

            minLength: 2, maxLength: 32

          - `workspace_id: string`

            Slack's identifier for the workspace the channel is in, starting with `T`, such as `T0123ABCD`.

            minLength: 2, maxLength: 32

    - `environment_id: BetaClaudeTagSettingSource or null`

      The settings level `environment_id` comes from.

    - `guest_policy: BetaClaudeTagSettingSource or null`

      The settings level `guest_policy` comes from.

    - `instructions: array of BetaClaudeTagSettingSource`

      Every settings level that contributes text to `instructions`, broadest first, in the order their text is joined. Empty when none does.

      - `BetaClaudeTagSlackChannelSettingSource object`

        The value comes from the addressed Slack channel itself.

      - `BetaClaudeTagSlackWorkspaceSettingSource object`

        The value comes from a Slack workspace of the organization.

      - `BetaClaudeTagSlackParentChannelSettingSource object`

        The value comes from the channel that a code channel was started from. A parent channel contributes `instructions` and `environment_id` only.

      - `BetaClaudeTagSlackDefaultSettingSource object`

        The value comes from the organization's Slack defaults, which have no identifier.

      - `BetaClaudeTagDefaultSettingSource object`

        No settings level sets a value, and the built-in default applies.

      - `BetaClaudeTagSlackGridChannelSettingSource object`

        The value comes from the addressed channel as it is set up under another workspace of its Enterprise Grid: a channel shared across the Grid keeps one Slack channel identifier in every workspace that sees it.

    - `model: BetaClaudeTagSettingSource or null`

      The settings level `model` comes from.

    - `reply_mode: BetaClaudeTagSettingSource or null`

      The settings level `reply_mode` comes from: the channel, when it stores one. With `include_inherited=true` and no stored mode, it is `default`.

  - `updated_at: string`

    Time Claude Tag's record of the workspace last changed. It advances on every change to a setting, and can also advance when data that no response includes changes. Treat a later value as a signal to read the workspace again, not as proof that a setting changed. Attaching or detaching a Bundle does not by itself change it.

    format: date-time

- `next_page: string or null`

  Cursor for the next page. Null on the last page.
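
The `settings` fields follow two resolution rules: most take the value from the nearest level that sets one, while `instructions` joins the text of every level. The following sketch models those rules locally with `jq`; it is an illustration, not the service's implementation. The function name `resolve_settings` and its input shape are hypothetical.

```bash
# Hypothetical model of the resolution rules.
# stdin: a JSON array of settings objects, broadest level first.
resolve_settings() {
  jq -c '
    # Keep non-null values and take the last (nearest) one. Comparing against
    # null explicitly preserves a stored false, which the // operator would skip.
    def nearest(f): map(f | select(. != null)) | last;
    {
      enabled: nearest(.enabled),
      environment_id: nearest(.environment_id),
      guest_policy: nearest(.guest_policy),
      model: nearest(.model),
      # List the texts that are joined, broadest first.
      instructions: (map(.instructions | select(. != null))
        | if length == 0 then null else . end)
    }'
}
```

Given Slack defaults that store `enabled: true` and a workspace that stores `enabled: false`, the model resolves `enabled` to `false`. It omits `reply_mode` because no settings level passes one on.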

### Errors

Any method can also return the general [HTTP errors](https://platform.claude.com/docs/en/api/errors?sdk=http).

Each code below is the value of `error.details.error_code` in the response body.

- `api_key_scope_missing` (HTTP status 403)

  The API key lacks the scope the request needs: `read:claude_tag` for a read, `write:claude_tag` for a change.

- `claude_tag_writes_not_enabled` (HTTP status 403)

  Changes through the Claude Tag API are not enabled for the organization.

- `compliance_configuration_restricted` (HTTP status 403)

  The organization's compliance configuration does not let Claude Tag store anything new.

- `organization_level_scoped_api_key_required` (HTTP status 403)

  The credential is not a scoped API key that is bound at the organization level.
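
All four errors share HTTP status 403, so a client has to read `error.details.error_code` to tell them apart. A minimal sketch, assuming `jq` is installed; the function name `explain_error` and the message wording are hypothetical.

```bash
# Hypothetical helper: read an error response body on stdin and print a short hint.
explain_error() {
  local code
  # General HTTP errors may carry no error_code, which leaves code empty.
  code=$(jq -r '.error.details.error_code // empty') || return 1
  case "$code" in
    api_key_scope_missing)
      echo 'Key needs read:claude_tag (reads) or write:claude_tag (changes).' ;;
    claude_tag_writes_not_enabled)
      echo 'Changes through the Claude Tag API are not enabled.' ;;
    compliance_configuration_restricted)
      echo 'Compliance configuration blocks storing anything new.' ;;
    organization_level_scoped_api_key_required)
      echo 'Use a scoped API key bound at the organization level.' ;;
    '')
      echo 'No error_code: see the general HTTP errors.' ;;
    *)
      printf 'Unrecognized error_code: %s\n' "$code" ;;
  esac
}
```

Run the request without curl's `-f` flag when piping into this function, because `-f` discards the error body.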

### Example

```bash
curl https://api.anthropic.com/v1/organizations/claude_tag/slack_workspaces \
    -H 'anthropic-version: 2026-10-21' \
    -H 'anthropic-beta: experimental-claude-tag-2026-10-21' \
    -H "Authorization: Bearer $ANTHROPIC_API_KEY"
```

#### Response (200)

```json
{
  "data": [
    {
      "id": "id",
      "created_at": "2019-12-27T18:11:19.117Z",
      "settings": {
        "enabled": true,
        "environment_id": "environment_id",
        "guest_policy": {
          "type": "allow"
        },
        "instructions": "instructions",
        "model": "model",
        "reply_mode": {
          "type": "automatic"
        }
      },
      "slack": {
        "workspace_id": "workspace_id"
      },
      "sources": {
        "enabled": {
          "slack_channel_id": "slack_channel_id",
          "type": "slack_channel"
        },
        "environment_id": {
          "slack_channel_id": "slack_channel_id",
          "type": "slack_channel"
        },
        "guest_policy": {
          "slack_channel_id": "slack_channel_id",
          "type": "slack_channel"
        },
        "instructions": [
          {
            "slack_channel_id": "slack_channel_id",
            "type": "slack_channel"
          }
        ],
        "model": {
          "slack_channel_id": "slack_channel_id",
          "type": "slack_channel"
        },
        "reply_mode": {
          "slack_channel_id": "slack_channel_id",
          "type": "slack_channel"
        }
      },
      "type": "slack_workspace",
      "updated_at": "2019-12-27T18:11:19.117Z"
    }
  ],
  "next_page": "next_page"
}
```

## Get Slack Workspace

**GET** `/v1/organizations/claude_tag/slack_workspaces/{id}`

Get one Slack workspace and its settings. By default, `settings` holds what the workspace itself stores: a null setting is not set on the workspace and is inherited. With `include_inherited=true`, `settings` holds what applies in the workspace once the organization's Slack defaults are taken into account; if a settings level cannot be read, the request fails with 503 rather than resolving against it. Either way, `sources` names the settings level each value comes from.
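
Because null marks a setting the workspace does not store, the default response is enough to see which settings it leaves to inheritance. A minimal sketch, assuming `curl` and `jq` are installed; the function name `list_inherited_settings` is hypothetical.

```bash
# Hypothetical helper: print the names of settings that workspace $1 does not store.
list_inherited_settings() {
  local body
  # No include_inherited, so settings holds only what the workspace itself stores.
  body=$(curl -sSf \
      "https://api.anthropic.com/v1/organizations/claude_tag/slack_workspaces/$1" \
      -H 'anthropic-version: 2026-10-21' \
      -H 'anthropic-beta: experimental-claude-tag-2026-10-21' \
      -H "Authorization: Bearer $ANTHROPIC_API_KEY") || return 1
  # Drop reply_mode: it is always null on a workspace and is never passed on.
  printf '%s\n' "$body" | jq -r '
    .settings | del(.reply_mode) | to_entries[]
    | select(.value == null) | .key'
}
```

A workspace that stores its own `instructions` does not appear to inherit them in this output, but broader levels can still contribute text.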

### Path parameters

- `id: string`

  The workspace's identifier, starting with `slws_`.

### Query parameters

- `include_inherited: optional boolean`

  When `true`, `settings` holds what applies in the workspace once the organization's Slack defaults are taken into account, and every member of `sources` names the level its value comes from. When `false` or omitted, `settings` holds what the workspace itself stores.
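
With `include_inherited=true`, each effective value can be paired with the level it comes from. The following sketch assumes `curl` and `jq` are installed; the function name `show_setting_sources` is hypothetical.

```bash
# Hypothetical helper: print "name<TAB>value<TAB>source types" for workspace $1.
show_setting_sources() {
  local body
  body=$(curl -sSf \
      "https://api.anthropic.com/v1/organizations/claude_tag/slack_workspaces/$1?include_inherited=true" \
      -H 'anthropic-version: 2026-10-21' \
      -H 'anthropic-beta: experimental-claude-tag-2026-10-21' \
      -H "Authorization: Bearer $ANTHROPIC_API_KEY") || return 1
  # sources.instructions is an array and the other members are single objects,
  # so wrap and flatten each one to handle both shapes the same way.
  printf '%s\n' "$body" | jq -r '
    .settings as $s | .sources | to_entries[]
    | [.key, ($s[.key] | tojson), ([.value] | flatten | map(.type) | join(", "))]
    | join("\t")'
}
```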

### Headers

- `"anthropic-version": optional string`

  The version of the Claude API you want to use.

  Read more about [versioning and our version history](https://platform.claude.com/docs/en/api/versioning?sdk=http).

- `"anthropic-beta": optional array of AnthropicBeta`

  This endpoint is in beta: requests must send `experimental-claude-tag-2026-10-21` in this header.

  - `string`

  - `"computer-use-2024-10-22"`

  - `"computer-use-2025-01-24"`

  - `"output-128k-2025-02-19"`

  - `"mcp-client-2025-04-04"`

  - `"mcp-client-2025-11-20"`

  - `"dev-full-thinking-2025-05-14"`

  - `"interleaved-thinking-2025-05-14"`

  - `"code-execution-2025-05-22"`

  - `"context-1m-2025-08-07"`

  - `"context-management-2025-06-27"`

  - `"model-context-window-exceeded-2025-08-26"`

  - `"fast-mode-2026-02-01"`

  - `"output-300k-2026-03-24"`

  - `"user-profiles-2026-03-24"`

  - `"user-profiles-2026-08-18"`

  - `"user-profiles-2026-09-04"`

  - `"advisor-tool-2026-03-01"`

  - `"managed-agents-2026-04-01"`

  - `"dreaming-2026-04-21"`

  - `"thinking-token-count-2026-05-13"`

  - `"server-side-fallback-2026-06-01"`

  - `"server-side-fallback-2026-07-01"`

  - `"fallback-credit-2026-06-01"`

  - `"fallback-credit-2026-07-01"`

  - `"agent-memory-2026-07-22"`

  - `"mid-conversation-tool-changes-2026-07-01"`

  - `"compact-2026-01-12"`

  - `"computer-use-2025-11-24"`

  - `"mcp-tunnels-2026-06-22"`

  - `"structured-outputs-2025-11-13"`

  - `"task-budgets-2026-03-13"`

  - `"thinking-display-updates-2026-08-18"`

  - `"mid-conversation-output-config-2026-07-01"`

  - `"thinking-binding-controls-2026-08-01"`

  - `"mid-conversation-system-clear-at-2026-08-21"`

  - `"compact-2026-09-04"`

  - `"inline-tools-2026-09-15"`

  - `"mcp-client-2026-09-15"`

  - `"ce-plugins-2026-09-01"`

  - `"spend-limit-reads-2026-09-26"`

  - `"telemetry-destinations-2026-08-11"`

  - `"webhooks-2026-10-07"`

  - `"admin-user-sign-out-2026-10-08"`

  - `"message-threads-2026-08-12"`

  - `"analytics-usage-cost-2026-08-24"`

  - `"experimental-claude-tag-2026-10-21"`

  - `"admin-ip-allowlist-2026-10-22"`

  - `"ce-claude-code-managed-settings-2026-10-06"`

  - `"ce-connectors-2026-09-16"`

  - `"ce-project-tags-2026-10-09"`

  - `"efs-2026-10-01"`

  - `"google-managed-data-controls-2026-09-01"`

  - `"mcp-client-2026-11-21"`

  - `"platform-efs-attestation-2026-11-05"`

  - `"resumption-2026-10-08"`

  - `"thinking-display-titles-2026-12-01"`

  - `"user-profiles-billing-2026-10-01"`

### Returns

- `BetaClaudeTagSlackWorkspace object`

  A Slack workspace the organization has connected, directly or through its Slack Enterprise Grid. The object carries the settings the workspace stores or, with `include_inherited=true`, the settings that apply in it.

  - `type: "slack_workspace"`

  - `id: string`

    The workspace's identifier, starting with `slws_`. It stays the same for as long as the workspace is set up. A workspace that is removed and set up again gets a new identifier, and the old one keeps returning 404; to find the new one, look up the workspace by its Slack identifier.

  - `created_at: string`

    Time the workspace was set up, regardless of how it was set up. It stays the same for as long as `id` does.

    format: date-time

  - `settings: BetaClaudeTagSettings`

    What the workspace itself stores or, with `include_inherited=true`, what applies in it. `sources` names the settings level each value comes from.

    - `enabled: boolean or null`

      Whether Claude is on. The nearest settings level that sets it decides.

    - `environment_id: string or null`

      The environment Claude's sessions run in, starting with `env_`, or the identifier of a self-hosted runner pool, starting with `ccpool_`. The nearest settings level that sets it decides.

    - `guest_policy: BetaClaudeTagGuestPolicy or null`

      What Claude does in a channel while a Slack guest is in it. The nearest settings level that sets it decides.

      - `BetaClaudeTagGuestPolicyAllow object`

        Claude answers in the channel.

        - `type: "allow"`

      - `BetaClaudeTagGuestPolicyRestrict object`

        Claude does not answer in the channel.

        - `type: "restrict"`

      - `BetaClaudeTagGuestPolicyChannelOnly object`

        Claude answers using only the Bundles attached to the channel itself.

        - `type: "channel_only"`

    - `instructions: string or null`

      Instructions for Claude. Instructions accumulate: the text from every settings level that sets them is joined, broadest level first.

    - `model: string or null`

      The model Claude uses: a model identifier or the name of a model line. The nearest settings level that sets it decides. When none does, Claude uses the product's default model.

    - `reply_mode: BetaClaudeTagReplyMode or null`

      How Claude takes part in the channel. Only a channel stores a reply mode, and no settings level passes one on, so it is always null on a workspace. Null on a channel means the channel does not store one yet: Claude then follows the reply mode chosen in Slack, or `automatic` if none was chosen. A stored reply mode can be changed but never cleared.

      - `BetaClaudeTagReplyModeAutomatic object`

        Claude reads along and joins in when it can help, and pauses on its own in quiet or busy channels.

        - `type: "automatic"`

      - `BetaClaudeTagReplyModeMentionOnly object`

        Claude replies only when it is @-mentioned.

        - `type: "mention_only"`

      - `BetaClaudeTagReplyModeAlwaysAwake object`

        Like `automatic`, but Claude never pauses on its own. Available where it is enabled for the channel.

        - `type: "always_awake"`

      - `BetaClaudeTagReplyModeThread object`

        Every new top-level message in the channel gets its own reply from Claude, in a thread under it. Available where it is enabled for the channel, and only once Claude has been used in the channel.

        - `type: "thread"`

  - `slack: BetaClaudeTagSlackWorkspaceIdentifiers`

    Slack's own identifier for the workspace.

    - `workspace_id: string`

      Slack's identifier for the workspace, starting with `T`, such as `T0123ABCD`.

  - `sources: BetaClaudeTagSettingSources`

    For each setting, the settings level its value in `settings` comes from.

    - `enabled: BetaClaudeTagSettingSource or null`

      The settings level `enabled` comes from.

      - `BetaClaudeTagSlackChannelSettingSource object`

        The value comes from the addressed Slack channel itself.

        - `type: "slack_channel"`

        - `slack_channel_id: string`

          The channel's identifier, starting with `slch_`.

      - `BetaClaudeTagSlackWorkspaceSettingSource object`

        The value comes from a Slack workspace of the organization.

        - `type: "slack_workspace"`

        - `slack_workspace_id: string`

          The workspace's identifier, starting with `slws_`.

      - `BetaClaudeTagSlackParentChannelSettingSource object`

        The value comes from the channel that a code channel was started from. A parent channel contributes `instructions` and `environment_id` only.

        - `type: "slack_parent_channel"`

        - `slack_channel_id: string`

          The parent channel's identifier, starting with `slch_`.

      - `BetaClaudeTagSlackDefaultSettingSource object`

        The value comes from the organization's Slack defaults, which have no identifier.

        - `type: "slack_default"`

      - `BetaClaudeTagDefaultSettingSource object`

        No settings level sets a value, and the built-in default applies.

        - `type: "default"`

      - `BetaClaudeTagSlackGridChannelSettingSource object`

        The value comes from the addressed channel as it is set up under another workspace of its Enterprise Grid: a channel shared across the Grid keeps one Slack channel identifier in every workspace that sees it.

        - `type: "slack_grid_channel"`

        - `slack: BetaClaudeTagSlackChannelIdentifiers`

          Slack's own identifiers for the channel under that other workspace.

          - `channel_id: string`

            Slack's identifier for the channel, starting with `C` or `G`, such as `C0456EFGH`.

            minLength: 2, maxLength: 32

          - `workspace_id: string`

            Slack's identifier for the workspace the channel is in, starting with `T`, such as `T0123ABCD`.

            minLength: 2, maxLength: 32

    - `environment_id: BetaClaudeTagSettingSource or null`

      The settings level `environment_id` comes from.

    - `guest_policy: BetaClaudeTagSettingSource or null`

      The settings level `guest_policy` comes from.

    - `instructions: array of BetaClaudeTagSettingSource`

      Every settings level that contributes text to `instructions`, broadest first, in the order their text is joined. Empty when none does.

      - `BetaClaudeTagSlackChannelSettingSource object`

        The value comes from the addressed Slack channel itself.

      - `BetaClaudeTagSlackWorkspaceSettingSource object`

        The value comes from a Slack workspace of the organization.

      - `BetaClaudeTagSlackParentChannelSettingSource object`

        The value comes from the channel that a code channel was started from. A parent channel contributes `instructions` and `environment_id` only.

      - `BetaClaudeTagSlackDefaultSettingSource object`

        The value comes from the organization's Slack defaults, which have no identifier.

      - `BetaClaudeTagDefaultSettingSource object`

        No settings level sets a value, and the built-in default applies.

      - `BetaClaudeTagSlackGridChannelSettingSource object`

        The value comes from the addressed channel as it is set up under another workspace of its Enterprise Grid: a channel shared across the Grid keeps one Slack channel identifier in every workspace that sees it.

    - `model: BetaClaudeTagSettingSource or null`

      The settings level `model` comes from.

    - `reply_mode: BetaClaudeTagSettingSource or null`

      The settings level `reply_mode` comes from: the channel, when it stores one. With `include_inherited=true` and no stored mode, it is `default`.

  - `updated_at: string`

    Time Claude Tag's record of the workspace last changed. It advances on every change to a setting, and can also advance when data that no response includes changes. Treat a later value as a signal to read the workspace again, not as proof that a setting changed. Attaching or detaching a Bundle does not by itself change it.

    format: date-time
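
Since a newer `updated_at` does not prove that a setting changed, a client that tracks a workspace can compare two saved responses instead. A minimal sketch, assuming `jq` is installed and both responses were fetched with the same `include_inherited` value; the function name `classify_change` and its labels are hypothetical.

```bash
# Hypothetical helper: compare two saved workspace responses ($1 older, $2 newer).
# The labels it prints are our own, not values the API returns.
classify_change() {
  jq -rn --slurpfile old "$1" --slurpfile new "$2" '
    $old[0] as $a | $new[0] as $b
    # A different id means the workspace was removed and set up again.
    | if $a.id != $b.id then "recreated"
      elif $a.settings != $b.settings then "settings_changed"
      # The record moved, but no setting differs.
      elif $a.updated_at != $b.updated_at then "record_touched"
      else "unchanged" end'
}
```

For example, `classify_change before.json after.json` (both file names hypothetical) prints one of the four labels.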

### Errors

Any method can also return the general [HTTP errors](https://platform.claude.com/docs/en/api/errors?sdk=http).

Each code below is the value of `error.details.error_code` in the response body.

- `api_key_scope_missing` (HTTP status 403)

  The API key lacks the scope the request needs: `read:claude_tag` for a read, `write:claude_tag` for a change.

- `claude_tag_writes_not_enabled` (HTTP status 403)

  Changes through the Claude Tag API are not enabled for the organization.

- `compliance_configuration_restricted` (HTTP status 403)

  The organization's compliance configuration does not let Claude Tag store anything new.

- `organization_level_scoped_api_key_required` (HTTP status 403)

  The credential is not a scoped API key that is bound at the organization level.

### Example

```bash
curl "https://api.anthropic.com/v1/organizations/claude_tag/slack_workspaces/$ID" \
    -H 'anthropic-version: 2026-10-21' \
    -H 'anthropic-beta: experimental-claude-tag-2026-10-21' \
    -H "Authorization: Bearer $ANTHROPIC_API_KEY"
```

#### Response (200)

```json
{
  "id": "id",
  "created_at": "2019-12-27T18:11:19.117Z",
  "settings": {
    "enabled": true,
    "environment_id": "environment_id",
    "guest_policy": {
      "type": "allow"
    },
    "instructions": "instructions",
    "model": "model",
    "reply_mode": {
      "type": "automatic"
    }
  },
  "slack": {
    "workspace_id": "workspace_id"
  },
  "sources": {
    "enabled": {
      "slack_channel_id": "slack_channel_id",
      "type": "slack_channel"
    },
    "environment_id": {
      "slack_channel_id": "slack_channel_id",
      "type": "slack_channel"
    },
    "guest_policy": {
      "slack_channel_id": "slack_channel_id",
      "type": "slack_channel"
    },
    "instructions": [
      {
        "slack_channel_id": "slack_channel_id",
        "type": "slack_channel"
      }
    ],
    "model": {
      "slack_channel_id": "slack_channel_id",
      "type": "slack_channel"
    },
    "reply_mode": {
      "slack_channel_id": "slack_channel_id",
      "type": "slack_channel"
    }
  },
  "type": "slack_workspace",
  "updated_at": "2019-12-27T18:11:19.117Z"
}
```

## Update Slack Workspace

**POST** `/v1/organizations/claude_tag/slack_workspaces/{id}`

Change the settings a Slack workspace stores. The update is partial: a setting left out is unchanged, and a setting sent as null is cleared, so the workspace inherits it. If any value is refused, no setting in the request is stored.
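
One request can set one value, clear another, and leave the rest alone. This is a minimal sketch that needs a key with the `write:claude_tag` scope; the function name `restrict_guests_and_inherit_model` is hypothetical, and sending the body as JSON with a `content-type` header is an assumption.

```bash
# Hypothetical helper: partially update workspace $1 (an slws_ identifier).
restrict_guests_and_inherit_model() {
  # guest_policy is set, model is cleared with null so the workspace inherits it,
  # and every setting missing from the body stays unchanged.
  # Assumption: the body is JSON. -d makes curl send a POST request.
  curl -sS \
      "https://api.anthropic.com/v1/organizations/claude_tag/slack_workspaces/$1" \
      -H 'content-type: application/json' \
      -H 'anthropic-version: 2026-10-21' \
      -H 'anthropic-beta: experimental-claude-tag-2026-10-21' \
      -H "Authorization: Bearer $ANTHROPIC_API_KEY" \
      -d '{"settings": {"guest_policy": {"type": "restrict"}, "model": null}}'
}
```

If either value is refused, neither change is stored.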

### Path parameters

- `id: string`

  The workspace's identifier, starting with `slws_`.

### Headers

- `"anthropic-version": optional string`

  The version of the Claude API you want to use.

  Read more about [versioning and our version history](https://platform.claude.com/docs/en/api/versioning?sdk=http).

- `"anthropic-beta": optional array of AnthropicBeta`

  This endpoint is in beta: requests must send `experimental-claude-tag-2026-10-21` in this header.

  - `string`

  - `"computer-use-2024-10-22"`

  - `"computer-use-2025-01-24"`

  - `"output-128k-2025-02-19"`

  - `"mcp-client-2025-04-04"`

  - `"mcp-client-2025-11-20"`

  - `"dev-full-thinking-2025-05-14"`

  - `"interleaved-thinking-2025-05-14"`

  - `"code-execution-2025-05-22"`

  - `"context-1m-2025-08-07"`

  - `"context-management-2025-06-27"`

  - `"model-context-window-exceeded-2025-08-26"`

  - `"fast-mode-2026-02-01"`

  - `"output-300k-2026-03-24"`

  - `"user-profiles-2026-03-24"`

  - `"user-profiles-2026-08-18"`

  - `"user-profiles-2026-09-04"`

  - `"advisor-tool-2026-03-01"`

  - `"managed-agents-2026-04-01"`

  - `"dreaming-2026-04-21"`

  - `"thinking-token-count-2026-05-13"`

  - `"server-side-fallback-2026-06-01"`

  - `"server-side-fallback-2026-07-01"`

  - `"fallback-credit-2026-06-01"`

  - `"fallback-credit-2026-07-01"`

  - `"agent-memory-2026-07-22"`

  - `"mid-conversation-tool-changes-2026-07-01"`

  - `"compact-2026-01-12"`

  - `"computer-use-2025-11-24"`

  - `"mcp-tunnels-2026-06-22"`

  - `"structured-outputs-2025-11-13"`

  - `"task-budgets-2026-03-13"`

  - `"thinking-display-updates-2026-08-18"`

  - `"mid-conversation-output-config-2026-07-01"`

  - `"thinking-binding-controls-2026-08-01"`

  - `"mid-conversation-system-clear-at-2026-08-21"`

  - `"compact-2026-09-04"`

  - `"inline-tools-2026-09-15"`

  - `"mcp-client-2026-09-15"`

  - `"ce-plugins-2026-09-01"`

  - `"spend-limit-reads-2026-09-26"`

  - `"telemetry-destinations-2026-08-11"`

  - `"webhooks-2026-10-07"`

  - `"admin-user-sign-out-2026-10-08"`

  - `"message-threads-2026-08-12"`

  - `"analytics-usage-cost-2026-08-24"`

  - `"experimental-claude-tag-2026-10-21"`

  - `"admin-ip-allowlist-2026-10-22"`

  - `"ce-claude-code-managed-settings-2026-10-06"`

  - `"ce-connectors-2026-09-16"`

  - `"ce-project-tags-2026-10-09"`

  - `"efs-2026-10-01"`

  - `"google-managed-data-controls-2026-09-01"`

  - `"mcp-client-2026-11-21"`

  - `"platform-efs-attestation-2026-11-05"`

  - `"resumption-2026-10-08"`

  - `"thinking-display-titles-2026-12-01"`

  - `"user-profiles-billing-2026-10-01"`

### Body parameters

- `settings: BetaClaudeTagSettingsUpdate`

  The settings to change.

  - `enabled: optional boolean or null`

    Whether Claude is on. `true` on a channel turns Claude on in it even when its workspace stores `false`. Null clears it.

  - `environment_id: optional string or null`

    The environment Claude's sessions run in: the identifier of an active environment of the organization, starting with `env_`, or of a self-hosted runner pool of the organization that every member may use, starting with `ccpool_`. Null clears it.

    minLength: 1, maxLength: 64

  - `guest_policy: optional BetaClaudeTagGuestPolicy or null`

    What Claude does in a channel while a Slack guest is in it. Null clears it.

    - `BetaClaudeTagGuestPolicyAllow object`

      Claude answers in the channel.

      - `type: "allow"`

    - `BetaClaudeTagGuestPolicyRestrict object`

      Claude does not answer in the channel.

      - `type: "restrict"`

    - `BetaClaudeTagGuestPolicyChannelOnly object`

      Claude answers using only the Bundles attached to the channel itself.

      - `type: "channel_only"`

  - `instructions: optional string or null`

    Instructions for Claude, up to 8,192 characters after leading and trailing white space is trimmed. Null or blank text clears them.

  - `model: optional string or null`

    The model Claude uses: the identifier of a model, or the name of a model line, that the organization is entitled to for Claude Tag. Null clears it.

    minLength: 1, maxLength: 128

  - `reply_mode: optional BetaClaudeTagReplyMode or null`

    How Claude takes part in the channel: `automatic`, `mention_only`, `always_awake` or `thread`. Only a channel takes a reply mode: a workspace update that sends a value is refused, and one that sends null changes nothing.

    A stored reply mode can be changed but never cleared. Null sent to a channel that stores none changes nothing, and null sent to a channel that stores one is refused. To get Claude's default behavior, send `automatic`.

    - `BetaClaudeTagReplyModeAutomatic object`

      Claude reads along and joins in when it can help, and pauses on its own in quiet or busy channels.

      - `type: "automatic"`

    - `BetaClaudeTagReplyModeMentionOnly object`

      Claude replies only when it is @-mentioned.

      - `type: "mention_only"`

    - `BetaClaudeTagReplyModeAlwaysAwake object`

      Like `automatic`, but Claude never pauses on its own. Available where it is enabled for the channel.

      - `type: "always_awake"`

    - `BetaClaudeTagReplyModeThread object`

      Every new top-level message in the channel gets its own reply from Claude, in a thread under it. Available where it is enabled for the channel, and only once Claude has been used in the channel.

      - `type: "thread"`
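
The `reply_mode` rules depend on the update's target, on what is stored, and on what is sent. The following minimal sketch restates them as a local check. The function `reply_mode_outcome` and its output words are hypothetical, and it ignores whether `always_awake` or `thread` is available for the channel.

```bash
# Hypothetical helper: predict what an update does with reply_mode.
# Arguments: target (workspace or channel), stored mode, sent mode.
# The word "null" stands for no stored mode, or for a JSON null in the request.
reply_mode_outcome() {
  local target="$1" stored="$2" sent="$3"
  if [ "$target" = workspace ]; then
    # A workspace never takes a reply mode; null is a no-op.
    if [ "$sent" = null ]; then echo unchanged; else echo refused; fi
  elif [ "$sent" != null ]; then
    # Assumption: the sent mode is available for this channel.
    echo stored
  elif [ "$stored" = null ]; then
    echo unchanged
  else
    # A stored reply mode cannot be cleared.
    echo refused
  fi
}

reply_mode_outcome workspace null thread        # refused
reply_mode_outcome channel thread null          # refused
reply_mode_outcome channel thread automatic     # stored
```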

### Returns

- `BetaClaudeTagSlackWorkspace object`

  A Slack workspace the organization has connected, either directly or through its Slack Enterprise Grid. It carries the settings the workspace stores or, with `include_inherited`, the settings that apply in it.

  - `type: "slack_workspace"`

  - `id: string`

    The workspace's identifier. Starts with `slws_`. It does not change while the workspace stays set up. A workspace that is removed and set up again gets a new identifier, and the old one keeps returning 404. To find the new identifier, look the workspace up by its Slack identifier.

  - `created_at: string`

    Time the workspace was set up, regardless of how it was set up. It stays the same for as long as `id` does.

    format: date-time

  - `settings: BetaClaudeTagSettings`

    What the workspace itself stores or, with `include_inherited`, what applies in it. `sources` says which.

    - `enabled: boolean or null`

      Whether Claude is on. The nearest settings level that sets it decides.

    - `environment_id: string or null`

      The identifier of the environment Claude's sessions run in, starting with `env_`, or of a self-hosted runner pool, starting with `ccpool_`. The nearest settings level that sets it decides.

    - `guest_policy: BetaClaudeTagGuestPolicy or null`

      What Claude does in a channel while a Slack guest is in it. The nearest settings level that sets it decides.

      - `BetaClaudeTagGuestPolicyAllow object`

        Claude answers in the channel.

        - `type: "allow"`

      - `BetaClaudeTagGuestPolicyRestrict object`

        Claude does not answer in the channel.

        - `type: "restrict"`

      - `BetaClaudeTagGuestPolicyChannelOnly object`

        Claude answers with only the Bundles attached to the channel itself.

        - `type: "channel_only"`

    - `instructions: string or null`

      Instructions for Claude. Instructions add up: the text from every settings level that sets them is joined, broadest first.

    - `model: string or null`

      The model Claude uses: a model identifier or the name of a model line. The nearest settings level that sets it decides. When none does, Claude uses the product's default model.

    - `reply_mode: BetaClaudeTagReplyMode or null`

      How Claude takes part in the channel. Only a channel stores a reply mode, and no settings level passes one on, so it is always null on a workspace. Null on a channel means the channel stores none yet: Claude then follows the reply mode chosen in Slack, or `automatic` if none was chosen. A stored reply mode can be changed but never cleared.

      - `BetaClaudeTagReplyModeAutomatic object`

        Claude reads along and joins in when it can help, and pauses on its own in quiet or busy channels.

        - `type: "automatic"`

      - `BetaClaudeTagReplyModeMentionOnly object`

        Claude replies only when it is @-mentioned.

        - `type: "mention_only"`

      - `BetaClaudeTagReplyModeAlwaysAwake object`

        Like `automatic`, but Claude never pauses on its own. Available where it is enabled for the channel.

        - `type: "always_awake"`

      - `BetaClaudeTagReplyModeThread object`

        Every new top-level message in the channel gets its own reply from Claude, in a thread under it. Available where it is enabled for the channel, and only once Claude has been used in the channel.

        - `type: "thread"`

  - `slack: BetaClaudeTagSlackWorkspaceIdentifiers`

    Slack's own identifier for the workspace.

    - `workspace_id: string`

      Slack's identifier for the workspace, starting with `T`, such as `T0123ABCD`.

  - `sources: BetaClaudeTagSettingSources`

    For each setting, the settings level its value in `settings` comes from.

    - `enabled: BetaClaudeTagSettingSource or null`

      The settings level `enabled` comes from.

      - `BetaClaudeTagSlackChannelSettingSource object`

        The value comes from the addressed Slack channel itself.

        - `type: "slack_channel"`

        - `slack_channel_id: string`

          The channel's identifier, starting with `slch_`.

      - `BetaClaudeTagSlackWorkspaceSettingSource object`

        The value comes from a Slack workspace of the organization.

        - `type: "slack_workspace"`

        - `slack_workspace_id: string`

          The workspace's identifier, starting with `slws_`.

      - `BetaClaudeTagSlackParentChannelSettingSource object`

        The value comes from the channel that a code channel was started from. A parent channel contributes `instructions` and `environment_id` only.

        - `type: "slack_parent_channel"`

        - `slack_channel_id: string`

          The parent channel's identifier, starting with `slch_`.

      - `BetaClaudeTagSlackDefaultSettingSource object`

        The value comes from the organization's Slack defaults, which have no identifier.

        - `type: "slack_default"`

      - `BetaClaudeTagDefaultSettingSource object`

        No settings level sets a value, and the built-in default applies.

        - `type: "default"`

      - `BetaClaudeTagSlackGridChannelSettingSource object`

        The value comes from the addressed channel as it is set up under another workspace of its Enterprise Grid: a channel shared across the Grid keeps one Slack channel identifier in every workspace that sees it.

        - `type: "slack_grid_channel"`

        - `slack: BetaClaudeTagSlackChannelIdentifiers`

          Slack's own identifiers for the channel under that other workspace.

          - `channel_id: string`

            Slack's identifier for the channel, starting with `C` or `G`, such as `C0456EFGH`.

            minLength: 2, maxLength: 32

          - `workspace_id: string`

            Slack's identifier for the workspace the channel is in, starting with `T`, such as `T0123ABCD`.

            minLength: 2, maxLength: 32

    - `environment_id: BetaClaudeTagSettingSource or null`

      The settings level `environment_id` comes from.

    - `guest_policy: BetaClaudeTagSettingSource or null`

      The settings level `guest_policy` comes from.

    - `instructions: array of BetaClaudeTagSettingSource`

      Every settings level that contributes text to `instructions`, broadest first, in the order their text is joined. Empty when none does.

      - `BetaClaudeTagSlackChannelSettingSource object`

        The value comes from the addressed Slack channel itself.

      - `BetaClaudeTagSlackWorkspaceSettingSource object`

        The value comes from a Slack workspace of the organization.

      - `BetaClaudeTagSlackParentChannelSettingSource object`

        The value comes from the channel that a code channel was started from. A parent channel contributes `instructions` and `environment_id` only.

      - `BetaClaudeTagSlackDefaultSettingSource object`

        The value comes from the organization's Slack defaults, which have no identifier.

      - `BetaClaudeTagDefaultSettingSource object`

        No settings level sets a value, and the built-in default applies.

      - `BetaClaudeTagSlackGridChannelSettingSource object`

        The value comes from the addressed channel as it is set up under another workspace of its Enterprise Grid: a channel shared across the Grid keeps one Slack channel identifier in every workspace that sees it.

    - `model: BetaClaudeTagSettingSource or null`

      The settings level `model` comes from.

    - `reply_mode: BetaClaudeTagSettingSource or null`

      The settings level `reply_mode` comes from: the channel, when it stores a reply mode. With `include_inherited=true` and no stored mode, it is `default`.

  - `updated_at: string`

    Time Claude Tag's record of the workspace last changed. It moves on every change to a setting, and it can also move when data that no response includes changes. A later value therefore means the workspace should be read again, not that a setting changed. Attaching or detaching a Bundle does not by itself move it.

    format: date-time
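
The two ways settings combine across levels can be sketched locally: the nearest level decides for settings such as `enabled`, while `instructions` accumulate. Both function names and the `level=value` argument format are hypothetical. Parent channel and Grid channel levels are left out.

```bash
# Hypothetical helpers. Each argument is "level=value", broadest level first.
# An empty value means the level does not set the setting.

# Print the value and source of the nearest level that sets the setting.
resolve_nearest() {
  local entry value="" level="default"
  for entry in "$@"; do
    if [ -n "${entry#*=}" ]; then
      value="${entry#*=}"
      level="${entry%%=*}"
    fi
  done
  printf '%s from %s\n' "${value:-(unset)}" "$level"
}

# Print the text of every level that sets instructions, broadest first.
join_instructions() {
  local entry
  for entry in "$@"; do
    if [ -n "${entry#*=}" ]; then printf '%s\n' "${entry#*=}"; fi
  done
}

resolve_nearest slack_default=true slack_workspace=false   # false from slack_workspace
resolve_nearest slack_default=true slack_workspace=        # true from slack_default
join_instructions "slack_default=Be polite." "slack_workspace=Keep replies short."
```

This is also why `sources.instructions` is an array while every other member of `sources` names at most one level.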

### Errors

Any method can also return the general [HTTP errors](https://platform.claude.com/docs/en/api/errors?sdk=http).

Each code below is the value of `error.details.error_code` in the response body.

- `api_key_scope_missing` (HTTP status 403)

  The API key lacks the scope the request needs: `read:claude_tag` for a read, `write:claude_tag` for a change.

- `claude_tag_writes_not_enabled` (HTTP status 403)

  Changes through the Claude Tag API are not enabled for the organization.

- `compliance_configuration_restricted` (HTTP status 403)

  The organization's compliance configuration does not let Claude Tag store anything new.

- `organization_level_scoped_api_key_required` (HTTP status 403)

  The credential is not a scoped API key that is bound at the organization level.

- `environment_not_found` (HTTP status 404)

  `settings.environment_id` names no environment the organization can reach.

- `slack_channel_set_up_environment_not_found` (HTTP status 404)

  `settings.environment_id` names no environment the organization can reach, and the request had already set the channel up. The channel stays set up with every setting unset.

- `slack_channel_set_up_settings_conflict` (HTTP status 409)

  The request set the channel up, and something else then changed or removed the channel. None of the values in `settings` were stored.
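
Several codes share an HTTP status, so a caller may prefer to branch on the code itself. A minimal sketch, assuming `jq` is installed: the functions `error_code` and `error_category` are hypothetical, and the grouping into categories is an assumption rather than part of the API.

```bash
# Hypothetical helper: read a response body on stdin and print its error code.
# Requires jq; prints nothing when the body has no error code.
error_code() {
  jq -r '.error.details.error_code // empty'
}

# Hypothetical helper: group the codes by what likely needs attention.
# Assumption: these categories are illustrative, not returned by the API.
error_category() {
  case "$1" in
    api_key_scope_missing | organization_level_scoped_api_key_required)
      echo credential ;;
    claude_tag_writes_not_enabled | compliance_configuration_restricted)
      echo organization ;;
    environment_not_found | slack_channel_set_up_environment_not_found)
      echo environment ;;
    slack_channel_set_up_settings_conflict)
      echo reread ;;
    *)
      echo general ;;
  esac
}

error_category api_key_scope_missing   # credential
```

With a saved response body in a hypothetical `response.json`, the two combine as `error_category "$(error_code < response.json)"`.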

### Example

```bash
curl "https://api.anthropic.com/v1/organizations/claude_tag/slack_workspaces/$ID" \
    -H 'Content-Type: application/json' \
    -H 'anthropic-version: 2026-10-21' \
    -H 'anthropic-beta: experimental-claude-tag-2026-10-21' \
    -H "Authorization: Bearer $ANTHROPIC_API_KEY" \
    -d '{
          "settings": {
            "enabled": true,
            "instructions": "Keep replies short."
          }
        }'
```
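
The same request can also set an object-valued setting and clear another one with null. A minimal sketch that reuses the URL and headers above, assuming settings left out of the body keep their stored values; both function names are hypothetical.

```bash
# Hypothetical helper: print a body that sets guest_policy and clears model.
workspace_update_body() {
  case "$1" in
    allow | restrict | channel_only) ;;
    *) echo "unknown guest policy: $1" >&2; return 1 ;;
  esac
  # Assumption: settings left out of the body are not changed.
  printf '{"settings":{"guest_policy":{"type":"%s"},"model":null}}\n' "$1"
}

# Hypothetical helper: send that body. Arguments: workspace ID, guest policy.
update_workspace() {
  local body
  body="$(workspace_update_body "$2")" || return 1
  curl "https://api.anthropic.com/v1/organizations/claude_tag/slack_workspaces/$1" \
      -H 'Content-Type: application/json' \
      -H 'anthropic-version: 2026-10-21' \
      -H 'anthropic-beta: experimental-claude-tag-2026-10-21' \
      -H "Authorization: Bearer $ANTHROPIC_API_KEY" \
      -d "$body"
}

# Print the body without sending it.
workspace_update_body restrict
```

Calling `update_workspace "$ID" restrict` would then send the update. The body omits `reply_mode` because a workspace update that sends a value for it is refused.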

#### Response (200)

```json
{
  "id": "id",
  "created_at": "2019-12-27T18:11:19.117Z",
  "settings": {
    "enabled": true,
    "environment_id": "environment_id",
    "guest_policy": {
      "type": "allow"
    },
    "instructions": "instructions",
    "model": "model",
    "reply_mode": {
      "type": "automatic"
    }
  },
  "slack": {
    "workspace_id": "workspace_id"
  },
  "sources": {
    "enabled": {
      "slack_channel_id": "slack_channel_id",
      "type": "slack_channel"
    },
    "environment_id": {
      "slack_channel_id": "slack_channel_id",
      "type": "slack_channel"
    },
    "guest_policy": {
      "slack_channel_id": "slack_channel_id",
      "type": "slack_channel"
    },
    "instructions": [
      {
        "slack_channel_id": "slack_channel_id",
        "type": "slack_channel"
      }
    ],
    "model": {
      "slack_channel_id": "slack_channel_id",
      "type": "slack_channel"
    },
    "reply_mode": {
      "slack_channel_id": "slack_channel_id",
      "type": "slack_channel"
    }
  },
  "type": "slack_workspace",
  "updated_at": "2019-12-27T18:11:19.117Z"
}
```

## Domain types

### Beta Claude Tag Slack Workspace

- `BetaClaudeTagSlackWorkspace object`

  A Slack workspace the organization has connected, either directly or through its Slack Enterprise Grid. It carries the settings the workspace stores or, with `include_inherited`, the settings that apply in it.

  - `type: "slack_workspace"`

  - `id: string`

    The workspace's identifier. Starts with `slws_`. It does not change while the workspace stays set up. A workspace that is removed and set up again gets a new identifier, and the old one keeps returning 404. To find the new identifier, look the workspace up by its Slack identifier.

  - `created_at: string`

    Time the workspace was set up, regardless of how it was set up. It stays the same for as long as `id` does.

    format: date-time

  - `settings: BetaClaudeTagSettings`

    What the workspace itself stores or, with `include_inherited`, what applies in it. `sources` says which.

    - `enabled: boolean or null`

      Whether Claude is on. The nearest settings level that sets it decides.

    - `environment_id: string or null`

      The identifier of the environment Claude's sessions run in, starting with `env_`, or of a self-hosted runner pool, starting with `ccpool_`. The nearest settings level that sets it decides.

    - `guest_policy: BetaClaudeTagGuestPolicy or null`

      What Claude does in a channel while a Slack guest is in it. The nearest settings level that sets it decides.

      - `BetaClaudeTagGuestPolicyAllow object`

        Claude answers in the channel.

        - `type: "allow"`

      - `BetaClaudeTagGuestPolicyRestrict object`

        Claude does not answer in the channel.

        - `type: "restrict"`

      - `BetaClaudeTagGuestPolicyChannelOnly object`

        Claude answers with only the Bundles attached to the channel itself.

        - `type: "channel_only"`

    - `instructions: string or null`

      Instructions for Claude. Instructions add up: the text from every settings level that sets them is joined, broadest first.

    - `model: string or null`

      The model Claude uses: a model identifier or the name of a model line. The nearest settings level that sets it decides. When none does, Claude uses the product's default model.

    - `reply_mode: BetaClaudeTagReplyMode or null`

      How Claude takes part in the channel. Only a channel stores a reply mode, and no settings level passes one on, so it is always null on a workspace. Null on a channel means the channel stores none yet: Claude then follows the reply mode chosen in Slack, or `automatic` if none was chosen. A stored reply mode can be changed but never cleared.

      - `BetaClaudeTagReplyModeAutomatic object`

        Claude reads along and joins in when it can help, and pauses on its own in quiet or busy channels.

        - `type: "automatic"`

      - `BetaClaudeTagReplyModeMentionOnly object`

        Claude replies only when it is @-mentioned.

        - `type: "mention_only"`

      - `BetaClaudeTagReplyModeAlwaysAwake object`

        Like `automatic`, but Claude never pauses on its own. Available where it is enabled for the channel.

        - `type: "always_awake"`

      - `BetaClaudeTagReplyModeThread object`

        Every new top-level message in the channel gets its own reply from Claude, in a thread under it. Available where it is enabled for the channel, and only once Claude has been used in the channel.

        - `type: "thread"`

  - `slack: BetaClaudeTagSlackWorkspaceIdentifiers`

    Slack's own identifier for the workspace.

    - `workspace_id: string`

      Slack's identifier for the workspace, starting with `T`, such as `T0123ABCD`.

  - `sources: BetaClaudeTagSettingSources`

    For each setting, the settings level its value in `settings` comes from.

    - `enabled: BetaClaudeTagSettingSource or null`

      The settings level `enabled` comes from.

      - `BetaClaudeTagSlackChannelSettingSource object`

        The value comes from the addressed Slack channel itself.

        - `type: "slack_channel"`

        - `slack_channel_id: string`

          The channel's identifier, starting with `slch_`.

      - `BetaClaudeTagSlackWorkspaceSettingSource object`

        The value comes from a Slack workspace of the organization.

        - `type: "slack_workspace"`

        - `slack_workspace_id: string`

          The workspace's identifier, starting with `slws_`.

      - `BetaClaudeTagSlackParentChannelSettingSource object`

        The value comes from the channel that a code channel was started from. A parent channel contributes `instructions` and `environment_id` only.

        - `type: "slack_parent_channel"`

        - `slack_channel_id: string`

          The parent channel's identifier, starting with `slch_`.

      - `BetaClaudeTagSlackDefaultSettingSource object`

        The value comes from the organization's Slack defaults, which have no identifier.

        - `type: "slack_default"`

      - `BetaClaudeTagDefaultSettingSource object`

        No settings level sets a value, and the built-in default applies.

        - `type: "default"`

      - `BetaClaudeTagSlackGridChannelSettingSource object`

        The value comes from the addressed channel as it is set up under another workspace of its Enterprise Grid: a channel shared across the Grid keeps one Slack channel identifier in every workspace that sees it.

        - `type: "slack_grid_channel"`

        - `slack: BetaClaudeTagSlackChannelIdentifiers`

          Slack's own identifiers for the channel under that other workspace.

          - `channel_id: string`

            Slack's identifier for the channel, starting with `C` or `G`, such as `C0456EFGH`.

            minLength: 2, maxLength: 32

          - `workspace_id: string`

            Slack's identifier for the workspace the channel is in, starting with `T`, such as `T0123ABCD`.

            minLength: 2, maxLength: 32

    - `environment_id: BetaClaudeTagSettingSource or null`

      The settings level `environment_id` comes from.

    - `guest_policy: BetaClaudeTagSettingSource or null`

      The settings level `guest_policy` comes from.

    - `instructions: array of BetaClaudeTagSettingSource`

      Every settings level that contributes text to `instructions`, broadest first, in the order their text is joined. Empty when none does.

      - `BetaClaudeTagSlackChannelSettingSource object`

        The value comes from the addressed Slack channel itself.

      - `BetaClaudeTagSlackWorkspaceSettingSource object`

        The value comes from a Slack workspace of the organization.

      - `BetaClaudeTagSlackParentChannelSettingSource object`

        The value comes from the channel that a code channel was started from. A parent channel contributes `instructions` and `environment_id` only.

      - `BetaClaudeTagSlackDefaultSettingSource object`

        The value comes from the organization's Slack defaults, which have no identifier.

      - `BetaClaudeTagDefaultSettingSource object`

        No settings level sets a value, and the built-in default applies.

      - `BetaClaudeTagSlackGridChannelSettingSource object`

        The value comes from the addressed channel as it is set up under another workspace of its Enterprise Grid: a channel shared across the Grid keeps one Slack channel identifier in every workspace that sees it.

    - `model: BetaClaudeTagSettingSource or null`

      The settings level `model` comes from.

    - `reply_mode: BetaClaudeTagSettingSource or null`

      The settings level `reply_mode` comes from: the channel, when it stores a reply mode. With `include_inherited=true` and no stored mode, it is `default`.

  - `updated_at: string`

    Time Claude Tag's record of the workspace last changed. It moves on every change to a setting, and it can also move when data that no response includes changes. A later value therefore means the workspace should be read again, not that a setting changed. Attaching or detaching a Bundle does not by itself move it.

    format: date-time
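
Because `id` changes when a workspace is removed and set up again, a caller holding an old `id` can recover the current one from `slack.workspace_id`. A minimal sketch using the list method's `slack_workspace_id` parameter and the headers of the list example, assuming `jq` is installed; both function names are hypothetical.

```bash
# Hypothetical helper: build the list URL filtered to one Slack workspace.
lookup_url() {
  printf '%s?slack_workspace_id=%s\n' \
      'https://api.anthropic.com/v1/organizations/claude_tag/slack_workspaces' "$1"
}

# Hypothetical helper: print the current slws_ identifier, or nothing when
# data is empty. Requires jq. Returns 1 when the request fails.
current_workspace_id() {
  local response
  # Same headers as the list example.
  response="$(curl --silent --show-error --fail "$(lookup_url "$1")" \
      -H 'anthropic-version: 2026-10-21' \
      -H 'anthropic-beta: experimental-claude-tag-2026-10-21' \
      -H "Authorization: Bearer $ANTHROPIC_API_KEY")" || return 1
  printf '%s\n' "$response" | jq -r '.data[0].id // empty'
}

# Print the URL without sending a request.
lookup_url T0123ABCD
```

Calling `current_workspace_id T0123ABCD` would perform the lookup. The response is captured before it reaches `jq` so that a failed request, such as a 404, is not mistaken for an empty result.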