---
title: Spend Limits
url: https://platform.claude.com/docs/en/api/beta/organization/spend_limits
---

# Spend Limits

## Set Spend Limit

**POST** `/v1/organizations/spend_limits`

Set a spend limit.

This is an upsert keyed on (`scope`, `period`): setting a limit that already
exists overwrites it in place. A Claude Enterprise organization sets `user`
limits; its seat-tier, group, and organization-level defaults are configured
in claude.ai. A Claude Console organization sets `organization` and
`workspace` limits, which are monthly and always carry an amount. Setting
`organization` and `workspace` limits is in an early access preview. To
request access, contact your Anthropic account team.
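
These rules can be checked locally before sending a request. The following is a minimal sketch: `can_set_limit` and the `enterprise`/`console` labels are hypothetical names, and it assumes a `user` limit accepts any period and either an amount or `null`.

```bash
# Hypothetical helper: mirrors the rules above locally and does not call the API.
# Usage: can_set_limit <enterprise|console> <scope_type> <period> <amount|null>
can_set_limit() {
  case "$1:$2" in
    enterprise:user)
      # Assumption: any period and either an amount or null are accepted.
      return 0 ;;
    console:organization | console:workspace)
      # Console limits are monthly and always carry an amount.
      [ "$3" = "monthly" ] && [ "$4" != "null" ] ;;
    *)
      # Any other organization and scope combination is rejected.
      return 1 ;;
  esac
}

can_set_limit console workspace monthly 50000 && echo allowed   # allowed
can_set_limit console workspace weekly 50000 || echo rejected   # rejected
```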

### Headers

- `"anthropic-version": optional string`

  The version of the Claude API you want to use.

  Read more about [versioning and our version history](https://platform.claude.com/docs/en/api/versioning?sdk=http).

- `"anthropic-beta": optional array of AnthropicBeta`

  Optional header to specify the beta version(s) you want to use.

  - `string`

  - `"computer-use-2024-10-22"`

  - `"computer-use-2025-01-24"`

  - `"output-128k-2025-02-19"`

  - `"mcp-client-2025-04-04"`

  - `"mcp-client-2025-11-20"`

  - `"dev-full-thinking-2025-05-14"`

  - `"interleaved-thinking-2025-05-14"`

  - `"code-execution-2025-05-22"`

  - `"context-1m-2025-08-07"`

  - `"context-management-2025-06-27"`

  - `"model-context-window-exceeded-2025-08-26"`

  - `"fast-mode-2026-02-01"`

  - `"output-300k-2026-03-24"`

  - `"user-profiles-2026-03-24"`

  - `"user-profiles-2026-08-18"`

  - `"user-profiles-2026-09-04"`

  - `"advisor-tool-2026-03-01"`

  - `"managed-agents-2026-04-01"`

  - `"dreaming-2026-04-21"`

  - `"thinking-token-count-2026-05-13"`

  - `"server-side-fallback-2026-06-01"`

  - `"server-side-fallback-2026-07-01"`

  - `"fallback-credit-2026-06-01"`

  - `"fallback-credit-2026-07-01"`

  - `"agent-memory-2026-07-22"`

  - `"mid-conversation-tool-changes-2026-07-01"`

  - `"compact-2026-01-12"`

  - `"computer-use-2025-11-24"`

  - `"mcp-tunnels-2026-06-22"`

  - `"structured-outputs-2025-11-13"`

  - `"task-budgets-2026-03-13"`

  - `"thinking-display-updates-2026-08-18"`

  - `"mid-conversation-output-config-2026-07-01"`

  - `"thinking-binding-controls-2026-08-01"`

  - `"mid-conversation-system-clear-at-2026-08-21"`

  - `"compact-2026-09-04"`

  - `"inline-tools-2026-09-15"`

  - `"mcp-client-2026-09-15"`

  - `"ce-plugins-2026-09-01"`

  - `"spend-limit-reads-2026-09-26"`

  - `"telemetry-destinations-2026-08-11"`

  - `"webhooks-2026-10-07"`

  - `"admin-user-sign-out-2026-10-08"`

  - `"message-threads-2026-08-12"`

  - `"analytics-usage-cost-2026-08-24"`

  - `"experimental-claude-tag-2026-10-21"`

  - `"admin-ip-allowlist-2026-10-22"`

  - `"ce-claude-code-managed-settings-2026-10-06"`

  - `"ce-connectors-2026-09-16"`

  - `"ce-project-tags-2026-10-09"`

  - `"efs-2026-10-01"`

  - `"google-managed-data-controls-2026-09-01"`

  - `"mcp-client-2026-11-21"`

  - `"platform-efs-attestation-2026-11-05"`

  - `"resumption-2026-10-08"`

  - `"thinking-display-titles-2026-12-01"`

  - `"user-profiles-billing-2026-10-01"`

### Body parameters

- `amount: string or null`

  Limit amount as a non-negative integer decimal string in the minor unit of the organization's billing currency (cents for USD): `"50000"` is $500.00. `null` sets an explicit no-limit override for this scope and `period` only. Each period resolves independently, so caps for other periods still apply.

- `scope: BetaSpendLimitUserScope or BetaSpendLimitOrganizationScope or BetaSpendLimitWorkspaceScope`

  What the limit applies to. Claude Enterprise organizations set `user` limits. Claude Console organizations set `organization` and `workspace` limits. Any other combination returns a 400 error. Setting `organization` and `workspace` limits through the API is in an early access preview. To request access, contact your Anthropic account team.

  - `BetaSpendLimitUserScope object`

    Scope selecting a single member of the organization.

    - `type: "user"`

      Scope type. Always `user` for this scope.

      default: user

    - `user_id: string`

      Tagged ID of the member the spend limit applies to.

  - `BetaSpendLimitOrganizationScope object`

    - `type: "organization"`

      default: organization

  - `BetaSpendLimitWorkspaceScope object`

    Scope selecting one workspace of a Claude Console organization.

    - `type: "workspace"`

      Scope type. Always `workspace` for this scope.

      default: workspace

    - `workspace_id: string`

      Tagged ID of the workspace the spend limit applies to.

- `period: optional BetaSpendLimitPeriod`

  Length of the window after which the limit resets. `amount` caps spend within each period.

  - `"daily"`

  - `"monthly"`

  - `"weekly"`
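
Because `amount` is an integer string in minor units, a value such as `500.00` has to be converted before it is sent. This sketch does so with string operations, which avoids floating-point rounding. `to_minor_units` is a hypothetical helper, and it assumes a currency with two decimal places, such as USD.

```bash
# Hypothetical helper: convert a major-unit amount ("500.00") to minor units.
# Assumption: the billing currency has two decimal places (cents for USD).
to_minor_units() {
  case "$1" in
    "" | *[!0-9.]* | .* | *.*.*) return 1 ;;    # empty, negative, or malformed
    *.??) digits="${1%.*}${1#*.}" ;;            # 500.00 -> 50000
    *.?)  digits="${1%.*}${1#*.}0" ;;           # 12.5   -> 1250
    *.*)  return 1 ;;                           # zero or 3+ fractional digits
    *)    digits="${1}00" ;;                    # 500    -> 50000
  esac
  # Drop leading zeros but keep at least one digit.
  printf '%s\n' "$digits" | sed 's/^0*\([0-9]\)/\1/'
}

# Build a request body for a monthly per-user limit of $500.00.
printf '{"amount":"%s","scope":{"type":"user","user_id":"%s"},"period":"monthly"}\n' \
    "$(to_minor_units 500.00)" user_01WxYzAbCdEfGhJkMnPqRsTu
```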

### Returns

- `BetaSpendLimit object`

  A configured spend limit: a cap on metered spend for one scope and period.

  - `type: "spend_limit"`

    Object type. Always `spend_limit`.

    default: spend_limit

  - `id: string`

    Unique tagged ID of the spend limit (`spl_...`).

  - `amount: string or null`

    Limit amount as a non-negative integer decimal string in the minor unit of `currency` (cents for USD): `"50000"` is $500.00. `null` means no numeric cap is configured at this scope; see the effective report for whether a limit applies.

  - `auto_raise: BetaSpendLimitAutoRaise or null`

    Read-only. The automatic raise on this limit, or `null` if it has none. Only a Claude Enterprise member's per-user limit can have one. The raise is set when the member's spend-limit increase request is approved automatically, and Anthropic reverts the limit some time after the raise's `expires_at`. Setting the limit to a different amount before the revert, through this API or in claude.ai, ends the raise for good: this field becomes `null` and the limit is not reverted, even if a later write sets the raised amount again. Setting the same amount leaves the raise in place, and the limit still reverts. A later period's automatic approval can start a new raise on the same limit.

    - `expires_at: string`

      RFC 3339 datetime at which the raise expires: the start of the limit's next period. The limit keeps the raised amount until Anthropic reverts it some time later, so this can be in the past.

      format: date-time

    - `reverts_to: BetaSpendLimitAutoRaiseRevertsTo`

      What the revert does: restore the member's earlier per-user amount, or remove this limit so an inherited one applies again.

      - `BetaSpendLimitAutoRaiseRevertsToAmount object`

        The member had a per-user limit before the raise. The revert restores
        this amount.

        - `type: "amount"`

          Always `amount` for this variant.

          default: amount

        - `amount: string`

          The per-user limit the member had before the raise, as a non-negative integer decimal string in the minor unit of the limit's `currency`.

      - `BetaSpendLimitAutoRaiseRevertsToInherited object`

        The member had no per-user limit for this period before the raise. The
        revert removes this limit, and any inherited limit applies again.

        - `type: "inherited"`

          Always `inherited` for this variant.

          default: inherited

    - `spend_limit_increase_request_id: string`

      Tagged ID (`slir_...`) of the spend-limit increase request whose automatic approval set this limit.

  - `created_at: string`

    RFC 3339 datetime at which the spend limit was created.

    format: date-time

  - `currency: string`

    ISO 4217 code of the organization's billing currency; the unit for `amount`.

  - `is_enabled: boolean`

    Read-only. `false` when extra usage is switched off for this organization (`organization` limit); `amount` is kept and applies again when it's switched back on. Always `true` for other limits.

  - `period: BetaSpendLimitPeriod`

    Length of the window after which the limit resets. `amount` caps spend within each period.

    - `"daily"`

    - `"monthly"`

    - `"weekly"`

  - `scope: BetaSpendLimitUserScope or BetaSpendLimitSeatTierScope or BetaSpendLimitRBACGroupScope or 4 more`

    What the limit applies to. A tagged union on `type`; each variant carries the identifier for its scope.

    - `BetaSpendLimitUserScope object`

      Scope selecting a single member of the organization.

      - `type: "user"`

        Scope type. Always `user` for this scope.

        default: user

      - `user_id: string`

        Tagged ID of the member the spend limit applies to.

    - `BetaSpendLimitSeatTierScope object`

      - `type: "seat_tier"`

        default: seat_tier

      - `seat_tier: string`

    - `BetaSpendLimitRBACGroupScope object`

      - `type: "rbac_group"`

        default: rbac_group

      - `rbac_group_id: string`

    - `BetaSpendLimitOrganizationServiceScope object`

      - `type: "organization_service"`

        default: organization_service

      - `service: string`

    - `BetaSpendLimitOrganizationScope object`

      - `type: "organization"`

        default: organization

    - `BetaSpendLimitWorkspaceScope object`

      Scope selecting one workspace of a Claude Console organization.

      - `type: "workspace"`

        Scope type. Always `workspace` for this scope.

        default: workspace

      - `workspace_id: string`

        Tagged ID of the workspace the spend limit applies to.

    - `BetaSpendLimitUsageTierScope object`

      Scope of the monthly spend cap Anthropic sets for a Claude Console
      organization from its usage tier, or a higher cap Anthropic granted the
      organization. Read-only; its `created_at` and `updated_at` are the
      organization's creation time, so `amount` can change while `updated_at` stays
      the same.

      - `type: "usage_tier"`

        Scope type. Always `usage_tier` for this scope.

        default: usage_tier

  - `updated_at: string`

    RFC 3339 datetime at which the spend limit was last modified.

    format: date-time
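
The `auto_raise` rules decide which amount a member ends up with once the revert runs. This sketch models them for at most one write made before the revert; `limit_after_revert`, the `-` marker for "no write", and the sample amounts are hypothetical.

```bash
# Hypothetical model of the auto_raise rules; it does not call the API.
# Usage: limit_after_revert <raised> <written|-> <reverts_to.type> [reverts_to.amount]
limit_after_revert() {
  raised=$1 written=$2 revert_type=$3 revert_amount=${4:-}
  if [ "$written" != "-" ] && [ "$written" != "$raised" ]; then
    # A different amount ends the raise, so nothing is reverted.
    echo "$written"
    return
  fi
  # No write, or the same amount: the raise stays and the revert runs.
  case "$revert_type" in
    amount)    echo "$revert_amount" ;;   # earlier per-user amount restored
    inherited) echo "inherited" ;;        # limit removed; inherited one applies
  esac
}

limit_after_revert 80000 -     amount 50000   # 50000
limit_after_revert 80000 80000 amount 50000   # 50000
limit_after_revert 80000 60000 amount 50000   # 60000
limit_after_revert 80000 -     inherited      # inherited
```

The second case is the one to watch: writing the raised amount again does not make the raise permanent.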

### Errors

Any method can also return the general [HTTP errors](https://platform.claude.com/docs/en/api/errors?sdk=http).

Each code below is the value of `error.details.error_code` in the response body.

- `sandbox_egress_restricted` (HTTP status 403)

  The request came from a Claude sandbox with restricted network access, which is not allowed to make this request. Send it from outside the sandbox, or from a sandbox with unrestricted network access.

- `spend_limits_admin_api_writes_not_enabled` (HTTP status 403)

  The organization cannot retrieve, set, or delete spend limits with an Admin API credential.
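
Both codes share HTTP status 403, so a client has to read `error.details.error_code` to tell them apart. This is a minimal sketch: `explain_error` and its messages are hypothetical, the sample body shows only that one field, and it assumes `error_code` appears once in the body.

```bash
# Hypothetical helper: map the error_code in a response body to a next step.
# Assumption: "error_code" appears once and its value has no escaped quotes.
explain_error() {
  code=$(printf '%s\n' "$1" |
    sed -n 's/.*"error_code"[[:space:]]*:[[:space:]]*"\([^"]*\)".*/\1/p')
  case "$code" in
    sandbox_egress_restricted)
      echo "resend from outside the restricted sandbox" ;;
    spend_limits_admin_api_writes_not_enabled)
      echo "Admin API access to spend limits is not enabled" ;;
    *)
      echo "see the general HTTP errors" ;;
  esac
}

# Trimmed sample body containing only the field documented above.
explain_error '{"error": {"details": {"error_code": "sandbox_egress_restricted"}}}'
# resend from outside the restricted sandbox
```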

### Example

```bash
curl https://api.anthropic.com/v1/organizations/spend_limits \
    -H 'Content-Type: application/json' \
    -H 'anthropic-version: 2026-10-21' \
    -H "Authorization: Bearer $ANTHROPIC_API_KEY" \
    -d '{
          "amount": "50000",
          "scope": {
            "type": "user",
            "user_id": "user_01WxYzAbCdEfGhJkMnPqRsTu"
          },
          "period": "monthly"
        }'
```

#### Response (200)

```json
{
  "id": "id",
  "amount": "50000",
  "auto_raise": {
    "expires_at": "2019-12-27T18:11:19.117Z",
    "reverts_to": {
      "amount": "50000",
      "type": "amount"
    },
    "spend_limit_increase_request_id": "spend_limit_increase_request_id"
  },
  "created_at": "2019-12-27T18:11:19.117Z",
  "currency": "USD",
  "is_enabled": true,
  "period": "daily",
  "scope": {
    "type": "user",
    "user_id": "user_01WxYzAbCdEfGhJkMnPqRsTu"
  },
  "type": "spend_limit",
  "updated_at": "2019-12-27T18:11:19.117Z"
}
```
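
The same endpoint covers the other request shapes described in the body parameters. This sketch wraps the request in a hypothetical `set_spend_limit` function and shows a no-limit override for one period and a workspace limit; `wrkspc_example` is a placeholder, not a real ID.

```bash
# Hypothetical wrapper: POST the given JSON body to the Set Spend Limit endpoint.
set_spend_limit() {
  curl -sS https://api.anthropic.com/v1/organizations/spend_limits \
      -H 'Content-Type: application/json' \
      -H 'anthropic-version: 2026-10-21' \
      -H "Authorization: Bearer $ANTHROPIC_API_KEY" \
      -d "$1"
}

# Claude Enterprise: no weekly cap for this member; caps for other periods still apply.
no_limit_body='{"amount": null, "scope": {"type": "user", "user_id": "user_01WxYzAbCdEfGhJkMnPqRsTu"}, "period": "weekly"}'

# Claude Console (early access preview): monthly, with an amount.
# wrkspc_example is a hypothetical workspace ID.
workspace_body='{"amount": "50000", "scope": {"type": "workspace", "workspace_id": "wrkspc_example"}, "period": "monthly"}'
```

Send either body with, for example, `set_spend_limit "$no_limit_body"`. Note that `null` is unquoted, while a numeric `amount` is a string.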

## Get Spend Limit

**GET** `/v1/organizations/spend_limits/{spend_limit_id}`

Retrieve a spend limit by ID.

### Path parameters

- `spend_limit_id: string`

  Tagged ID of the spend limit (`spl_...`).

### Headers

- `"anthropic-version": optional string`

  The version of the Claude API you want to use.

  Read more about [versioning and our version history](https://platform.claude.com/docs/en/api/versioning?sdk=http).

### Returns

- `BetaSpendLimit object`

  A configured spend limit: a cap on metered spend for one scope and period.

  - `type: "spend_limit"`

    Object type. Always `spend_limit`.

    default: spend_limit

  - `id: string`

    Unique tagged ID of the spend limit (`spl_...`).

  - `amount: string or null`

    Limit amount as a non-negative integer decimal string in the minor unit of `currency` (cents for USD): `"50000"` is $500.00. `null` means no numeric cap is configured at this scope; see the effective report for whether a limit applies.

  - `auto_raise: BetaSpendLimitAutoRaise or null`

    Read-only. The automatic raise on this limit, or `null` if it has none. Only a Claude Enterprise member's per-user limit can have one. The raise is set when the member's spend-limit increase request is approved automatically, and Anthropic reverts the limit some time after the raise's `expires_at`. Setting the limit to a different amount before the revert, through this API or in claude.ai, ends the raise for good: this field becomes `null` and the limit is not reverted, even if a later write sets the raised amount again. Setting the same amount leaves the raise in place, and the limit still reverts. A later period's automatic approval can start a new raise on the same limit.

    - `expires_at: string`

      RFC 3339 datetime at which the raise expires: the start of the limit's next period. The limit keeps the raised amount until Anthropic reverts it some time later, so this can be in the past.

      format: date-time

    - `reverts_to: BetaSpendLimitAutoRaiseRevertsTo`

      What the revert does: restore the member's earlier per-user amount, or remove this limit so an inherited one applies again.

      - `BetaSpendLimitAutoRaiseRevertsToAmount object`

        The member had a per-user limit before the raise. The revert restores
        this amount.

        - `type: "amount"`

          Always `amount` for this variant.

          default: amount

        - `amount: string`

          The per-user limit the member had before the raise, as a non-negative integer decimal string in the minor unit of the limit's `currency`.

      - `BetaSpendLimitAutoRaiseRevertsToInherited object`

        The member had no per-user limit for this period before the raise. The
        revert removes this limit, and any inherited limit applies again.

        - `type: "inherited"`

          Always `inherited` for this variant.

          default: inherited

    - `spend_limit_increase_request_id: string`

      Tagged ID (`slir_...`) of the spend-limit increase request whose automatic approval set this limit.

  - `created_at: string`

    RFC 3339 datetime at which the spend limit was created.

    format: date-time

  - `currency: string`

    ISO 4217 code of the organization's billing currency; the unit for `amount`.

  - `is_enabled: boolean`

    Read-only. `false` when extra usage is switched off for this organization (`organization` limit); `amount` is kept and applies again when it's switched back on. Always `true` for other limits.

  - `period: BetaSpendLimitPeriod`

    Length of the window after which the limit resets. `amount` caps spend within each period.

    - `"daily"`

    - `"monthly"`

    - `"weekly"`

  - `scope: BetaSpendLimitUserScope or BetaSpendLimitSeatTierScope or BetaSpendLimitRBACGroupScope or 4 more`

    What the limit applies to. A tagged union on `type`; each variant carries the identifier for its scope.

    - `BetaSpendLimitUserScope object`

      Scope selecting a single member of the organization.

      - `type: "user"`

        Scope type. Always `user` for this scope.

        default: user

      - `user_id: string`

        Tagged ID of the member the spend limit applies to.

    - `BetaSpendLimitSeatTierScope object`

      - `type: "seat_tier"`

        default: seat_tier

      - `seat_tier: string`

    - `BetaSpendLimitRBACGroupScope object`

      - `type: "rbac_group"`

        default: rbac_group

      - `rbac_group_id: string`

    - `BetaSpendLimitOrganizationServiceScope object`

      - `type: "organization_service"`

        default: organization_service

      - `service: string`

    - `BetaSpendLimitOrganizationScope object`

      - `type: "organization"`

        default: organization

    - `BetaSpendLimitWorkspaceScope object`

      Scope selecting one workspace of a Claude Console organization.

      - `type: "workspace"`

        Scope type. Always `workspace` for this scope.

        default: workspace

      - `workspace_id: string`

        Tagged ID of the workspace the spend limit applies to.

    - `BetaSpendLimitUsageTierScope object`

      Scope of the monthly spend cap Anthropic sets for a Claude Console
      organization from its usage tier, or a higher cap Anthropic granted the
      organization. Read-only; its `created_at` and `updated_at` are the
      organization's creation time, so `amount` can change while `updated_at` stays
      the same.

      - `type: "usage_tier"`

        Scope type. Always `usage_tier` for this scope.

        default: usage_tier

  - `updated_at: string`

    RFC 3339 datetime at which the spend limit was last modified.

    format: date-time
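
Displaying a retrieved limit means reading `amount`, `currency`, and `is_enabled` together. This sketch shows one way to combine them; `describe_limit` and its wording are hypothetical, and it assumes a two-decimal currency and an `amount` without leading zeros.

```bash
# Hypothetical helper. Usage: describe_limit <amount|null> <currency> <is_enabled>
# Assumptions: two decimal places; amount has no leading zeros.
describe_limit() {
  amount=$1 currency=$2 is_enabled=$3
  if [ "$amount" = "null" ]; then
    # A limit from another scope may still apply; see the effective report.
    echo "no numeric cap at this scope"
    return
  fi
  text=$(printf '%d.%02d %s' $((amount / 100)) $((amount % 100)) "$currency")
  if [ "$is_enabled" = "false" ]; then
    # The amount is kept and applies again when extra usage is switched back on.
    text="$text (extra usage is off)"
  fi
  echo "$text"
}

describe_limit 50000 USD true    # 500.00 USD
describe_limit 1205 USD false    # 12.05 USD (extra usage is off)
describe_limit null USD true     # no numeric cap at this scope
```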

### Errors

Any method can also return the general [HTTP errors](https://platform.claude.com/docs/en/api/errors?sdk=http).

Each code below is the value of `error.details.error_code` in the response body.

- `spend_limits_admin_api_writes_not_enabled` (HTTP status 403)

  The organization cannot retrieve, set, or delete spend limits with an Admin API credential.

### Example

```bash
curl "https://api.anthropic.com/v1/organizations/spend_limits/$SPEND_LIMIT_ID" \
    -H 'anthropic-version: 2026-10-21' \
    -H "Authorization: Bearer $ANTHROPIC_API_KEY"
```

#### Response (200)

```json
{
  "id": "id",
  "amount": "50000",
  "auto_raise": {
    "expires_at": "2019-12-27T18:11:19.117Z",
    "reverts_to": {
      "amount": "50000",
      "type": "amount"
    },
    "spend_limit_increase_request_id": "spend_limit_increase_request_id"
  },
  "created_at": "2019-12-27T18:11:19.117Z",
  "currency": "USD",
  "is_enabled": true,
  "period": "daily",
  "scope": {
    "type": "user",
    "user_id": "user_01WxYzAbCdEfGhJkMnPqRsTu"
  },
  "type": "spend_limit",
  "updated_at": "2019-12-27T18:11:19.117Z"
}
```

## Delete Spend Limit

**DELETE** `/v1/organizations/spend_limits/{spend_limit_id}`

Delete a spend limit.

For a Claude Enterprise organization, this deletes a per-user override, and
the member falls back to any inherited spend limit for that period. The
organization's seat-tier, group, and organization-level limits cannot be
deleted through this endpoint. A Claude Console organization can delete its
`organization` and `workspace` limits, but not its `usage_tier` limit.
Deleting `organization` and `workspace` limits through the API is in an early
access preview.
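
A cleanup script can skip limits this endpoint cannot delete instead of sending a request that fails. This is a minimal sketch: `delete_spend_limit` and the `enterprise`/`console` labels are hypothetical, and it assumes the caller already knows the limit's `scope.type` from an earlier Get or List response.

```bash
# Hypothetical wrapper.
# Usage: delete_spend_limit <enterprise|console> <scope.type> <spend_limit_id>
delete_spend_limit() {
  case "$1:$2" in
    enterprise:user | console:organization | console:workspace)
      curl -sS -X DELETE \
          "https://api.anthropic.com/v1/organizations/spend_limits/$3" \
          -H 'anthropic-version: 2026-10-21' \
          -H "Authorization: Bearer $ANTHROPIC_API_KEY" ;;
    *)
      # For example, an Enterprise seat_tier limit or a Console usage_tier limit.
      echo "skipping $3: $2 limits cannot be deleted here" >&2
      return 1 ;;
  esac
}
```

For example, `delete_spend_limit enterprise user "$SPEND_LIMIT_ID"` sends the request, while `delete_spend_limit console usage_tier "$SPEND_LIMIT_ID"` skips it.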

### Path parameters

- `spend_limit_id: string`

  Tagged ID of the spend limit (`spl_...`).

### Headers

- `"anthropic-version": optional string`

  The version of the Claude API you want to use.

  Read more about [versioning and our version history](https://platform.claude.com/docs/en/api/versioning?sdk=http).

### Returns

- `type: "spend_limit_deleted"`

  default: spend_limit_deleted

- `spend_limit_id: string`

  ID of the deleted spend limit.

- `id: string`

  **Deprecated**: Use `spend_limit_id` instead; `id` always has the same value.

### Errors

Any method can also return the general [HTTP errors](https://platform.claude.com/docs/en/api/errors?sdk=http).

Each code below is the value of `error.details.error_code` in the response body.

- `sandbox_egress_restricted` (HTTP status 403)

  The request came from a Claude sandbox with restricted network access, which is not allowed to make this request. Send it from outside the sandbox, or from a sandbox with unrestricted network access.

- `spend_limits_admin_api_writes_not_enabled` (HTTP status 403)

  The organization cannot retrieve, set, or delete spend limits with an Admin API credential.

### Example

```bash
curl "https://api.anthropic.com/v1/organizations/spend_limits/$SPEND_LIMIT_ID" \
    -X DELETE \
    -H 'anthropic-version: 2026-10-21' \
    -H "Authorization: Bearer $ANTHROPIC_API_KEY"
```

#### Response (200)

```json
{
  "id": "id",
  "spend_limit_id": "spend_limit_id",
  "type": "spend_limit_deleted"
}
```

## List Spend Limits

**GET** `/v1/organizations/spend_limits`

List the organization's spend limits.

A Claude Console organization's limits, including any read-only `usage_tier`
limit, are returned newest first. Listing them is in an early access preview.
To request access, contact your Anthropic account team. A Claude Enterprise
organization's limits are grouped by scope type, in the order `organization`,
`seat_tier`, `rbac_group`, `organization_service`, `user`; within a type they
are returned in a fixed order that is not creation order.
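
A Claude Enterprise client that wants newest-first results therefore has to sort on `created_at` itself. This sketch assumes every timestamp is in UTC with the same precision, in which case a plain string sort matches time order; `newest_first` and the sample rows are hypothetical.

```bash
# Hypothetical helper: reads "<created_at> <id>" lines, prints newest first.
# Assumption: all timestamps are UTC ("Z") with the same fractional precision.
newest_first() {
  LC_ALL=C sort -r
}

# Hypothetical sample rows.
printf '%s\n' \
    '2019-12-27T18:11:19.117Z spl_a' \
    '2020-03-01T09:00:00.000Z spl_b' \
    '2020-01-15T12:30:00.000Z spl_c' | newest_first
# 2020-03-01T09:00:00.000Z spl_b
# 2020-01-15T12:30:00.000Z spl_c
# 2019-12-27T18:11:19.117Z spl_a
```

If `jq` is available, `jq -r '.data[] | "\(.created_at) \(.id)"'` turns a list response into lines of this shape.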

### Query parameters

- `limit: optional number`

  Maximum number of limits per page. Defaults to `20`.

  default: 20, minimum: 1, maximum: 1000

- `page: optional string`

  Opaque cursor from a previous response's `next_page` field.

- `"scope_type[]": optional array of "organization" or "organization_service" or "rbac_group" or 4 more`

  Return only limits with these scope types. Omit to return all scope types. A scope type that doesn't apply to the organization returns a 400 error.

  maxItems: 100

  - `"organization"`

  - `"organization_service"`

  - `"rbac_group"`

  - `"seat_tier"`

  - `"usage_tier"`

  - `"user"`

  - `"workspace"`

- `workspace_id: optional string`

  Return only the limits whose `scope.workspace_id` is this workspace (`wrkspc_...`). Claude Console organizations only; other organizations receive a 400 error.
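
curl treats `[]` in a URL as a glob pattern, so it is simpler to pass `scope_type[]` with `-G` and `--data-urlencode`. This sketch assumes the array is sent by repeating the parameter once per value; `list_limits_by_scope` is a hypothetical wrapper and `limit=100` is an arbitrary page size.

```bash
# Hypothetical wrapper. Usage: list_limits_by_scope <scope_type>...
# Assumption: the array is encoded as one scope_type[]=<value> pair per value.
list_limits_by_scope() {
  count=$#
  for scope in "$@"; do
    set -- "$@" --data-urlencode "scope_type[]=$scope"
  done
  shift "$count"   # drop the raw scope names, keeping only the curl options

  # -G appends the data options to the URL as a GET query string.
  curl -sS -G https://api.anthropic.com/v1/organizations/spend_limits \
      -d limit=100 "$@" \
      -H 'anthropic-version: 2026-10-21' \
      -H 'anthropic-beta: spend-limit-reads-2026-09-26' \
      -H "Authorization: Bearer $ANTHROPIC_API_KEY"
}
```

For example, `list_limits_by_scope seat_tier rbac_group` requests only those two scope types.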

### Headers

- `"anthropic-version": optional string`

  The version of the Claude API you want to use.

  Read more about [versioning and our version history](https://platform.claude.com/docs/en/api/versioning?sdk=http).

- `"anthropic-beta": array of AnthropicBeta`

  This endpoint is in beta: requests must send `spend-limit-reads-2026-09-26` in this header.

  - `string`

  - `"computer-use-2024-10-22"`

  - `"computer-use-2025-01-24"`

  - `"output-128k-2025-02-19"`

  - `"mcp-client-2025-04-04"`

  - `"mcp-client-2025-11-20"`

  - `"dev-full-thinking-2025-05-14"`

  - `"interleaved-thinking-2025-05-14"`

  - `"code-execution-2025-05-22"`

  - `"context-1m-2025-08-07"`

  - `"context-management-2025-06-27"`

  - `"model-context-window-exceeded-2025-08-26"`

  - `"fast-mode-2026-02-01"`

  - `"output-300k-2026-03-24"`

  - `"user-profiles-2026-03-24"`

  - `"user-profiles-2026-08-18"`

  - `"user-profiles-2026-09-04"`

  - `"advisor-tool-2026-03-01"`

  - `"managed-agents-2026-04-01"`

  - `"dreaming-2026-04-21"`

  - `"thinking-token-count-2026-05-13"`

  - `"server-side-fallback-2026-06-01"`

  - `"server-side-fallback-2026-07-01"`

  - `"fallback-credit-2026-06-01"`

  - `"fallback-credit-2026-07-01"`

  - `"agent-memory-2026-07-22"`

  - `"mid-conversation-tool-changes-2026-07-01"`

  - `"compact-2026-01-12"`

  - `"computer-use-2025-11-24"`

  - `"mcp-tunnels-2026-06-22"`

  - `"structured-outputs-2025-11-13"`

  - `"task-budgets-2026-03-13"`

  - `"thinking-display-updates-2026-08-18"`

  - `"mid-conversation-output-config-2026-07-01"`

  - `"thinking-binding-controls-2026-08-01"`

  - `"mid-conversation-system-clear-at-2026-08-21"`

  - `"compact-2026-09-04"`

  - `"inline-tools-2026-09-15"`

  - `"mcp-client-2026-09-15"`

  - `"ce-plugins-2026-09-01"`

  - `"spend-limit-reads-2026-09-26"`

  - `"telemetry-destinations-2026-08-11"`

  - `"webhooks-2026-10-07"`

  - `"admin-user-sign-out-2026-10-08"`

  - `"message-threads-2026-08-12"`

  - `"analytics-usage-cost-2026-08-24"`

  - `"experimental-claude-tag-2026-10-21"`

  - `"admin-ip-allowlist-2026-10-22"`

  - `"ce-claude-code-managed-settings-2026-10-06"`

  - `"ce-connectors-2026-09-16"`

  - `"ce-project-tags-2026-10-09"`

  - `"efs-2026-10-01"`

  - `"google-managed-data-controls-2026-09-01"`

  - `"mcp-client-2026-11-21"`

  - `"platform-efs-attestation-2026-11-05"`

  - `"resumption-2026-10-08"`

  - `"thinking-display-titles-2026-12-01"`

  - `"user-profiles-billing-2026-10-01"`

### Returns

- `data: array of BetaSpendLimit`

  - `type: "spend_limit"`

    Object type. Always `spend_limit`.

    default: spend_limit

  - `id: string`

    Unique tagged ID of the spend limit (`spl_...`).

  - `amount: string or null`

    Limit amount as a non-negative integer decimal string in the minor unit of `currency` (cents for USD): `"50000"` is $500.00. `null` means no numeric cap is configured at this scope; see the effective report for whether a limit applies.

  - `auto_raise: BetaSpendLimitAutoRaise or null`

    Read-only. The automatic raise on this limit, or `null` if it has none. Only a Claude Enterprise member's per-user limit can have one. The raise is set when the member's spend-limit increase request is approved automatically, and Anthropic reverts the limit some time after the raise's `expires_at`. Setting the limit to a different amount before the revert, through this API or in claude.ai, ends the raise for good: this field becomes `null` and the limit is not reverted, even if a later write sets the raised amount again. Setting the same amount leaves the raise in place, and the limit still reverts. A later period's automatic approval can start a new raise on the same limit.

    - `expires_at: string`

      RFC 3339 datetime at which the raise expires: the start of the limit's next period. The limit keeps the raised amount until Anthropic reverts it some time later, so this can be in the past.

      format: date-time

    - `reverts_to: BetaSpendLimitAutoRaiseRevertsTo`

      What the revert does: restore the member's earlier per-user amount, or remove this limit so an inherited one applies again.

      - `BetaSpendLimitAutoRaiseRevertsToAmount object`

        The member had a per-user limit before the raise. The revert restores
        this amount.

        - `type: "amount"`

          Always `amount` for this variant.

          default: amount

        - `amount: string`

          The per-user limit the member had before the raise, as a non-negative integer decimal string in the minor unit of the limit's `currency`.

      - `BetaSpendLimitAutoRaiseRevertsToInherited object`

        The member had no per-user limit for this period before the raise. The
        revert removes this limit, and any inherited limit applies again.

        - `type: "inherited"`

          Always `inherited` for this variant.

          default: inherited

    - `spend_limit_increase_request_id: string`

      Tagged ID (`slir_...`) of the spend-limit increase request whose automatic approval set this limit.

  - `created_at: string`

    RFC 3339 datetime at which the spend limit was created.

    format: date-time

  - `currency: string`

    ISO 4217 code of the organization's billing currency; the unit for `amount`.

  - `is_enabled: boolean`

    Read-only. `false` when extra usage is switched off for this organization (`organization` limit); `amount` is kept and applies again when it's switched back on. Always `true` for other limits.

  - `period: BetaSpendLimitPeriod`

    Length of the window after which the limit resets. `amount` caps spend within each period.

    - `"daily"`

    - `"monthly"`

    - `"weekly"`

  - `scope: BetaSpendLimitUserScope or BetaSpendLimitSeatTierScope or BetaSpendLimitRBACGroupScope or 4 more`

    What the limit applies to. A tagged union on `type`; each variant carries the identifier for its scope.

    - `BetaSpendLimitUserScope object`

      Scope selecting a single member of the organization.

      - `type: "user"`

        Scope type. Always `user` for this scope.

        default: user

      - `user_id: string`

        Tagged ID of the member the spend limit applies to.

    - `BetaSpendLimitSeatTierScope object`

      - `type: "seat_tier"`

        default: seat_tier

      - `seat_tier: string`

    - `BetaSpendLimitRBACGroupScope object`

      - `type: "rbac_group"`

        default: rbac_group

      - `rbac_group_id: string`

    - `BetaSpendLimitOrganizationServiceScope object`

      - `type: "organization_service"`

        default: organization_service

      - `service: string`

    - `BetaSpendLimitOrganizationScope object`

      - `type: "organization"`

        default: organization

    - `BetaSpendLimitWorkspaceScope object`

      Scope selecting one workspace of a Claude Console organization.

      - `type: "workspace"`

        Scope type. Always `workspace` for this scope.

        default: workspace

      - `workspace_id: string`

        Tagged ID of the workspace the spend limit applies to.

    - `BetaSpendLimitUsageTierScope object`

      Scope of the monthly spend cap Anthropic sets for a Claude Console
      organization from its usage tier, or a higher cap Anthropic granted the
      organization. Read-only; its `created_at` and `updated_at` are the
      organization's creation time, so `amount` can change while `updated_at` stays
      the same.

      - `type: "usage_tier"`

        Scope type. Always `usage_tier` for this scope.

        default: usage_tier

  - `updated_at: string`

    RFC 3339 datetime at which the spend limit was last modified.

    format: date-time

- `next_page: string or null`

  Opaque cursor to send as the `page` query parameter to fetch the next page.

### Errors

Any method can also return the general [HTTP errors](https://platform.claude.com/docs/en/api/errors?sdk=http).

Each code below is the value of `error.details.error_code` in the response body.

- `organization_type_not_supported` (HTTP status 400)

  The endpoint does not support the organization's type. Each endpoint's description says which organization types it supports.

### Example

```bash
curl https://api.anthropic.com/v1/organizations/spend_limits \
    -H 'anthropic-version: 2026-10-21' \
    -H 'anthropic-beta: spend-limit-reads-2026-09-26' \
    -H "Authorization: Bearer $ANTHROPIC_API_KEY"
```

#### Response (200)

```json
{
  "data": [
    {
      "id": "id",
      "amount": "50000",
      "auto_raise": {
        "expires_at": "2019-12-27T18:11:19.117Z",
        "reverts_to": {
          "amount": "50000",
          "type": "amount"
        },
        "spend_limit_increase_request_id": "spend_limit_increase_request_id"
      },
      "created_at": "2019-12-27T18:11:19.117Z",
      "currency": "USD",
      "is_enabled": true,
      "period": "daily",
      "scope": {
        "type": "user",
        "user_id": "user_01WxYzAbCdEfGhJkMnPqRsTu"
      },
      "type": "spend_limit",
      "updated_at": "2019-12-27T18:11:19.117Z"
    }
  ],
  "next_page": "next_page"
}
```
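
To fetch every limit, pass each response's `next_page` back as `page`. This is a minimal sketch: `list_all_limits` is a hypothetical wrapper, and it assumes that `next_page` is `null` on the last page and that the cursor contains no escaped quotes.

```bash
# Hypothetical wrapper: prints the JSON body of every page in turn.
list_all_limits() {
  page=""
  while :; do
    # The page option is added only once a cursor is available.
    body=$(curl -sS --fail -G https://api.anthropic.com/v1/organizations/spend_limits \
        -d limit=1000 ${page:+--data-urlencode "page=$page"} \
        -H 'anthropic-version: 2026-10-21' \
        -H 'anthropic-beta: spend-limit-reads-2026-09-26' \
        -H "Authorization: Bearer $ANTHROPIC_API_KEY") || return 1
    printf '%s\n' "$body"

    # Assumption: a null next_page marks the last page; it yields an empty match.
    page=$(printf '%s\n' "$body" |
      sed -n 's/.*"next_page"[[:space:]]*:[[:space:]]*"\([^"]*\)".*/\1/p')
    [ -n "$page" ] || break
  done
}
```

`limit=1000` is the documented maximum page size, which keeps the number of requests low. The cursor is opaque, so the loop passes it back unchanged apart from URL encoding.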

## Domain types

### Beta Spend Limit

- `BetaSpendLimit object`

  A configured spend limit: a cap on metered spend for one scope and period.

  - `type: "spend_limit"`

    Object type. Always `spend_limit`.

    default: spend_limit

  - `id: string`

    Unique tagged ID of the spend limit (`spl_...`).

  - `amount: string or null`

    Limit amount as a non-negative integer decimal string in the minor unit of `currency` (cents for USD): `"50000"` is $500.00. `null` means no numeric cap is configured at this scope; see the effective report for whether a limit applies.

  - `auto_raise: BetaSpendLimitAutoRaise or null`

    Read-only. The automatic raise on this limit, or `null` if it has none. Only a Claude Enterprise member's per-user limit can have one. The raise is set when the member's spend-limit increase request is approved automatically, and Anthropic reverts the limit some time after the raise's `expires_at`. Setting the limit to a different amount before the revert, through this API or in claude.ai, ends the raise for good: this field becomes `null` and the limit is not reverted, even if a later write sets the raised amount again. Setting the same amount leaves the raise in place, and the limit still reverts. A later period's automatic approval can start a new raise on the same limit.

    - `expires_at: string`

      RFC 3339 datetime at which the raise expires: the start of the limit's next period. The limit keeps the raised amount until Anthropic reverts it some time later, so this timestamp can be in the past.

      format: date-time

    - `reverts_to: BetaSpendLimitAutoRaiseRevertsTo`

      What the revert does: restore the member's earlier per-user amount, or remove this limit so an inherited one applies again.

      - `BetaSpendLimitAutoRaiseRevertsToAmount object`

        The member had a per-user limit before the raise. The revert restores
        this amount.

        - `type: "amount"`

          Always `amount` for this variant.

          default: amount

        - `amount: string`

          The per-user limit the member had before the raise, as a non-negative integer decimal string in the minor unit of the limit's `currency`.

      - `BetaSpendLimitAutoRaiseRevertsToInherited object`

        The member had no per-user limit for this period before the raise. The
        revert removes this limit, and any inherited limit applies again.

        - `type: "inherited"`

          Always `inherited` for this variant.

          default: inherited

    - `spend_limit_increase_request_id: string`

      Tagged ID (`slir_...`) of the spend-limit increase request whose automatic approval set this limit.

  - `created_at: string`

    RFC 3339 datetime at which the spend limit was created.

    format: date-time

  - `currency: string`

    ISO 4217 code of the organization's billing currency; `amount` is expressed in its minor unit.

  - `is_enabled: boolean`

    Read-only. On an `organization` limit, `false` when extra usage is switched off for this organization; `amount` is kept and applies again when extra usage is switched back on. Always `true` for other limits.

  - `period: BetaSpendLimitPeriod`

    Length of the window after which the limit resets. `amount` caps spend within each period.

    - `"daily"`

    - `"monthly"`

    - `"weekly"`

  - `scope: BetaSpendLimitUserScope or BetaSpendLimitSeatTierScope or BetaSpendLimitRBACGroupScope or 4 more`

    What the limit applies to. A tagged union on `type`; each variant carries the identifier for its scope.

    - `BetaSpendLimitUserScope object`

      Scope selecting a single member of the organization.

      - `type: "user"`

        Scope type. Always `user` for this scope.

        default: user

      - `user_id: string`

        Tagged ID of the member the spend limit applies to.

    - `BetaSpendLimitSeatTierScope object`

      - `type: "seat_tier"`

        default: seat_tier

      - `seat_tier: string`

    - `BetaSpendLimitRBACGroupScope object`

      - `type: "rbac_group"`

        default: rbac_group

      - `rbac_group_id: string`

    - `BetaSpendLimitOrganizationServiceScope object`

      - `type: "organization_service"`

        default: organization_service

      - `service: string`

    - `BetaSpendLimitOrganizationScope object`

      - `type: "organization"`

        default: organization

    - `BetaSpendLimitWorkspaceScope object`

      Scope selecting one workspace of a Claude Console organization.

      - `type: "workspace"`

        Scope type. Always `workspace` for this scope.

        default: workspace

      - `workspace_id: string`

        Tagged ID of the workspace the spend limit applies to.

    - `BetaSpendLimitUsageTierScope object`

      Scope of the monthly spend cap Anthropic sets for a Claude Console
      organization from its usage tier, or a higher cap Anthropic granted the
      organization. Read-only; the limit's `created_at` and `updated_at` are the
      organization's creation time, so `amount` can change while `updated_at` stays
      the same.

      - `type: "usage_tier"`

        Scope type. Always `usage_tier` for this scope.

        default: usage_tier

  - `updated_at: string`

    RFC 3339 datetime at which the spend limit was last modified.

    format: date-time
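
Because `amount` is a string of minor units, a client usually converts it before display and again before writing. A minimal sketch of both directions, assuming hypothetical helpers `format_amount` and `to_amount` and a local exponent table that covers only USD (the one currency this reference spells out):

```python
from decimal import Decimal
from typing import Optional

# Assumption: a local table of minor-unit exponents. Only USD (cents) is listed;
# add an entry for each billing currency you handle.
MINOR_UNIT_EXPONENT = {"USD": 2}


def format_amount(amount: Optional[str], currency: str) -> str:
    """Hypothetical helper: render a minor-unit string in major units."""
    if amount is None:
        # `null` means no numeric cap is configured at this scope.
        return "no cap at this scope"
    major = Decimal(amount).scaleb(-MINOR_UNIT_EXPONENT[currency])
    return f"{major:f} {currency}"


def to_amount(major: str, currency: str) -> str:
    """Hypothetical helper: convert major units to an `amount` string."""
    minor = Decimal(major).scaleb(MINOR_UNIT_EXPONENT[currency])
    # `amount` must be a non-negative integer number of minor units.
    if minor < 0 or minor != minor.to_integral_value():
        raise ValueError(f"not a whole, non-negative minor-unit amount: {major}")
    return str(int(minor))


print(format_amount("50000", "USD"))  # 500.00 USD
print(to_amount("500.00", "USD"))  # 50000
```

`Decimal` avoids the rounding drift that binary floating point introduces for currency values.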

### Beta Spend Limit Auto Raise

- `BetaSpendLimitAutoRaise object`

  An automatic raise on a per-user limit, set when a member's spend-limit
  increase request was approved automatically. Anthropic reverts the limit
  some time after `expires_at`, unless it is set to a different amount
  first.

  - `expires_at: string`

    RFC 3339 datetime at which the raise expires: the start of the limit's next period. The limit keeps the raised amount until Anthropic reverts it some time later, so this timestamp can be in the past.

    format: date-time

  - `reverts_to: BetaSpendLimitAutoRaiseRevertsTo`

    What the revert does: restore the member's earlier per-user amount, or remove this limit so an inherited one applies again.

    - `BetaSpendLimitAutoRaiseRevertsToAmount object`

      The member had a per-user limit before the raise. The revert restores
      this amount.

      - `type: "amount"`

        Always `amount` for this variant.

        default: amount

      - `amount: string`

        The per-user limit the member had before the raise, as a non-negative integer decimal string in the minor unit of the limit's `currency`.

    - `BetaSpendLimitAutoRaiseRevertsToInherited object`

      The member had no per-user limit for this period before the raise. The
      revert removes this limit, and any inherited limit applies again.

      - `type: "inherited"`

        Always `inherited` for this variant.

        default: inherited

  - `spend_limit_increase_request_id: string`

    Tagged ID (`slir_...`) of the spend-limit increase request whose automatic approval set this limit.
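
A raise can outlive its `expires_at`, and a write with a different amount ends it, so a client may want to check both before acting. A rough sketch of those two checks, assuming hypothetical helpers `raise_state` and `write_keeps_raise`, illustrative state names, and amounts written as canonical integer strings:

```python
from datetime import datetime
from typing import Optional


def raise_state(limit: dict, now: datetime) -> str:
    """Hypothetical helper; the returned state names are illustrative only."""
    auto_raise = limit["auto_raise"]
    if auto_raise is None:
        return "none"
    # Rewrite the "Z" suffix so fromisoformat also accepts it before Python 3.11.
    expires_at = datetime.fromisoformat(
        auto_raise["expires_at"].replace("Z", "+00:00")
    )
    # Past `expires_at`, the raised amount still applies until the revert runs.
    return "active" if now < expires_at else "awaiting_revert"


def write_keeps_raise(limit: dict, new_amount: Optional[str]) -> bool:
    """Hypothetical helper: True if setting `new_amount` leaves the raise in place."""
    # Assumption: equal amounts are spelled identically (no leading zeros).
    return limit["auto_raise"] is not None and new_amount == limit["amount"]
```

Pass a timezone-aware `now`, such as `datetime.now(timezone.utc)`; comparing a naive datetime with the parsed timestamp raises `TypeError`.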

### Beta Spend Limit Auto Raise Reverts To

- `BetaSpendLimitAutoRaiseRevertsTo = BetaSpendLimitAutoRaiseRevertsToAmount or BetaSpendLimitAutoRaiseRevertsToInherited`

  What the revert does: restore the member's earlier per-user amount, or remove this limit so an inherited one applies again.

  - `BetaSpendLimitAutoRaiseRevertsToAmount object`

    The member had a per-user limit before the raise. The revert restores
    this amount.

    - `type: "amount"`

      Always `amount` for this variant.

      default: amount

    - `amount: string`

      The per-user limit the member had before the raise, as a non-negative integer decimal string in the minor unit of the limit's `currency`.

  - `BetaSpendLimitAutoRaiseRevertsToInherited object`

    The member had no per-user limit for this period before the raise. The
    revert removes this limit, and any inherited limit applies again.

    - `type: "inherited"`

      Always `inherited` for this variant.

      default: inherited
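
The two variants can be told apart by `type`. One possible way to estimate the amount that applies after the revert, assuming a hypothetical helper `amount_after_revert` and a caller-supplied `inherited_amount` (the `inherited` variant does not carry that value):

```python
from typing import Optional


def amount_after_revert(
    reverts_to: dict, inherited_amount: Optional[str]
) -> Optional[str]:
    """Hypothetical helper: amount expected to apply once the raise is reverted.

    `inherited_amount` is an assumed input that the caller looks up separately;
    pass None when the member inherits no limit for this period.
    """
    if reverts_to["type"] == "amount":
        # The member's earlier per-user amount is restored.
        return reverts_to["amount"]
    if reverts_to["type"] == "inherited":
        # The per-user limit is removed, so any inherited limit applies.
        return inherited_amount
    # Fail loudly rather than guess at a variant this sketch does not know.
    raise ValueError(f"unknown reverts_to type: {reverts_to['type']}")
```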

### Beta Spend Limit Auto Raise Reverts To Amount

- `BetaSpendLimitAutoRaiseRevertsToAmount object`

  The member had a per-user limit before the raise. The revert restores
  this amount.

  - `type: "amount"`

    Always `amount` for this variant.

    default: amount

  - `amount: string`

    The per-user limit the member had before the raise, as a non-negative integer decimal string in the minor unit of the limit's `currency`.

### Beta Spend Limit Auto Raise Reverts To Inherited

- `BetaSpendLimitAutoRaiseRevertsToInherited object`

  The member had no per-user limit for this period before the raise. The
  revert removes this limit, and any inherited limit applies again.

  - `type: "inherited"`

    Always `inherited` for this variant.

    default: inherited

### Beta Spend Limit Organization Scope

- `BetaSpendLimitOrganizationScope object`

  - `type: "organization"`

    default: organization

### Beta Spend Limit Organization Service Scope

- `BetaSpendLimitOrganizationServiceScope object`

  - `type: "organization_service"`

    default: organization_service

  - `service: string`

### Beta Spend Limit Period

- `BetaSpendLimitPeriod = "daily" or "monthly" or "weekly"`

  - `"daily"`

  - `"monthly"`

  - `"weekly"`

### Beta Spend Limit RBAC Group Scope

- `BetaSpendLimitRBACGroupScope object`

  - `type: "rbac_group"`

    default: rbac_group

  - `rbac_group_id: string`

### Beta Spend Limit Scoped API Key Actor

- `BetaSpendLimitScopedAPIKeyActor object`

  A scoped Admin API key acting on behalf of the organization.

  - `type: "scoped_api_key_actor"`

    default: scoped_api_key_actor

  - `scoped_api_key_id: string`

### Beta Spend Limit Seat Tier Scope

- `BetaSpendLimitSeatTierScope object`

  - `type: "seat_tier"`

    default: seat_tier

  - `seat_tier: string`

### Beta Spend Limit Usage Tier Scope

- `BetaSpendLimitUsageTierScope object`

  Scope of the monthly spend cap Anthropic sets for a Claude Console
  organization from its usage tier, or a higher cap Anthropic granted the
  organization. Read-only; the limit's `created_at` and `updated_at` are the
  organization's creation time, so `amount` can change while `updated_at` stays
  the same.

  - `type: "usage_tier"`

    Scope type. Always `usage_tier` for this scope.

    default: usage_tier

### Beta Spend Limit User Actor

- `BetaSpendLimitUserActor object`

  A user within the organization. `name` and `email_address` are
  null when the underlying account is unavailable or has been deleted;
  `deleted` is true only for deleted accounts.

  - `type: "user_actor"`

    Actor type. Always `user_actor`.

    default: user_actor

  - `deleted: boolean`

    True only when the underlying account has been deleted.

    default: false

  - `email_address: string or null`

    The user's email address. Null when the account is unavailable or has been deleted.

  - `name: string or null`

    The user's current display name. Null when the account is unavailable, has been deleted, or has no name set.

  - `user_id: string`

    Tagged ID of the user.
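
Since `name` and `email_address` can both be null, display code needs a fallback. A small sketch covering both actor types, assuming a hypothetical helper `actor_label` and an illustrative fallback order and wording:

```python
def actor_label(actor: dict) -> str:
    """Hypothetical helper: pick a display label for a spend-limit actor."""
    if actor["type"] == "scoped_api_key_actor":
        return f"API key {actor['scoped_api_key_id']}"
    if actor["deleted"]:
        # Deleted accounts have null `name` and `email_address`.
        return f"deleted user {actor['user_id']}"
    # Assumed order: name, then email, then the always-present `user_id`.
    return actor["name"] or actor["email_address"] or actor["user_id"]
```

An unavailable account that has not been deleted falls through to `user_id`, because both nullable fields are null while `deleted` is false.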

### Beta Spend Limit User Scope

- `BetaSpendLimitUserScope object`

  Scope selecting a single member of the organization.

  - `type: "user"`

    Scope type. Always `user` for this scope.

    default: user

  - `user_id: string`

    Tagged ID of the member the spend limit applies to.

### Beta Spend Limit Workspace Scope

- `BetaSpendLimitWorkspaceScope object`

  Scope selecting one workspace of a Claude Console organization.

  - `type: "workspace"`

    Scope type. Always `workspace` for this scope.

    default: workspace

  - `workspace_id: string`

    Tagged ID of the workspace the spend limit applies to.
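
The scope types form a tagged union on `type`, and setting a limit upserts on (scope, period). A minimal sketch that builds a matching local lookup key, assuming a hypothetical helper `limit_key` and a tuple layout chosen for illustration:

```python
from typing import Optional, Tuple

# Identifier field for each scope variant; None means the variant carries no ID.
SCOPE_ID_FIELD = {
    "user": "user_id",
    "seat_tier": "seat_tier",
    "rbac_group": "rbac_group_id",
    "organization_service": "service",
    "organization": None,
    "workspace": "workspace_id",
    "usage_tier": None,
}


def limit_key(limit: dict) -> Tuple[str, Optional[str], str]:
    """Hypothetical helper: (scope type, scope identifier, period)."""
    scope = limit["scope"]
    id_field = SCOPE_ID_FIELD[scope["type"]]
    scope_id = scope[id_field] if id_field else None
    return scope["type"], scope_id, limit["period"]
```

Indexing listed limits by this key lets a client see whether a planned write would overwrite an existing limit.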

### Beta Spend Limits Admin API Writes Not Enabled Error Details

- `BetaSpendLimitsAdminAPIWritesNotEnabledErrorDetails object`

  - `error_code: "spend_limits_admin_api_writes_not_enabled"`

### Beta Spend Summary

- `BetaSpendSummary object`

  Per-member effective-limit report row (`GET /v1/organizations/spend_limits/effective`).

  - `actor: BetaSpendLimitUserActor or BetaSpendLimitScopedAPIKeyActor`

    - `BetaSpendLimitUserActor object`

      A user within the organization. `name` and `email_address` are
      null when the underlying account is unavailable or has been deleted;
      `deleted` is true only for deleted accounts.

      - `type: "user_actor"`

        Actor type. Always `user_actor`.

        default: user_actor

      - `deleted: boolean`

        True only when the underlying account has been deleted.

        default: false

      - `email_address: string or null`

        The user's email address. Null when the account is unavailable or has been deleted.

      - `name: string or null`

        The user's current display name. Null when the account is unavailable, has been deleted, or has no name set.

      - `user_id: string`

        Tagged ID of the user.

    - `BetaSpendLimitScopedAPIKeyActor object`

      A scoped Admin API key acting on behalf of the organization.

      - `type: "scoped_api_key_actor"`

        default: scoped_api_key_actor

      - `scoped_api_key_id: string`

  - `amount: string or null`

    Effective limit amount as a non-negative integer decimal string in the minor unit of `currency` (cents for USD). `null` means no limit applies for this row's `period`. Each period resolves independently, so another period may still cap this member.

  - `auto_raise: BetaSpendLimitAutoRaise or null`

    The `auto_raise` of the limit that `spend_limit_id` identifies: `null` unless `source` is the member's own per-user limit (type `user`) and that limit has an automatic raise.

    - `expires_at: string`

      RFC 3339 datetime at which the raise expires: the start of the limit's next period. The limit keeps the raised amount until Anthropic reverts it some time later, so this timestamp can be in the past.

      format: date-time

    - `reverts_to: BetaSpendLimitAutoRaiseRevertsTo`

      What the revert does: restore the member's earlier per-user amount, or remove this limit so an inherited one applies again.

      - `BetaSpendLimitAutoRaiseRevertsToAmount object`

        The member had a per-user limit before the raise. The revert restores
        this amount.

        - `type: "amount"`

          Always `amount` for this variant.

          default: amount

        - `amount: string`

          The per-user limit the member had before the raise, as a non-negative integer decimal string in the minor unit of the limit's `currency`.

      - `BetaSpendLimitAutoRaiseRevertsToInherited object`

        The member had no per-user limit for this period before the raise. The
        revert removes this limit, and any inherited limit applies again.

        - `type: "inherited"`

          Always `inherited` for this variant.

          default: inherited

    - `spend_limit_increase_request_id: string`

      Tagged ID (`slir_...`) of the spend-limit increase request whose automatic approval set this limit.

  - `currency: string`

    ISO 4217 code of the organization's billing currency; `amount` and `period_to_date_spend` are expressed in its minor unit.

  - `period: BetaSpendLimitPeriod`

    Period this row's effective limit and spend are reported for.

    - `"daily"`

    - `"monthly"`

    - `"weekly"`

  - `period_to_date_spend: string`

    The member's spend so far in the current period, as a non-negative decimal string in the minor unit of `currency` (cents for USD). May carry fractional minor units up to three decimal places (e.g. `"12050.5"`) because metered usage is not rounded to whole cents. Reads as `"0"` when the spend reading is temporarily unavailable.

  - `scope: BetaSpendLimitUserScope or BetaSpendLimitSeatTierScope or BetaSpendLimitRBACGroupScope or 4 more`

    - `BetaSpendLimitUserScope object`

      Scope selecting a single member of the organization.

      - `type: "user"`

        Scope type. Always `user` for this scope.

        default: user

      - `user_id: string`

        Tagged ID of the member the spend limit applies to.

    - `BetaSpendLimitSeatTierScope object`

      - `type: "seat_tier"`

        default: seat_tier

      - `seat_tier: string`

    - `BetaSpendLimitRBACGroupScope object`

      - `type: "rbac_group"`

        default: rbac_group

      - `rbac_group_id: string`

    - `BetaSpendLimitOrganizationServiceScope object`

      - `type: "organization_service"`

        default: organization_service

      - `service: string`

    - `BetaSpendLimitOrganizationScope object`

      - `type: "organization"`

        default: organization

    - `BetaSpendLimitWorkspaceScope object`

      Scope selecting one workspace of a Claude Console organization.

      - `type: "workspace"`

        Scope type. Always `workspace` for this scope.

        default: workspace

      - `workspace_id: string`

        Tagged ID of the workspace the spend limit applies to.

    - `BetaSpendLimitUsageTierScope object`

      Scope of the monthly spend cap Anthropic sets for a Claude Console
      organization from its usage tier, or a higher cap Anthropic granted the
      organization. Read-only; the limit's `created_at` and `updated_at` are the
      organization's creation time, so `amount` can change while `updated_at` stays
      the same.

      - `type: "usage_tier"`

        Scope type. Always `usage_tier` for this scope.

        default: usage_tier

  - `source: BetaSpendLimitUserScope or BetaSpendLimitSeatTierScope or BetaSpendLimitRBACGroupScope or 4 more`

    The scope the effective limit comes from.

    - `BetaSpendLimitUserScope object`

      Scope selecting a single member of the organization.

    - `BetaSpendLimitSeatTierScope object`

    - `BetaSpendLimitRBACGroupScope object`

    - `BetaSpendLimitOrganizationServiceScope object`

    - `BetaSpendLimitOrganizationScope object`

    - `BetaSpendLimitWorkspaceScope object`

      Scope selecting one workspace of a Claude Console organization.

    - `BetaSpendLimitUsageTierScope object`

      Scope of the monthly spend cap Anthropic sets for a Claude Console
      organization from its usage tier, or a higher cap Anthropic granted the
      organization. Read-only; the limit's `created_at` and `updated_at` are the
      organization's creation time, so `amount` can change while `updated_at` stays
      the same.

  - `spend_limit_id: string`
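
Subtracting `period_to_date_spend` from `amount` gives a member's remaining headroom for one row. A sketch of that arithmetic, assuming hypothetical helpers `remaining` and `tightest_remaining`, and assuming the smallest headroom across a member's capped periods is the one that binds first:

```python
from decimal import Decimal
from typing import Iterable, Optional


def remaining(row: dict) -> Optional[Decimal]:
    """Hypothetical helper: headroom in minor units, or None if uncapped."""
    if row["amount"] is None:
        return None
    # Spend may carry fractional minor units, so keep exact decimals.
    headroom = Decimal(row["amount"]) - Decimal(row["period_to_date_spend"])
    return max(headroom, Decimal(0))


def tightest_remaining(rows: Iterable[dict]) -> Optional[Decimal]:
    """Hypothetical helper: smallest headroom across one member's period rows."""
    # Assumption: every capped period applies at once, so the minimum binds first.
    capped = [r for r in map(remaining, rows) if r is not None]
    return min(capped, default=None)


print(remaining({"amount": "50000", "period_to_date_spend": "12050.5"}))  # 37949.5
```

A spend of `"0"` can also mean the reading is temporarily unavailable, in which case the computed headroom is overstated.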

### Spend Limit Delete Response

- `SpendLimitDeleteResponse object`

  - `type: "spend_limit_deleted"`

    default: spend_limit_deleted

  - `spend_limit_id: string`

    ID of the deleted spend limit.

  - `id: string`

    **Deprecated**: Use `spend_limit_id` instead; `id` always has the same value.

## Errors

### spend_limits_admin_api_writes_not_enabled

HTTP status 403

- `error_code: "spend_limits_admin_api_writes_not_enabled"`

  The organization cannot retrieve, set or delete spend limits with an Admin API credential.

  - `details: BetaSpendLimitsAdminAPIWritesNotEnabledErrorDetails`

    - `error_code: "spend_limits_admin_api_writes_not_enabled"`

## Spend Limits › Effective

### List Effective Spend Limits

**GET** `/v1/organizations/spend_limits/effective`

List each member's effective spend limit and period-to-date spend.

Returns one row for each (member, period) pair that resolves to a spend
limit, along with the `source` scope the limit was inherited from.
Paginates by member, so a member's periods never split across pages.
Supported for Claude Enterprise organizations only, not for Claude Console
organizations.

#### Query parameters

- `limit: optional number`

  Maximum number of members per page. A member's period rows never split across pages, so a page may carry more rows than this. Defaults to `20`.

  default: 20, minimum: 1, maximum: 1000

- `page: optional string`

  Opaque cursor from a previous response's `next_page` field.

- `"period[]": optional array of BetaSpendLimitPeriod`

  Restrict the report to these limit periods. Omit to return one row for every period in which a member resolves a spend limit.

  maxItems: 3

  - `"daily"`

  - `"monthly"`

  - `"weekly"`

- `"user_ids[]": optional array of string`

  Restrict the report to these members, by tagged user ID (`user_...`). At most 100 entries.

  maxItems: 100
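
The parameters above can be combined into one query string. A minimal sketch that also checks the documented bounds locally, assuming a hypothetical helper `effective_query` and assuming array parameters are sent by repeating the bracketed key once per value:

```python
from typing import Optional, Sequence
from urllib.parse import urlencode


def effective_query(
    limit: int = 20,
    page: Optional[str] = None,
    periods: Sequence[str] = (),
    user_ids: Sequence[str] = (),
) -> str:
    """Hypothetical helper: build the query string for the effective report."""
    if not 1 <= limit <= 1000:
        raise ValueError("limit must be between 1 and 1000")
    if len(periods) > 3 or len(user_ids) > 100:
        raise ValueError("at most 3 periods and 100 user IDs are allowed")
    params = [("limit", str(limit))]
    if page is not None:
        params.append(("page", page))
    # Assumption: arrays are encoded as one bracketed key per value.
    params += [("period[]", period) for period in periods]
    params += [("user_ids[]", user_id) for user_id in user_ids]
    # urlencode percent-encodes the brackets as %5B%5D.
    return urlencode(params)


print(effective_query(limit=50, periods=["daily", "monthly"]))
# limit=50&period%5B%5D=daily&period%5B%5D=monthly
```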

#### Headers

- `"anthropic-version": optional string`

  The version of the Claude API you want to use.

  Read more about versioning and our version history [here](https://platform.claude.com/docs/en/api/versioning?sdk=http).

#### Returns

- `data: array of BetaSpendSummary`

  - `actor: BetaSpendLimitUserActor or BetaSpendLimitScopedAPIKeyActor`

    - `BetaSpendLimitUserActor object`

      A user within the organization. `name` and `email_address` are
      null when the underlying account is unavailable or has been deleted;
      `deleted` is true only for deleted accounts.

      - `type: "user_actor"`

        Actor type. Always `user_actor`.

        default: user_actor

      - `deleted: boolean`

        True only when the underlying account has been deleted.

        default: false

      - `email_address: string or null`

        The user's email address. Null when the account is unavailable or has been deleted.

      - `name: string or null`

        The user's current display name. Null when the account is unavailable, has been deleted, or has no name set.

      - `user_id: string`

        Tagged ID of the user.

    - `BetaSpendLimitScopedAPIKeyActor object`

      A scoped Admin API key acting on behalf of the organization.

      - `type: "scoped_api_key_actor"`

        default: scoped_api_key_actor

      - `scoped_api_key_id: string`

  - `amount: string or null`

    Effective limit amount as a non-negative integer decimal string in the minor unit of `currency` (cents for USD). `null` means no limit applies for this row's `period`. Each period resolves independently, so another period may still cap this member.

  - `auto_raise: BetaSpendLimitAutoRaise or null`

    The `auto_raise` of the limit that `spend_limit_id` identifies: `null` unless `source` is the member's own per-user limit (type `user`) and that limit has an automatic raise.

    - `expires_at: string`

      RFC 3339 datetime at which the raise expires: the start of the limit's next period. The limit keeps the raised amount until Anthropic reverts it some time later, so this timestamp can be in the past.

      format: date-time

    - `reverts_to: BetaSpendLimitAutoRaiseRevertsTo`

      What the revert does: restore the member's earlier per-user amount, or remove this limit so an inherited one applies again.

      - `BetaSpendLimitAutoRaiseRevertsToAmount object`

        The member had a per-user limit before the raise. The revert restores
        this amount.

        - `type: "amount"`

          Always `amount` for this variant.

          default: amount

        - `amount: string`

          The per-user limit the member had before the raise, as a non-negative integer decimal string in the minor unit of the limit's `currency`.

      - `BetaSpendLimitAutoRaiseRevertsToInherited object`

        The member had no per-user limit for this period before the raise. The
        revert removes this limit, and any inherited limit applies again.

        - `type: "inherited"`

          Always `inherited` for this variant.

          default: inherited

    - `spend_limit_increase_request_id: string`

      Tagged ID (`slir_...`) of the spend-limit increase request whose automatic approval set this limit.

  - `currency: string`

    ISO 4217 code of the organization's billing currency; `amount` and `period_to_date_spend` are expressed in its minor unit.

  - `period: BetaSpendLimitPeriod`

    Period this row's effective limit and spend are reported for.

    - `"daily"`

    - `"monthly"`

    - `"weekly"`

  - `period_to_date_spend: string`

    The member's spend so far in the current period, as a non-negative decimal string in the minor unit of `currency` (cents for USD). May carry fractional minor units up to three decimal places (e.g. `"12050.5"`) because metered usage is not rounded to whole cents. Reads as `"0"` when the spend reading is temporarily unavailable.

  - `scope: BetaSpendLimitUserScope or BetaSpendLimitSeatTierScope or BetaSpendLimitRBACGroupScope or 4 more`

    - `BetaSpendLimitUserScope object`

      Scope selecting a single member of the organization.

      - `type: "user"`

        Scope type. Always `user` for this scope.

        default: user

      - `user_id: string`

        Tagged ID of the member the spend limit applies to.

    - `BetaSpendLimitSeatTierScope object`

      - `type: "seat_tier"`

        default: seat_tier

      - `seat_tier: string`

    - `BetaSpendLimitRBACGroupScope object`

      - `type: "rbac_group"`

        default: rbac_group

      - `rbac_group_id: string`

    - `BetaSpendLimitOrganizationServiceScope object`

      - `type: "organization_service"`

        default: organization_service

      - `service: string`

    - `BetaSpendLimitOrganizationScope object`

      - `type: "organization"`

        default: organization

    - `BetaSpendLimitWorkspaceScope object`

      Scope selecting one workspace of a Claude Console organization.

      - `type: "workspace"`

        Scope type. Always `workspace` for this scope.

        default: workspace

      - `workspace_id: string`

        Tagged ID of the workspace the spend limit applies to.

    - `BetaSpendLimitUsageTierScope object`

      Scope of the monthly spend cap Anthropic sets for a Claude Console
      organization from its usage tier, or a higher cap Anthropic granted the
      organization. Read-only; the limit's `created_at` and `updated_at` are the
      organization's creation time, so `amount` can change while `updated_at` stays
      the same.

      - `type: "usage_tier"`

        Scope type. Always `usage_tier` for this scope.

        default: usage_tier

  - `source: BetaSpendLimitUserScope or BetaSpendLimitSeatTierScope or BetaSpendLimitRBACGroupScope or 4 more`

    The scope the effective limit comes from.

    - `BetaSpendLimitUserScope object`

      Scope selecting a single member of the organization.

    - `BetaSpendLimitSeatTierScope object`

    - `BetaSpendLimitRBACGroupScope object`

    - `BetaSpendLimitOrganizationServiceScope object`

    - `BetaSpendLimitOrganizationScope object`

    - `BetaSpendLimitWorkspaceScope object`

      Scope selecting one workspace of a Claude Console organization.

    - `BetaSpendLimitUsageTierScope object`

      Scope of the monthly spend cap Anthropic sets for a Claude Console
      organization from its usage tier, or a higher cap Anthropic granted the
      organization. Read-only; the limit's `created_at` and `updated_at` are the
      organization's creation time, so `amount` can change while `updated_at` stays
      the same.

  - `spend_limit_id: string`

- `next_page: string or null`

  Opaque cursor to pass as the `page` query parameter on the next request.

#### Errors

Any method can also return the general [HTTP errors](https://platform.claude.com/docs/en/api/errors?sdk=http).

Each code below is the value of `error.details.error_code` in the response body.

- `organization_type_not_supported` (HTTP status 400)

  The endpoint does not support the organization's type. Each endpoint's description says which organization types it supports.
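
To branch on these codes, read `error.details.error_code` from the response body. A minimal sketch, assuming a hypothetical helper `error_code`, assuming general HTTP errors may omit `details`, and using a sample body trimmed to that one path:

```python
import json
from typing import Optional


def error_code(body: str) -> Optional[str]:
    """Hypothetical helper: return `error.details.error_code`, if present."""
    payload = json.loads(body)
    # Assumption: `details` may be missing or null on general HTTP errors.
    details = (payload.get("error") or {}).get("details") or {}
    return details.get("error_code")


# Illustrative body showing only the documented path; real bodies may hold more.
sample = '{"error": {"details": {"error_code": "organization_type_not_supported"}}}'
if error_code(sample) == "organization_type_not_supported":
    print("This endpoint does not support the organization's type.")
```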

#### Example

```bash
curl https://api.anthropic.com/v1/organizations/spend_limits/effective \
    -H 'anthropic-version: 2026-10-21' \
    -H "Authorization: Bearer $ANTHROPIC_API_KEY"
```

##### Response (200)

```json
{
  "data": [
    {
      "actor": {
        "deleted": true,
        "email_address": "email_address",
        "name": "name",
        "type": "user_actor",
        "user_id": "user_01WxYzAbCdEfGhJkMnPqRsTu"
      },
      "amount": "50000",
      "auto_raise": {
        "expires_at": "2019-12-27T18:11:19.117Z",
        "reverts_to": {
          "amount": "50000",
          "type": "amount"
        },
        "spend_limit_increase_request_id": "spend_limit_increase_request_id"
      },
      "currency": "USD",
      "period": "daily",
      "period_to_date_spend": "12050.5",
      "scope": {
        "type": "user",
        "user_id": "user_01WxYzAbCdEfGhJkMnPqRsTu"
      },
      "source": {
        "type": "user",
        "user_id": "user_01WxYzAbCdEfGhJkMnPqRsTu"
      },
      "spend_limit_id": "spend_limit_id"
    }
  ],
  "next_page": "next_page"
}
```
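
Because a member's periods never split across pages, rows can be grouped by member one page at a time. A sketch of that loop, reusing the URL and headers from the curl example; `fetch_page` and `iter_members` are hypothetical helpers, and it assumes a null `next_page` marks the last page:

```python
import json
import os
from typing import Callable, Dict, Iterator, List, Optional, Tuple
from urllib.parse import urlencode
from urllib.request import Request, urlopen

URL = "https://api.anthropic.com/v1/organizations/spend_limits/effective"


def fetch_page(page: Optional[str]) -> dict:
    """Hypothetical helper: GET one page of the effective report."""
    query = "?" + urlencode({"page": page}) if page else ""
    request = Request(
        URL + query,
        headers={
            "anthropic-version": "2026-10-21",
            "Authorization": f"Bearer {os.environ['ANTHROPIC_API_KEY']}",
        },
    )
    with urlopen(request) as response:
        return json.load(response)


def iter_members(
    fetch: Callable[[Optional[str]], dict] = fetch_page,
) -> Iterator[Tuple[str, List[dict]]]:
    """Hypothetical helper: yield (actor ID, that actor's period rows)."""
    page = None
    while True:
        body = fetch(page)
        grouped: Dict[str, List[dict]] = {}
        for row in body["data"]:
            actor = row["actor"]
            # User actors carry `user_id`; key actors carry `scoped_api_key_id`.
            actor_id = actor.get("user_id") or actor["scoped_api_key_id"]
            grouped.setdefault(actor_id, []).append(row)
        # Each group is complete because periods never split across pages.
        yield from grouped.items()
        page = body["next_page"]
        if page is None:  # Assumption: null means there are no more pages.
            return
```

Iterate with `for member_id, rows in iter_members():`. Taking `fetch` as a parameter lets you substitute canned pages in tests.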

## Spend Limits › Increase Requests

### List Spend Limit Increase Requests

**GET** `/v1/organizations/spend_limit_increase_requests`

List spend limit increase requests, most recent first.

Pending requests include a live `spend_summary` for the requester.
Requests whose requester is no longer a member are excluded.
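
A client can treat a null `resolution` as pending and show the live `spend_summary`, then branch on `resolution.type` otherwise. One possible sketch, assuming a hypothetical helper `describe_request` and illustrative wording, with amounts left in minor units:

```python
def describe_request(request: dict) -> str:
    """Hypothetical helper: one-line description of an increase request."""
    resolution = request["resolution"]
    if resolution is None:
        # Pending: include the requester's live spend when a summary is present.
        summary = request["spend_summary"]
        if summary is None:
            return "pending"
        cap = summary["amount"] or "no limit"
        return f"pending: spent {summary['period_to_date_spend']} of {cap}"
    if resolution["type"] == "auto_approval":
        return (
            f"auto-approved: +{resolution['increase_amount']}"
            f" to {resolution['amount']} ({resolution['currency']} minor units)"
        )
    # The `decision` variant carries only `type`, not whether it was approved.
    return "resolved by decision"
```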

#### Query parameters

- `"actor_ids[]": optional array of string`

  Filter by requester, as `user_...` tagged IDs.

- `limit: optional number`

  default: 20, minimum: 1, maximum: 1000

- `page: optional string`

  Opaque cursor from a previous response's `next_page`.

- `"status[]": optional array of BetaSpendLimitIncreaseRequestStatus`

  Filter by status. Omit to return requests of every status.

  - `"approved"`

  - `"denied"`

  - `"pending"`

#### Headers

- `"anthropic-version": optional string`

  The version of the Claude API you want to use.

  Read more about versioning and our version history [here](https://platform.claude.com/docs/en/api/versioning?sdk=http).

#### Returns

- `data: array of BetaSpendLimitIncreaseRequest`

  - `type: "spend_limit_increase_request"`

    default: spend_limit_increase_request

  - `id: string`

  - `actor: BetaSpendLimitIncreaseRequestActor`

    Who submitted the increase request.

    - `BetaSpendLimitUserActor object`

      A user within the organization. `name` and `email_address` are
      null when the underlying account is unavailable or has been deleted;
      `deleted` is true only for deleted accounts.

      - `type: "user_actor"`

        Actor type. Always `user_actor`.

        default: user_actor

      - `deleted: boolean`

        True only when the underlying account has been deleted.

        default: false

      - `email_address: string or null`

        The user's email address. Null when the account is unavailable or has been deleted.

      - `name: string or null`

        The user's current display name. Null when the account is unavailable, has been deleted, or has no name set.

      - `user_id: string`

        Tagged ID of the user.

    - `BetaSpendLimitScopedAPIKeyActor object`

      A scoped Admin API key acting on behalf of the organization.

      - `type: "scoped_api_key_actor"`

        default: scoped_api_key_actor

      - `scoped_api_key_id: string`

  - `created_at: string`

    format: date-time

  - `period: BetaSpendLimitPeriod`

    - `"daily"`

    - `"monthly"`

    - `"weekly"`

  - `resolution: BetaSpendLimitIncreaseRequestResolution or null`

    How the request was resolved, or `null` while it is pending.

    - `BetaSpendLimitIncreaseRequestDecisionResolution object`

      The request was resolved in some way other than automatic approval: an
      approve or deny call to this API, an admin's action in claude.ai, or an
      action by Anthropic.

      - `type: "decision"`

        Always `decision` for this variant.

        default: decision

    - `BetaSpendLimitIncreaseRequestAutoApprovalResolution object`

      The request was approved automatically under the organization's
      auto-approval setting. The member's per-user limit for the request's
      `period` was raised by a fixed amount for the rest of that period. While
      the raise is in place, that limit's `auto_raise` field says when it
      expires.

      - `type: "auto_approval"`

        Always `auto_approval` for this variant.

        default: auto_approval

      - `amount: string`

        The per-user limit the approval set, as a non-negative integer decimal string in the minor unit of `currency`.

      - `currency: string`

        ISO 4217 code of the currency of `amount` and `increase_amount`.

      - `increase_amount: string`

        The amount the approval added to the limit that stopped the member, as a non-negative integer decimal string in the minor unit of `currency`.

  - `resolved_at: string or null`

    format: date-time

  - `resolved_by: BetaSpendLimitIncreaseRequestResolvedBy or null`

    Who approved or denied the increase request.

    - `BetaSpendLimitUserActor object`

      A user within the organization. `name` and `email_address` are
      null when the underlying account is unavailable or has been deleted;
      `deleted` is true only for deleted accounts.

    - `BetaSpendLimitScopedAPIKeyActor object`

      A scoped Admin API key acting on behalf of the organization.

  - `spend_summary: BetaSpendSummary or null`

    Per-member effective-limit report row (`GET /v1/organizations/spend_limits/effective`).

    - `actor: BetaSpendLimitUserActor or BetaSpendLimitScopedAPIKeyActor`

      - `BetaSpendLimitUserActor object`

        A user within the organization. `name` and `email_address` are
        null when the underlying account is unavailable or has been deleted;
        `deleted` is true only for deleted accounts.

      - `BetaSpendLimitScopedAPIKeyActor object`

        A scoped Admin API key acting on behalf of the organization.

    - `amount: string or null`

      Effective limit amount as a non-negative integer decimal string in the minor unit of `currency` (cents for USD). `null` means no limit applies for this row's `period`. Each period resolves independently, so another period may still cap this member.

    - `auto_raise: BetaSpendLimitAutoRaise or null`

      The `auto_raise` of the limit that `spend_limit_id` identifies: `null` unless `source` is the member's own per-user limit (type `user`) and that limit has an automatic raise.

      - `expires_at: string`

        RFC 3339 datetime at which the raise expires: the start of the limit's next period. The limit keeps the raised amount until Anthropic reverts it some time later, so `expires_at` can be in the past.

        format: date-time

      - `reverts_to: BetaSpendLimitAutoRaiseRevertsTo`

        What the revert does: restore the member's earlier per-user amount, or remove this limit so an inherited one applies again.

        - `BetaSpendLimitAutoRaiseRevertsToAmount object`

          The member had a per-user limit before the raise. The revert restores
          this amount.

          - `type: "amount"`

            Always `amount` for this variant.

            default: amount

          - `amount: string`

            The per-user limit the member had before the raise, as a non-negative integer decimal string in the minor unit of the limit's `currency`.

        - `BetaSpendLimitAutoRaiseRevertsToInherited object`

          The member had no per-user limit for this period before the raise. The
          revert removes this limit, and any inherited limit applies again.

          - `type: "inherited"`

            Always `inherited` for this variant.

            default: inherited

      - `spend_limit_increase_request_id: string`

        Tagged ID (`slir_...`) of the spend-limit increase request whose automatic approval set this limit.

    - `currency: string`

      ISO 4217 code of the organization's billing currency; the unit for `amount` and `period_to_date_spend`.

    - `period: BetaSpendLimitPeriod`

      Period this row's effective limit and spend are reported for.

    - `period_to_date_spend: string`

      The member's spend so far in the current period, as a non-negative decimal string in the minor unit of `currency` (cents for USD). May carry fractional minor units up to three decimal places (e.g. `"12050.5"`), because metered usage is not rounded to whole cents. Reads as `"0"` when the spend reading is temporarily unavailable.

    - `scope: BetaSpendLimitUserScope or BetaSpendLimitSeatTierScope or BetaSpendLimitRBACGroupScope or 4 more`

      - `BetaSpendLimitUserScope object`

        Scope selecting a single member of the organization.

        - `type: "user"`

          Scope type. Always `user` for this scope.

          default: user

        - `user_id: string`

          Tagged ID of the member the spend limit applies to.

      - `BetaSpendLimitSeatTierScope object`

        - `type: "seat_tier"`

          default: seat_tier

        - `seat_tier: string`

      - `BetaSpendLimitRBACGroupScope object`

        - `type: "rbac_group"`

          default: rbac_group

        - `rbac_group_id: string`

      - `BetaSpendLimitOrganizationServiceScope object`

        - `type: "organization_service"`

          default: organization_service

        - `service: string`

      - `BetaSpendLimitOrganizationScope object`

        - `type: "organization"`

          default: organization

      - `BetaSpendLimitWorkspaceScope object`

        Scope selecting one workspace of a Claude Console organization.

        - `type: "workspace"`

          Scope type. Always `workspace` for this scope.

          default: workspace

        - `workspace_id: string`

          Tagged ID of the workspace the spend limit applies to.

      - `BetaSpendLimitUsageTierScope object`

        Scope of the monthly spend cap Anthropic sets for a Claude Console
        organization from its usage tier, or a higher cap Anthropic granted the
        organization. Read-only; the cap's `created_at` and `updated_at` are both the
        organization's creation time, so `amount` can change while `updated_at` stays
        the same.

        - `type: "usage_tier"`

          Scope type. Always `usage_tier` for this scope.

          default: usage_tier

    - `source: BetaSpendLimitUserScope or BetaSpendLimitSeatTierScope or BetaSpendLimitRBACGroupScope or 4 more`

      - `BetaSpendLimitUserScope object`

        Scope selecting a single member of the organization.

      - `BetaSpendLimitSeatTierScope object`

      - `BetaSpendLimitRBACGroupScope object`

      - `BetaSpendLimitOrganizationServiceScope object`

      - `BetaSpendLimitOrganizationScope object`

      - `BetaSpendLimitWorkspaceScope object`

        Scope selecting one workspace of a Claude Console organization.

      - `BetaSpendLimitUsageTierScope object`

        Scope of the monthly spend cap Anthropic sets for a Claude Console
        organization from its usage tier, or a higher cap Anthropic granted the
        organization. Read-only; the cap's `created_at` and `updated_at` are both the
        organization's creation time, so `amount` can change while `updated_at` stays
        the same.

    - `spend_limit_id: string`

  - `status: BetaSpendLimitIncreaseRequestStatus`

    - `"approved"`

    - `"denied"`

    - `"pending"`

- `next_page: string or null`
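
The `amount` and `period_to_date_spend` fields of `spend_summary` use the same minor unit, but only the spend can be fractional. A minimal sketch of computing a member's remaining headroom from the two strings, assuming neither value has leading zeros; the helper names `to_thousandths` and `headroom` are hypothetical:

```bash
# Hypothetical helper: turn a decimal string with up to three decimal places
# (e.g. "12050.5") into an integer count of thousandths of a minor unit.
# Assumption: the whole part has no leading zeros.
to_thousandths() {
  local whole=${1%%.*} frac=
  case $1 in *.*) frac=${1#*.} ;; esac
  # Right-pad the fraction to exactly three digits.
  frac=$(printf '%s000' "$frac" | cut -c1-3)
  # Prefix a 1 and subtract 1000 so a fraction like "050" is not read as octal.
  echo $(( whole * 1000 + 1${frac} - 1000 ))
}

# Hypothetical helper: headroom <amount or "null"> <period_to_date_spend>
headroom() {
  if [ "$1" = null ]; then
    echo "no limit for this period"
    return 0
  fi
  local left=$(( $1 * 1000 - $(to_thousandths "$2") ))
  # Clamp at zero in case spend has passed the limit.
  if [ "$left" -lt 0 ]; then left=0; fi
  printf '%d.%03d\n' $(( left / 1000 )) $(( left % 1000 ))
}

headroom 50000 12050.5   # prints 37949.500 (minor units)
```

Integer arithmetic avoids floating-point rounding on money values. Because spend reads as `"0"` when the reading is unavailable, a result equal to the full limit may overstate the real headroom.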

#### Example

```bash
curl https://api.anthropic.com/v1/organizations/spend_limit_increase_requests \
    -H 'anthropic-version: 2026-10-21' \
    -H "Authorization: Bearer $ANTHROPIC_API_KEY"
```

##### Response (200)

```json
{
  "data": [
    {
      "id": "id",
      "actor": {
        "deleted": true,
        "email_address": "email_address",
        "name": "name",
        "type": "user_actor",
        "user_id": "user_01WxYzAbCdEfGhJkMnPqRsTu"
      },
      "created_at": "2019-12-27T18:11:19.117Z",
      "period": "daily",
      "resolution": {
        "type": "decision"
      },
      "resolved_at": "2019-12-27T18:11:19.117Z",
      "resolved_by": {
        "deleted": true,
        "email_address": "email_address",
        "name": "name",
        "type": "user_actor",
        "user_id": "user_01WxYzAbCdEfGhJkMnPqRsTu"
      },
      "spend_summary": {
        "actor": {
          "deleted": true,
          "email_address": "email_address",
          "name": "name",
          "type": "user_actor",
          "user_id": "user_01WxYzAbCdEfGhJkMnPqRsTu"
        },
        "amount": "50000",
        "auto_raise": {
          "expires_at": "2019-12-27T18:11:19.117Z",
          "reverts_to": {
            "amount": "50000",
            "type": "amount"
          },
          "spend_limit_increase_request_id": "spend_limit_increase_request_id"
        },
        "currency": "USD",
        "period": "daily",
        "period_to_date_spend": "12050.5",
        "scope": {
          "type": "user",
          "user_id": "user_01WxYzAbCdEfGhJkMnPqRsTu"
        },
        "source": {
          "type": "user",
          "user_id": "user_01WxYzAbCdEfGhJkMnPqRsTu"
        },
        "spend_limit_id": "spend_limit_id"
      },
      "status": "approved",
      "type": "spend_limit_increase_request"
    }
  ],
  "next_page": "next_page"
}
```
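
One way to fetch every page is to follow `next_page` until it is `null`. This is a sketch under two assumptions: that the cursor is passed back in a query parameter named `page` (check the endpoint's query parameters), and that a `null` cursor marks the last page. The function name `list_all_requests` is hypothetical:

```bash
# Hypothetical helper: print each page of increase requests in turn.
list_all_requests() {
  local base=https://api.anthropic.com/v1/organizations/spend_limit_increase_requests
  local cursor= body
  while :; do
    if [ -n "$cursor" ]; then
      # Assumption: the cursor parameter is named "page".
      set -- --get --data-urlencode "page=$cursor"
    else
      set --
    fi
    body=$(curl --silent --show-error --fail "$@" "$base" \
        -H 'anthropic-version: 2026-10-21' \
        -H "Authorization: Bearer $ANTHROPIC_API_KEY") || return 1
    printf '%s\n' "$body"
    # A string value is captured; a null value does not match and yields "".
    cursor=$(printf '%s\n' "$body" |
        sed -n 's/.*"next_page": *"\([^"]*\)".*/\1/p')
    # Assumption: a null next_page means there are no more pages.
    [ -n "$cursor" ] || break
  done
}
```

The `sed` expression keeps the sketch free of dependencies; a JSON-aware tool is a safer choice for anything beyond this one field.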

### Get Spend Limit Increase Request

**GET** `/v1/organizations/spend_limit_increase_requests/{spend_limit_increase_request_id}`

Retrieve a spend limit increase request.

While the request is `pending`, the response includes a live
`spend_summary` for the requester, reported for the request's period.

#### Path parameters

- `spend_limit_increase_request_id: string`

  ID of the spend limit increase request.

#### Headers

- `"anthropic-version": optional string`

  The version of the Claude API you want to use.

  Read more about [versioning and our version history](https://platform.claude.com/docs/en/api/versioning?sdk=http).

#### Returns

- `BetaSpendLimitIncreaseRequest object`

  - `type: "spend_limit_increase_request"`

    default: spend_limit_increase_request

  - `id: string`

  - `actor: BetaSpendLimitIncreaseRequestActor`

    Who submitted the increase request.

    - `BetaSpendLimitUserActor object`

      A user within the organization. `name` and `email_address` are
      null when the underlying account is unavailable or has been deleted;
      `deleted` is true only for deleted accounts.

      - `type: "user_actor"`

        Actor type. Always `user_actor`.

        default: user_actor

      - `deleted: boolean`

        True only when the underlying account has been deleted.

        default: false

      - `email_address: string or null`

        The user's email address. Null when the account is unavailable or has been deleted.

      - `name: string or null`

        The user's current display name. Null when the account is unavailable, has been deleted, or has no name set.

      - `user_id: string`

        Tagged ID of the user.

    - `BetaSpendLimitScopedAPIKeyActor object`

      A scoped Admin API key acting on behalf of the organization.

      - `type: "scoped_api_key_actor"`

        default: scoped_api_key_actor

      - `scoped_api_key_id: string`

  - `created_at: string`

    format: date-time

  - `period: BetaSpendLimitPeriod`

    - `"daily"`

    - `"monthly"`

    - `"weekly"`

  - `resolution: BetaSpendLimitIncreaseRequestResolution or null`

    How the request was resolved, or `null` while it is pending.

    - `BetaSpendLimitIncreaseRequestDecisionResolution object`

      The request was resolved in some way other than automatic approval: an
      approve or deny call to this API, an admin's action in claude.ai, or an
      action by Anthropic.

      - `type: "decision"`

        Always `decision` for this variant.

        default: decision

    - `BetaSpendLimitIncreaseRequestAutoApprovalResolution object`

      The request was approved automatically under the organization's
      auto-approval setting. The member's per-user limit for the request's
      `period` was raised by a fixed amount for the rest of that period. While
      the raise is in place, that limit's `auto_raise` field says when it
      expires.

      - `type: "auto_approval"`

        Always `auto_approval` for this variant.

        default: auto_approval

      - `amount: string`

        The per-user limit the approval set, as a non-negative integer decimal string in the minor unit of `currency`.

      - `currency: string`

        ISO 4217 code of the currency of `amount` and `increase_amount`.

      - `increase_amount: string`

        The amount the approval added to the limit that blocked the member, as a non-negative integer decimal string in the minor unit of `currency`.

  - `resolved_at: string or null`

    format: date-time

  - `resolved_by: BetaSpendLimitIncreaseRequestResolvedBy or null`

    Who approved or denied the increase request.

    - `BetaSpendLimitUserActor object`

      A user within the organization. `name` and `email_address` are
      null when the underlying account is unavailable or has been deleted;
      `deleted` is true only for deleted accounts.

    - `BetaSpendLimitScopedAPIKeyActor object`

      A scoped Admin API key acting on behalf of the organization.

  - `spend_summary: BetaSpendSummary or null`

    Per-member effective-limit report row (`GET /spend_limits/effective`).

    - `actor: BetaSpendLimitUserActor or BetaSpendLimitScopedAPIKeyActor`

      - `BetaSpendLimitUserActor object`

        A user within the organization. `name` and `email_address` are
        null when the underlying account is unavailable or has been deleted;
        `deleted` is true only for deleted accounts.

      - `BetaSpendLimitScopedAPIKeyActor object`

        A scoped Admin API key acting on behalf of the organization.

    - `amount: string or null`

      Effective limit amount as a non-negative integer decimal string in the minor unit of `currency` (cents for USD). `null` means no limit applies for this row's `period`. Each period resolves independently, so a limit for another period may still cap this member.

    - `auto_raise: BetaSpendLimitAutoRaise or null`

      The `auto_raise` of the limit that `spend_limit_id` identifies: `null` unless `source` is the member's own per-user limit (type `user`) and that limit has an automatic raise.

      - `expires_at: string`

        RFC 3339 datetime at which the raise expires: the start of the limit's next period. The limit keeps the raised amount until Anthropic reverts it some time later, so `expires_at` can be in the past.

        format: date-time

      - `reverts_to: BetaSpendLimitAutoRaiseRevertsTo`

        What the revert does: restore the member's earlier per-user amount, or remove this limit so an inherited one applies again.

        - `BetaSpendLimitAutoRaiseRevertsToAmount object`

          The member had a per-user limit before the raise. The revert restores
          this amount.

          - `type: "amount"`

            Always `amount` for this variant.

            default: amount

          - `amount: string`

            The per-user limit the member had before the raise, as a non-negative integer decimal string in the minor unit of the limit's `currency`.

        - `BetaSpendLimitAutoRaiseRevertsToInherited object`

          The member had no per-user limit for this period before the raise. The
          revert removes this limit, and any inherited limit applies again.

          - `type: "inherited"`

            Always `inherited` for this variant.

            default: inherited

      - `spend_limit_increase_request_id: string`

        Tagged ID (`slir_...`) of the spend-limit increase request whose automatic approval set this limit.

    - `currency: string`

      ISO 4217 code of the organization's billing currency; the unit for `amount` and `period_to_date_spend`.

    - `period: BetaSpendLimitPeriod`

      Period this row's effective limit and spend are reported for.

    - `period_to_date_spend: string`

      The member's spend so far in the current period, as a non-negative decimal string in the minor unit of `currency` (cents for USD). May carry fractional minor units up to three decimal places (e.g. `"12050.5"`), because metered usage is not rounded to whole cents. Reads as `"0"` when the spend reading is temporarily unavailable.

    - `scope: BetaSpendLimitUserScope or BetaSpendLimitSeatTierScope or BetaSpendLimitRBACGroupScope or 4 more`

      - `BetaSpendLimitUserScope object`

        Scope selecting a single member of the organization.

        - `type: "user"`

          Scope type. Always `user` for this scope.

          default: user

        - `user_id: string`

          Tagged ID of the member the spend limit applies to.

      - `BetaSpendLimitSeatTierScope object`

        - `type: "seat_tier"`

          default: seat_tier

        - `seat_tier: string`

      - `BetaSpendLimitRBACGroupScope object`

        - `type: "rbac_group"`

          default: rbac_group

        - `rbac_group_id: string`

      - `BetaSpendLimitOrganizationServiceScope object`

        - `type: "organization_service"`

          default: organization_service

        - `service: string`

      - `BetaSpendLimitOrganizationScope object`

        - `type: "organization"`

          default: organization

      - `BetaSpendLimitWorkspaceScope object`

        Scope selecting one workspace of a Claude Console organization.

        - `type: "workspace"`

          Scope type. Always `workspace` for this scope.

          default: workspace

        - `workspace_id: string`

          Tagged ID of the workspace the spend limit applies to.

      - `BetaSpendLimitUsageTierScope object`

        Scope of the monthly spend cap Anthropic sets for a Claude Console
        organization from its usage tier, or a higher cap Anthropic granted the
        organization. Read-only; the cap's `created_at` and `updated_at` are both the
        organization's creation time, so `amount` can change while `updated_at` stays
        the same.

        - `type: "usage_tier"`

          Scope type. Always `usage_tier` for this scope.

          default: usage_tier

    - `source: BetaSpendLimitUserScope or BetaSpendLimitSeatTierScope or BetaSpendLimitRBACGroupScope or 4 more`

      - `BetaSpendLimitUserScope object`

        Scope selecting a single member of the organization.

      - `BetaSpendLimitSeatTierScope object`

      - `BetaSpendLimitRBACGroupScope object`

      - `BetaSpendLimitOrganizationServiceScope object`

      - `BetaSpendLimitOrganizationScope object`

      - `BetaSpendLimitWorkspaceScope object`

        Scope selecting one workspace of a Claude Console organization.

      - `BetaSpendLimitUsageTierScope object`

        Scope of the monthly spend cap Anthropic sets for a Claude Console
        organization from its usage tier, or a higher cap Anthropic granted the
        organization. Read-only; the cap's `created_at` and `updated_at` are both the
        organization's creation time, so `amount` can change while `updated_at` stays
        the same.

    - `spend_limit_id: string`

  - `status: BetaSpendLimitIncreaseRequestStatus`

    - `"approved"`

    - `"denied"`

    - `"pending"`
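
Since `resolution` is either `null` or one of two variants selected by `type`, a client can branch on that value. A minimal sketch, assuming the fields have already been read from the response and that `amount` minus `increase_amount` gives the limit that blocked the member; the function name and sample values are hypothetical:

```bash
# Hypothetical helper:
# describe_resolution <resolution type or "null"> [amount] [increase_amount]
describe_resolution() {
  local kind=$1 amount=${2:-0} increase=${3:-0}
  case $kind in
    null)
      echo "pending" ;;
    decision)
      # This variant carries no outcome of its own; status holds it.
      echo "decided: see status" ;;
    auto_approval)
      # Assumption: amount - increase_amount is the limit that blocked the member.
      echo "auto-approved: raised from $(( amount - increase )) to $amount" ;;
    *)
      echo "unrecognized resolution type: $kind" >&2
      return 1 ;;
  esac
}

describe_resolution auto_approval 60000 10000
# prints: auto-approved: raised from 50000 to 60000
```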

#### Example

```bash
curl "https://api.anthropic.com/v1/organizations/spend_limit_increase_requests/$SPEND_LIMIT_INCREASE_REQUEST_ID" \
    -H 'anthropic-version: 2026-10-21' \
    -H "Authorization: Bearer $ANTHROPIC_API_KEY"
```

##### Response (200)

```json
{
  "id": "id",
  "actor": {
    "deleted": true,
    "email_address": "email_address",
    "name": "name",
    "type": "user_actor",
    "user_id": "user_01WxYzAbCdEfGhJkMnPqRsTu"
  },
  "created_at": "2019-12-27T18:11:19.117Z",
  "period": "daily",
  "resolution": {
    "type": "decision"
  },
  "resolved_at": "2019-12-27T18:11:19.117Z",
  "resolved_by": {
    "deleted": true,
    "email_address": "email_address",
    "name": "name",
    "type": "user_actor",
    "user_id": "user_01WxYzAbCdEfGhJkMnPqRsTu"
  },
  "spend_summary": {
    "actor": {
      "deleted": true,
      "email_address": "email_address",
      "name": "name",
      "type": "user_actor",
      "user_id": "user_01WxYzAbCdEfGhJkMnPqRsTu"
    },
    "amount": "50000",
    "auto_raise": {
      "expires_at": "2019-12-27T18:11:19.117Z",
      "reverts_to": {
        "amount": "50000",
        "type": "amount"
      },
      "spend_limit_increase_request_id": "spend_limit_increase_request_id"
    },
    "currency": "USD",
    "period": "daily",
    "period_to_date_spend": "12050.5",
    "scope": {
      "type": "user",
      "user_id": "user_01WxYzAbCdEfGhJkMnPqRsTu"
    },
    "source": {
      "type": "user",
      "user_id": "user_01WxYzAbCdEfGhJkMnPqRsTu"
    },
    "spend_limit_id": "spend_limit_id"
  },
  "status": "approved",
  "type": "spend_limit_increase_request"
}
```
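
To wait for a pending request to be resolved, one option is to call this endpoint repeatedly until `status` changes. This sketch assumes `status` is the only key with that name in the response, as in the sample; the function name, retry count, delay, and exit codes are hypothetical choices:

```bash
# Hypothetical helper: wait_for_resolution <request id> [tries] [delay seconds]
# Prints the final status. Returns 0 when resolved, 2 if still pending.
wait_for_resolution() {
  local id=$1 tries=${2:-10} delay=${3:-30} body state
  while [ "$tries" -gt 0 ]; do
    body=$(curl --silent --show-error --fail \
        "https://api.anthropic.com/v1/organizations/spend_limit_increase_requests/$id" \
        -H 'anthropic-version: 2026-10-21' \
        -H "Authorization: Bearer $ANTHROPIC_API_KEY") || return 1
    # Assumption: "status" appears only once in the response body.
    state=$(printf '%s\n' "$body" |
        sed -n 's/.*"status": *"\([^"]*\)".*/\1/p')
    case $state in
      approved|denied) echo "$state"; return 0 ;;
      pending) ;;
      *) echo "unexpected status: $state" >&2; return 1 ;;
    esac
    tries=$(( tries - 1 ))
    # Skip the pause after the last attempt.
    if [ "$tries" -gt 0 ]; then sleep "$delay"; fi
  done
  echo pending
  return 2
}
```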

### Approve Spend Limit Increase Request

**POST** `/v1/organizations/spend_limit_increase_requests/{spend_limit_increase_request_id}/approve`

Approve a pending spend limit increase request.

Writes a per-user spend limit at `amount` for the requester and
transitions the request to `approved`. `period` defaults to the period
the member was blocked on. Anthropic emails the requester unless
`suppress_notification` is set.

#### Path parameters

- `spend_limit_increase_request_id: string`

  ID of the spend limit increase request.

#### Headers

- `"anthropic-version": optional string`

  The version of the Claude API you want to use.

  Read more about [versioning and our version history](https://platform.claude.com/docs/en/api/versioning?sdk=http).

#### Body parameters

- `amount: string`

  New per-user spend limit as a non-negative integer decimal string in the minor unit of the organization's billing currency (cents for USD).

- `period: optional BetaSpendLimitPeriod or null`

  Defaults to the period the member was blocked on.

  - `"daily"`

  - `"monthly"`

  - `"weekly"`

- `suppress_notification: optional boolean`

  When set, Anthropic does not email the requester.
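
Because `amount` is a string of minor units, a dollar figure has to be converted before it is sent. A minimal sketch of building the request body, assuming a USD organization (two decimal places) and that `suppress_notification: true` is what turns off the email; the helpers `usd_to_minor` and `approve_body` and the `quiet` argument are hypothetical:

```bash
# Hypothetical helper: convert dollars ("500" or "12.5") to cents.
# Assumption: the billing currency is USD, so there are two decimal places.
usd_to_minor() {
  case $1 in
    # Reject empty input, non-digits, extra dots, a missing whole part,
    # leading zeros, and more than two decimal places.
    ''|*[!0-9.]*|*.*.*|.*|0[0-9]*|*.???*)
      echo "invalid amount: $1" >&2
      return 1 ;;
  esac
  local whole=${1%%.*} frac=
  case $1 in *.*) frac=${1#*.} ;; esac
  frac=$(printf '%s00' "$frac" | cut -c1-2)
  # Prefix a 1 and subtract 100 so a fraction like "08" is not read as octal.
  echo $(( whole * 100 + 1${frac} - 100 ))
}

# Hypothetical helper: approve_body <dollars> [period] [quiet]
approve_body() {
  local amount
  amount=$(usd_to_minor "$1") || return 1
  printf '{"amount": "%s"' "$amount"
  # Leaving period out lets it default to the period the member was blocked on.
  if [ -n "${2:-}" ]; then printf ', "period": "%s"' "$2"; fi
  # Assumption: true is the value that suppresses the email.
  if [ "${3:-}" = quiet ]; then printf ', "suppress_notification": true'; fi
  printf '}\n'
}

approve_body 500 monthly quiet
# prints: {"amount": "50000", "period": "monthly", "suppress_notification": true}
```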

#### Returns

- `type: "spend_limit_increase_request"`

  default: spend_limit_increase_request

- `id: string`

- `actor: BetaSpendLimitIncreaseRequestActor`

  Who submitted the increase request.

  - `BetaSpendLimitUserActor object`

    A user within the organization. `name` and `email_address` are
    null when the underlying account is unavailable or has been deleted;
    `deleted` is true only for deleted accounts.

    - `type: "user_actor"`

      Actor type. Always `user_actor`.

      default: user_actor

    - `deleted: boolean`

      True only when the underlying account has been deleted.

      default: false

    - `email_address: string or null`

      The user's email address. Null when the account is unavailable or has been deleted.

    - `name: string or null`

      The user's current display name. Null when the account is unavailable, has been deleted, or has no name set.

    - `user_id: string`

      Tagged ID of the user.

  - `BetaSpendLimitScopedAPIKeyActor object`

    A scoped Admin API key acting on behalf of the organization.

    - `type: "scoped_api_key_actor"`

      default: scoped_api_key_actor

    - `scoped_api_key_id: string`

- `created_at: string`

  format: date-time

- `period: BetaSpendLimitPeriod`

  - `"daily"`

  - `"monthly"`

  - `"weekly"`

- `resolution: BetaSpendLimitIncreaseRequestResolution or null`

  How the request was resolved, or `null` while it is pending.

  - `BetaSpendLimitIncreaseRequestDecisionResolution object`

    The request was resolved in some way other than automatic approval: an
    approve or deny call to this API, an admin's action in claude.ai, or an
    action by Anthropic.

    - `type: "decision"`

      Always `decision` for this variant.

      default: decision

  - `BetaSpendLimitIncreaseRequestAutoApprovalResolution object`

    The request was approved automatically under the organization's
    auto-approval setting. The member's per-user limit for the request's
    `period` was raised by a fixed amount for the rest of that period. While
    the raise is in place, that limit's `auto_raise` field says when it
    expires.

    - `type: "auto_approval"`

      Always `auto_approval` for this variant.

      default: auto_approval

    - `amount: string`

      The per-user limit the approval set, as a non-negative integer decimal string in the minor unit of `currency`.

    - `currency: string`

      ISO 4217 code of the currency of `amount` and `increase_amount`.

    - `increase_amount: string`

      The amount the approval added to the limit that blocked the member, as a non-negative integer decimal string in the minor unit of `currency`.

- `resolved_at: string or null`

  format: date-time

- `resolved_by: BetaSpendLimitIncreaseRequestResolvedBy or null`

  Who approved or denied the increase request.

  - `BetaSpendLimitUserActor object`

    A user within the organization. `name` and `email_address` are
    null when the underlying account is unavailable or has been deleted;
    `deleted` is true only for deleted accounts.

  - `BetaSpendLimitScopedAPIKeyActor object`

    A scoped Admin API key acting on behalf of the organization.

- `spend_limit: BetaSpendLimit or null`

  A configured spend limit: a cap on metered spend for one scope and period.

  - `type: "spend_limit"`

    Object type. Always `spend_limit`.

    default: spend_limit

  - `id: string`

    Unique tagged ID of the spend limit (`spl_...`).

  - `amount: string or null`

    Limit amount as a non-negative integer decimal string in the minor unit of `currency` (cents for USD): `"50000"` is $500.00. `null` means no numeric cap is configured at this scope; see the effective-limit report for whether a limit applies.

  - `auto_raise: BetaSpendLimitAutoRaise or null`

    Read-only. The automatic raise on this limit, or `null` if it has none. Only a Claude Enterprise member's per-user limit can have one. The raise is set when the member's spend-limit increase request is approved automatically, and Anthropic reverts the limit some time after the raise's `expires_at`.

    Setting the limit to a different amount before the revert, through this API or in claude.ai, ends the raise for good: this field becomes `null` and the limit is not reverted, even if a later write sets the raised amount again. Setting the same amount leaves the raise in place, and the limit still reverts. A later period's automatic approval can start a new raise on the same limit.

    - `expires_at: string`

      RFC 3339 datetime at which the raise expires: the start of the limit's next period. The limit keeps the raised amount until Anthropic reverts it some time later, so `expires_at` can be in the past.

      format: date-time

    - `reverts_to: BetaSpendLimitAutoRaiseRevertsTo`

      What the revert does: restore the member's earlier per-user amount, or remove this limit so an inherited one applies again.

      - `BetaSpendLimitAutoRaiseRevertsToAmount object`

        The member had a per-user limit before the raise. The revert restores
        this amount.

        - `type: "amount"`

          Always `amount` for this variant.

          default: amount

        - `amount: string`

          The per-user limit the member had before the raise, as a non-negative integer decimal string in the minor unit of the limit's `currency`.

      - `BetaSpendLimitAutoRaiseRevertsToInherited object`

        The member had no per-user limit for this period before the raise. The
        revert removes this limit, and any inherited limit applies again.

        - `type: "inherited"`

          Always `inherited` for this variant.

          default: inherited

    - `spend_limit_increase_request_id: string`

      Tagged ID (`slir_...`) of the spend-limit increase request whose automatic approval set this limit.

  - `created_at: string`

    RFC 3339 datetime at which the spend limit was created.

    format: date-time

  - `currency: string`

    ISO 4217 code of the organization's billing currency; the unit for `amount`.

  - `is_enabled: boolean`

    Read-only. For an `organization` limit, `false` when extra usage is switched off for the organization; `amount` is kept and applies again when extra usage is switched back on. Always `true` for other limits.

  - `period: BetaSpendLimitPeriod`

    Length of the window the limit resets over. `amount` caps spend within each period.

  - `scope: BetaSpendLimitUserScope or BetaSpendLimitSeatTierScope or BetaSpendLimitRBACGroupScope or 4 more`

    What the limit applies to. A tagged union on `type`; each variant carries the identifier for its scope.

    - `BetaSpendLimitUserScope object`

      Scope selecting a single member of the organization.

      - `type: "user"`

        Scope type. Always `user` for this scope.

        default: user

      - `user_id: string`

        Tagged ID of the member the spend limit applies to.

    - `BetaSpendLimitSeatTierScope object`

      - `type: "seat_tier"`

        default: seat_tier

      - `seat_tier: string`

    - `BetaSpendLimitRBACGroupScope object`

      - `type: "rbac_group"`

        default: rbac_group

      - `rbac_group_id: string`

    - `BetaSpendLimitOrganizationServiceScope object`

      - `type: "organization_service"`

        default: organization_service

      - `service: string`

    - `BetaSpendLimitOrganizationScope object`

      - `type: "organization"`

        default: organization

    - `BetaSpendLimitWorkspaceScope object`

      Scope selecting one workspace of a Claude Console organization.

      - `type: "workspace"`

        Scope type. Always `workspace` for this scope.

        default: workspace

      - `workspace_id: string`

        Tagged ID of the workspace the spend limit applies to.

    - `BetaSpendLimitUsageTierScope object`

      Scope of the monthly spend cap Anthropic sets for a Claude Console
      organization from its usage tier, or a higher cap Anthropic granted the
      organization. Read-only; the cap's `created_at` and `updated_at` are both the
      organization's creation time, so `amount` can change while `updated_at` stays
      the same.

      - `type: "usage_tier"`

        Scope type. Always `usage_tier` for this scope.

        default: usage_tier

  - `updated_at: string`

    RFC 3339 datetime at which the spend limit was last modified.

    format: date-time

- `spend_summary: BetaSpendSummary or null`

  Per-member effective-limit report row (`GET /spend_limits/effective`).

  - `actor: BetaSpendLimitUserActor or BetaSpendLimitScopedAPIKeyActor`

    - `BetaSpendLimitUserActor object`

      A user within the organization. `name` and `email_address` are
      null when the underlying account is unavailable or has been deleted;
      `deleted` is true only for deleted accounts.

    - `BetaSpendLimitScopedAPIKeyActor object`

      A scoped Admin API key acting on behalf of the organization.

  - `amount: string or null`

    Effective limit amount as a non-negative integer decimal string in the minor unit of `currency` (cents for USD). `null` means no limit applies for this row's `period`. Each period resolves independently, so a limit for another period may still cap this member.

  - `auto_raise: BetaSpendLimitAutoRaise or null`

    The `auto_raise` of the limit that `spend_limit_id` identifies: `null` unless `source` is the member's own per-user limit (type `user`) and that limit has an automatic raise.

  - `currency: string`

    ISO 4217 code of the organization's billing currency; the unit for `amount` and `period_to_date_spend`.

  - `period: BetaSpendLimitPeriod`

    Period this row's effective limit and spend are reported for.

  - `period_to_date_spend: string`

    The member's spend so far in the current period, as a non-negative decimal string in the minor unit of `currency` (cents for USD). May carry fractional minor units up to three decimal places (e.g. `"12050.5"`), because metered usage is not rounded to whole cents. Reads as `"0"` when the spend reading is temporarily unavailable.

  - `scope: BetaSpendLimitUserScope or BetaSpendLimitSeatTierScope or BetaSpendLimitRBACGroupScope or 4 more`

    - `BetaSpendLimitUserScope object`

      Scope selecting a single member of the organization.

    - `BetaSpendLimitSeatTierScope object`

    - `BetaSpendLimitRBACGroupScope object`

    - `BetaSpendLimitOrganizationServiceScope object`

    - `BetaSpendLimitOrganizationScope object`

    - `BetaSpendLimitWorkspaceScope object`

      Scope selecting one workspace of a Claude Console organization.

    - `BetaSpendLimitUsageTierScope object`

      Scope of the monthly spend cap Anthropic sets for a Claude Console
      organization from its usage tier, or a higher cap Anthropic granted the
      organization. Read-only; the cap's `created_at` and `updated_at` are both the
      organization's creation time, so `amount` can change while `updated_at` stays
      the same.

  - `source: BetaSpendLimitUserScope or BetaSpendLimitSeatTierScope or BetaSpendLimitRBACGroupScope or 4 more`

    - `BetaSpendLimitUserScope object`

      Scope selecting a single member of the organization.

    - `BetaSpendLimitSeatTierScope object`

    - `BetaSpendLimitRBACGroupScope object`

    - `BetaSpendLimitOrganizationServiceScope object`

    - `BetaSpendLimitOrganizationScope object`

    - `BetaSpendLimitWorkspaceScope object`

      Scope selecting one workspace of a Claude Console organization.

    - `BetaSpendLimitUsageTierScope object`

      Scope of the monthly spend cap Anthropic sets for a Claude Console
      organization from its usage tier, or a higher cap Anthropic granted the
      organization. Read-only; the cap's `created_at` and `updated_at` are both the
      organization's creation time, so `amount` can change while `updated_at` stays
      the same.

  - `spend_limit_id: string`

- `status: BetaSpendLimitIncreaseRequestStatus`

  - `"approved"`

  - `"denied"`

  - `"pending"`
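
The `auto_raise` rules for `spend_limit` can be modeled locally to predict what happens to a raised limit. This sketch only mirrors the documented behavior and makes no API calls; the function names, the `yes`/`no` flag, and the sample amounts are hypothetical:

```bash
# Hypothetical model: raise_after_write <current amount> <has raise> <new amount>
# Writing the same amount keeps the raise; any other amount ends it for good.
raise_after_write() {
  if [ "$2" = yes ] && [ "$1" = "$3" ]; then echo yes; else echo no; fi
}

# Hypothetical model:
# limit_after_revert <has raise> <current amount> <reverts_to.type> [reverts_to.amount]
limit_after_revert() {
  if [ "$1" != yes ]; then
    echo "$2"          # No raise left, so nothing is reverted.
    return 0
  fi
  case $3 in
    amount) echo "$4" ;;             # The earlier per-user amount is restored.
    inherited) echo "inherited" ;;   # The limit is removed.
    *) return 1 ;;
  esac
}

# A limit raised from 50000 to 60000 is set to 70000, then back to 60000.
raise=yes
amount=60000
for new in 70000 60000; do
  raise=$(raise_after_write "$amount" "$raise" "$new")
  amount=$new
done
limit_after_revert "$raise" "$amount" amount 50000   # prints 60000
```

The first write ends the raise, so restoring the raised amount afterward does not bring the revert back.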

#### Errors

Any method can also return the general [HTTP errors](https://platform.claude.com/docs/en/api/errors?sdk=http).

Each code below is the value of `error.details.error_code` in the response body.

- `sandbox_egress_restricted` (HTTP status 403)

  The request came from a Claude sandbox with restricted network access, which is not allowed to make this request. Send it from outside the sandbox, or from a sandbox with unrestricted network access.
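
A caller can separate this error from other failures by checking both the HTTP status and the error code. A minimal sketch, assuming `error_code` appears only once in the error body; the function name `approve_request` and its exit codes are hypothetical:

```bash
# Hypothetical helper: approve_request <request id> <JSON body>
# Returns 0 on HTTP 200, 3 for sandbox_egress_restricted, 1 otherwise.
approve_request() {
  local out code body err
  # --write-out appends the HTTP status on its own final line.
  out=$(curl --silent --show-error --write-out '\n%{http_code}' \
      "https://api.anthropic.com/v1/organizations/spend_limit_increase_requests/$1/approve" \
      -H 'Content-Type: application/json' \
      -H 'anthropic-version: 2026-10-21' \
      -H "Authorization: Bearer $ANTHROPIC_API_KEY" \
      -d "$2") || return 1
  code=$(printf '%s\n' "$out" | tail -n 1)
  body=$(printf '%s\n' "$out" | sed '$d')
  if [ "$code" = 200 ]; then
    printf '%s\n' "$body"
    return 0
  fi
  # Assumption: "error_code" appears only once in the error body.
  err=$(printf '%s\n' "$body" |
      sed -n 's/.*"error_code": *"\([^"]*\)".*/\1/p')
  if [ "$code" = 403 ] && [ "$err" = sandbox_egress_restricted ]; then
    echo "blocked by the sandbox network policy; send from outside it" >&2
    return 3
  fi
  echo "HTTP $code: $body" >&2
  return 1
}
```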

#### Example

```bash
curl "https://api.anthropic.com/v1/organizations/spend_limit_increase_requests/$SPEND_LIMIT_INCREASE_REQUEST_ID/approve" \
    -H 'Content-Type: application/json' \
    -H 'anthropic-version: 2026-10-21' \
    -H "Authorization: Bearer $ANTHROPIC_API_KEY" \
    -d '{
          "amount": "50000",
          "period": "monthly"
        }'
```
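Assuming the request's `amount` follows the same convention as the response fields (an integer string in the currency's minor unit, cents for USD), `"50000"` means 500.00 USD. A minimal sketch of building that value with string operations, which avoids floating-point rounding, might look like this; `usd_to_cents` is a hypothetical helper and only suits currencies with two decimal places.

```bash
# Hypothetical helper: convert a dollar string such as 500 or 12.5 to cents.
# Assumes a currency with two decimal places.
usd_to_cents() {
  case $1 in
    *.*) whole=${1%%.*} frac=${1#*.} ;;
    *) whole=$1 frac= ;;
  esac
  # Reject empty input, non-digits, and sub-cent precision.
  case "$whole$frac" in '' | *[!0-9]*) return 1 ;; esac
  [ "${#frac}" -le 2 ] || return 1
  # Pad the fraction to two digits, then strip leading zeros.
  frac=$(printf '%s00' "$frac" | cut -c1-2)
  printf '%s%s\n' "$whole" "$frac" | sed 's/^0*\([0-9]\)/\1/'
}

printf '{"amount": "%s", "period": "monthly"}\n' "$(usd_to_cents 500)"
# prints {"amount": "50000", "period": "monthly"}
```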

##### Response (200)

```json
{
  "id": "id",
  "actor": {
    "deleted": true,
    "email_address": "email_address",
    "name": "name",
    "type": "user_actor",
    "user_id": "user_01WxYzAbCdEfGhJkMnPqRsTu"
  },
  "created_at": "2019-12-27T18:11:19.117Z",
  "period": "daily",
  "resolution": {
    "type": "decision"
  },
  "resolved_at": "2019-12-27T18:11:19.117Z",
  "resolved_by": {
    "deleted": true,
    "email_address": "email_address",
    "name": "name",
    "type": "user_actor",
    "user_id": "user_01WxYzAbCdEfGhJkMnPqRsTu"
  },
  "spend_limit": {
    "id": "id",
    "amount": "50000",
    "auto_raise": {
      "expires_at": "2019-12-27T18:11:19.117Z",
      "reverts_to": {
        "amount": "50000",
        "type": "amount"
      },
      "spend_limit_increase_request_id": "spend_limit_increase_request_id"
    },
    "created_at": "2019-12-27T18:11:19.117Z",
    "currency": "USD",
    "is_enabled": true,
    "period": "daily",
    "scope": {
      "type": "user",
      "user_id": "user_01WxYzAbCdEfGhJkMnPqRsTu"
    },
    "type": "spend_limit",
    "updated_at": "2019-12-27T18:11:19.117Z"
  },
  "spend_summary": {
    "actor": {
      "deleted": true,
      "email_address": "email_address",
      "name": "name",
      "type": "user_actor",
      "user_id": "user_01WxYzAbCdEfGhJkMnPqRsTu"
    },
    "amount": "50000",
    "auto_raise": {
      "expires_at": "2019-12-27T18:11:19.117Z",
      "reverts_to": {
        "amount": "50000",
        "type": "amount"
      },
      "spend_limit_increase_request_id": "spend_limit_increase_request_id"
    },
    "currency": "USD",
    "period": "daily",
    "period_to_date_spend": "12050.5",
    "scope": {
      "type": "user",
      "user_id": "user_01WxYzAbCdEfGhJkMnPqRsTu"
    },
    "source": {
      "type": "user",
      "user_id": "user_01WxYzAbCdEfGhJkMnPqRsTu"
    },
    "spend_limit_id": "spend_limit_id"
  },
  "status": "approved",
  "type": "spend_limit_increase_request"
}
```
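The `auto_raise` object describes what happens when a temporary raise is reverted, and `reverts_to.type` selects the outcome. As a sketch, assuming the two values have already been extracted from the JSON and that an empty type stands for `"auto_raise": null`, a hypothetical `describe_auto_raise` helper could report it like this:

```bash
# Hypothetical helper.
#   $1: auto_raise.reverts_to.type (empty when auto_raise is null, an assumption)
#   $2: auto_raise.reverts_to.amount (only used for the "amount" variant)
describe_auto_raise() {
  case $1 in
    '') echo "no automatic raise" ;;
    amount) echo "raised; reverts to $2 minor units" ;;
    inherited) echo "raised; limit is removed and any inherited limit applies" ;;
    *) echo "unrecognized revert type: $1" ;;
  esac
}

describe_auto_raise amount 50000 # prints "raised; reverts to 50000 minor units"
```

The sketch does not compare `expires_at` with the current time, because the raised amount stays in effect until Anthropic reverts it, which can be after that timestamp.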

### Deny Spend Limit Increase Request

**POST** `/v1/organizations/spend_limit_increase_requests/{spend_limit_increase_request_id}/deny`

Deny a pending spend limit increase request.

Denying a request that is already `denied` is idempotent; denying a request that
is already `approved` returns HTTP status 400. Anthropic emails the requester
unless `suppress_notification` is set.
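Because the call is idempotent on `denied`, a client can retry it after a transient failure. This is a minimal sketch, not an official client: `deny_request` is a hypothetical helper, the three-attempt policy is illustrative, and it assumes a repeated deny returns HTTP status 200.

```bash
# Hypothetical helper: deny request ID $1, retrying transient failures.
# Returns 0 when denied, 1 on HTTP 400, and 2 on any other failure.
deny_request() {
  for attempt in 1 2 3; do
    # curl prints 000 as the status when no response arrives.
    http_status=$(curl -sS -o /dev/null -w '%{http_code}' \
      "https://api.anthropic.com/v1/organizations/spend_limit_increase_requests/$1/deny" \
      -H 'Content-Type: application/json' \
      -H 'anthropic-version: 2026-10-21' \
      -H "Authorization: Bearer $ANTHROPIC_API_KEY" \
      -d '{}') || true
    case $http_status in
      200) echo "denied"; return 0 ;; # assumed for repeated denies too
      400) echo "rejected; the request may already be approved" >&2; return 1 ;;
      000 | 5??) sleep "$attempt" ;;  # transient: wait, then retry
      *) break ;;
    esac
  done
  echo "failed with status $http_status" >&2
  return 2
}
```

Call it as `deny_request "$SPEND_LIMIT_INCREASE_REQUEST_ID"`. A 400 is not retried, since sending the same request again would not change an `approved` status.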

#### Path parameters

- `spend_limit_increase_request_id: string`

  ID of the spend limit increase request.

#### Headers

- `"anthropic-version": optional string`

  The version of the Claude API you want to use.

  Read more about versioning and our version history [here](https://platform.claude.com/docs/en/api/versioning?sdk=http).

#### Body parameters

- `suppress_notification: optional boolean`

  When set, Anthropic does not email the requester.

#### Returns

- `BetaSpendLimitIncreaseRequest object`

  - `type: "spend_limit_increase_request"`

    default: spend_limit_increase_request

  - `id: string`

  - `actor: BetaSpendLimitIncreaseRequestActor`

    Who submitted the increase request.

    - `BetaSpendLimitUserActor object`

      A user within the organization. `name` and `email_address` are
      null when the underlying account is unavailable or has been deleted;
      `deleted` is true only for deleted accounts.

      - `type: "user_actor"`

        Actor type. Always `user_actor`.

        default: user_actor

      - `deleted: boolean`

        True only when the underlying account has been deleted.

        default: false

      - `email_address: string or null`

        The user's email address. Null when the account is unavailable or has been deleted.

      - `name: string or null`

        The user's current display name. Null when the account is unavailable, has been deleted, or has no name set.

      - `user_id: string`

        Tagged ID of the user.

    - `BetaSpendLimitScopedAPIKeyActor object`

      A scoped Admin API key acting on behalf of the organization.

      - `type: "scoped_api_key_actor"`

        default: scoped_api_key_actor

      - `scoped_api_key_id: string`

  - `created_at: string`

    format: date-time

  - `period: BetaSpendLimitPeriod`

    - `"daily"`

    - `"monthly"`

    - `"weekly"`

  - `resolution: BetaSpendLimitIncreaseRequestResolution or null`

    How the request was resolved, or `null` while it is pending.

    - `BetaSpendLimitIncreaseRequestDecisionResolution object`

      The request was resolved in some way other than automatic approval: an
      approve or deny call to this API, an admin's action in claude.ai, or an
      action by Anthropic.

      - `type: "decision"`

        Always `decision` for this variant.

        default: decision

    - `BetaSpendLimitIncreaseRequestAutoApprovalResolution object`

      The request was approved automatically under the organization's
      auto-approval setting. The member's per-user limit for the request's
      `period` was raised by a fixed amount for the rest of that period. While
      the raise is in place, that limit's `auto_raise` field says when it
      expires.

      - `type: "auto_approval"`

        Always `auto_approval` for this variant.

        default: auto_approval

      - `amount: string`

        The per-user limit the approval set, as a non-negative integer decimal string in the minor unit of `currency`.

      - `currency: string`

        ISO 4217 code of the currency of `amount` and `increase_amount`.

      - `increase_amount: string`

        The amount the approval added to the limit that blocked the member, as a non-negative integer decimal string in the minor unit of `currency`.

  - `resolved_at: string or null`

    format: date-time

  - `resolved_by: BetaSpendLimitIncreaseRequestResolvedBy or null`

    Who approved or denied the increase request.

    - `BetaSpendLimitUserActor object`

      A user within the organization. `name` and `email_address` are
      null when the underlying account is unavailable or has been deleted;
      `deleted` is true only for deleted accounts.

    - `BetaSpendLimitScopedAPIKeyActor object`

      A scoped Admin API key acting on behalf of the organization.

  - `spend_summary: BetaSpendSummary or null`

    Per-member effective-limit report row (`GET /spend_limits/effective`).

    - `actor: BetaSpendLimitUserActor or BetaSpendLimitScopedAPIKeyActor`

      - `BetaSpendLimitUserActor object`

        A user within the organization. `name` and `email_address` are
        null when the underlying account is unavailable or has been deleted;
        `deleted` is true only for deleted accounts.

      - `BetaSpendLimitScopedAPIKeyActor object`

        A scoped Admin API key acting on behalf of the organization.

    - `amount: string or null`

      Effective limit amount as a non-negative integer decimal string in the minor unit of `currency` (cents for USD). `null` means no limit applies for this row's `period`. Each period resolves independently, so another period may still cap this member.

    - `auto_raise: BetaSpendLimitAutoRaise or null`

      The `auto_raise` of the limit that `spend_limit_id` identifies: `null` unless `source` is the member's own per-user limit (type `user`) and that limit has an automatic raise.

      - `expires_at: string`

        RFC 3339 datetime at which the raise expires: the start of the limit's next period. The limit keeps the raised amount until Anthropic reverts it some time after that, so this timestamp can be in the past.

        format: date-time

      - `reverts_to: BetaSpendLimitAutoRaiseRevertsTo`

        What the revert does: restore the member's earlier per-user amount, or remove this limit so an inherited one applies again.

        - `BetaSpendLimitAutoRaiseRevertsToAmount object`

          The member had a per-user limit before the raise. The revert restores
          this amount.

          - `type: "amount"`

            Always `amount` for this variant.

            default: amount

          - `amount: string`

            The per-user limit the member had before the raise, as a non-negative integer decimal string in the minor unit of the limit's `currency`.

        - `BetaSpendLimitAutoRaiseRevertsToInherited object`

          The member had no per-user limit for this period before the raise. The
          revert removes this limit, and any inherited limit applies again.

          - `type: "inherited"`

            Always `inherited` for this variant.

            default: inherited

      - `spend_limit_increase_request_id: string`

        Tagged ID (`slir_...`) of the spend limit increase request whose automatic approval set this limit.

    - `currency: string`

      ISO 4217 code of the organization's billing currency; the unit for `amount` and `period_to_date_spend`.

    - `period: BetaSpendLimitPeriod`

      Period this row's effective limit and spend are reported for.

    - `period_to_date_spend: string`

      The member's spend so far in the current period, as a non-negative decimal string in the minor unit of `currency` (cents for USD). It may carry fractional minor units up to three decimal places (e.g. `"12050.5"`) because metered usage is not rounded to whole cents. It reads as `"0"` when the spend reading is temporarily unavailable.

    - `scope: BetaSpendLimitUserScope or BetaSpendLimitSeatTierScope or BetaSpendLimitRBACGroupScope or 4 more`

      - `BetaSpendLimitUserScope object`

        Scope selecting a single member of the organization.

        - `type: "user"`

          Scope type. Always `user` for this scope.

          default: user

        - `user_id: string`

          Tagged ID of the member the spend limit applies to.

      - `BetaSpendLimitSeatTierScope object`

        - `type: "seat_tier"`

          default: seat_tier

        - `seat_tier: string`

      - `BetaSpendLimitRBACGroupScope object`

        - `type: "rbac_group"`

          default: rbac_group

        - `rbac_group_id: string`

      - `BetaSpendLimitOrganizationServiceScope object`

        - `type: "organization_service"`

          default: organization_service

        - `service: string`

      - `BetaSpendLimitOrganizationScope object`

        - `type: "organization"`

          default: organization

      - `BetaSpendLimitWorkspaceScope object`

        Scope selecting one workspace of a Claude Console organization.

        - `type: "workspace"`

          Scope type. Always `workspace` for this scope.

          default: workspace

        - `workspace_id: string`

          Tagged ID of the workspace the spend limit applies to.

      - `BetaSpendLimitUsageTierScope object`

        Scope of the monthly spend cap Anthropic sets for a Claude Console
        organization based on its usage tier, or of a higher cap Anthropic granted
        the organization. A limit with this scope is read-only. Its `created_at` and
        `updated_at` are both the organization's creation time, so `amount` can
        change while `updated_at` stays the same.

        - `type: "usage_tier"`

          Scope type. Always `usage_tier` for this scope.

          default: usage_tier

    - `source: BetaSpendLimitUserScope or BetaSpendLimitSeatTierScope or BetaSpendLimitRBACGroupScope or 4 more`

      - `BetaSpendLimitUserScope object`

        Scope selecting a single member of the organization.

      - `BetaSpendLimitSeatTierScope object`

      - `BetaSpendLimitRBACGroupScope object`

      - `BetaSpendLimitOrganizationServiceScope object`

      - `BetaSpendLimitOrganizationScope object`

      - `BetaSpendLimitWorkspaceScope object`

        Scope selecting one workspace of a Claude Console organization.

      - `BetaSpendLimitUsageTierScope object`

        Scope of the monthly spend cap Anthropic sets for a Claude Console
        organization based on its usage tier, or of a higher cap Anthropic granted
        the organization. A limit with this scope is read-only. Its `created_at` and
        `updated_at` are both the organization's creation time, so `amount` can
        change while `updated_at` stays the same.

    - `spend_limit_id: string`

  - `status: BetaSpendLimitIncreaseRequestStatus`

    - `"approved"`

    - `"denied"`

    - `"pending"`
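The `resolution` field is a union keyed on `type`, so a client typically branches on it. In this sketch, `describe_resolution` is a hypothetical helper that takes fields already extracted from the response, the sample amounts are made up, and the earlier limit is inferred as `amount` minus `increase_amount` from the field descriptions above.

```bash
# Hypothetical helper.
#   $1: status   $2: resolution.type ("null" while pending)
#   $3: amount   $4: increase_amount   $5: currency (auto_approval only)
describe_resolution() {
  case $2 in
    null) echo "pending" ;;
    decision) echo "$1 by decision" ;;
    auto_approval)
      # Assumption: earlier limit = amount - increase_amount.
      echo "auto-approved: $(($3 - $4)) raised to $3 ($5 minor units)" ;;
    *) echo "unrecognized resolution: $2" ;;
  esac
}

describe_resolution denied decision # prints "denied by decision"
describe_resolution approved auto_approval 60000 10000 USD
# prints "auto-approved: 50000 raised to 60000 (USD minor units)"
```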

#### Errors

Any method can also return the general [HTTP errors](https://platform.claude.com/docs/en/api/errors?sdk=http).

Each code below is the value of `error.details.error_code` in the response body.

- `sandbox_egress_restricted` (HTTP status 403)

  The request came from a Claude sandbox with restricted network access, and such sandboxes are not allowed to call this endpoint. Send the request from outside the sandbox, or from a sandbox with unrestricted network access.

#### Example

```bash
curl "https://api.anthropic.com/v1/organizations/spend_limit_increase_requests/$SPEND_LIMIT_INCREASE_REQUEST_ID/deny" \
    -H 'Content-Type: application/json' \
    -H 'anthropic-version: 2026-10-21' \
    -H "Authorization: Bearer $ANTHROPIC_API_KEY" \
    -d '{}'
```
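The request above sends an empty body, so the requester is emailed. A minimal variant that skips the email, assuming `true` is the value that counts as setting `suppress_notification`, is sketched here as a hypothetical `deny_without_email` wrapper.

```bash
# Hypothetical wrapper: deny request ID $1 without emailing the requester.
# Assumes suppress_notification: true disables the email.
deny_without_email() {
  curl "https://api.anthropic.com/v1/organizations/spend_limit_increase_requests/$1/deny" \
    -H 'Content-Type: application/json' \
    -H 'anthropic-version: 2026-10-21' \
    -H "Authorization: Bearer $ANTHROPIC_API_KEY" \
    -d '{"suppress_notification": true}'
}
```

Call it as `deny_without_email "$SPEND_LIMIT_INCREASE_REQUEST_ID"`.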

##### Response (200)

```json
{
  "id": "id",
  "actor": {
    "deleted": true,
    "email_address": "email_address",
    "name": "name",
    "type": "user_actor",
    "user_id": "user_01WxYzAbCdEfGhJkMnPqRsTu"
  },
  "created_at": "2019-12-27T18:11:19.117Z",
  "period": "daily",
  "resolution": {
    "type": "decision"
  },
  "resolved_at": "2019-12-27T18:11:19.117Z",
  "resolved_by": {
    "deleted": true,
    "email_address": "email_address",
    "name": "name",
    "type": "user_actor",
    "user_id": "user_01WxYzAbCdEfGhJkMnPqRsTu"
  },
  "spend_summary": {
    "actor": {
      "deleted": true,
      "email_address": "email_address",
      "name": "name",
      "type": "user_actor",
      "user_id": "user_01WxYzAbCdEfGhJkMnPqRsTu"
    },
    "amount": "50000",
    "auto_raise": {
      "expires_at": "2019-12-27T18:11:19.117Z",
      "reverts_to": {
        "amount": "50000",
        "type": "amount"
      },
      "spend_limit_increase_request_id": "spend_limit_increase_request_id"
    },
    "currency": "USD",
    "period": "daily",
    "period_to_date_spend": "12050.5",
    "scope": {
      "type": "user",
      "user_id": "user_01WxYzAbCdEfGhJkMnPqRsTu"
    },
    "source": {
      "type": "user",
      "user_id": "user_01WxYzAbCdEfGhJkMnPqRsTu"
    },
    "spend_limit_id": "spend_limit_id"
  },
  "status": "approved",
  "type": "spend_limit_increase_request"
}
```
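The `spend_summary` values can be combined to estimate how much the member can still spend this period. Since `period_to_date_spend` may carry up to three decimal places, this sketch scales both values to thousandths of a minor unit and uses integer arithmetic. `to_milli` and `remaining_spend` are hypothetical helpers, and clamping the result at zero is an assumption of this example.

```bash
# Hypothetical helper: scale a decimal string to thousandths of a minor unit.
to_milli() {
  case $1 in
    *.*) whole=${1%%.*} frac=${1#*.} ;;
    *) whole=$1 frac= ;;
  esac
  frac=$(printf '%s000' "$frac" | cut -c1-3)
  # Strip leading zeros so the shell does not read the value as octal.
  printf '%s%s\n' "$whole" "$frac" | sed 's/^0*\([0-9]\)/\1/'
}

# Hypothetical helper: $1 is amount (or "null"), $2 is period_to_date_spend.
remaining_spend() {
  if [ "$1" = null ]; then
    echo "no limit for this period"
    return 0
  fi
  left=$(($(to_milli "$1") - $(to_milli "$2")))
  [ "$left" -ge 0 ] || left=0 # assumption: report overspend as zero headroom
  printf '%d.%03d\n' $((left / 1000)) $((left % 1000))
}

remaining_spend 50000 12050.5 # prints 37949.500
```

Treat the result as an estimate: a `period_to_date_spend` of `"0"` can mean the reading is temporarily unavailable, and a limit for another period may still apply.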