---
title: Stop Work
url: https://platform.claude.com/docs/en/api/beta/environments/work/stop
---

# Stop Work

**POST** `/v1/environments/{environment_id}/work/{work_id}/stop`

Stop a work item. Shutdown is graceful by default; set `force` to `true` to stop the work immediately.

## Path parameters

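- `environment_id: string`

  Identifier of the environment the work item belongs to (e.g., `env_...`)

- `work_id: string`

  Identifier of the work item to stop (e.g., `work_...`)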

## Headers

- `"anthropic-version": optional string`

  The version of the Claude API you want to use.

  Read more about [versioning and our version history](https://platform.claude.com/docs/en/api/versioning?sdk=http).

- `"anthropic-beta": optional array of AnthropicBeta`

  Optional header to specify the beta version(s) you want to use.

  - `string`

  - `"computer-use-2024-10-22"`

  - `"computer-use-2025-01-24"`

  - `"output-128k-2025-02-19"`

  - `"mcp-client-2025-04-04"`

  - `"mcp-client-2025-11-20"`

  - `"dev-full-thinking-2025-05-14"`

  - `"interleaved-thinking-2025-05-14"`

  - `"code-execution-2025-05-22"`

  - `"context-1m-2025-08-07"`

  - `"context-management-2025-06-27"`

  - `"model-context-window-exceeded-2025-08-26"`

  - `"fast-mode-2026-02-01"`

  - `"output-300k-2026-03-24"`

  - `"user-profiles-2026-03-24"`

  - `"user-profiles-2026-08-18"`

  - `"user-profiles-2026-09-04"`

  - `"advisor-tool-2026-03-01"`

  - `"managed-agents-2026-04-01"`

  - `"dreaming-2026-04-21"`

  - `"thinking-token-count-2026-05-13"`

  - `"server-side-fallback-2026-06-01"`

  - `"server-side-fallback-2026-07-01"`

  - `"fallback-credit-2026-06-01"`

  - `"fallback-credit-2026-07-01"`

  - `"agent-memory-2026-07-22"`

  - `"mid-conversation-tool-changes-2026-07-01"`

  - `"compact-2026-01-12"`

  - `"computer-use-2025-11-24"`

  - `"mcp-tunnels-2026-06-22"`

  - `"structured-outputs-2025-11-13"`

  - `"task-budgets-2026-03-13"`

  - `"thinking-display-updates-2026-08-18"`

  - `"mid-conversation-output-config-2026-07-01"`

  - `"thinking-binding-controls-2026-08-01"`

  - `"mid-conversation-system-clear-at-2026-08-21"`

  - `"compact-2026-09-04"`

  - `"inline-tools-2026-09-15"`

  - `"mcp-client-2026-09-15"`

  - `"ce-plugins-2026-09-01"`

  - `"spend-limit-reads-2026-09-26"`

  - `"telemetry-destinations-2026-08-11"`

  - `"webhooks-2026-10-07"`

  - `"admin-user-sign-out-2026-10-08"`

  - `"message-threads-2026-08-12"`

  - `"analytics-usage-cost-2026-08-24"`

  - `"experimental-claude-tag-2026-10-21"`

  - `"admin-ip-allowlist-2026-10-22"`

  - `"ce-claude-code-managed-settings-2026-10-06"`

  - `"ce-connectors-2026-09-16"`

  - `"ce-project-tags-2026-10-09"`

  - `"efs-2026-10-01"`

  - `"google-managed-data-controls-2026-09-01"`

  - `"mcp-client-2026-11-21"`

  - `"platform-efs-attestation-2026-11-05"`

  - `"resumption-2026-10-08"`

  - `"thinking-display-titles-2026-12-01"`

  - `"user-profiles-billing-2026-10-01"`

- `"anthropic-workspace-id": optional string`

  Optional header to select the Workspace for this request. The value is a Workspace ID (for example, `wrkspc_011CZkZaBF1tNoB5wlCeusgy`).

  Only needed for credentials that can act on more than one Workspace. A credential that belongs to a specific Workspace may omit it; if sent, it must match that Workspace.
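
A minimal sketch of assembling these headers, sending `anthropic-workspace-id` only when a Workspace ID is supplied. The `work_headers` helper is hypothetical, the version value is taken from this page's curl examples, and the sketch assumes that multiple betas are sent as one comma-separated header value.

```bash
# Hypothetical helper: prints one request header per line.
# Usage: work_headers WORKSPACE_ID BETA [BETA...]
# Pass an empty string as WORKSPACE_ID to omit the Workspace header.
work_headers() {
  local workspace_id=$1
  shift

  # Assumption: multiple betas are joined with commas in a single header.
  local betas
  betas=$(IFS=,; printf '%s' "$*")

  printf 'Content-Type: application/json\n'
  printf 'anthropic-version: 2026-10-21\n'
  printf 'anthropic-beta: %s\n' "$betas"

  # Needed only for credentials that can act on more than one Workspace.
  if [ -n "$workspace_id" ]; then
    printf 'anthropic-workspace-id: %s\n' "$workspace_id"
  fi
}
```

Write the output to a file and pass it to curl 7.55.0 or later with `-H @headers.txt`. Authentication headers are not included and must be added separately.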

## Body parameters

- `force: optional boolean`

  If `true`, stop the work immediately, without a graceful shutdown.

  default: false
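
A minimal sketch of choosing between a graceful and a forced stop. The `stop_body` and `stop_work` helpers are hypothetical; the URL and headers follow this page's curl example and assume `ANTHROPIC_API_KEY` is set.

```bash
# Hypothetical helper: prints the JSON body for a stop request.
# Usage: stop_body [true|false]
stop_body() {
  case "${1:-false}" in
    true)  printf '{"force": true}' ;;  # stop immediately
    false) printf '{}' ;;               # omit force; it defaults to false
    *)     echo "force must be true or false" >&2; return 1 ;;
  esac
}

# Hypothetical helper: sends the stop request and prints the response body.
# Usage: stop_work ENVIRONMENT_ID WORK_ID [true|false]
stop_work() {
  local body
  body=$(stop_body "${3:-false}") || return 1

  # curl sends a POST request when -d is given.
  curl -sS "https://api.anthropic.com/v1/environments/$1/work/$2/stop" \
    -H 'Content-Type: application/json' \
    -H 'anthropic-version: 2026-10-21' \
    -H 'anthropic-beta: managed-agents-2026-04-01' \
    -H "Authorization: Bearer $ANTHROPIC_API_KEY" \
    -d "$body"
}
```

For example, `stop_work "$ENVIRONMENT_ID" "$WORK_ID"` requests a graceful stop, and `stop_work "$ENVIRONMENT_ID" "$WORK_ID" true` forces one.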

## Returns

- `BetaSelfHostedWork object`

  A unit of work in a self-hosted environment.

  Work items are queued when a session is created or when a long-dormant session
  receives a new message. The environment worker polls for work items and executes
  them in a self-hosted sandbox.

  - `type: "work"`

    The type of object (always `"work"`)

    default: work

  - `id: string`

    Work identifier (e.g., `work_...`)

  - `acknowledged_at: string or null`

    RFC 3339 timestamp when the work item was acknowledged and assigned to a self-hosted sandbox

  - `created_at: string`

    RFC 3339 timestamp when the work item was created

  - `data: BetaSessionWorkData`

    The work to be performed

    - `type: "session"`

      The type of work data (always `"session"`)

    - `id: string`

      Session identifier (e.g., `session_...`)

  - `environment_id: string`

    Identifier of the environment this work item belongs to (e.g., `env_...`)

  - `latest_heartbeat_at: string or null`

    RFC 3339 timestamp of the most recent heartbeat

  - `metadata: map[string]`

    User-provided metadata key-value pairs associated with this work item

  - `secret: string or null`

    Credential payload used by the environment worker to execute this work item. May be populated when polling for work; null on all other retrieval paths.

  - `started_at: string or null`

    RFC 3339 timestamp when work execution started

  - `state: "queued" or "starting" or "active" or 2 more`

    Current state of the work item

    - `"queued"`

    - `"starting"`

    - `"active"`

    - `"stopping"`

    - `"stopped"`

  - `stop_requested_at: string or null`

    RFC 3339 timestamp when the stop was requested

  - `stopped_at: string or null`

    RFC 3339 timestamp when work execution stopped
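
A small sketch of branching on the returned `state`. The `stop_progress` helper and its labels are hypothetical, and the grouping assumes that `"stopping"` means shutdown is still in progress and `"stopped"` means it has finished.

```bash
# Hypothetical helper: maps a work item's state to a shutdown progress label.
# Assumption: "stopping" is in progress and "stopped" is finished.
# Usage: stop_progress STATE
stop_progress() {
  case "$1" in
    stopped)                echo "finished" ;;
    stopping)               echo "in-progress" ;;
    queued|starting|active) echo "not-stopping-yet" ;;
    *)
      # Report values outside the documented set instead of guessing.
      echo "unknown state: $1" >&2
      return 1
      ;;
  esac
}
```

With the response saved to a file, `stop_progress "$(jq -r '.state' response.json)"` prints the label. Checking `state` avoids treating a successful response as proof that execution has already ended.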

## Errors

In addition to the codes listed here, any method can return the general [HTTP errors](https://platform.claude.com/docs/en/api/errors?sdk=http).

Each code is returned as the value of `error.details.error_code` in the response body.

- `claude_code_key_creator_not_member` (HTTP status 400)

  The API key belongs to the Claude Code workspace, and the user who created it is no longer a member of the organization or of that workspace.

- `organization_on_hold` (HTTP status 400)

  Anthropic has disabled the organization for trust and safety reasons. An organization disabled for any other reason, such as billing, does not get this code. `appeal_url`, when present, is where the organization can appeal.
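
A minimal sketch of telling these codes apart from general HTTP errors. The `explain_error_code` and `report_error` helpers are hypothetical, and `report_error` requires `jq`.

```bash
# Hypothetical helper: prints a short explanation for an error code.
# Usage: explain_error_code CODE   (pass "" when the response has no code)
explain_error_code() {
  case "$1" in
    claude_code_key_creator_not_member)
      echo "API key creator is no longer a member of the organization or workspace" ;;
    organization_on_hold)
      echo "organization disabled for trust and safety reasons" ;;
    "")
      echo "no error code: treat as a general HTTP error" ;;
    *)
      echo "unrecognized error code: $1" ;;
  esac
}

# Hypothetical helper: reads a saved error response and reports on it.
# Usage: report_error RESPONSE_FILE
report_error() {
  local code
  # "// empty" yields an empty string when the field is missing or null.
  code=$(jq -r '.error.details.error_code // empty' "$1")

  explain_error_code "$code"
}
```

Both codes share HTTP status 400, so the status alone cannot distinguish them.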

## Example

```bash
# The empty body leaves `force` at its default (false), requesting a graceful stop.
curl "https://api.anthropic.com/v1/environments/$ENVIRONMENT_ID/work/$WORK_ID/stop" \
    -H 'Content-Type: application/json' \
    -H 'anthropic-version: 2026-10-21' \
    -H 'anthropic-beta: managed-agents-2026-04-01' \
    -H "Authorization: Bearer $ANTHROPIC_API_KEY" \
    -d '{}'
```

### Response (200)

```json
{
  "id": "id",
  "acknowledged_at": "acknowledged_at",
  "created_at": "created_at",
  "data": {
    "id": "id",
    "type": "session"
  },
  "environment_id": "environment_id",
  "latest_heartbeat_at": "latest_heartbeat_at",
  "metadata": {
    "foo": "string"
  },
  "secret": "secret",
  "started_at": "started_at",
  "state": "queued",
  "stop_requested_at": "stop_requested_at",
  "stopped_at": "stopped_at",
  "type": "work"
}
```

## Example (Claude Platform on AWS)

```bash
# Signs the request with AWS SigV4 (--aws-sigv4 requires curl 7.75.0 or later).
curl "https://aws-external-anthropic.$AWS_REGION.api.aws/v1/environments/$ENVIRONMENT_ID/work/$WORK_ID/stop" \
    -H 'Content-Type: application/json' \
    -H 'anthropic-version: 2026-10-21' \
    -H 'anthropic-beta: managed-agents-2026-04-01' \
    --aws-sigv4 "aws:amz:$AWS_REGION:aws-external-anthropic" \
    --user "$AWS_ACCESS_KEY_ID:$AWS_SECRET_ACCESS_KEY" \
    -H "x-amz-security-token: $AWS_SESSION_TOKEN" \
    -H "anthropic-workspace-id: $ANTHROPIC_AWS_WORKSPACE_ID" \
    -d '{}'
```

## Example (Google Cloud, Anthropic managed)

```bash
# Authenticates with an access token from Application Default Credentials.
curl "https://claude.googleapis.com/v1/projects/$ANTHROPIC_GOOGLE_CLOUD_PROJECT/locations/global/workspaces/$ANTHROPIC_GOOGLE_CLOUD_WORKSPACE_ID/invoke/v1/environments/$ENVIRONMENT_ID/work/$WORK_ID/stop" \
    -H 'Content-Type: application/json' \
    -H 'anthropic-version: 2026-10-21' \
    -H 'anthropic-beta: managed-agents-2026-04-01' \
    -H "Authorization: Bearer $(gcloud auth application-default print-access-token)" \
    -d '{}'
```