---
title: Summaries
url: https://platform.claude.com/docs/en/api/beta/organization/analytics/summaries
---

# Summaries

## Get Activity Summaries

**GET** `/v1/organizations/analytics/summaries`

Get organization-wide activity summaries for a date range.

Returns one entry per day from `starting_date` (inclusive) to `ending_date`
(exclusive) in `data`, using the same `data` / `next_page` envelope as the
other analytics list endpoints. The series is currently returned in full, so
`next_page` is always null.

Data is typically available with a 1-day lag and may be revised by a few
percent over the following days. When `ending_date` is omitted, it defaults
to the day after the most recent available day, so the last entry covers
the most recent available day. The series can be scoped to an RBAC group
via `filter[]=rbac_group_id:{id}`.

Available to organizations on a Claude Enterprise plan. Requires an API key
with the `read:analytics` scope.
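
To make the inclusive/exclusive range concrete, here is a minimal sketch that lists the days a request would be expected to cover. The `list_days` helper is hypothetical (not part of the API), and the sketch assumes a `date` command that supports `-d`, such as GNU `date`.

```bash
# Hypothetical helper: print each UTC day in [starting_date, ending_date).
# Assumes a `date` that supports -d (e.g. GNU coreutils).
list_days() {
  local cur end
  cur=$(date -u -d "$1" +%s)   # starting_date at UTC midnight, as epoch seconds
  end=$(date -u -d "$2" +%s)   # ending_date at UTC midnight, as epoch seconds
  # Strict less-than keeps ending_date itself out of the output.
  while [ "$cur" -lt "$end" ]; do
    date -u -d "@$cur" +%F
    cur=$((cur + 86400))       # advance one UTC day
  done
}

list_days 2026-09-01 2026-09-04
# 2026-09-01
# 2026-09-02
# 2026-09-03
```

Because the end is exclusive, back-to-back requests can reuse one request's `ending_date` as the next request's `starting_date` without duplicating a day.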

### Query parameters

- `starting_date: string`

  UTC date in YYYY-MM-DD format. Start of the date range (inclusive). Must be no earlier than 2026-01-01. Data is typically available with a 1-day lag (the lag varies by query; the error for a too-recent date names the latest available day) and may be revised by a few percent over the following days.

  format: date

- `ending_date: optional string`

  UTC date in YYYY-MM-DD format. End of the date range (exclusive). Data is typically available with a 1-day lag, so this can be at most today. Today is also the default when the parameter is omitted, so the last entry covers the most recent available day. Data may be revised by a few percent over the following days. The range may span at most 366 days.

  format: date

- `"filter[]": optional array of string`

  Filters in the form `dimension:value`. Only `rbac_group_id` is supported (e.g. `filter[]=rbac_group_id:{id}`); repeat the parameter to OR across groups. Scopes the whole day series to members of the matching group(s), re-aggregated from member-level activity. Org-wide seat and invite fields, and the adoption rates derived from them, are null on scoped rows. `rbac_group_id` accepts the tagged ID (`rbac_group_...`, as emitted in responses and by the spend-limits API) or a bare group UUID, and matches users who belonged to the group at any point during each UTC day (time-of-usage attribution). At most 100 entries.

  maxItems: 100

- `limit: optional number`

  Number of results per page (1-1000, default 100). The day series (at most 366 entries) is currently returned in full in a single page, so `limit` does not yet shorten it.

  minimum: 1, maximum: 1000

- `page: optional string`

  Opaque cursor from a previous response's `next_page` field. `next_page` is currently always null, so there is never a cursor to send.
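
The date constraints above can be checked client-side before sending a request. This is a sketch under stated assumptions: `check_range` and its messages are hypothetical, the optional third argument (an override for "today") exists only to make the check reproducible, and a `date` command that supports `-d` is assumed.

```bash
# Hypothetical helper: check a date range against the documented limits.
# Usage: check_range STARTING_DATE ENDING_DATE [TODAY]
check_range() {
  local start end min today
  start=$(date -u -d "$1" +%s) || return 1
  end=$(date -u -d "$2" +%s) || return 1
  min=$(date -u -d 2026-01-01 +%s)
  today=$(date -u -d "${3:-$(date -u +%F)}" +%s)  # defaults to the current UTC day

  if [ "$start" -lt "$min" ]; then
    echo "starting_date is earlier than 2026-01-01"; return 1
  fi
  if [ "$end" -gt "$today" ]; then
    echo "ending_date is later than today"; return 1
  fi
  if [ $(( (end - start) / 86400 )) -gt 366 ]; then
    echo "range spans more than 366 days"; return 1
  fi
  echo ok
}

check_range 2026-09-01 2026-09-08 2026-10-01   # ok
```

Passing this check does not guarantee the data is ready: the lag varies by query, so the API can still reject a too-recent date and name the latest available day.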

### Headers

- `"anthropic-version": optional string`

  The version of the Claude API you want to use.

  Read more about [versioning and our version history](https://platform.claude.com/docs/en/api/versioning?sdk=http).

### Returns

- `data: array of BetaAnalyticsSingleDayActivitySummary`

  One entry per day in the requested range, ascending by date.

  - `assigned_seat_count: number or null`

    Number of seats currently assigned to members. Null when the response is scoped to an RBAC group, because seat assignment is org-wide and has no per-group analogue.

  - `cowork_daily_active_user_count: number`

    Number of users with Cowork activity on the requested day.

  - `cowork_monthly_active_user_count: number`

    Number of users with Cowork activity in the 30-day rolling window.

  - `cowork_weekly_active_user_count: number`

    Number of users with Cowork activity in the 7-day rolling window.

  - `daily_active_user_count: number`

    Number of users with token consumption on the requested day.

  - `daily_adoption_rate: number or null`

    Percentage of assigned seats with activity on the requested day (`DAU / assigned_seat_count * 100`). Null when the response is scoped to an RBAC group.

  - `ending_at: string`

    End of the aggregation period (exclusive), UTC midnight in RFC 3339 format (e.g. `2026-01-16T00:00:00Z`).

    format: date-time

  - `monthly_active_user_count: number`

    Number of users with token consumption in the 30-day rolling window.

  - `monthly_adoption_rate: number or null`

    Percentage of assigned seats with activity in the 30-day rolling window (`MAU / assigned_seat_count * 100`). Null when the response is scoped to an RBAC group.

  - `pending_invite_count: number or null`

    Number of pending invitations to join the organization. Null when the response is scoped to an RBAC group.

  - `starting_at: string`

    Start of the aggregation period (inclusive), UTC midnight in RFC 3339 format (e.g. `2026-01-15T00:00:00Z`).

    format: date-time

  - `weekly_active_user_count: number`

    Number of users with token consumption in the 7-day rolling window.

  - `weekly_adoption_rate: number or null`

    Percentage of assigned seats with activity in the 7-day rolling window (`WAU / assigned_seat_count * 100`). Null when the response is scoped to an RBAC group.

  - `chat_cowork_unified_daily_active_user_count: optional number or null`

    Number of users with activity in Chat and Cowork unified on the requested day. Omitted from the response where Chat and Cowork unified is not available.

  - `chat_cowork_unified_monthly_active_user_count: optional number or null`

    Number of users with activity in Chat and Cowork unified in the 28-day rolling window (30 days when the request filters by `rbac_group_id`). Omitted from the response where Chat and Cowork unified is not available.

  - `chat_cowork_unified_weekly_active_user_count: optional number or null`

    Number of users with activity in Chat and Cowork unified in the 7-day rolling window. Omitted from the response where Chat and Cowork unified is not available.

  - `chat_daily_active_user_count: optional number or null`

    Number of users with claude.ai (chat) activity on the requested day. Omitted from the response while the per-product breakdown is not enabled for this organization.

  - `chat_monthly_active_user_count: optional number or null`

    Number of users with claude.ai (chat) activity in the 30-day rolling window. Omitted from the response while the per-product breakdown is not enabled for this organization.

  - `chat_weekly_active_user_count: optional number or null`

    Number of users with claude.ai (chat) activity in the 7-day rolling window. Omitted from the response while the per-product breakdown is not enabled for this organization.

  - `claude_code_daily_active_user_count: optional number or null`

    Number of users with Claude Code activity on the requested day. Omitted from the response while the per-product breakdown is not enabled for this organization.

  - `claude_code_monthly_active_user_count: optional number or null`

    Number of users with Claude Code activity in the 30-day rolling window. Omitted from the response while the per-product breakdown is not enabled for this organization.

  - `claude_code_weekly_active_user_count: optional number or null`

    Number of users with Claude Code activity in the 7-day rolling window. Omitted from the response while the per-product breakdown is not enabled for this organization.

  - `claude_design_daily_active_user_count: optional number or null`

    Number of users with Claude Design activity on the requested day. Omitted from the response while the per-product breakdown is not enabled for this organization.

  - `claude_design_monthly_active_user_count: optional number or null`

    Number of users with Claude Design activity in the 30-day rolling window. Omitted from the response while the per-product breakdown is not enabled for this organization.

  - `claude_design_weekly_active_user_count: optional number or null`

    Number of users with Claude Design activity in the 7-day rolling window. Omitted from the response while the per-product breakdown is not enabled for this organization.

  - `claude_tag_daily_active_user_count: optional number or null`

    Number of Slack users active in Claude Tag on the requested day. Counts distinct Slack users, including users who have not linked a Claude account, so it can exceed `daily_active_user_count` and `assigned_seat_count`. Null on a day with no measured value, when Claude Tag data cannot be read for the request, and when the response is scoped to an RBAC group, because an unlinked user belongs to no group. Omitted from the response on deployments that do not offer Claude Tag reporting.

  - `claude_tag_monthly_active_user_count: optional number or null`

    Number of Slack users active in Claude Tag in the 28-day rolling window. Counts distinct Slack users, including users who have not linked a Claude account, so it can exceed `daily_active_user_count` and `assigned_seat_count`. Null on a day with no measured value, when Claude Tag data cannot be read for the request, and when the response is scoped to an RBAC group, because an unlinked user belongs to no group. Omitted from the response on deployments that do not offer Claude Tag reporting.

  - `claude_tag_weekly_active_user_count: optional number or null`

    Number of Slack users active in Claude Tag in the 7-day rolling window. Counts distinct Slack users, including users who have not linked a Claude account, so it can exceed `daily_active_user_count` and `assigned_seat_count`. Null on a day with no measured value, when Claude Tag data cannot be read for the request, and when the response is scoped to an RBAC group, because an unlinked user belongs to no group. Omitted from the response on deployments that do not offer Claude Tag reporting.

  - `office_agent_daily_active_user_count: optional number or null`

    Number of users with Claude in Office activity on the requested day. Omitted from the response while the per-product breakdown is not enabled for this organization.

  - `office_agent_monthly_active_user_count: optional number or null`

    Number of users with Claude in Office activity in the 30-day rolling window. Omitted from the response while the per-product breakdown is not enabled for this organization.

  - `office_agent_weekly_active_user_count: optional number or null`

    Number of users with Claude in Office activity in the 7-day rolling window. Omitted from the response while the per-product breakdown is not enabled for this organization.

  - `science_daily_active_user_count: optional number or null`

    Number of users with Claude Science activity on the requested day. Omitted from the response while the per-product breakdown is not enabled for this organization.

  - `science_entitled_user_count: optional number or null`

    Number of users with a Claude Science seat entitlement (per-seat RBAC) at the time of the daily snapshot. This is the top of the Claude Science funnel and is independent of the org-level Claude Science toggle. Null when the response is scoped to an RBAC group, because entitlement is org-wide and has no per-group analogue. Omitted from the response while the per-product breakdown is not enabled for this organization.

  - `science_monthly_active_user_count: optional number or null`

    Number of users with Claude Science activity in the 30-day rolling window. Omitted from the response while the per-product breakdown is not enabled for this organization.

  - `science_weekly_active_user_count: optional number or null`

    Number of users with Claude Science activity in the 7-day rolling window. Omitted from the response while the per-product breakdown is not enabled for this organization.

- `next_page: string or null`

  Opaque cursor for the next page, or null if there are no more results. Currently always null: the day series is returned in full.
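
The daily, weekly, and monthly adoption rates share one formula: active users divided by `assigned_seat_count`, times 100. A minimal sketch follows. The `adoption_rate` helper and the sample counts are hypothetical, and both the one-decimal rounding and the null result for zero seats are assumptions rather than documented behavior.

```bash
# Hypothetical helper: adoption rate = active / assigned_seat_count * 100.
# Usage: adoption_rate ACTIVE_USERS ASSIGNED_SEAT_COUNT
adoption_rate() {
  local active=$1 seats=$2
  # Group-scoped rows have a null seat count, so the rate is null too.
  # Assumption: also return null for zero seats to avoid dividing by zero.
  if [ "$seats" = "null" ] || [ "$seats" -eq 0 ]; then
    echo null
    return 0
  fi
  # Assumption: round to one decimal place for display.
  awk -v a="$active" -v s="$seats" 'BEGIN { printf "%.1f\n", a / s * 100 }'
}

adoption_rate 45 200    # 22.5 (made-up counts: 45 DAU, 200 seats)
adoption_rate 45 null   # null (row scoped to an RBAC group)
```

Pass `weekly_active_user_count` or `monthly_active_user_count` as the first argument to get the weekly or monthly rate.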

### Example

```bash
curl -G https://api.anthropic.com/v1/organizations/analytics/summaries \
    -H 'anthropic-version: 2026-10-21' \
    -H "Authorization: Bearer $ANTHROPIC_API_KEY" \
    -d 'starting_date=2026-09-01'
```
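
To scope the series to one or more RBAC groups, repeat `filter[]` once per group. The sketch below extends the request above with an explicit `ending_date` and group filters. The `get_group_summaries` wrapper and the `GROUP_A` / `GROUP_B` variables are hypothetical; the URL and headers are the same as in the request above.

```bash
# Hypothetical wrapper: fetch summaries scoped to one or more RBAC groups.
# Usage: get_group_summaries STARTING_DATE ENDING_DATE GROUP_ID [GROUP_ID...]
get_group_summaries() {
  local start=$1 end=$2
  shift 2
  local filters=() id
  for id in "$@"; do
    # One filter[] per group; the API ORs them together (at most 100 entries).
    filters+=(-d "filter[]=rbac_group_id:$id")
  done
  # -G sends every -d value as a query parameter on a GET request.
  curl -G https://api.anthropic.com/v1/organizations/analytics/summaries \
      -H 'anthropic-version: 2026-10-21' \
      -H "Authorization: Bearer $ANTHROPIC_API_KEY" \
      -d "starting_date=$start" \
      -d "ending_date=$end" \
      "${filters[@]}"
}

# Example call, where GROUP_A and GROUP_B are placeholders for your group IDs:
# get_group_summaries 2026-09-01 2026-09-08 "$GROUP_A" "$GROUP_B"
```

Because scoped rows are re-aggregated from member-level activity, one request with both groups may return lower counts than the sum of two single-group requests if some users belong to both groups.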

#### Response (200)

```json
{
  "data": [
    {
      "assigned_seat_count": 0,
      "cowork_daily_active_user_count": 0,
      "cowork_monthly_active_user_count": 0,
      "cowork_weekly_active_user_count": 0,
      "daily_active_user_count": 0,
      "daily_adoption_rate": 0,
      "ending_at": "2019-12-27T18:11:19.117Z",
      "monthly_active_user_count": 0,
      "monthly_adoption_rate": 0,
      "pending_invite_count": 0,
      "starting_at": "2019-12-27T18:11:19.117Z",
      "weekly_active_user_count": 0,
      "weekly_adoption_rate": 0,
      "chat_cowork_unified_daily_active_user_count": 0,
      "chat_cowork_unified_monthly_active_user_count": 0,
      "chat_cowork_unified_weekly_active_user_count": 0,
      "chat_daily_active_user_count": 0,
      "chat_monthly_active_user_count": 0,
      "chat_weekly_active_user_count": 0,
      "claude_code_daily_active_user_count": 0,
      "claude_code_monthly_active_user_count": 0,
      "claude_code_weekly_active_user_count": 0,
      "claude_design_daily_active_user_count": 0,
      "claude_design_monthly_active_user_count": 0,
      "claude_design_weekly_active_user_count": 0,
      "claude_tag_daily_active_user_count": 0,
      "claude_tag_monthly_active_user_count": 0,
      "claude_tag_weekly_active_user_count": 0,
      "office_agent_daily_active_user_count": 0,
      "office_agent_monthly_active_user_count": 0,
      "office_agent_weekly_active_user_count": 0,
      "science_daily_active_user_count": 0,
      "science_entitled_user_count": 0,
      "science_monthly_active_user_count": 0,
      "science_weekly_active_user_count": 0
    }
  ],
  "next_page": "next_page"
}
```
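
Optional per-product fields can hold a number, be null, or be omitted entirely, and those cases mean different things. One way to keep them apart is sketched below, assuming `jq` is installed. The `field_by_day` helper, the `omitted` label, and the trimmed sample response are hypothetical.

```bash
# Hypothetical helper: print "DAY VALUE" for one field of each entry in data.
# Reads a response on stdin; requires jq. Prints "omitted" if the key is absent.
field_by_day() {
  jq -r --arg f "$1" '
    .data[]
    | [ .starting_at[0:10],
        (if has($f) then (.[$f] | tostring) else "omitted" end) ]
    | join(" ")'
}

# Made-up, trimmed response used only for illustration.
response='{"data":[{"starting_at":"2026-09-01T00:00:00Z",
  "daily_active_user_count":45,
  "claude_tag_daily_active_user_count":null}],"next_page":null}'

echo "$response" | field_by_day daily_active_user_count             # 2026-09-01 45
echo "$response" | field_by_day claude_tag_daily_active_user_count  # 2026-09-01 null
echo "$response" | field_by_day chat_daily_active_user_count        # 2026-09-01 omitted
```

The `has` check matters because reading an absent key in `jq` also yields null, which would hide the difference between "no value for this day" and "not reported for this organization".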