---
title: Tags
url: https://platform.claude.com/docs/en/api/beta/organization/apps/projects/tags
---

# Tags

## Get Project Tags

**GET** `/v1/organizations/apps/projects/{claude_project_id}/tags`

Retrieve a project's tags.

Not every project can have tags. See [Which projects can have tags](https://platform.claude.com/docs/en/manage-claude/project-tags?sdk=http#which-projects-can-have-tags).

**Accepted credentials:** an organization-level Admin API key with the `read:project_tags` scope.

Every request must include the beta header `anthropic-beta: ce-project-tags-2026-10-09`. The SDKs and the `ant` CLI send it for you. A request without it, or from an organization that doesn't have access to project tags, returns `404`. The Admin API for project tags is in beta for eligible Claude Enterprise organizations. See [Before you begin](https://platform.claude.com/docs/en/manage-claude/project-tags?sdk=http#before-you-begin).
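
A minimal sketch of a request that always sends the beta header and reports `404` separately. The function name `get_project_tags` and its messages are hypothetical, the URL and headers match this page's example request, and `ANTHROPIC_API_KEY` is assumed to hold the Admin API key.

```bash
# Hypothetical helper. $1 is the project ID.
# Prints the response body and succeeds only on HTTP 200.
# Assumes ANTHROPIC_API_KEY holds an Admin API key with the read:project_tags scope.
get_project_tags() {
  local response code
  # -w appends the status code on its own line after the body.
  response=$(curl -sS -w '\n%{http_code}' \
    "https://api.anthropic.com/v1/organizations/apps/projects/$1/tags" \
    -H 'anthropic-version: 2026-10-21' \
    -H 'anthropic-beta: ce-project-tags-2026-10-09' \
    -H "Authorization: Bearer $ANTHROPIC_API_KEY") || return 1
  code=$(printf '%s\n' "$response" | tail -n 1)
  # Print everything except the trailing status line.
  printf '%s\n' "$response" | sed '$d'
  case "$code" in
    200) return 0 ;;
    404) echo 'HTTP 404: check access to project tags' >&2; return 1 ;;
    *) echo "HTTP $code" >&2; return 1 ;;
  esac
}
```

Because the helper always sends the beta header, a `404` from it can point to the organization's access to project tags.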

### Path parameters

- `claude_project_id: string`

  ID of the project. Treat it as an opaque string. These endpoints don't list projects. To get the ID, see [Find a project's ID](https://platform.claude.com/docs/en/manage-claude/project-tags?sdk=http#find-a-projects-id).

### Headers

- `"anthropic-version": optional string`

  The version of the Claude API you want to use.

  For details, see [versioning and version history](https://platform.claude.com/docs/en/api/versioning?sdk=http).

- `"anthropic-beta": array of AnthropicBeta`

  This endpoint is in beta: requests must send `ce-project-tags-2026-10-09` in this header.

  - `string`

  - `"computer-use-2024-10-22"`

  - `"computer-use-2025-01-24"`

  - `"output-128k-2025-02-19"`

  - `"mcp-client-2025-04-04"`

  - `"mcp-client-2025-11-20"`

  - `"dev-full-thinking-2025-05-14"`

  - `"interleaved-thinking-2025-05-14"`

  - `"code-execution-2025-05-22"`

  - `"context-1m-2025-08-07"`

  - `"context-management-2025-06-27"`

  - `"model-context-window-exceeded-2025-08-26"`

  - `"fast-mode-2026-02-01"`

  - `"output-300k-2026-03-24"`

  - `"user-profiles-2026-03-24"`

  - `"user-profiles-2026-08-18"`

  - `"user-profiles-2026-09-04"`

  - `"advisor-tool-2026-03-01"`

  - `"managed-agents-2026-04-01"`

  - `"dreaming-2026-04-21"`

  - `"thinking-token-count-2026-05-13"`

  - `"server-side-fallback-2026-06-01"`

  - `"server-side-fallback-2026-07-01"`

  - `"fallback-credit-2026-06-01"`

  - `"fallback-credit-2026-07-01"`

  - `"agent-memory-2026-07-22"`

  - `"mid-conversation-tool-changes-2026-07-01"`

  - `"compact-2026-01-12"`

  - `"computer-use-2025-11-24"`

  - `"mcp-tunnels-2026-06-22"`

  - `"structured-outputs-2025-11-13"`

  - `"task-budgets-2026-03-13"`

  - `"thinking-display-updates-2026-08-18"`

  - `"mid-conversation-output-config-2026-07-01"`

  - `"thinking-binding-controls-2026-08-01"`

  - `"mid-conversation-system-clear-at-2026-08-21"`

  - `"compact-2026-09-04"`

  - `"inline-tools-2026-09-15"`

  - `"mcp-client-2026-09-15"`

  - `"ce-plugins-2026-09-01"`

  - `"spend-limit-reads-2026-09-26"`

  - `"telemetry-destinations-2026-08-11"`

  - `"webhooks-2026-10-07"`

  - `"admin-user-sign-out-2026-10-08"`

  - `"message-threads-2026-08-12"`

  - `"analytics-usage-cost-2026-08-24"`

  - `"experimental-claude-tag-2026-10-21"`

  - `"admin-ip-allowlist-2026-10-22"`

  - `"ce-claude-code-managed-settings-2026-10-06"`

  - `"ce-connectors-2026-09-16"`

  - `"ce-project-tags-2026-10-09"`

  - `"efs-2026-10-01"`

  - `"google-managed-data-controls-2026-09-01"`

  - `"mcp-client-2026-11-21"`

  - `"platform-efs-attestation-2026-11-05"`

  - `"resumption-2026-10-08"`

  - `"thinking-display-titles-2026-12-01"`

  - `"user-profiles-billing-2026-10-01"`

### Returns

- `BetaProjectTags object`

  A project's tags.

  - `type: "project_tags"`

    Object type. Always `project_tags`.

    default: project_tags

  - `claude_project_id: string`

    The project's ID. Treat it as an opaque string.

  - `tags: map[string]`

    The project's tags. Each property name is a tag key's `key`, and each property value is the project's value for that key. Archived keys are included. A key with no value is absent, and the object is empty when the project has no tags.
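
Since a key with no value is absent from `tags`, a client needs a fallback when it reads one tag. A minimal sketch, assuming `jq` is installed; the function name `tag_or_default` is hypothetical.

```bash
# Hypothetical helper; assumes jq is installed.
# Reads a BetaProjectTags object on stdin and prints the value of tag key $1,
# or the fallback $2 when that key is absent.
tag_or_default() {
  jq -r --arg key "$1" --arg fallback "$2" '.tags[$key] // $fallback'
}

# Usage, with a response saved in a hypothetical file:
#   tag_or_default foo unset < response.json
```

For a response whose `tags` is `{"foo": "string"}`, `tag_or_default foo unset` prints `string` and `tag_or_default bar unset` prints `unset`.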

### Errors

In addition to the codes listed here, any method can return the general [HTTP errors](https://platform.claude.com/docs/en/api/errors?sdk=http).

Each code below is the value of `error.details.error_code` in the response body.

- `cmek_key_disabled` (HTTP status 400)

  The workspace's customer-managed encryption key is disabled or revoked. Re-enable the key, then retry.

- `sandbox_egress_restricted` (HTTP status 403)

  The request came from a Claude sandbox with restricted network access, and such sandboxes can't make this request. Send it from outside the sandbox, or from a sandbox with unrestricted network access.
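
One way to act on these codes is to read `error.details.error_code` and branch on it. A minimal sketch, assuming `jq` is installed; the function name `explain_error` and its messages are hypothetical.

```bash
# Hypothetical helper; assumes jq is installed.
# Reads an error response body on stdin and prints a suggested next step.
explain_error() {
  local code
  # Fall back to an empty string if the body has no error_code.
  code=$(jq -r '.error.details.error_code // empty')
  case "$code" in
    cmek_key_disabled) echo 'Re-enable the encryption key, then retry.' ;;
    sandbox_egress_restricted) echo 'Send the request from outside the restricted sandbox.' ;;
    '') echo 'No error_code: handle as a general HTTP error.' ;;
    *) echo "Unlisted error_code: $code" ;;
  esac
}
```

Branching on the code rather than the HTTP status keeps the handling specific, because several codes can share one status.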

### Example

```bash
# ANTHROPIC_API_KEY must hold an Admin API key with the read:project_tags scope.
curl "https://api.anthropic.com/v1/organizations/apps/projects/$CLAUDE_PROJECT_ID/tags" \
    -H 'anthropic-version: 2026-10-21' \
    -H 'anthropic-beta: ce-project-tags-2026-10-09' \
    -H "Authorization: Bearer $ANTHROPIC_API_KEY"
```

#### Response (200)

```json
{
  "claude_project_id": "claude_project_id",
  "tags": {
    "foo": "string"
  },
  "type": "project_tags"
}
```

## Update Project Tags

**POST** `/v1/organizations/apps/projects/{claude_project_id}/tags`

Set or remove a project's tags. The changes are merged into the project's existing tags, and values for keys you don't name are kept.

Not every project can have tags. See [Which projects can have tags](https://platform.claude.com/docs/en/manage-claude/project-tags?sdk=http#which-projects-can-have-tags).

A tag set with an upgraded project's classic ID stays on the classic project and doesn't reach the upgraded project.

The update is all-or-nothing on the project that the request names: either every change applies, or none does. A project can have values for at most 16 tag keys, including archived keys. The limit applies to the result of the merge, so one request can remove a tag and add another.
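
The merge and the 16-key limit can be previewed locally before sending a request. A minimal sketch, assuming `jq` is installed; the function name `preview_merge` and the tag keys `team`, `env`, and `cost` are hypothetical, and the server's response remains the source of truth.

```bash
# Hypothetical helper; assumes jq is installed.
# $1 is the project's current tags object, $2 is the changes object.
# Prints the merged tags with sorted keys, or fails if the result exceeds 16 keys.
preview_merge() {
  jq -c -n -S --argjson current "$1" --argjson changes "$2" '
    ($current + $changes | with_entries(select(.value != null))) as $result
    | if ($result | length) > 16 then error("more than 16 tag keys") else $result end'
}

# Usage, with hypothetical tag keys:
#   preview_merge '{"team":"a","env":"dev"}' '{"env":null,"cost":"42"}'
```

That call prints `{"cost":"42","team":"a"}`. The count runs after `null` entries are dropped, so a project already at 16 keys passes when one request removes a key and adds another.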

**Accepted credentials:** an organization-level Admin API key with the `write:project_tags` scope.

Every request must include the beta header `anthropic-beta: ce-project-tags-2026-10-09`. The SDKs and the `ant` CLI send it for you. A request without it, or from an organization that doesn't have access to project tags, returns `404`. The Admin API for project tags is in beta for eligible Claude Enterprise organizations. See [Before you begin](https://platform.claude.com/docs/en/manage-claude/project-tags?sdk=http#before-you-begin).

A write that returns `503` may still have been applied. Retrying it is safe.
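
A minimal sketch of retrying a write on `503`. The function name `update_tags_with_retry`, the three attempts, and the wait times are assumptions chosen for illustration, and `ANTHROPIC_API_KEY` is assumed to hold the Admin API key.

```bash
# Hypothetical helper. $1 is the project ID, $2 is the JSON request body.
# Retries only on HTTP 503, prints the last response body, and succeeds only on HTTP 200.
# Assumes ANTHROPIC_API_KEY holds an Admin API key with the write:project_tags scope.
update_tags_with_retry() {
  local attempt response code
  # Assumption: three attempts, waiting 2 and then 4 seconds between them.
  for attempt in 1 2 3; do
    response=$(curl -sS -w '\n%{http_code}' \
      "https://api.anthropic.com/v1/organizations/apps/projects/$1/tags" \
      -H 'Content-Type: application/json' \
      -H 'anthropic-version: 2026-10-21' \
      -H 'anthropic-beta: ce-project-tags-2026-10-09' \
      -H "Authorization: Bearer $ANTHROPIC_API_KEY" \
      -d "$2") || return 1
    code=$(printf '%s\n' "$response" | tail -n 1)
    [ "$code" = 503 ] || break
    [ "$attempt" -eq 3 ] || sleep $((attempt * 2))
  done
  # Print everything except the trailing status line.
  printf '%s\n' "$response" | sed '$d'
  [ "$code" = 200 ]
}
```

Each attempt resends the same body unchanged, and any status other than `503` ends the loop immediately.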

### Path parameters

- `claude_project_id: string`

  ID of the project. Treat it as an opaque string. These endpoints don't list projects. To get the ID, see [Find a project's ID](https://platform.claude.com/docs/en/manage-claude/project-tags?sdk=http#find-a-projects-id).

### Headers

- `"anthropic-version": optional string`

  The version of the Claude API you want to use.

  For details, see [versioning and version history](https://platform.claude.com/docs/en/api/versioning?sdk=http).

- `"anthropic-beta": array of AnthropicBeta`

  This endpoint is in beta: requests must send `ce-project-tags-2026-10-09` in this header.

  - `string`

  - `"computer-use-2024-10-22"`

  - `"computer-use-2025-01-24"`

  - `"output-128k-2025-02-19"`

  - `"mcp-client-2025-04-04"`

  - `"mcp-client-2025-11-20"`

  - `"dev-full-thinking-2025-05-14"`

  - `"interleaved-thinking-2025-05-14"`

  - `"code-execution-2025-05-22"`

  - `"context-1m-2025-08-07"`

  - `"context-management-2025-06-27"`

  - `"model-context-window-exceeded-2025-08-26"`

  - `"fast-mode-2026-02-01"`

  - `"output-300k-2026-03-24"`

  - `"user-profiles-2026-03-24"`

  - `"user-profiles-2026-08-18"`

  - `"user-profiles-2026-09-04"`

  - `"advisor-tool-2026-03-01"`

  - `"managed-agents-2026-04-01"`

  - `"dreaming-2026-04-21"`

  - `"thinking-token-count-2026-05-13"`

  - `"server-side-fallback-2026-06-01"`

  - `"server-side-fallback-2026-07-01"`

  - `"fallback-credit-2026-06-01"`

  - `"fallback-credit-2026-07-01"`

  - `"agent-memory-2026-07-22"`

  - `"mid-conversation-tool-changes-2026-07-01"`

  - `"compact-2026-01-12"`

  - `"computer-use-2025-11-24"`

  - `"mcp-tunnels-2026-06-22"`

  - `"structured-outputs-2025-11-13"`

  - `"task-budgets-2026-03-13"`

  - `"thinking-display-updates-2026-08-18"`

  - `"mid-conversation-output-config-2026-07-01"`

  - `"thinking-binding-controls-2026-08-01"`

  - `"mid-conversation-system-clear-at-2026-08-21"`

  - `"compact-2026-09-04"`

  - `"inline-tools-2026-09-15"`

  - `"mcp-client-2026-09-15"`

  - `"ce-plugins-2026-09-01"`

  - `"spend-limit-reads-2026-09-26"`

  - `"telemetry-destinations-2026-08-11"`

  - `"webhooks-2026-10-07"`

  - `"admin-user-sign-out-2026-10-08"`

  - `"message-threads-2026-08-12"`

  - `"analytics-usage-cost-2026-08-24"`

  - `"experimental-claude-tag-2026-10-21"`

  - `"admin-ip-allowlist-2026-10-22"`

  - `"ce-claude-code-managed-settings-2026-10-06"`

  - `"ce-connectors-2026-09-16"`

  - `"ce-project-tags-2026-10-09"`

  - `"efs-2026-10-01"`

  - `"google-managed-data-controls-2026-09-01"`

  - `"mcp-client-2026-11-21"`

  - `"platform-efs-attestation-2026-11-05"`

  - `"resumption-2026-10-08"`

  - `"thinking-display-titles-2026-12-01"`

  - `"user-profiles-billing-2026-10-01"`

### Body parameters

- `tags: map[string]`

  Changes to merge into the project's tags, naming at most 64 tag keys. Each property name must match a tag key's `key` exactly, including letter case. A string of 1 to 256 characters sets or replaces the tag key's value, and `null` removes it. Tag keys that you don't name keep their values, and `{}` changes nothing.
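
A minimal sketch of a body that sets one tag and removes another in the same request, assuming `jq` is installed. The function name `build_tags_body` and the tag keys `team` and `env` are hypothetical.

```bash
# Hypothetical helper; assumes jq is installed.
# Builds a request body that sets tag key $1 to value $2 and removes tag key $3.
build_tags_body() {
  jq -c -n --arg set_key "$1" --arg value "$2" --arg remove_key "$3" \
    '{tags: {($set_key): $value, ($remove_key): null}}'
}

# Usage, with hypothetical tag keys, as the curl request body:
#   -d "$(build_tags_body team research env)"
```

`build_tags_body team research env` prints `{"tags":{"team":"research","env":null}}`. Passing values through `--arg` lets `jq` escape quotes and backslashes, and it emits a JSON `null` rather than the string `"null"`, which would set a value instead of removing it.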

### Returns

- `BetaProjectTags object`

  A project's tags.

  - `type: "project_tags"`

    Object type. Always `project_tags`.

    default: project_tags

  - `claude_project_id: string`

    The project's ID. Treat it as an opaque string.

  - `tags: map[string]`

    The project's tags. Each property name is a tag key's `key`, and each property value is the project's value for that key. Archived keys are included. A key with no value is absent, and the object is empty when the project has no tags.

### Errors

In addition to the codes listed here, any method can return the general [HTTP errors](https://platform.claude.com/docs/en/api/errors?sdk=http).

Each code below is the value of `error.details.error_code` in the response body.

- `cmek_key_disabled` (HTTP status 400)

  The workspace's customer-managed encryption key is disabled or revoked. Re-enable the key, then retry.

- `invalid_tag_value` (HTTP status 400)

  A tag value is invalid. A value must be a string of 1 to 256 characters with no leading or trailing whitespace, no `anthropic:` prefix in any letter case, and no control, line-break, invisible, or blank-looking characters. A project's tags also accept `null`, which removes a key's value.

- `tag_key_archived` (HTTP status 400)

  The tag key is archived. Values cannot be added to it, and a project's value for it can only be removed or sent back unchanged.

- `tag_value_archived` (HTTP status 400)

  The tag key accepts any value except the archived values on its list, and the value you sent is archived. Only a project that already has this value can keep it. Use another value.

- `tag_value_not_on_list` (HTTP status 400)

  The tag key accepts only the active values on its list, or the value the project already has. Add the value to the list first. If the value is archived, make it active again in claude.ai's settings.

- `too_many_unlisted_tag_values` (HTTP status 400)

  The tag key accepts any value, but it has reached its limit of distinct values that are not on its list. Use a value the key has had before, use another tag key, or have an owner switch the key to a list in claude.ai's settings and add the value to that list.

- `unknown_tag_key` (HTTP status 400)

  A key in `tags` does not exactly match the name of one of the organization's tag keys (case-sensitive).

- `sandbox_egress_restricted` (HTTP status 403)

  The request came from a Claude sandbox with restricted network access, and such sandboxes can't make this request. Send it from outside the sandbox, or from a sandbox with unrestricted network access.
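
Some `invalid_tag_value` errors can be caught before sending the request. A partial sketch: the function name `check_tag_value` is hypothetical, it assumes a UTF-8 locale so that the length is counted in characters, and it doesn't detect invisible or blank-looking characters.

```bash
# Hypothetical helper: a partial client-side check for invalid_tag_value.
# Succeeds when $1 passes the rules below; invisible and blank-looking characters aren't checked.
check_tag_value() {
  case "$1" in
    '') echo 'value is empty' >&2; return 1 ;;
    [[:space:]]* | *[[:space:]]) echo 'leading or trailing whitespace' >&2; return 1 ;;
    [Aa][Nn][Tt][Hh][Rr][Oo][Pp][Ii][Cc]:*) echo 'anthropic: prefix' >&2; return 1 ;;
    *[[:cntrl:]]*) echo 'control or line-break character' >&2; return 1 ;;
  esac
  # Assumption: a UTF-8 locale, so ${#1} counts characters rather than bytes.
  if [ "${#1}" -gt 256 ]; then
    echo 'longer than 256 characters' >&2
    return 1
  fi
}
```

A value that passes this check can still be rejected, for example with `tag_value_not_on_list` or `tag_value_archived`, because those rules depend on the tag key's settings.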

### Example

```bash
# ANTHROPIC_API_KEY must hold an Admin API key with the write:project_tags scope.
curl "https://api.anthropic.com/v1/organizations/apps/projects/$CLAUDE_PROJECT_ID/tags" \
    -H 'Content-Type: application/json' \
    -H 'anthropic-version: 2026-10-21' \
    -H 'anthropic-beta: ce-project-tags-2026-10-09' \
    -H "Authorization: Bearer $ANTHROPIC_API_KEY" \
    -d '{
          "tags": {
            "foo": "x"
          }
        }'
```

#### Response (200)

```json
{
  "claude_project_id": "claude_project_id",
  "tags": {
    "foo": "string"
  },
  "type": "project_tags"
}
```

## Domain types

### Beta Project Tags

- `BetaProjectTags object`

  A project's tags.

  - `type: "project_tags"`

    Object type. Always `project_tags`.

    default: project_tags

  - `claude_project_id: string`

    The project's ID. Treat it as an opaque string.

  - `tags: map[string]`

    The project's tags. Each property name is a tag key's `key`, and each property value is the project's value for that key. Archived keys are included. A key with no value is absent, and the object is empty when the project has no tags.