---
title: Targets
url: https://platform.claude.com/docs/en/api/beta/organization/claude_tag/bundles/targets
---

# Targets

## List Bundle Targets

**GET** `/v1/organizations/claude_tag/bundles/{bundle_id}/targets`

List the Slack channels and Slack workspaces a Bundle is attached to, newest first by `created_at`. Only channels and workspaces the organization owns are listed; an attachment to anything else has no Bundle Target.

### Path parameters

- `bundle_id: string`

  The Bundle's identifier, starting with `capp_`.

### Query parameters

- `limit: optional number`

  Number of items to return per page, between 1 and 100. Defaults to 20.

  format: int32, maximum: 100

- `page: optional string`

  Opaque cursor from a previous response's `next_page`.

### Headers

- `"anthropic-version": optional string`

  The version of the Claude API you want to use.

  Read more about [versioning and our version history](https://platform.claude.com/docs/en/api/versioning?sdk=http).

- `"anthropic-beta": optional array of AnthropicBeta`

  This endpoint is in beta: requests must send `experimental-claude-tag-2026-10-21` in this header.

  - `string`

  - `"computer-use-2024-10-22"`

  - `"computer-use-2025-01-24"`

  - `"output-128k-2025-02-19"`

  - `"mcp-client-2025-04-04"`

  - `"mcp-client-2025-11-20"`

  - `"dev-full-thinking-2025-05-14"`

  - `"interleaved-thinking-2025-05-14"`

  - `"code-execution-2025-05-22"`

  - `"context-1m-2025-08-07"`

  - `"context-management-2025-06-27"`

  - `"model-context-window-exceeded-2025-08-26"`

  - `"fast-mode-2026-02-01"`

  - `"output-300k-2026-03-24"`

  - `"user-profiles-2026-03-24"`

  - `"user-profiles-2026-08-18"`

  - `"user-profiles-2026-09-04"`

  - `"advisor-tool-2026-03-01"`

  - `"managed-agents-2026-04-01"`

  - `"dreaming-2026-04-21"`

  - `"thinking-token-count-2026-05-13"`

  - `"server-side-fallback-2026-06-01"`

  - `"server-side-fallback-2026-07-01"`

  - `"fallback-credit-2026-06-01"`

  - `"fallback-credit-2026-07-01"`

  - `"agent-memory-2026-07-22"`

  - `"mid-conversation-tool-changes-2026-07-01"`

  - `"compact-2026-01-12"`

  - `"computer-use-2025-11-24"`

  - `"mcp-tunnels-2026-06-22"`

  - `"structured-outputs-2025-11-13"`

  - `"task-budgets-2026-03-13"`

  - `"thinking-display-updates-2026-08-18"`

  - `"mid-conversation-output-config-2026-07-01"`

  - `"thinking-binding-controls-2026-08-01"`

  - `"mid-conversation-system-clear-at-2026-08-21"`

  - `"compact-2026-09-04"`

  - `"inline-tools-2026-09-15"`

  - `"mcp-client-2026-09-15"`

  - `"ce-plugins-2026-09-01"`

  - `"spend-limit-reads-2026-09-26"`

  - `"telemetry-destinations-2026-08-11"`

  - `"webhooks-2026-10-07"`

  - `"admin-user-sign-out-2026-10-08"`

  - `"message-threads-2026-08-12"`

  - `"analytics-usage-cost-2026-08-24"`

  - `"experimental-claude-tag-2026-10-21"`

  - `"admin-ip-allowlist-2026-10-22"`

  - `"ce-claude-code-managed-settings-2026-10-06"`

  - `"ce-connectors-2026-09-16"`

  - `"ce-project-tags-2026-10-09"`

  - `"efs-2026-10-01"`

  - `"google-managed-data-controls-2026-09-01"`

  - `"mcp-client-2026-11-21"`

  - `"platform-efs-attestation-2026-11-05"`

  - `"resumption-2026-10-08"`

  - `"thinking-display-titles-2026-12-01"`

  - `"user-profiles-billing-2026-10-01"`

### Returns

- `data: array of BetaClaudeTagBundleTarget`

  Bundle Targets on this page, newest first.

  - `BetaClaudeTagSlackChannelBundleTarget object`

    One Bundle attached to one Slack channel. The Bundle can be used in that channel only.

    - `type: "slack_channel"`

    - `id: string`

      The Bundle Target's opaque identifier, starting with `btgt_`. It is unique across Bundle Targets and stable: the same Bundle and target always produce the same identifier, even after a detach and a new attach.

    - `created_at: string`

      Time the Bundle was attached.

      format: date-time

    - `slack_channel_id: string`

      The identifier of the Slack channel the Bundle is attached to, starting with `slch_`. It is the channel object's `id`, not Slack's `channel_id`.

  - `BetaClaudeTagSlackWorkspaceBundleTarget object`

    One Bundle attached to one Slack workspace. The Bundle can be used in the workspace and in every channel in it.

    - `type: "slack_workspace"`

    - `id: string`

      The Bundle Target's opaque identifier, starting with `btgt_`. It is unique across Bundle Targets and stable: the same Bundle and target always produce the same identifier, even after a detach and a new attach.

    - `created_at: string`

      Time the Bundle was attached.

      format: date-time

    - `slack_workspace_id: string`

      The identifier of the Slack workspace the Bundle is attached to, starting with `slws_`.

- `next_page: string or null`

  Cursor for the next page. Null on the last page.

### Errors

Any method can also return the general [HTTP errors](https://platform.claude.com/docs/en/api/errors?sdk=http).

Each code below is the value of `error.details.error_code` in the response body.

- `api_key_scope_missing` (HTTP status 403)

  The API key lacks the scope the request needs: `read:claude_tag` for a read, `write:claude_tag` for a change.

- `claude_tag_writes_not_enabled` (HTTP status 403)

  Changes through the Claude Tag API are not enabled for the organization.

- `compliance_configuration_restricted` (HTTP status 403)

  The organization's compliance configuration does not let Claude Tag store anything new.

- `organization_level_scoped_api_key_required` (HTTP status 403)

  The credential is not a scoped API key that is bound at the organization level.
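
All four codes share HTTP status 403, so a client has to read `error.details.error_code` to tell them apart. A minimal sketch follows. The function name `explain_claude_tag_error` and the hint strings are hypothetical, the sample body is trimmed to the one field it reads, and the `sed` pattern assumes the code is a plain JSON string.

```bash
# Hypothetical helper: read an error body on stdin and print a short hint.
explain_claude_tag_error() {
  local code
  # Assumption: error_code appears once, as a string with no escaped quotes.
  code=$(sed -n 's/.*"error_code": *"\([^"]*\)".*/\1/p')
  case "$code" in
    api_key_scope_missing)
      echo 'Use a key with read:claude_tag (reads) or write:claude_tag (changes).' ;;
    claude_tag_writes_not_enabled)
      echo 'Changes are not enabled for the organization.' ;;
    compliance_configuration_restricted)
      echo 'The compliance configuration blocks storing anything new.' ;;
    organization_level_scoped_api_key_required)
      echo 'Use a scoped API key bound at the organization level.' ;;
    *)
      # Anything else, including a body with no error_code.
      echo "Unrecognized code: ${code:-none}" ;;
  esac
}

# Trimmed, illustrative error body.
echo '{"error": {"details": {"error_code": "api_key_scope_missing"}}}' | explain_claude_tag_error
```

To inspect the error body, call `curl` without `--fail`, because that flag suppresses the body on HTTP errors.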

### Example

```bash
# List the first page of targets for the Bundle in $BUNDLE_ID.
curl "https://api.anthropic.com/v1/organizations/claude_tag/bundles/$BUNDLE_ID/targets" \
    -H 'anthropic-version: 2026-10-21' \
    -H 'anthropic-beta: experimental-claude-tag-2026-10-21' \
    -H "Authorization: Bearer $ANTHROPIC_API_KEY"
```

#### Response (200)

```json
{
  "data": [
    {
      "id": "id",
      "created_at": "2019-12-27T18:11:19.117Z",
      "slack_channel_id": "slack_channel_id",
      "type": "slack_channel"
    }
  ],
  "next_page": "next_page"
}
```
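
To read every target, pass each response's `next_page` back as `page` until it is null. A minimal sketch follows, assuming `BUNDLE_ID` and `ANTHROPIC_API_KEY` are set. The function name `list_all_targets` is hypothetical, and the `sed` pattern assumes the cursor contains no escaped quotes.

```bash
# Hypothetical helper: print the JSON body of every page of Bundle Targets.
# Assumes BUNDLE_ID and ANTHROPIC_API_KEY are set.
list_all_targets() {
  local url="https://api.anthropic.com/v1/organizations/claude_tag/bundles/$BUNDLE_ID/targets"
  local page="" body
  while :; do
    # -G sends the --data-urlencode values as query parameters.
    # The page parameter is added only once a cursor is known.
    body=$(curl -sS --fail -G "$url" \
      --data-urlencode 'limit=100' \
      ${page:+--data-urlencode "page=$page"} \
      -H 'anthropic-version: 2026-10-21' \
      -H 'anthropic-beta: experimental-claude-tag-2026-10-21' \
      -H "Authorization: Bearer $ANTHROPIC_API_KEY") || return 1
    printf '%s\n' "$body"
    # A null next_page does not match the pattern, so page becomes empty.
    page=$(printf '%s\n' "$body" | sed -n 's/.*"next_page": *"\([^"]*\)".*/\1/p')
    [ -n "$page" ] || break
  done
}
```

The cursor is opaque, so the sketch URL-encodes it and never parses it. A JSON parser such as `jq` is more robust than `sed` for production use.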

## Attach Bundle

**POST** `/v1/organizations/claude_tag/bundles/{bundle_id}/targets`

Attach a Bundle to a Slack channel or a Slack workspace. A Bundle attached to a workspace can be used in the workspace and in every channel in it. Attaching a Bundle to a channel or workspace it is already attached to returns the existing Bundle Target. The channel or workspace must already be set up; attaching never sets up a channel. A Bundle cannot be attached to a group direct message; such a request returns 400.

### Path parameters

- `bundle_id: string`

  The Bundle's identifier, starting with `capp_`.

### Headers

- `"anthropic-version": optional string`

  The version of the Claude API you want to use.

  Read more about [versioning and our version history](https://platform.claude.com/docs/en/api/versioning?sdk=http).

- `"anthropic-beta": optional array of AnthropicBeta`

  This endpoint is in beta: requests must send `experimental-claude-tag-2026-10-21` in this header.

  - `string`

  - `"computer-use-2024-10-22"`

  - `"computer-use-2025-01-24"`

  - `"output-128k-2025-02-19"`

  - `"mcp-client-2025-04-04"`

  - `"mcp-client-2025-11-20"`

  - `"dev-full-thinking-2025-05-14"`

  - `"interleaved-thinking-2025-05-14"`

  - `"code-execution-2025-05-22"`

  - `"context-1m-2025-08-07"`

  - `"context-management-2025-06-27"`

  - `"model-context-window-exceeded-2025-08-26"`

  - `"fast-mode-2026-02-01"`

  - `"output-300k-2026-03-24"`

  - `"user-profiles-2026-03-24"`

  - `"user-profiles-2026-08-18"`

  - `"user-profiles-2026-09-04"`

  - `"advisor-tool-2026-03-01"`

  - `"managed-agents-2026-04-01"`

  - `"dreaming-2026-04-21"`

  - `"thinking-token-count-2026-05-13"`

  - `"server-side-fallback-2026-06-01"`

  - `"server-side-fallback-2026-07-01"`

  - `"fallback-credit-2026-06-01"`

  - `"fallback-credit-2026-07-01"`

  - `"agent-memory-2026-07-22"`

  - `"mid-conversation-tool-changes-2026-07-01"`

  - `"compact-2026-01-12"`

  - `"computer-use-2025-11-24"`

  - `"mcp-tunnels-2026-06-22"`

  - `"structured-outputs-2025-11-13"`

  - `"task-budgets-2026-03-13"`

  - `"thinking-display-updates-2026-08-18"`

  - `"mid-conversation-output-config-2026-07-01"`

  - `"thinking-binding-controls-2026-08-01"`

  - `"mid-conversation-system-clear-at-2026-08-21"`

  - `"compact-2026-09-04"`

  - `"inline-tools-2026-09-15"`

  - `"mcp-client-2026-09-15"`

  - `"ce-plugins-2026-09-01"`

  - `"spend-limit-reads-2026-09-26"`

  - `"telemetry-destinations-2026-08-11"`

  - `"webhooks-2026-10-07"`

  - `"admin-user-sign-out-2026-10-08"`

  - `"message-threads-2026-08-12"`

  - `"analytics-usage-cost-2026-08-24"`

  - `"experimental-claude-tag-2026-10-21"`

  - `"admin-ip-allowlist-2026-10-22"`

  - `"ce-claude-code-managed-settings-2026-10-06"`

  - `"ce-connectors-2026-09-16"`

  - `"ce-project-tags-2026-10-09"`

  - `"efs-2026-10-01"`

  - `"google-managed-data-controls-2026-09-01"`

  - `"mcp-client-2026-11-21"`

  - `"platform-efs-attestation-2026-11-05"`

  - `"resumption-2026-10-08"`

  - `"thinking-display-titles-2026-12-01"`

  - `"user-profiles-billing-2026-10-01"`

### Body parameters

- `target: BetaClaudeTagBundleTargetCreate`

  - `BetaClaudeTagSlackChannelBundleTargetCreate object`

    Attach the Bundle to a Slack channel.

    - `type: "slack_channel"`

    - `slack_channel_id: string`

      The identifier of the Slack channel to attach the Bundle to, starting with `slch_`. It is the channel object's `id`, not Slack's `channel_id`.

      minLength: 8, maxLength: 64

  - `BetaClaudeTagSlackWorkspaceBundleTargetCreate object`

    Attach the Bundle to a Slack workspace.

    - `type: "slack_workspace"`

    - `slack_workspace_id: string`

      The identifier of the Slack workspace to attach the Bundle to, starting with `slws_`.

      minLength: 8, maxLength: 64

### Returns

- `BetaClaudeTagBundleTarget = BetaClaudeTagSlackChannelBundleTarget or BetaClaudeTagSlackWorkspaceBundleTarget`

  One Bundle attached to one Slack channel or one Slack workspace. More target types may be added.

  - `BetaClaudeTagSlackChannelBundleTarget object`

    One Bundle attached to one Slack channel. The Bundle can be used in that channel only.

    - `type: "slack_channel"`

    - `id: string`

      The Bundle Target's opaque identifier, starting with `btgt_`. It is unique across Bundle Targets and stable: the same Bundle and target always produce the same identifier, even after a detach and a new attach.

    - `created_at: string`

      Time the Bundle was attached.

      format: date-time

    - `slack_channel_id: string`

      The identifier of the Slack channel the Bundle is attached to, starting with `slch_`. It is the channel object's `id`, not Slack's `channel_id`.

  - `BetaClaudeTagSlackWorkspaceBundleTarget object`

    One Bundle attached to one Slack workspace. The Bundle can be used in the workspace and in every channel in it.

    - `type: "slack_workspace"`

    - `id: string`

      The Bundle Target's opaque identifier, starting with `btgt_`. It is unique across Bundle Targets and stable: the same Bundle and target always produce the same identifier, even after a detach and a new attach.

    - `created_at: string`

      Time the Bundle was attached.

      format: date-time

    - `slack_workspace_id: string`

      The identifier of the Slack workspace the Bundle is attached to, starting with `slws_`.

### Errors

Any method can also return the general [HTTP errors](https://platform.claude.com/docs/en/api/errors?sdk=http).

Each code below is the value of `error.details.error_code` in the response body.

- `api_key_scope_missing` (HTTP status 403)

  The API key lacks the scope the request needs: `read:claude_tag` for a read, `write:claude_tag` for a change.

- `claude_tag_writes_not_enabled` (HTTP status 403)

  Changes through the Claude Tag API are not enabled for the organization.

- `compliance_configuration_restricted` (HTTP status 403)

  The organization's compliance configuration does not let Claude Tag store anything new.

- `organization_level_scoped_api_key_required` (HTTP status 403)

  The credential is not a scoped API key that is bound at the organization level.

### Example

```bash
# Attach the Bundle in $BUNDLE_ID to a Slack channel (-d makes this a POST).
curl "https://api.anthropic.com/v1/organizations/claude_tag/bundles/$BUNDLE_ID/targets" \
    -H 'Content-Type: application/json' \
    -H 'anthropic-version: 2026-10-21' \
    -H 'anthropic-beta: experimental-claude-tag-2026-10-21' \
    -H "Authorization: Bearer $ANTHROPIC_API_KEY" \
    -d '{
          "slack_channel_id": "slch_01SvpyRQK3nN6eH9uhRA7n1q",
          "type": "slack_channel"
        }'
```

#### Response (200)

```json
{
  "id": "id",
  "created_at": "2019-12-27T18:11:19.117Z",
  "slack_channel_id": "slack_channel_id",
  "type": "slack_channel"
}
```
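
Attaching to a workspace uses the other body variant. A minimal sketch follows, assuming the variant's fields are sent at the top level of the body, as in the channel request. The function name `attach_to_workspace` is hypothetical, and `BUNDLE_ID` and `ANTHROPIC_API_KEY` are assumed to be set.

```bash
# Hypothetical helper: attach the Bundle to a workspace and print the target's id.
# $1 is a workspace identifier starting with slws_.
# Assumes BUNDLE_ID and ANTHROPIC_API_KEY are set.
attach_to_workspace() {
  local body
  # -d makes this a POST; --fail turns an HTTP error into a non-zero exit status.
  body=$(curl -sS --fail \
    "https://api.anthropic.com/v1/organizations/claude_tag/bundles/$BUNDLE_ID/targets" \
    -H 'Content-Type: application/json' \
    -H 'anthropic-version: 2026-10-21' \
    -H 'anthropic-beta: experimental-claude-tag-2026-10-21' \
    -H "Authorization: Bearer $ANTHROPIC_API_KEY" \
    -d "{\"slack_workspace_id\": \"$1\", \"type\": \"slack_workspace\"}") || return 1
  # Match the "id" key exactly, not "slack_workspace_id".
  printf '%s\n' "$body" | sed -n 's/.*"id": *"\([^"]*\)".*/\1/p'
}
```

Because a repeated attach returns the existing Bundle Target, calling `attach_to_workspace` twice with the same workspace should print the same identifier both times.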

## Get Bundle Target

**GET** `/v1/organizations/claude_tag/bundles/{bundle_id}/targets/{target_id}`

Get one Bundle Target. Returns 404 when `target_id` identifies a Bundle Target of another Bundle, or when the Bundle Target was detached.

### Path parameters

- `bundle_id: string`

  The Bundle's identifier, starting with `capp_`.

- `target_id: string`

  The Bundle Target's identifier, starting with `btgt_`. Attach Bundle and List Bundle Targets return it. It is never the identifier of the channel or workspace.

### Headers

- `"anthropic-version": optional string`

  The version of the Claude API you want to use.

  Read more about [versioning and our version history](https://platform.claude.com/docs/en/api/versioning?sdk=http).

- `"anthropic-beta": optional array of AnthropicBeta`

  This endpoint is in beta: requests must send `experimental-claude-tag-2026-10-21` in this header.

  - `string`

  - `"computer-use-2024-10-22"`

  - `"computer-use-2025-01-24"`

  - `"output-128k-2025-02-19"`

  - `"mcp-client-2025-04-04"`

  - `"mcp-client-2025-11-20"`

  - `"dev-full-thinking-2025-05-14"`

  - `"interleaved-thinking-2025-05-14"`

  - `"code-execution-2025-05-22"`

  - `"context-1m-2025-08-07"`

  - `"context-management-2025-06-27"`

  - `"model-context-window-exceeded-2025-08-26"`

  - `"fast-mode-2026-02-01"`

  - `"output-300k-2026-03-24"`

  - `"user-profiles-2026-03-24"`

  - `"user-profiles-2026-08-18"`

  - `"user-profiles-2026-09-04"`

  - `"advisor-tool-2026-03-01"`

  - `"managed-agents-2026-04-01"`

  - `"dreaming-2026-04-21"`

  - `"thinking-token-count-2026-05-13"`

  - `"server-side-fallback-2026-06-01"`

  - `"server-side-fallback-2026-07-01"`

  - `"fallback-credit-2026-06-01"`

  - `"fallback-credit-2026-07-01"`

  - `"agent-memory-2026-07-22"`

  - `"mid-conversation-tool-changes-2026-07-01"`

  - `"compact-2026-01-12"`

  - `"computer-use-2025-11-24"`

  - `"mcp-tunnels-2026-06-22"`

  - `"structured-outputs-2025-11-13"`

  - `"task-budgets-2026-03-13"`

  - `"thinking-display-updates-2026-08-18"`

  - `"mid-conversation-output-config-2026-07-01"`

  - `"thinking-binding-controls-2026-08-01"`

  - `"mid-conversation-system-clear-at-2026-08-21"`

  - `"compact-2026-09-04"`

  - `"inline-tools-2026-09-15"`

  - `"mcp-client-2026-09-15"`

  - `"ce-plugins-2026-09-01"`

  - `"spend-limit-reads-2026-09-26"`

  - `"telemetry-destinations-2026-08-11"`

  - `"webhooks-2026-10-07"`

  - `"admin-user-sign-out-2026-10-08"`

  - `"message-threads-2026-08-12"`

  - `"analytics-usage-cost-2026-08-24"`

  - `"experimental-claude-tag-2026-10-21"`

  - `"admin-ip-allowlist-2026-10-22"`

  - `"ce-claude-code-managed-settings-2026-10-06"`

  - `"ce-connectors-2026-09-16"`

  - `"ce-project-tags-2026-10-09"`

  - `"efs-2026-10-01"`

  - `"google-managed-data-controls-2026-09-01"`

  - `"mcp-client-2026-11-21"`

  - `"platform-efs-attestation-2026-11-05"`

  - `"resumption-2026-10-08"`

  - `"thinking-display-titles-2026-12-01"`

  - `"user-profiles-billing-2026-10-01"`

### Returns

- `BetaClaudeTagBundleTarget = BetaClaudeTagSlackChannelBundleTarget or BetaClaudeTagSlackWorkspaceBundleTarget`

  One Bundle attached to one Slack channel or one Slack workspace. More target types may be added.

  - `BetaClaudeTagSlackChannelBundleTarget object`

    One Bundle attached to one Slack channel. The Bundle can be used in that channel only.

    - `type: "slack_channel"`

    - `id: string`

      The Bundle Target's opaque identifier, starting with `btgt_`. It is unique across Bundle Targets and stable: the same Bundle and target always produce the same identifier, even after a detach and a new attach.

    - `created_at: string`

      Time the Bundle was attached.

      format: date-time

    - `slack_channel_id: string`

      The identifier of the Slack channel the Bundle is attached to, starting with `slch_`. It is the channel object's `id`, not Slack's `channel_id`.

  - `BetaClaudeTagSlackWorkspaceBundleTarget object`

    One Bundle attached to one Slack workspace. The Bundle can be used in the workspace and in every channel in it.

    - `type: "slack_workspace"`

    - `id: string`

      The Bundle Target's opaque identifier, starting with `btgt_`. It is unique across Bundle Targets and stable: the same Bundle and target always produce the same identifier, even after a detach and a new attach.

    - `created_at: string`

      Time the Bundle was attached.

      format: date-time

    - `slack_workspace_id: string`

      The identifier of the Slack workspace the Bundle is attached to, starting with `slws_`.

### Errors

Any method can also return the general [HTTP errors](https://platform.claude.com/docs/en/api/errors?sdk=http).

Each code below is the value of `error.details.error_code` in the response body.

- `api_key_scope_missing` (HTTP status 403)

  The API key lacks the scope the request needs: `read:claude_tag` for a read, `write:claude_tag` for a change.

- `claude_tag_writes_not_enabled` (HTTP status 403)

  Changes through the Claude Tag API are not enabled for the organization.

- `compliance_configuration_restricted` (HTTP status 403)

  The organization's compliance configuration does not let Claude Tag store anything new.

- `organization_level_scoped_api_key_required` (HTTP status 403)

  The credential is not a scoped API key that is bound at the organization level.

### Example

```bash
# Get the Bundle Target in $TARGET_ID for the Bundle in $BUNDLE_ID.
curl "https://api.anthropic.com/v1/organizations/claude_tag/bundles/$BUNDLE_ID/targets/$TARGET_ID" \
    -H 'anthropic-version: 2026-10-21' \
    -H 'anthropic-beta: experimental-claude-tag-2026-10-21' \
    -H "Authorization: Bearer $ANTHROPIC_API_KEY"
```

#### Response (200)

```json
{
  "id": "id",
  "created_at": "2019-12-27T18:11:19.117Z",
  "slack_channel_id": "slack_channel_id",
  "type": "slack_channel"
}
```
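
Since a detached target returns 404, the status code alone can tell you whether a stored `btgt_` identifier is still attached to the Bundle. A minimal sketch follows. The function name `target_is_attached` and its exit codes are hypothetical, and `BUNDLE_ID` and `ANTHROPIC_API_KEY` are assumed to be set.

```bash
# Hypothetical helper: exit 0 if attached, 1 on 404, 2 on any other outcome.
# $1 is a Bundle Target identifier starting with btgt_.
# Assumes BUNDLE_ID and ANTHROPIC_API_KEY are set.
target_is_attached() {
  local code
  # Discard the body and capture only the HTTP status code.
  code=$(curl -sS -o /dev/null -w '%{http_code}' \
    "https://api.anthropic.com/v1/organizations/claude_tag/bundles/$BUNDLE_ID/targets/$1" \
    -H 'anthropic-version: 2026-10-21' \
    -H 'anthropic-beta: experimental-claude-tag-2026-10-21' \
    -H "Authorization: Bearer $ANTHROPIC_API_KEY") || return 2
  case "$code" in
    200) return 0 ;;
    404) return 1 ;; # detached, or the target belongs to another Bundle
    *) echo "unexpected HTTP status $code" >&2; return 2 ;;
  esac
}
```

Keeping a separate exit code for other statuses stops a 403 from being mistaken for a detached target.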

## Detach Bundle

**DELETE** `/v1/organizations/claude_tag/bundles/{bundle_id}/targets/{target_id}`

Detach a Bundle from a Slack channel or a Slack workspace. A repeated detach returns 404.

### Path parameters

- `bundle_id: string`

  The Bundle's identifier, starting with `capp_`.

- `target_id: string`

  The Bundle Target's identifier, starting with `btgt_`. Attach Bundle and List Bundle Targets return it. It is never the identifier of the channel or workspace.

### Headers

- `"anthropic-version": optional string`

  The version of the Claude API you want to use.

  Read more about [versioning and our version history](https://platform.claude.com/docs/en/api/versioning?sdk=http).

- `"anthropic-beta": optional array of AnthropicBeta`

  This endpoint is in beta: requests must send `experimental-claude-tag-2026-10-21` in this header.

  - `string`

  - `"computer-use-2024-10-22"`

  - `"computer-use-2025-01-24"`

  - `"output-128k-2025-02-19"`

  - `"mcp-client-2025-04-04"`

  - `"mcp-client-2025-11-20"`

  - `"dev-full-thinking-2025-05-14"`

  - `"interleaved-thinking-2025-05-14"`

  - `"code-execution-2025-05-22"`

  - `"context-1m-2025-08-07"`

  - `"context-management-2025-06-27"`

  - `"model-context-window-exceeded-2025-08-26"`

  - `"fast-mode-2026-02-01"`

  - `"output-300k-2026-03-24"`

  - `"user-profiles-2026-03-24"`

  - `"user-profiles-2026-08-18"`

  - `"user-profiles-2026-09-04"`

  - `"advisor-tool-2026-03-01"`

  - `"managed-agents-2026-04-01"`

  - `"dreaming-2026-04-21"`

  - `"thinking-token-count-2026-05-13"`

  - `"server-side-fallback-2026-06-01"`

  - `"server-side-fallback-2026-07-01"`

  - `"fallback-credit-2026-06-01"`

  - `"fallback-credit-2026-07-01"`

  - `"agent-memory-2026-07-22"`

  - `"mid-conversation-tool-changes-2026-07-01"`

  - `"compact-2026-01-12"`

  - `"computer-use-2025-11-24"`

  - `"mcp-tunnels-2026-06-22"`

  - `"structured-outputs-2025-11-13"`

  - `"task-budgets-2026-03-13"`

  - `"thinking-display-updates-2026-08-18"`

  - `"mid-conversation-output-config-2026-07-01"`

  - `"thinking-binding-controls-2026-08-01"`

  - `"mid-conversation-system-clear-at-2026-08-21"`

  - `"compact-2026-09-04"`

  - `"inline-tools-2026-09-15"`

  - `"mcp-client-2026-09-15"`

  - `"ce-plugins-2026-09-01"`

  - `"spend-limit-reads-2026-09-26"`

  - `"telemetry-destinations-2026-08-11"`

  - `"webhooks-2026-10-07"`

  - `"admin-user-sign-out-2026-10-08"`

  - `"message-threads-2026-08-12"`

  - `"analytics-usage-cost-2026-08-24"`

  - `"experimental-claude-tag-2026-10-21"`

  - `"admin-ip-allowlist-2026-10-22"`

  - `"ce-claude-code-managed-settings-2026-10-06"`

  - `"ce-connectors-2026-09-16"`

  - `"ce-project-tags-2026-10-09"`

  - `"efs-2026-10-01"`

  - `"google-managed-data-controls-2026-09-01"`

  - `"mcp-client-2026-11-21"`

  - `"platform-efs-attestation-2026-11-05"`

  - `"resumption-2026-10-08"`

  - `"thinking-display-titles-2026-12-01"`

  - `"user-profiles-billing-2026-10-01"`

### Returns

- `BetaClaudeTagDeletedBundleTarget object`

  Confirms that a Bundle was detached.

  - `type: "bundle_target_deleted"`

  - `bundle_target_id: string`

    The identifier the Bundle Target had.

  - `id: string`

    **Deprecated**: Use `bundle_target_id` instead, which always has the same value as `id`.

    The identifier the Bundle Target had.

### Errors

Any method can also return the general [HTTP errors](https://platform.claude.com/docs/en/api/errors?sdk=http).

Each code below is the value of `error.details.error_code` in the response body.

- `api_key_scope_missing` (HTTP status 403)

  The API key lacks the scope the request needs: `read:claude_tag` for a read, `write:claude_tag` for a change.

- `claude_tag_writes_not_enabled` (HTTP status 403)

  Changes through the Claude Tag API are not enabled for the organization.

- `compliance_configuration_restricted` (HTTP status 403)

  The organization's compliance configuration does not let Claude Tag store anything new.

- `organization_level_scoped_api_key_required` (HTTP status 403)

  The credential is not a scoped API key that is bound at the organization level.

### Example

```bash
# Detach the Bundle Target in $TARGET_ID from the Bundle in $BUNDLE_ID.
curl "https://api.anthropic.com/v1/organizations/claude_tag/bundles/$BUNDLE_ID/targets/$TARGET_ID" \
    -X DELETE \
    -H 'anthropic-version: 2026-10-21' \
    -H 'anthropic-beta: experimental-claude-tag-2026-10-21' \
    -H "Authorization: Bearer $ANTHROPIC_API_KEY"
```

#### Response (200)

```json
{
  "id": "id",
  "bundle_target_id": "bundle_target_id",
  "type": "bundle_target_deleted"
}
```
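
A repeated detach returns 404, so a script that may run more than once can choose to treat 404 as success. A minimal sketch of that choice follows. The function name `ensure_detached` and its messages are hypothetical, and `BUNDLE_ID` and `ANTHROPIC_API_KEY` are assumed to be set.

```bash
# Hypothetical helper: detach a target, accepting 404 as "nothing to detach".
# $1 is a Bundle Target identifier starting with btgt_.
# Assumes BUNDLE_ID and ANTHROPIC_API_KEY are set.
ensure_detached() {
  local code
  # Discard the body and capture only the HTTP status code.
  code=$(curl -sS -o /dev/null -w '%{http_code}' -X DELETE \
    "https://api.anthropic.com/v1/organizations/claude_tag/bundles/$BUNDLE_ID/targets/$1" \
    -H 'anthropic-version: 2026-10-21' \
    -H 'anthropic-beta: experimental-claude-tag-2026-10-21' \
    -H "Authorization: Bearer $ANTHROPIC_API_KEY") || return 1
  case "$code" in
    200) echo "detached $1" ;;
    404) echo "not attached $1" ;;
    *) echo "unexpected HTTP status $code" >&2; return 1 ;;
  esac
}
```

The trade-off is that a mistyped identifier may also return 404, so this pattern can hide that mistake.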

## Domain types

### Beta Claude Tag Bundle Target

- `BetaClaudeTagBundleTarget = BetaClaudeTagSlackChannelBundleTarget or BetaClaudeTagSlackWorkspaceBundleTarget`

  One Bundle attached to one Slack channel or one Slack workspace. More target types may be added.

  - `BetaClaudeTagSlackChannelBundleTarget object`

    One Bundle attached to one Slack channel. The Bundle can be used in that channel only.

    - `type: "slack_channel"`

    - `id: string`

      The Bundle Target's opaque identifier, starting with `btgt_`. It is unique across Bundle Targets and stable: the same Bundle and target always produce the same identifier, even after a detach and a new attach.

    - `created_at: string`

      Time the Bundle was attached.

      format: date-time

    - `slack_channel_id: string`

      The identifier of the Slack channel the Bundle is attached to, starting with `slch_`. It is the channel object's `id`, not Slack's `channel_id`.

  - `BetaClaudeTagSlackWorkspaceBundleTarget object`

    One Bundle attached to one Slack workspace. The Bundle can be used in the workspace and in every channel in it.

    - `type: "slack_workspace"`

    - `id: string`

      The Bundle Target's opaque identifier, starting with `btgt_`. It is unique across Bundle Targets and stable: the same Bundle and target always produce the same identifier, even after a detach and a new attach.

    - `created_at: string`

      Time the Bundle was attached.

      format: date-time

    - `slack_workspace_id: string`

      The identifier of the Slack workspace the Bundle is attached to, starting with `slws_`.
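
The `type` field tells the variants apart, and new types can appear, so a client should branch on `type` and keep a fallback. A minimal sketch follows. The helpers `json_field` and `describe_target` are hypothetical, the input is assumed to be one flat Bundle Target object, and the sample identifiers are placeholders.

```bash
# Hypothetical helper: print string field $1 from the flat JSON object $2.
# Assumption: the value contains no escaped quotes.
json_field() {
  printf '%s\n' "$2" | sed -n "s/.*\"$1\": *\"\([^\"]*\)\".*/\1/p"
}

# Hypothetical helper: describe one Bundle Target object passed as $1.
describe_target() {
  local kind
  kind=$(json_field type "$1")
  case "$kind" in
    slack_channel)   echo "channel $(json_field slack_channel_id "$1")" ;;
    slack_workspace) echo "workspace $(json_field slack_workspace_id "$1")" ;;
    # Fall back instead of failing when the type is not recognized.
    *)               echo "unknown type $kind" ;;
  esac
}

# Placeholder identifiers.
describe_target '{"id": "btgt_example", "slack_workspace_id": "slws_example", "type": "slack_workspace"}'
```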

### Beta Claude Tag Bundle Target Create

- `BetaClaudeTagBundleTargetCreate = BetaClaudeTagSlackChannelBundleTargetCreate or BetaClaudeTagSlackWorkspaceBundleTargetCreate`

  - `BetaClaudeTagSlackChannelBundleTargetCreate object`

    Attach the Bundle to a Slack channel.

    - `type: "slack_channel"`

    - `slack_channel_id: string`

      The identifier of the Slack channel to attach the Bundle to, starting with `slch_`. It is the channel object's `id`, not Slack's `channel_id`.

      minLength: 8, maxLength: 64

  - `BetaClaudeTagSlackWorkspaceBundleTargetCreate object`

    Attach the Bundle to a Slack workspace.

    - `type: "slack_workspace"`

    - `slack_workspace_id: string`

      The identifier of the Slack workspace to attach the Bundle to, starting with `slws_`.

      minLength: 8, maxLength: 64
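
The identifier's prefix indicates which variant to send, and both variants limit the identifier to 8 to 64 characters. A minimal sketch that builds the object and checks those constraints locally follows. The function name `build_target_body` is hypothetical, and it assumes identifiers need no JSON escaping.

```bash
# Hypothetical helper: print the Create object for a slch_ or slws_ identifier.
build_target_body() {
  local id="$1"
  # Both variants require minLength 8 and maxLength 64.
  if [ "${#id}" -lt 8 ] || [ "${#id}" -gt 64 ]; then
    echo "identifier must be 8 to 64 characters" >&2
    return 1
  fi
  # Assumption: the identifier contains no characters that need JSON escaping.
  case "$id" in
    slch_*) printf '{"type": "slack_channel", "slack_channel_id": "%s"}\n' "$id" ;;
    slws_*) printf '{"type": "slack_workspace", "slack_workspace_id": "%s"}\n' "$id" ;;
    *) echo "expected an slch_ or slws_ identifier" >&2; return 1 ;;
  esac
}

build_target_body slch_01SvpyRQK3nN6eH9uhRA7n1q
```

The prefix check also catches the mistake of passing Slack's own `channel_id` instead of the channel object's `id`.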

### Beta Claude Tag Deleted Bundle Target

- `BetaClaudeTagDeletedBundleTarget object`

  Confirms that a Bundle was detached.

  - `type: "bundle_target_deleted"`

  - `bundle_target_id: string`

    The identifier the Bundle Target had.

  - `id: string`

    **Deprecated**: Use `bundle_target_id` instead, which always has the same value as `id`.

    The identifier the Bundle Target had.

### Beta Claude Tag Slack Channel Bundle Target

- `BetaClaudeTagSlackChannelBundleTarget object`

  One Bundle attached to one Slack channel. The Bundle can be used in that channel only.

  - `type: "slack_channel"`

  - `id: string`

    The Bundle Target's opaque identifier, starting with `btgt_`. It is unique across Bundle Targets and stable: the same Bundle and target always produce the same identifier, even after a detach and a new attach.

  - `created_at: string`

    Time the Bundle was attached.

    format: date-time

  - `slack_channel_id: string`

    The identifier of the Slack channel the Bundle is attached to, starting with `slch_`. It is the channel object's `id`, not Slack's `channel_id`.

### Beta Claude Tag Slack Channel Bundle Target Create

- `BetaClaudeTagSlackChannelBundleTargetCreate object`

  Attach the Bundle to a Slack channel.

  - `type: "slack_channel"`

  - `slack_channel_id: string`

    The identifier of the Slack channel to attach the Bundle to, starting with `slch_`. It is the channel object's `id`, not Slack's `channel_id`.

    minLength: 8, maxLength: 64

### Beta Claude Tag Slack Workspace Bundle Target

- `BetaClaudeTagSlackWorkspaceBundleTarget object`

  One Bundle attached to one Slack workspace. The Bundle can be used in the workspace and in every channel in it.

  - `type: "slack_workspace"`

  - `id: string`

    The Bundle Target's opaque identifier, starting with `btgt_`. It is unique across Bundle Targets and stable: the same Bundle and target always produce the same identifier, even after a detach and a new attach.

  - `created_at: string`

    Time the Bundle was attached.

    format: date-time

  - `slack_workspace_id: string`

    The identifier of the Slack workspace the Bundle is attached to, starting with `slws_`.

### Beta Claude Tag Slack Workspace Bundle Target Create

- `BetaClaudeTagSlackWorkspaceBundleTargetCreate object`

  Attach the Bundle to a Slack workspace.

  - `type: "slack_workspace"`

  - `slack_workspace_id: string`

    The identifier of the Slack workspace to attach the Bundle to, starting with `slws_`.

    minLength: 8, maxLength: 64