---
title: Telemetry Destinations
url: https://platform.claude.com/docs/en/api/beta/organization/telemetry_destinations
---

# Telemetry Destinations

## Create a Telemetry Destination

**POST** `/v1/organizations/telemetry_destinations`

Register an OpenTelemetry destination for the organization.

The destination starts in the `enabled` state. An organization can have at most 10 destinations, including disabled ones.

See the [OpenTelemetry export guide](https://platform.claude.com/docs/en/manage-claude/opentelemetry/api?sdk=http#add-a-destination) to learn more about adding a destination.

### Headers

- `"anthropic-version": optional string`

  The version of the Claude API you want to use.

  Read more about [versioning and our version history](https://platform.claude.com/docs/en/api/versioning?sdk=http).

- `"anthropic-beta": optional array of AnthropicBeta`

  Optional header to specify the beta version(s) you want to use.

  - `string`

  - `"computer-use-2024-10-22"`

  - `"computer-use-2025-01-24"`

  - `"output-128k-2025-02-19"`

  - `"mcp-client-2025-04-04"`

  - `"mcp-client-2025-11-20"`

  - `"dev-full-thinking-2025-05-14"`

  - `"interleaved-thinking-2025-05-14"`

  - `"code-execution-2025-05-22"`

  - `"context-1m-2025-08-07"`

  - `"context-management-2025-06-27"`

  - `"model-context-window-exceeded-2025-08-26"`

  - `"fast-mode-2026-02-01"`

  - `"output-300k-2026-03-24"`

  - `"user-profiles-2026-03-24"`

  - `"user-profiles-2026-08-18"`

  - `"user-profiles-2026-09-04"`

  - `"advisor-tool-2026-03-01"`

  - `"managed-agents-2026-04-01"`

  - `"dreaming-2026-04-21"`

  - `"thinking-token-count-2026-05-13"`

  - `"server-side-fallback-2026-06-01"`

  - `"server-side-fallback-2026-07-01"`

  - `"fallback-credit-2026-06-01"`

  - `"fallback-credit-2026-07-01"`

  - `"agent-memory-2026-07-22"`

  - `"mid-conversation-tool-changes-2026-07-01"`

  - `"compact-2026-01-12"`

  - `"computer-use-2025-11-24"`

  - `"mcp-tunnels-2026-06-22"`

  - `"structured-outputs-2025-11-13"`

  - `"task-budgets-2026-03-13"`

  - `"thinking-display-updates-2026-08-18"`

  - `"mid-conversation-output-config-2026-07-01"`

  - `"thinking-binding-controls-2026-08-01"`

  - `"mid-conversation-system-clear-at-2026-08-21"`

  - `"compact-2026-09-04"`

  - `"inline-tools-2026-09-15"`

  - `"mcp-client-2026-09-15"`

  - `"ce-plugins-2026-09-01"`

  - `"spend-limit-reads-2026-09-26"`

  - `"telemetry-destinations-2026-08-11"`

  - `"webhooks-2026-10-07"`

  - `"admin-user-sign-out-2026-10-08"`

  - `"message-threads-2026-08-12"`

  - `"analytics-usage-cost-2026-08-24"`

  - `"experimental-claude-tag-2026-10-21"`

  - `"admin-ip-allowlist-2026-10-22"`

  - `"ce-claude-code-managed-settings-2026-10-06"`

  - `"ce-connectors-2026-09-16"`

  - `"ce-project-tags-2026-10-09"`

  - `"efs-2026-10-01"`

  - `"google-managed-data-controls-2026-09-01"`

  - `"mcp-client-2026-11-21"`

  - `"platform-efs-attestation-2026-11-05"`

  - `"resumption-2026-10-08"`

  - `"thinking-display-titles-2026-12-01"`

  - `"user-profiles-billing-2026-10-01"`

### Body parameters

- `endpoint_url: string`

  The base URL of your collector's OTLP/HTTP endpoint, for example `https://gateway.example.com`.

  The URL must use `https` and a hostname, not an IP address. The port, if given, must be 443. The URL must not contain a query string, a fragment, or a username and password. At most 2,048 characters.

  A path prefix, such as `/otlp`, is allowed. Don't include the per-signal path (`/v1/traces`), because the API appends it on delivery. If your collector takes traces on another path, also set `traces.endpoint_url`.

  minLength: 1, maxLength: 2048

- `workspaces: BetaTelemetryDestinationWorkspacesParams`

  Which of the organization's workspaces the destination covers.

  - `BetaTelemetryDestinationWorkspacesAllParams object`

    Cover every workspace of the organization. Doesn't take `workspace_ids`.

    An update that sets `all` empties the destination's workspace list.

    - `type: "all"`

  - `BetaTelemetryDestinationWorkspacesIncludeParams object`

    Cover only the workspaces on the list.

    - `type: "include"`

    - `workspace_ids: optional array of string`

      The IDs of the workspaces on the destination's list (`wrkspc_...`). At most 100 per request.

      On create, these workspaces become the destination's list. If you leave `workspace_ids` out, the list starts empty. If the API refuses one of the IDs, it doesn't create the destination.

      On update, `workspace_ids` replaces the whole list. A workspace that stays on the list keeps its entry and its `created_at`. An empty array empties the list.

      If you leave `workspace_ids` out and the type stays the same, the list doesn't change. If you leave it out and the type changes, the new list starts empty. After a change to `include` without `workspace_ids`, the destination doesn't cover any workspace until one is added. After a change to `exclude` without `workspace_ids`, it covers every workspace.

      An ID sent more than once is added once. An archived workspace can't be added to a list. An update can keep an archived workspace that is already on the list.

  - `BetaTelemetryDestinationWorkspacesExcludeParams object`

    Cover every workspace of the organization except the workspaces on the list.

    - `type: "exclude"`

    - `workspace_ids: optional array of string`

      The IDs of the workspaces on the destination's list (`wrkspc_...`). At most 100 per request.

      On create, these workspaces become the destination's list. If you leave `workspace_ids` out, the list starts empty. If the API refuses one of the IDs, it doesn't create the destination.

      On update, `workspace_ids` replaces the whole list. A workspace that stays on the list keeps its entry and its `created_at`. An empty array empties the list.

      If you leave `workspace_ids` out and the type stays the same, the list doesn't change. If you leave it out and the type changes, the new list starts empty. After a change to `include` without `workspace_ids`, the destination doesn't cover any workspace until one is added. After a change to `exclude` without `workspace_ids`, it covers every workspace.

      An ID sent more than once is added once. An archived workspace can't be added to a list. An update can keep an archived workspace that is already on the list.

- `display_name: optional string or null`

  Human-readable name for the destination, 1 to 255 characters.

- `headers: optional map[string]`

  Request headers that the API sends with every delivery, typically your collector's authentication header (for example `authorization`).

  The API never returns the values. Reads show only `header_names`.

  At most 20 headers. Names are at most 128 characters. Two names can't differ only in case. Values are printable ASCII, at most 4,096 characters, and can't begin or end with a space. Names and values together are at most 16,384 bytes.

  Reserved names are rejected, for example `host`, `cookie`, `user-agent`, and names that start with `content-`, `proxy-`, `x-forwarded-`, or `anthropic-`. For this check, `_` in a name counts as `-`.

- `traces: optional BetaTelemetryDestinationTracesParams or null`

  The settings for the traces that the destination receives. If you leave it out, every setting takes its default.

  - `content_mode: optional BetaTelemetryDestinationContentMode or null`

    What the exported spans contain. Defaults to `metadata_only` on create.

    On update, `null` sets `metadata_only`.

    - `"metadata_only"`

      The spans contain identifiers, timing, status, token counts, and similar metadata. They don't contain prompt text, completion text, or tool inputs and outputs.

    - `"content"`

      The spans contain the same metadata as `metadata_only`, plus message and tool content.

      An organization with a data-handling restriction, such as under HIPAA, can't choose this mode. The API exports only metadata for such an organization, even to a destination that already has `content`.

  - `enabled: optional boolean`

    Whether the destination receives traces. Defaults to `true` on create. It can't be `null`.

  - `endpoint_url: optional string or null`

    The full URL of your collector's traces endpoint, for a collector that takes traces on a path other than `/v1/traces`. The API posts traces to it exactly as given and appends nothing.

    The rules for the destination's `endpoint_url` also apply to this URL, except that any path is allowed. It must have the same scheme, host, and port as the destination's `endpoint_url`. At most 2,048 characters.

    On create, `null` is the same as leaving it out. On update, `null` removes it, and the API then posts traces to the destination's `endpoint_url` with `/v1/traces` appended. Changing only this URL keeps the registered headers.

    maxLength: 2048

  - `max_content_bytes: optional number or null`

    The maximum number of bytes of content that one exported span can contain, from 1 up to the API's maximum. `null` sets no bound, so only the API's maximum applies.

    On create, leaving it out is the same as `null`. If you send a value above the API's maximum, the error states the maximum.

    format: int32
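
The URL and header rules above can be checked locally before you send a request. This is a minimal sketch: the function names are hypothetical, the IP check is a rough heuristic, and the reserved names are only the examples listed above. The API's own validation remains the authority.

```bash
#!/usr/bin/env bash

# Hypothetical helper: succeeds when a base URL follows the rules above.
valid_endpoint_url() {
  local url="$1" rest authority host
  [ "${#url}" -le 2048 ] || return 1
  case "$url" in
    *\?* | *\#*) return 1 ;;  # no query string or fragment
    */v1/traces) return 1 ;;  # the API appends this path itself
    https://*) ;;
    *) return 1 ;;            # https only
  esac
  rest="${url#https://}"
  authority="${rest%%/*}"
  case "$authority" in
    *@* | \[*) return 1 ;;    # credentials or an IPv6 literal
    *:443) host="${authority%:443}" ;;
    *:*) return 1 ;;          # any port other than 443
    *) host="$authority" ;;
  esac
  case "$host" in
    "" | *:*) return 1 ;;
    *[!0-9.]*) return 0 ;;    # assumption: treat this as a hostname
    *) return 1 ;;            # only digits and dots, so an IPv4 address
  esac
}

# Hypothetical helper: prints where traces go, given the base URL and an
# optional traces.endpoint_url, which is used exactly as given.
traces_url() {
  if [ -n "${2:-}" ]; then
    printf '%s\n' "$2"
  else
    printf '%s/v1/traces\n' "$1"
  fi
}

# Hypothetical helper: succeeds for the reserved names listed above.
reserved_header_name() {
  local name
  # "_" counts as "-".
  name=$(printf '%s' "$1" | tr '_' '-')
  case "$name" in
    host | cookie | user-agent) return 0 ;;
    content-* | proxy-* | x-forwarded-* | anthropic-*) return 0 ;;
    *) return 1 ;;
  esac
}

traces_url "https://gateway.example.com/otlp"
# prints https://gateway.example.com/otlp/v1/traces
```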

### Returns

- `BetaTelemetryDestination object`

  An OpenTelemetry destination: an OTLP/HTTP endpoint, the request headers sent with every delivery to it, what the exported spans contain, and which workspaces it covers. A destination belongs to an organization. A workspace's spans go to every enabled destination that covers it.

  - `type: "telemetry_destination"`

  - `id: string`

    The unique ID of the destination (`tdst_...`).

  - `created_at: string`

    Time the destination was created.

    format: date-time

  - `delivery_health: BetaTelemetryDestinationDeliveryHealth`

    The most recent delivery results for this destination.

    - `traces: BetaTelemetryDestinationSignalDeliveryHealth`

      The most recent results of span deliveries to this destination.

      - `last_error: string or null`

        A message that describes the most recent failed delivery to the destination, or `null` if no delivery has failed yet.

        Examples are `temporary DNS failure`, `TLS failure`, `timeout`, `connection failure`, `invalid address`, `HTTP error (status 503)`, and `redirect (status 301)`. The message is `invalid address` both for a hostname that doesn't exist and for an address that isn't publicly routable. It never contains the endpoint's response body, a header value, a network address, or TLS details.

        `last_error` and `last_error_at` always change together. A later successful delivery doesn't clear them. If `last_success_at` is later than `last_error_at`, a delivery has succeeded since this failure.

        See the [OpenTelemetry export guide](https://platform.claude.com/docs/en/manage-claude/opentelemetry/api?sdk=http#delivery-errors) to learn the likely cause of each error.

      - `last_error_at: string or null`

        Time of the failure that `last_error` describes, or `null` if no delivery has failed yet. Changes together with `last_error`.

        format: date-time

      - `last_success_at: string or null`

        Time of the most recent successful delivery to the destination, or `null` if no delivery has succeeded yet.

        format: date-time

  - `display_name: string or null`

    Human-readable name for the destination, or `null` if none was set.

  - `endpoint_url: string`

    The base URL of the destination's OTLP/HTTP endpoint, exactly as registered.

    The API appends the per-signal path, such as `/v1/traces`, on delivery, unless `traces.endpoint_url` is set.

  - `header_names: array of string`

    Names of the registered request headers. Header values are write-only and are never returned.

  - `state: BetaTelemetryDestinationState`

    Whether the destination receives deliveries.

    - `BetaTelemetryDestinationStateEnabled object`

      The telemetry destination receives the spans of the workspaces that it covers.

      - `type: "enabled"`

    - `BetaTelemetryDestinationStateDisabled object`

      The API doesn't deliver anything to the telemetry destination.

      Spans produced while it is disabled aren't delivered later.

      - `type: "disabled"`

      - `reason: BetaTelemetryDestinationDisabledReason`

        Whether a caller or the API disabled the destination and, when the API did, why. Read-only.

        - `BetaTelemetryDestinationDisabledReasonCaller object`

          A caller disabled the destination with an update that set `state` to `disabled`.

          - `type: "caller"`

        - `BetaTelemetryDestinationDisabledReasonSustainedFailure object`

          The API disabled the destination because deliveries to it kept failing, with no successful delivery in between, for longer than a threshold. Anthropic configures the threshold, and it is not part of this contract. The reason is `invalid_address` instead when the most recent failure was caused by an invalid address.

          - `type: "sustained_failure"`

        - `BetaTelemetryDestinationDisabledReasonInvalidAddress object`

          The API disabled the destination because deliveries to it failed for longer than the `sustained_failure` threshold, and the most recent failure was caused by an invalid address.

          An address is invalid when the DNS answer says that the endpoint's hostname doesn't exist or doesn't have an address, or when the address that the API would connect to isn't publicly routable or is reserved, for example a loopback, link-local, private-network, or cloud-metadata address. The API doesn't connect to such an address, and retries the delivery a bounded number of times, as it does after a timeout.

          A DNS lookup that times out or returns a server failure is a temporary DNS failure, not an invalid address.

          - `type: "invalid_address"`

        - `BetaTelemetryDestinationDisabledReasonRedirect object`

          The API disabled the destination because the endpoint answered a delivery with a 3xx status. Redirects are never followed, and one such answer disables the destination at once.

          - `type: "redirect"`

  - `traces: BetaTelemetryDestinationTraces`

    The destination's settings for the traces it receives.

    - `content_mode: BetaTelemetryDestinationContentMode`

      What the exported spans contain.

      - `"metadata_only"`

        The spans contain identifiers, timing, status, token counts, and similar metadata. They don't contain prompt text, completion text, or tool inputs and outputs.

      - `"content"`

        The spans contain the same metadata as `metadata_only`, plus message and tool content.

        An organization with a data-handling restriction, such as under HIPAA, can't choose this mode. The API exports only metadata for such an organization, even to a destination that already has `content`.

    - `enabled: boolean`

      Whether the destination receives traces. A destination whose `enabled` is `false` keeps its other settings.

    - `endpoint_url: string or null`

      The full URL that the API posts traces to, exactly as registered, or `null` if the destination doesn't have one.

      When it is `null`, the API posts traces to the destination's `endpoint_url` with `/v1/traces` appended.

    - `max_content_bytes: number or null`

      The maximum number of bytes of content that one exported span can contain, or `null` if only the API's maximum applies.

      Content means model prompts and responses, and tool inputs and outputs. The API shortens longer content to this size before it delivers the span. A destination whose `content_mode` is `metadata_only` keeps this value. It applies once `content_mode` is `content`.

      format: int32

  - `updated_at: string`

    Time of the last change to the destination's configuration or state. Changes to `delivery_health` don't change it.

    An update that sets a header value always changes it, even when the value is the same as before. An update that changes the destination's workspace list also changes it, but adding or removing a single workspace outside an update doesn't.

    format: date-time

  - `workspaces: BetaTelemetryDestinationWorkspaces`

    Which of the organization's workspaces the destination covers.

    - `BetaTelemetryDestinationWorkspacesAll object`

      The destination covers every workspace of the organization, including the default workspace, archived workspaces, and workspaces created later. It doesn't have a list.

      - `type: "all"`

    - `BetaTelemetryDestinationWorkspacesInclude object`

      The destination covers the workspaces on its list, and no others.

      - `type: "include"`

    - `BetaTelemetryDestinationWorkspacesExclude object`

      The destination covers every workspace of the organization except the workspaces on its list. A workspace created later is covered until it is added to the list.

      - `type: "exclude"`
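
The returned `workspaces` object carries only `type`, so it can help to work out what an update does to the list. This sketch models the `workspace_ids` rules from the body parameters. The function name, the space-separated lists, and the workspace IDs are hypothetical, and it ignores the 100-ID limit and the archived-workspace rule.

```bash
#!/usr/bin/env bash

# Hypothetical model: list_after_update OLD_TYPE OLD_LIST NEW_TYPE [NEW_IDS]
# Omit NEW_IDS to model leaving workspace_ids out; pass "" for an empty array.
list_after_update() {
  local old_type="$1" old_list="$2" new_type="$3" result="" id
  if [ "$new_type" = all ]; then
    result=""                 # "all" empties the list
  elif [ "$#" -ge 4 ]; then
    for id in $4; do          # replace the list, adding each ID once
      case " $result " in
        *" $id "*) ;;
        *) result="${result:+$result }$id" ;;
      esac
    done
  elif [ "$new_type" = "$old_type" ]; then
    result="$old_list"        # same type and no IDs: unchanged
  fi                          # changed type and no IDs: starts empty
  printf '%s\n' "$result"
}

list_after_update include "wrkspc_a" include "wrkspc_b wrkspc_b wrkspc_c"
# prints wrkspc_b wrkspc_c
```

An empty result means opposite things for the two list types: `include` then covers no workspace, and `exclude` covers every workspace.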

### Example

```bash
curl https://api.anthropic.com/v1/organizations/telemetry_destinations \
    -H 'Content-Type: application/json' \
    -H 'anthropic-version: 2026-10-21' \
    -H "Authorization: Bearer $ANTHROPIC_API_KEY" \
    -d '{
          "endpoint_url": "https://gateway.example.com",
          "workspaces": {
            "type": "all"
          }
        }'
```
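
A request that also sets the optional parameters might look like the sketch below. The function names, the display name, the collector's bearer-token scheme, and the 4,096-byte bound are illustrative assumptions, and the bound is assumed to be within the API's maximum.

```bash
#!/usr/bin/env bash

# Hypothetical helper: create_body COLLECTOR_TOKEN WORKSPACE_ID
# Assumes the token contains no characters that need JSON escaping.
# The display name and the 4096-byte bound are illustrative values.
create_body() {
  cat <<EOF
{
  "endpoint_url": "https://gateway.example.com/otlp",
  "display_name": "Production collector",
  "headers": {"authorization": "Bearer $1"},
  "workspaces": {"type": "include", "workspace_ids": ["$2"]},
  "traces": {"content_mode": "content", "max_content_bytes": 4096}
}
EOF
}

# Hypothetical helper: sends the body on stdin (-d @-), which keeps the
# collector token out of curl's command-line arguments.
create_destination() {
  create_body "$1" "$2" |
    curl https://api.anthropic.com/v1/organizations/telemetry_destinations \
      -H 'Content-Type: application/json' \
      -H 'anthropic-version: 2026-10-21' \
      -H "Authorization: Bearer $ANTHROPIC_API_KEY" \
      -d @-
}
```

With this body, the response lists `authorization` in `header_names` but never returns the token.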

#### Response (200)

```json
{
  "id": "id",
  "created_at": "2019-12-27T18:11:19.117Z",
  "delivery_health": {
    "traces": {
      "last_error": "last_error",
      "last_error_at": "2019-12-27T18:11:19.117Z",
      "last_success_at": "2019-12-27T18:11:19.117Z"
    }
  },
  "display_name": "display_name",
  "endpoint_url": "endpoint_url",
  "header_names": [
    "string"
  ],
  "state": {
    "type": "enabled"
  },
  "traces": {
    "content_mode": "metadata_only",
    "enabled": true,
    "endpoint_url": "endpoint_url",
    "max_content_bytes": 0
  },
  "type": "telemetry_destination",
  "updated_at": "2019-12-27T18:11:19.117Z",
  "workspaces": {
    "type": "all"
  }
}
```

### Example (Claude Platform on AWS)

```bash
curl "https://aws-external-anthropic.$AWS_REGION.api.aws/v1/organizations/telemetry_destinations" \
    -H 'Content-Type: application/json' \
    -H 'anthropic-version: 2026-10-21' \
    --aws-sigv4 "aws:amz:$AWS_REGION:aws-external-anthropic" \
    --user "$AWS_ACCESS_KEY_ID:$AWS_SECRET_ACCESS_KEY" \
    -H "x-amz-security-token: $AWS_SESSION_TOKEN" \
    -H "anthropic-workspace-id: $ANTHROPIC_AWS_WORKSPACE_ID" \
    -d '{
          "endpoint_url": "https://gateway.example.com",
          "workspaces": {
            "type": "all"
          }
        }'
```

### Example (Google Cloud, Anthropic managed)

```bash
curl "https://claude.googleapis.com/v1/projects/$ANTHROPIC_GOOGLE_CLOUD_PROJECT/locations/global/claudeOrganization/invoke/v1/organizations/telemetry_destinations" \
    -H 'Content-Type: application/json' \
    -H 'anthropic-version: 2026-10-21' \
    -H "Authorization: Bearer $(gcloud auth application-default print-access-token)" \
    -d '{
          "endpoint_url": "https://gateway.example.com",
          "workspaces": {
            "type": "all"
          }
        }'
```

## List Telemetry Destinations

**GET** `/v1/organizations/telemetry_destinations`

List the organization's destinations, newest first. You can limit the results to the destinations that cover given workspaces.

See the [OpenTelemetry export guide](https://platform.claude.com/docs/en/manage-claude/opentelemetry/api?sdk=http) to learn more about destinations.

### Query parameters

- `limit: optional number`

  Number of destinations to return per page, between 1 and 1,000. Defaults to 20.

  format: int32

- `page: optional string`

  Opaque cursor from a previous response's `next_page`. Leave it out to get the first page.

- `"workspace_ids[]": optional array of string`

  Return only the destinations that cover at least one of these workspaces (`wrkspc_...`).

  Send at most 100 IDs, as `workspace_ids[]`. A destination covers a workspace when its `workspaces.type` is `all`, when its `include` list has the workspace, or when its `exclude` list doesn't have it. Both enabled and disabled destinations can match. An ID that doesn't belong to one of the organization's workspaces doesn't match any destination, not even one whose type is `all`.
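
The coverage rule and the repeated `workspace_ids[]` parameter can be sketched as follows. The function names and workspace IDs are hypothetical, and `covers` assumes that the workspace belongs to the organization.

```bash
#!/usr/bin/env bash

# Hypothetical model: covers TYPE "SPACE-SEPARATED LIST" WORKSPACE_ID
# Assumes WORKSPACE_ID is one of the organization's workspaces.
covers() {
  local type="$1" list="$2" workspace="$3" listed=no
  case " $list " in *" $workspace "*) listed=yes ;; esac
  case "$type" in
    all) return 0 ;;
    include) [ "$listed" = yes ] ;;
    exclude) [ "$listed" = no ] ;;
    *) return 1 ;;
  esac
}

# Hypothetical helper: list_covering WORKSPACE_ID...
list_covering() {
  local id
  # Swap each ID argument for a --data-urlencode option pair.
  for id in "$@"; do
    set -- "$@" --data-urlencode "workspace_ids[]=$id"
    shift
  done
  # -G sends the pairs as a query string; -g turns off [] URL globbing.
  curl -g -G https://api.anthropic.com/v1/organizations/telemetry_destinations \
    -H 'anthropic-version: 2026-10-21' \
    -H "Authorization: Bearer $ANTHROPIC_API_KEY" \
    "$@"
}

covers exclude "wrkspc_a" wrkspc_b && echo covered  # prints covered
```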

### Headers

- `"anthropic-version": optional string`

  The version of the Claude API you want to use.

  Read more about [versioning and our version history](https://platform.claude.com/docs/en/api/versioning?sdk=http).

- `"anthropic-beta": optional array of AnthropicBeta`

  Optional header to specify the beta version(s) you want to use.

  - `string`

  - `"computer-use-2024-10-22"`

  - `"computer-use-2025-01-24"`

  - `"output-128k-2025-02-19"`

  - `"mcp-client-2025-04-04"`

  - `"mcp-client-2025-11-20"`

  - `"dev-full-thinking-2025-05-14"`

  - `"interleaved-thinking-2025-05-14"`

  - `"code-execution-2025-05-22"`

  - `"context-1m-2025-08-07"`

  - `"context-management-2025-06-27"`

  - `"model-context-window-exceeded-2025-08-26"`

  - `"fast-mode-2026-02-01"`

  - `"output-300k-2026-03-24"`

  - `"user-profiles-2026-03-24"`

  - `"user-profiles-2026-08-18"`

  - `"user-profiles-2026-09-04"`

  - `"advisor-tool-2026-03-01"`

  - `"managed-agents-2026-04-01"`

  - `"dreaming-2026-04-21"`

  - `"thinking-token-count-2026-05-13"`

  - `"server-side-fallback-2026-06-01"`

  - `"server-side-fallback-2026-07-01"`

  - `"fallback-credit-2026-06-01"`

  - `"fallback-credit-2026-07-01"`

  - `"agent-memory-2026-07-22"`

  - `"mid-conversation-tool-changes-2026-07-01"`

  - `"compact-2026-01-12"`

  - `"computer-use-2025-11-24"`

  - `"mcp-tunnels-2026-06-22"`

  - `"structured-outputs-2025-11-13"`

  - `"task-budgets-2026-03-13"`

  - `"thinking-display-updates-2026-08-18"`

  - `"mid-conversation-output-config-2026-07-01"`

  - `"thinking-binding-controls-2026-08-01"`

  - `"mid-conversation-system-clear-at-2026-08-21"`

  - `"compact-2026-09-04"`

  - `"inline-tools-2026-09-15"`

  - `"mcp-client-2026-09-15"`

  - `"ce-plugins-2026-09-01"`

  - `"spend-limit-reads-2026-09-26"`

  - `"telemetry-destinations-2026-08-11"`

  - `"webhooks-2026-10-07"`

  - `"admin-user-sign-out-2026-10-08"`

  - `"message-threads-2026-08-12"`

  - `"analytics-usage-cost-2026-08-24"`

  - `"experimental-claude-tag-2026-10-21"`

  - `"admin-ip-allowlist-2026-10-22"`

  - `"ce-claude-code-managed-settings-2026-10-06"`

  - `"ce-connectors-2026-09-16"`

  - `"ce-project-tags-2026-10-09"`

  - `"efs-2026-10-01"`

  - `"google-managed-data-controls-2026-09-01"`

  - `"mcp-client-2026-11-21"`

  - `"platform-efs-attestation-2026-11-05"`

  - `"resumption-2026-10-08"`

  - `"thinking-display-titles-2026-12-01"`

  - `"user-profiles-billing-2026-10-01"`

### Returns

- `data: array of BetaTelemetryDestination`

  Destinations on this page, newest first.

  - `type: "telemetry_destination"`

  - `id: string`

    The unique ID of the destination (`tdst_...`).

  - `created_at: string`

    Time the destination was created.

    format: date-time

  - `delivery_health: BetaTelemetryDestinationDeliveryHealth`

    The most recent delivery results for this destination.

    - `traces: BetaTelemetryDestinationSignalDeliveryHealth`

      The most recent results of span deliveries to this destination.

      - `last_error: string or null`

        A message that describes the most recent failed delivery to the destination, or `null` if no delivery has failed yet.

        Examples are `temporary DNS failure`, `TLS failure`, `timeout`, `connection failure`, `invalid address`, `HTTP error (status 503)`, and `redirect (status 301)`. The message is `invalid address` both for a hostname that doesn't exist and for an address that isn't publicly routable. It never contains the endpoint's response body, a header value, a network address, or TLS details.

        `last_error` and `last_error_at` always change together. A later successful delivery doesn't clear them. If `last_success_at` is later than `last_error_at`, a delivery has succeeded since this failure.

        See the [OpenTelemetry export guide](https://platform.claude.com/docs/en/manage-claude/opentelemetry/api?sdk=http#delivery-errors) to learn the likely cause of each error.

      - `last_error_at: string or null`

        Time of the failure that `last_error` describes, or `null` if no delivery has failed yet. Changes together with `last_error`.

        format: date-time

      - `last_success_at: string or null`

        Time of the most recent successful delivery to the destination, or `null` if no delivery has succeeded yet.

        format: date-time

  - `display_name: string or null`

    Human-readable name for the destination, or `null` if none was set.

  - `endpoint_url: string`

    The base URL of the destination's OTLP/HTTP endpoint, exactly as registered.

    The API appends the per-signal path, such as `/v1/traces`, on delivery, unless `traces.endpoint_url` is set.

  - `header_names: array of string`

    Names of the registered request headers. Header values are write-only and are never returned.

  - `state: BetaTelemetryDestinationState`

    Whether the destination receives deliveries.

    - `BetaTelemetryDestinationStateEnabled object`

      The telemetry destination receives the spans of the workspaces that it covers.

      - `type: "enabled"`

    - `BetaTelemetryDestinationStateDisabled object`

      The API doesn't deliver anything to the telemetry destination.

      Spans produced while it is disabled aren't delivered later.

      - `type: "disabled"`

      - `reason: BetaTelemetryDestinationDisabledReason`

        Whether a caller or the API disabled the destination and, when the API did, why. Read-only.

        - `BetaTelemetryDestinationDisabledReasonCaller object`

          A caller disabled the destination with an update that set `state` to `disabled`.

          - `type: "caller"`

        - `BetaTelemetryDestinationDisabledReasonSustainedFailure object`

          The API disabled the destination because deliveries to it kept failing, with no successful delivery in between, for longer than a threshold. Anthropic configures the threshold, and it is not part of this contract. The reason is `invalid_address` instead when the most recent failure was caused by an invalid address.

          - `type: "sustained_failure"`

        - `BetaTelemetryDestinationDisabledReasonInvalidAddress object`

          The API disabled the destination because deliveries to it failed for longer than the `sustained_failure` threshold, and the most recent failure was caused by an invalid address.

          An address is invalid when the DNS answer says that the endpoint's hostname doesn't exist or doesn't have an address, or when the address that the API would connect to isn't publicly routable or is reserved, for example a loopback, link-local, private-network, or cloud-metadata address. The API doesn't connect to such an address, and retries the delivery a bounded number of times, as it does after a timeout.

          A DNS lookup that times out or returns a server failure is a temporary DNS failure, not an invalid address.

          - `type: "invalid_address"`

        - `BetaTelemetryDestinationDisabledReasonRedirect object`

          The API disabled the destination because the endpoint answered a delivery with a 3xx status. Redirects are never followed, and one such answer disables the destination at once.

          - `type: "redirect"`

  - `traces: BetaTelemetryDestinationTraces`

    The destination's settings for the traces it receives.

    - `content_mode: BetaTelemetryDestinationContentMode`

      What the exported spans contain.

      - `"metadata_only"`

        The spans contain identifiers, timing, status, token counts, and similar metadata. They don't contain prompt text, completion text, or tool inputs and outputs.

      - `"content"`

        The spans contain the same metadata as `metadata_only`, plus message and tool content.

        An organization with a data-handling restriction, such as under HIPAA, can't choose this mode. The API exports only metadata for such an organization, even to a destination that already has `content`.

    - `enabled: boolean`

      Whether the destination receives traces. A destination whose `enabled` is `false` keeps its other settings.

    - `endpoint_url: string or null`

      The full URL that the API posts traces to, exactly as registered, or `null` if the destination doesn't have one.

      When it is `null`, the API posts traces to the destination's `endpoint_url` with `/v1/traces` appended.

    - `max_content_bytes: number or null`

      The maximum number of bytes of content that one exported span can contain, or `null` if only the API's maximum applies.

      Content means model prompts and responses, and tool inputs and outputs. The API shortens longer content to this size before it delivers the span. A destination whose `content_mode` is `metadata_only` keeps this value. It applies once `content_mode` is `content`.

      format: int32

  - `updated_at: string`

    Time of the last change to the destination's configuration or state. Changes to `delivery_health` don't change it.

    An update that sets a header value always changes it, even when the value is the same as before. An update that changes the destination's workspace list also changes it, but adding or removing a single workspace outside an update doesn't.

    format: date-time

  - `workspaces: BetaTelemetryDestinationWorkspaces`

    Which of the organization's workspaces the destination covers.

    - `BetaTelemetryDestinationWorkspacesAll object`

      The destination covers every workspace of the organization, including the default workspace, archived workspaces, and workspaces created later. It doesn't have a list.

      - `type: "all"`

    - `BetaTelemetryDestinationWorkspacesInclude object`

      The destination covers the workspaces on its list, and no others.

      - `type: "include"`

    - `BetaTelemetryDestinationWorkspacesExclude object`

      The destination covers every workspace of the organization except the workspaces on its list. A workspace created later is covered until it is added to the list.

      - `type: "exclude"`

- `next_page: string or null`

  Cursor for the next page, or `null` on the last page.
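
The three `reason` values that the API sets itself follow a simple order, which this sketch models from the descriptions above. It isn't the API's implementation: the function name, the `yes`/`no` threshold flag, and the `none` result are hypothetical, and the redirect message format is assumed from the `redirect (status 301)` example.

```bash
#!/usr/bin/env bash

# Hypothetical model: disabled_reason LATEST_FAILURE_MESSAGE PAST_THRESHOLD
# PAST_THRESHOLD is "yes" when failures have outlasted the threshold.
disabled_reason() {
  case "$1" in
    # Assumed message format. One 3xx answer is enough to disable.
    "redirect (status 3"*) echo redirect; return 0 ;;
  esac
  if [ "$2" != yes ]; then
    echo none                 # not an API value: still enabled
  elif [ "$1" = "invalid address" ]; then
    echo invalid_address
  else
    echo sustained_failure
  fi
}

disabled_reason "redirect (status 301)" no   # prints redirect
disabled_reason "temporary DNS failure" yes  # prints sustained_failure
```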

### Example

```bash
curl https://api.anthropic.com/v1/organizations/telemetry_destinations \
    -H 'anthropic-version: 2026-10-21' \
    -H "Authorization: Bearer $ANTHROPIC_API_KEY"
```

#### Response (200)

```json
{
  "data": [
    {
      "id": "id",
      "created_at": "2019-12-27T18:11:19.117Z",
      "delivery_health": {
        "traces": {
          "last_error": "last_error",
          "last_error_at": "2019-12-27T18:11:19.117Z",
          "last_success_at": "2019-12-27T18:11:19.117Z"
        }
      },
      "display_name": "display_name",
      "endpoint_url": "endpoint_url",
      "header_names": [
        "string"
      ],
      "state": {
        "type": "enabled"
      },
      "traces": {
        "content_mode": "metadata_only",
        "enabled": true,
        "endpoint_url": "endpoint_url",
        "max_content_bytes": 0
      },
      "type": "telemetry_destination",
      "updated_at": "2019-12-27T18:11:19.117Z",
      "workspaces": {
        "type": "all"
      }
    }
  ],
  "next_page": "next_page"
}
```
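
To read every page, pass `next_page` back as `page` until it is `null`. A minimal sketch follows. The function names and the page size of 5 are hypothetical, and the `sed` extraction assumes that the cursor contains no escaped quotes, so a JSON parser is the sturdier choice.

```bash
#!/usr/bin/env bash

# Hypothetical helper: fetch_page [CURSOR]. No cursor fetches the first page.
fetch_page() {
  curl -fsS -G https://api.anthropic.com/v1/organizations/telemetry_destinations \
    -H 'anthropic-version: 2026-10-21' \
    -H "Authorization: Bearer $ANTHROPIC_API_KEY" \
    --data-urlencode "limit=5" \
    ${1:+--data-urlencode "page=$1"}
}

# Prints next_page from stdin, or nothing when it is null.
# Assumes the cursor contains no escaped quotes.
next_cursor() {
  sed -n 's/.*"next_page" *: *"\([^"]*\)".*/\1/p'
}

# Prints each response body in order, stopping on the last page.
list_all_destinations() {
  local page="" body
  while :; do
    body=$(fetch_page "$page") || return 1
    printf '%s\n' "$body"
    page=$(printf '%s\n' "$body" | next_cursor)
    [ -n "$page" ] || break
  done
}
```

The cursor is opaque, so the loop URL-encodes it and sends it back unchanged.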

### Example (Claude Platform on AWS)

```bash
curl "https://aws-external-anthropic.$AWS_REGION.api.aws/v1/organizations/telemetry_destinations" \
    -H 'anthropic-version: 2026-10-21' \
    --aws-sigv4 "aws:amz:$AWS_REGION:aws-external-anthropic" \
    --user "$AWS_ACCESS_KEY_ID:$AWS_SECRET_ACCESS_KEY" \
    -H "x-amz-security-token: $AWS_SESSION_TOKEN" \
    -H "anthropic-workspace-id: $ANTHROPIC_AWS_WORKSPACE_ID"
```

### Example (Google Cloud, Anthropic managed)

```bash
curl "https://claude.googleapis.com/v1/projects/$ANTHROPIC_GOOGLE_CLOUD_PROJECT/locations/global/claudeOrganization/invoke/v1/organizations/telemetry_destinations" \
    -H 'anthropic-version: 2026-10-21' \
    -H "Authorization: Bearer $(gcloud auth application-default print-access-token)"
```

## Retrieve a Telemetry Destination

**GET** `/v1/organizations/telemetry_destinations/{destination_id}`

Read a destination's configuration, state, and most recent delivery results.

See the [OpenTelemetry export guide](https://platform.claude.com/docs/en/manage-claude/opentelemetry/api?sdk=http#delivery-and-health) to learn how the API delivers spans and when it disables a destination.

### Path parameters

- `destination_id: string`

  ID of the destination (`tdst_...`).

### Headers

- `"anthropic-version": optional string`

  The version of the Claude API you want to use.

  Read more about versioning and our version history [here](https://platform.claude.com/docs/en/api/versioning?sdk=http).

- `"anthropic-beta": optional array of AnthropicBeta`

  Optional header to specify the beta version(s) you want to use.

  - `string`

  - `"computer-use-2024-10-22"`

  - `"computer-use-2025-01-24"`

  - `"output-128k-2025-02-19"`

  - `"mcp-client-2025-04-04"`

  - `"mcp-client-2025-11-20"`

  - `"dev-full-thinking-2025-05-14"`

  - `"interleaved-thinking-2025-05-14"`

  - `"code-execution-2025-05-22"`

  - `"context-1m-2025-08-07"`

  - `"context-management-2025-06-27"`

  - `"model-context-window-exceeded-2025-08-26"`

  - `"fast-mode-2026-02-01"`

  - `"output-300k-2026-03-24"`

  - `"user-profiles-2026-03-24"`

  - `"user-profiles-2026-08-18"`

  - `"user-profiles-2026-09-04"`

  - `"advisor-tool-2026-03-01"`

  - `"managed-agents-2026-04-01"`

  - `"dreaming-2026-04-21"`

  - `"thinking-token-count-2026-05-13"`

  - `"server-side-fallback-2026-06-01"`

  - `"server-side-fallback-2026-07-01"`

  - `"fallback-credit-2026-06-01"`

  - `"fallback-credit-2026-07-01"`

  - `"agent-memory-2026-07-22"`

  - `"mid-conversation-tool-changes-2026-07-01"`

  - `"compact-2026-01-12"`

  - `"computer-use-2025-11-24"`

  - `"mcp-tunnels-2026-06-22"`

  - `"structured-outputs-2025-11-13"`

  - `"task-budgets-2026-03-13"`

  - `"thinking-display-updates-2026-08-18"`

  - `"mid-conversation-output-config-2026-07-01"`

  - `"thinking-binding-controls-2026-08-01"`

  - `"mid-conversation-system-clear-at-2026-08-21"`

  - `"compact-2026-09-04"`

  - `"inline-tools-2026-09-15"`

  - `"mcp-client-2026-09-15"`

  - `"ce-plugins-2026-09-01"`

  - `"spend-limit-reads-2026-09-26"`

  - `"telemetry-destinations-2026-08-11"`

  - `"webhooks-2026-10-07"`

  - `"admin-user-sign-out-2026-10-08"`

  - `"message-threads-2026-08-12"`

  - `"analytics-usage-cost-2026-08-24"`

  - `"experimental-claude-tag-2026-10-21"`

  - `"admin-ip-allowlist-2026-10-22"`

  - `"ce-claude-code-managed-settings-2026-10-06"`

  - `"ce-connectors-2026-09-16"`

  - `"ce-project-tags-2026-10-09"`

  - `"efs-2026-10-01"`

  - `"google-managed-data-controls-2026-09-01"`

  - `"mcp-client-2026-11-21"`

  - `"platform-efs-attestation-2026-11-05"`

  - `"resumption-2026-10-08"`

  - `"thinking-display-titles-2026-12-01"`

  - `"user-profiles-billing-2026-10-01"`

### Returns

- `BetaTelemetryDestination object`

  An OpenTelemetry destination: an OTLP/HTTP endpoint, the request headers sent with every delivery to it, what the exported spans contain, and which workspaces it covers. A destination belongs to an organization. A workspace's spans go to every enabled destination that covers it.

  - `type: "telemetry_destination"`

  - `id: string`

    The unique ID of the destination (`tdst_...`).

  - `created_at: string`

    Time the destination was created.

    format: date-time

  - `delivery_health: BetaTelemetryDestinationDeliveryHealth`

    The most recent delivery results for this destination.

    - `traces: BetaTelemetryDestinationSignalDeliveryHealth`

      The most recent span delivery results for this destination.

      - `last_error: string or null`

        A message that describes the most recent failed delivery to the destination, or `null` if no delivery has failed yet.

        Examples are `temporary DNS failure`, `TLS failure`, `timeout`, `connection failure`, `invalid address`, `HTTP error (status 503)`, and `redirect (status 301)`. The message is `invalid address` both for a hostname that doesn't exist and for an address that isn't publicly routable. It never contains the endpoint's response body, a header value, a network address, or TLS details.

        `last_error` and `last_error_at` always change together. A later successful delivery doesn't clear them. If `last_success_at` is later than `last_error_at`, a delivery has succeeded since this failure.

        See the [OpenTelemetry export guide](https://platform.claude.com/docs/en/manage-claude/opentelemetry/api?sdk=http#delivery-errors) to learn the likely cause of each error.

      - `last_error_at: string or null`

        Time of the failure that `last_error` describes. Changes together with `last_error`. Null until a delivery first fails.

        format: date-time

      - `last_success_at: string or null`

        Time of the most recent successful delivery to the destination, or `null` if no delivery has succeeded yet.

        format: date-time

  - `display_name: string or null`

    Human-readable name for the destination. Null when none was set.

  - `endpoint_url: string`

    The base URL of the destination's OTLP/HTTP endpoint, exactly as registered.

    The API appends the per-signal path, such as `/v1/traces`, on delivery, unless `traces.endpoint_url` is set.

  - `header_names: array of string`

    Names of the registered request headers. Header values are write-only and are never returned.

  - `state: BetaTelemetryDestinationState`

    Whether the destination receives deliveries.

    - `BetaTelemetryDestinationStateEnabled object`

      The telemetry destination receives the spans of the workspaces that it covers.

      - `type: "enabled"`

    - `BetaTelemetryDestinationStateDisabled object`

      The API doesn't deliver anything to the telemetry destination.

      Spans produced while it is disabled aren't delivered later.

      - `type: "disabled"`

      - `reason: BetaTelemetryDestinationDisabledReason`

        Whether a caller or the API disabled the destination and, when the API did, why. Read-only.

        - `BetaTelemetryDestinationDisabledReasonCaller object`

          A caller disabled the destination with an update that set `state` to `disabled`.

          - `type: "caller"`

        - `BetaTelemetryDestinationDisabledReasonSustainedFailure object`

          The API disabled the destination because deliveries to it kept failing, with no successful delivery in between, for longer than a threshold. Anthropic configures the threshold, and it is not part of this contract. If the most recent failed delivery failed with an invalid address, the reason is `invalid_address` instead.

          - `type: "sustained_failure"`

        - `BetaTelemetryDestinationDisabledReasonInvalidAddress object`

          The API disabled the destination because deliveries to it failed for longer than the `sustained_failure` threshold, and the most recent failed delivery failed with an invalid address.

          An address is invalid in two cases: the DNS answer says that the endpoint's hostname doesn't exist or doesn't have an address, or the address that the API would connect to isn't publicly routable or is reserved, such as a loopback, link-local, private-network, or cloud-metadata address. The API doesn't connect to such an address. It retries the delivery a bounded number of times, as it does after a timeout.

          A DNS lookup that times out or hits a server failure counts as a temporary DNS failure, not an invalid address.

          - `type: "invalid_address"`

        - `BetaTelemetryDestinationDisabledReasonRedirect object`

          The API disabled the destination because the endpoint answered a delivery with a 3xx status. Redirects are never followed, and one such answer disables the destination at once.

          - `type: "redirect"`

  - `traces: BetaTelemetryDestinationTraces`

    The destination's settings for the traces it receives.

    - `content_mode: BetaTelemetryDestinationContentMode`

      What the exported spans contain.

      - `"metadata_only"`

        The spans contain identifiers, timing, status, token counts, and similar metadata. They don't contain prompt text, completion text, or tool inputs and outputs.

      - `"content"`

        The spans contain the same metadata as `metadata_only`, plus message and tool content.

        An organization with a data-handling restriction, such as under HIPAA, can't choose this mode. The API exports only metadata for such an organization, even to a destination that already has `content`.

    - `enabled: boolean`

      Whether the destination receives traces. When `enabled` is `false`, the destination keeps its other settings.

    - `endpoint_url: string or null`

      The full URL that the API posts traces to, exactly as registered, or `null` if the destination doesn't have one.

      When it is `null`, the API posts traces to the destination's `endpoint_url` with `/v1/traces` appended.

    - `max_content_bytes: number or null`

      The maximum number of bytes of content that one exported span can contain, or `null` if only the API's maximum applies.

      Content means model prompts and responses, and tool inputs and outputs. The API shortens longer content to this size before it delivers the span. A destination whose `content_mode` is `metadata_only` keeps this value. It applies once `content_mode` is `content`.

      format: int32

  - `updated_at: string`

    Time of the last change to the destination's configuration or state. Changes to `delivery_health` don't change it.

    An update that sets a header value always changes it, even when the value is the same as before. Adding a single workspace to the destination's list, or removing one from it, doesn't change it, but an update request that changes the list does.

    format: date-time

  - `workspaces: BetaTelemetryDestinationWorkspaces`

    Which of the organization's workspaces the destination covers.

    - `BetaTelemetryDestinationWorkspacesAll object`

      The destination covers every workspace of the organization, including the default workspace, archived workspaces, and workspaces created later. It doesn't have a list.

      - `type: "all"`

    - `BetaTelemetryDestinationWorkspacesInclude object`

      The destination covers the workspaces on its list, and no others.

      - `type: "include"`

    - `BetaTelemetryDestinationWorkspacesExclude object`

      The destination covers every workspace of the organization except the workspaces on its list. A workspace created later is covered until it is added to the list.

      - `type: "exclude"`
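
The `state`, `traces.enabled`, and `workspaces` fields together determine whether a workspace's spans reach a destination. The sketch below combines those rules as described above. The `receives_spans` function and the workspace IDs are hypothetical, and it assumes that you pass the destination's workspace list separately, because the object doesn't contain it.

```bash
# Hypothetical helper. Exits 0 when the workspace's spans go to the destination.
# Usage: receives_spans STATE TRACES_ENABLED SCOPE WORKSPACE_ID [LISTED_ID...]
receives_spans() {
  local state=$1 traces_enabled=$2 scope=$3 workspace=$4 listed=no id
  shift 4
  # A disabled destination, or one with traces turned off, receives no spans.
  if [ "$state" != enabled ] || [ "$traces_enabled" != true ]; then
    return 1
  fi
  # Check whether the workspace is on the destination's list.
  for id in "$@"; do
    if [ "$id" = "$workspace" ]; then listed=yes; fi
  done
  case $scope in
    all) return 0 ;;                  # no list: every workspace is covered
    include) [ "$listed" = yes ] ;;   # only listed workspaces
    exclude) [ "$listed" = no ] ;;    # every workspace that isn't listed
    *) return 2 ;;                    # unrecognized scope type
  esac
}

# A new workspace (hypothetical ID) is covered until it is added to an exclude list.
receives_spans enabled true exclude wrkspc_new wrkspc_a && echo covered   # prints "covered"
```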

### Example

```bash
curl https://api.anthropic.com/v1/organizations/telemetry_destinations/$DESTINATION_ID \
    -H 'anthropic-version: 2026-10-21' \
    -H "Authorization: Bearer $ANTHROPIC_API_KEY"
```

#### Response (200)

```json
{
  "id": "id",
  "created_at": "2019-12-27T18:11:19.117Z",
  "delivery_health": {
    "traces": {
      "last_error": "last_error",
      "last_error_at": "2019-12-27T18:11:19.117Z",
      "last_success_at": "2019-12-27T18:11:19.117Z"
    }
  },
  "display_name": "display_name",
  "endpoint_url": "endpoint_url",
  "header_names": [
    "string"
  ],
  "state": {
    "type": "enabled"
  },
  "traces": {
    "content_mode": "metadata_only",
    "enabled": true,
    "endpoint_url": "endpoint_url",
    "max_content_bytes": 0
  },
  "type": "telemetry_destination",
  "updated_at": "2019-12-27T18:11:19.117Z",
  "workspaces": {
    "type": "all"
  }
}
```
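
Because a successful delivery doesn't clear `last_error`, a non-null error alone doesn't mean that the destination is failing now. The sketch below compares the two timestamps instead. The `delivery_status` function and its labels are hypothetical, and it assumes that both timestamps use the same UTC format as the response above, so that string order matches time order.

```bash
# Hypothetical helper. Pass the literal word "null" for a null field.
# Usage: delivery_status LAST_SUCCESS_AT LAST_ERROR_AT
delivery_status() {
  local success=$1 error=$2
  if [ "$error" = null ]; then
    # No delivery has failed yet.
    if [ "$success" = null ]; then echo "no results yet"; else echo "healthy"; fi
  elif [ "$success" != null ] && [ "$success" \> "$error" ]; then
    # Assumption: identically formatted UTC timestamps sort chronologically as strings.
    echo "recovered"
  else
    echo "no success since last error"
  fi
}

delivery_status 2019-12-27T18:20:00.000Z 2019-12-27T18:11:19.117Z   # prints "recovered"
```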

### Example (Claude Platform on AWS)

```bash
curl https://aws-external-anthropic.$AWS_REGION.api.aws/v1/organizations/telemetry_destinations/$DESTINATION_ID \
    -H 'anthropic-version: 2026-10-21' \
    --aws-sigv4 "aws:amz:$AWS_REGION:aws-external-anthropic" \
    --user "$AWS_ACCESS_KEY_ID:$AWS_SECRET_ACCESS_KEY" \
    -H "x-amz-security-token: $AWS_SESSION_TOKEN" \
    -H "anthropic-workspace-id: $ANTHROPIC_AWS_WORKSPACE_ID"
```

### Example (Google Cloud, Anthropic managed)

```bash
curl https://claude.googleapis.com/v1/projects/$ANTHROPIC_GOOGLE_CLOUD_PROJECT/locations/global/claudeOrganization/invoke/v1/organizations/telemetry_destinations/$DESTINATION_ID \
    -H 'anthropic-version: 2026-10-21' \
    -H "Authorization: Bearer $(gcloud auth application-default print-access-token)"
```
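
### Example (check why a destination is disabled)

This sketch retrieves a destination and branches on `state.reason.type`. The `explain_state` function is hypothetical, the printed next steps are suggestions rather than API output, and the `sed` pattern assumes that `type` is the first key of `reason`.

```bash
# Hypothetical helper. Usage: explain_state DESTINATION_ID
explain_state() {
  local body reason
  body=$(curl -sS --fail "https://api.anthropic.com/v1/organizations/telemetry_destinations/$1" \
      -H 'anthropic-version: 2026-10-21' \
      -H "Authorization: Bearer $ANTHROPIC_API_KEY") || return 1
  # Remove spaces and newlines, then extract reason.type.
  # Assumption: "type" is the first key inside "reason".
  reason=$(printf '%s' "$body" | tr -d ' \n' | sed -n 's/.*"reason":{"type":"\([a-z_]*\)".*/\1/p')
  case $reason in
    "") echo "no disabled reason found" ;;
    caller) echo "disabled by an update request" ;;
    sustained_failure) echo "check last_error and the collector" ;;
    invalid_address) echo "check DNS and that the address is publicly routable" ;;
    redirect) echo "register the URL that answers without a redirect" ;;
    *) echo "unrecognized reason: $reason" ;;
  esac
}
```

Spans produced while the destination is disabled aren't delivered later, so it is worth fixing the cause and enabling the destination again promptly.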

## Update a Telemetry Destination

**POST** `/v1/organizations/telemetry_destinations/{destination_id}`

Change a telemetry destination's settings, its state, or which workspaces it covers.

Send at least one field. Omitted fields keep their stored values, with one exception: changing the endpoint's hostname or port removes the registered headers. Only `display_name`, `traces`, `traces.endpoint_url`, `traces.content_mode`, `traces.max_content_bytes`, and individual `headers` values accept `null`.

If another request changes the destination while the update runs, the API returns a 409 `conflict_error`. Read the destination again, then retry the update.
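
One way to handle the conflict is a read, build, and update loop. This is a minimal sketch: the function names are hypothetical, and the three attempts and the linear delay are arbitrary choices, not API requirements.

```bash
# Hypothetical helper. BUILD_BODY reads the current destination JSON on stdin
# and prints the update body. Usage: update_with_retry DESTINATION_ID BUILD_BODY
update_with_retry() {
  local url="https://api.anthropic.com/v1/organizations/telemetry_destinations/$1"
  local build_body=$2 attempt current body code
  for attempt in 1 2 3; do   # assumption: three attempts are enough
    # Read the destination again before every attempt.
    current=$(curl -sS --fail "$url" \
        -H 'anthropic-version: 2026-10-21' \
        -H "Authorization: Bearer $ANTHROPIC_API_KEY") || return 1
    body=$(printf '%s' "$current" | "$build_body") || return 1
    # Send the update and keep only the HTTP status code.
    code=$(curl -sS -o /dev/null -w '%{http_code}' "$url" \
        -H 'Content-Type: application/json' \
        -H 'anthropic-version: 2026-10-21' \
        -H "Authorization: Bearer $ANTHROPIC_API_KEY" \
        -d "$body") || return 1
    case $code in
      2??) return 0 ;;
      409) sleep "$attempt" ;;   # conflict_error: wait, then read again
      *) echo "update failed with HTTP $code" >&2; return 1 ;;
    esac
  done
  echo "still conflicting after 3 attempts" >&2
  return 1
}

# Hypothetical body builder that discards the current state and disables the destination.
disable_body() {
  cat >/dev/null
  echo '{"state": {"type": "disabled"}}'
}
```

Call it as `update_with_retry "$DESTINATION_ID" disable_body`. Building the body inside the loop lets each retry take the other request's change into account.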

See the [OpenTelemetry export guide](https://platform.claude.com/docs/en/manage-claude/opentelemetry/api?sdk=http#delivery-and-health) to learn more about changing a destination.

### Path parameters

- `destination_id: string`

  ID of the destination (`tdst_...`).

### Headers

- `"anthropic-version": optional string`

  The version of the Claude API you want to use.

  Read more about versioning and our version history [here](https://platform.claude.com/docs/en/api/versioning?sdk=http).

- `"anthropic-beta": optional array of AnthropicBeta`

  Optional header to specify the beta version(s) you want to use.

  - `string`

  - `"computer-use-2024-10-22"`

  - `"computer-use-2025-01-24"`

  - `"output-128k-2025-02-19"`

  - `"mcp-client-2025-04-04"`

  - `"mcp-client-2025-11-20"`

  - `"dev-full-thinking-2025-05-14"`

  - `"interleaved-thinking-2025-05-14"`

  - `"code-execution-2025-05-22"`

  - `"context-1m-2025-08-07"`

  - `"context-management-2025-06-27"`

  - `"model-context-window-exceeded-2025-08-26"`

  - `"fast-mode-2026-02-01"`

  - `"output-300k-2026-03-24"`

  - `"user-profiles-2026-03-24"`

  - `"user-profiles-2026-08-18"`

  - `"user-profiles-2026-09-04"`

  - `"advisor-tool-2026-03-01"`

  - `"managed-agents-2026-04-01"`

  - `"dreaming-2026-04-21"`

  - `"thinking-token-count-2026-05-13"`

  - `"server-side-fallback-2026-06-01"`

  - `"server-side-fallback-2026-07-01"`

  - `"fallback-credit-2026-06-01"`

  - `"fallback-credit-2026-07-01"`

  - `"agent-memory-2026-07-22"`

  - `"mid-conversation-tool-changes-2026-07-01"`

  - `"compact-2026-01-12"`

  - `"computer-use-2025-11-24"`

  - `"mcp-tunnels-2026-06-22"`

  - `"structured-outputs-2025-11-13"`

  - `"task-budgets-2026-03-13"`

  - `"thinking-display-updates-2026-08-18"`

  - `"mid-conversation-output-config-2026-07-01"`

  - `"thinking-binding-controls-2026-08-01"`

  - `"mid-conversation-system-clear-at-2026-08-21"`

  - `"compact-2026-09-04"`

  - `"inline-tools-2026-09-15"`

  - `"mcp-client-2026-09-15"`

  - `"ce-plugins-2026-09-01"`

  - `"spend-limit-reads-2026-09-26"`

  - `"telemetry-destinations-2026-08-11"`

  - `"webhooks-2026-10-07"`

  - `"admin-user-sign-out-2026-10-08"`

  - `"message-threads-2026-08-12"`

  - `"analytics-usage-cost-2026-08-24"`

  - `"experimental-claude-tag-2026-10-21"`

  - `"admin-ip-allowlist-2026-10-22"`

  - `"ce-claude-code-managed-settings-2026-10-06"`

  - `"ce-connectors-2026-09-16"`

  - `"ce-project-tags-2026-10-09"`

  - `"efs-2026-10-01"`

  - `"google-managed-data-controls-2026-09-01"`

  - `"mcp-client-2026-11-21"`

  - `"platform-efs-attestation-2026-11-05"`

  - `"resumption-2026-10-08"`

  - `"thinking-display-titles-2026-12-01"`

  - `"user-profiles-billing-2026-10-01"`

### Body parameters

- `display_name: optional string or null`

  New human-readable name, 1 to 255 characters. Null clears it.

- `endpoint_url: optional string`

  The new base URL of the destination's OTLP/HTTP endpoint. The same rules as on create apply.

  A change of hostname or port first removes every registered header, so send the headers for the new endpoint in the same request. When the destination has a `traces.endpoint_url`, such a change must also set `traces.endpoint_url` to a URL with the new hostname and port, or to `null`. A change of the path alone keeps the headers.

  maxLength: 2048

- `headers: optional map[string] or null`

  Headers to set or remove. The API merges them into the destination's headers by name.

  Names compare case-insensitively. A string value sets or replaces that header. A `null` value removes it. Headers that you omit don't change. The field itself can't be `null`.

  A request that sets a header value must also include `endpoint_url`. The current URL is accepted.

  The resulting set must stay within the same limits as on create. When the request sets a value, each stored value that it doesn't set counts as 4,096 bytes toward the 16,384-byte limit, because you can't read its real length. Four such values fill the limit (4 × 4,096 = 16,384). To change one header of a destination that has four or more other headers, send the values of the others again in the same request.

- `state: optional BetaTelemetryDestinationStateParams`

  Whether the destination receives deliveries after the update. The field can't be `null`.

  - `BetaTelemetryDestinationStateEnabledParams object`

    Start deliveries to the telemetry destination again.

    This doesn't reset `delivery_health`.

    - `type: "enabled"`

  - `BetaTelemetryDestinationStateDisabledParams object`

    Stop deliveries to the telemetry destination.

    Spans produced while it is disabled aren't delivered later. A destination that is already disabled keeps its `reason`.

    - `type: "disabled"`

- `traces: optional BetaTelemetryDestinationTracesParams or null`

  The traces settings to change. Omitted settings keep their stored values.

  `null` sets every traces setting to its create default.

  - `content_mode: optional BetaTelemetryDestinationContentMode or null`

    What the exported spans contain. Defaults to `metadata_only` on create.

    On update, `null` sets `metadata_only`.

    - `"metadata_only"`

      The spans contain identifiers, timing, status, token counts, and similar metadata. They don't contain prompt text, completion text, or tool inputs and outputs.

    - `"content"`

      The spans contain the same metadata as `metadata_only`, plus message and tool content.

      An organization with a data-handling restriction, such as under HIPAA, can't choose this mode. The API exports only metadata for such an organization, even to a destination that already has `content`.

  - `enabled: optional boolean`

    Whether the destination receives traces. Defaults to `true` on create. The field can't be `null`.

  - `endpoint_url: optional string or null`

    The full URL of your collector's traces endpoint, for a collector that takes traces on a path other than `/v1/traces`. The API posts traces to it exactly as given and appends nothing.

    The same rules as for the destination's `endpoint_url` apply, except that any path is allowed. It must have the same scheme, host, and port as the destination's `endpoint_url`. At most 2,048 characters.

    On create, `null` is the same as leaving it out. On update, `null` removes it. The API then posts traces to the destination's `endpoint_url` with `/v1/traces` appended. A change of this URL alone keeps the registered headers.

    maxLength: 2048

  - `max_content_bytes: optional number or null`

    The maximum number of bytes of content that one exported span can contain, from 1 up to the API's maximum. `null` sets no bound, so only the API's maximum applies.

    On create, leaving it out is the same as `null`. The error for a value above the maximum states the maximum.

    format: int32

- `workspaces: optional BetaTelemetryDestinationWorkspacesParams`

  The new workspace scope, in the same form as on create. The field can't be `null`.

  The API refuses an update that changes the type or sends `workspace_ids` while the destination's list has more than 750 workspaces.

  - `BetaTelemetryDestinationWorkspacesAllParams object`

    Cover every workspace of the organization. Doesn't take `workspace_ids`.

    An update that sets `all` empties the destination's workspace list.

    - `type: "all"`

  - `BetaTelemetryDestinationWorkspacesIncludeParams object`

    Cover only the workspaces on the list.

    - `type: "include"`

    - `workspace_ids: optional array of string`

      The IDs of the workspaces on the destination's list (`wrkspc_...`). At most 100 per request.

      On create, these workspaces become the destination's list. If you leave `workspace_ids` out, the list starts empty. If the API refuses one of the IDs, it doesn't create the destination.

      On update, `workspace_ids` replaces the whole list. A workspace that stays on the list keeps its entry and its `created_at`. An empty array empties the list.

      If you leave `workspace_ids` out and the type stays the same, the list doesn't change. If you leave it out and the type changes, the new list starts empty. After a change to `include` without `workspace_ids`, the destination doesn't cover any workspace until one is added. After a change to `exclude` without `workspace_ids`, it covers every workspace.

      An ID sent more than once is added once. An archived workspace can't be added to a list. An update can keep an archived workspace that is already on the list.

  - `BetaTelemetryDestinationWorkspacesExcludeParams object`

    Cover every workspace of the organization except the workspaces on the list.

    - `type: "exclude"`

    - `workspace_ids: optional array of string`

      The IDs of the workspaces on the destination's list (`wrkspc_...`). At most 100 per request.

      On create, these workspaces become the destination's list. If you leave `workspace_ids` out, the list starts empty. If the API refuses one of the IDs, it doesn't create the destination.

      On update, `workspace_ids` replaces the whole list. A workspace that stays on the list keeps its entry and its `created_at`. An empty array empties the list.

      If you leave `workspace_ids` out and the type stays the same, the list doesn't change. If you leave it out and the type changes, the new list starts empty. After a change to `include` without `workspace_ids`, the destination doesn't cover any workspace until one is added. After a change to `exclude` without `workspace_ids`, it covers every workspace.

      An ID sent more than once is added once. An archived workspace can't be added to a list. An update can keep an archived workspace that is already on the list.
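
The size rule for `headers` can be estimated before you send an update. Header names and values together count toward the 16,384-byte limit; the rules on create are authoritative. The function names, header names, and header values are hypothetical.

```bash
# Hypothetical helper. Usage: header_bytes UNSENT_COUNT [NAME_OR_VALUE...]
# UNSENT_COUNT is the number of stored values that the request leaves in place.
# Pass every header name in the resulting set and every value that the request sends.
header_bytes() {
  local total=$(( $1 * 4096 )) value   # each unsent stored value counts as 4,096 bytes
  shift
  for value in "$@"; do
    # Names and sent values count as their byte length.
    total=$(( total + $(printf '%s' "$value" | wc -c) ))
  done
  echo "$total"
}

# Exits 0 when the estimate is within the 16,384-byte limit.
fits_header_limit() {
  [ "$(header_bytes "$@")" -le 16384 ]
}

header_bytes 3 x-a x-b x-c authorization new-token               # 12319: within the limit
header_bytes 4 x-a x-b x-c x-d authorization new-token           # 16418: over the limit
header_bytes 0 x-a a x-b b x-c c x-d d authorization new-token   # 38: the four other values are sent again
```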

### Returns

- `BetaTelemetryDestination object`

  An OpenTelemetry destination: an OTLP/HTTP endpoint, the request headers sent with every delivery to it, what the exported spans contain, and which workspaces it covers. A destination belongs to an organization. A workspace's spans go to every enabled destination that covers it.

  - `type: "telemetry_destination"`

  - `id: string`

    The unique ID of the destination (`tdst_...`).

  - `created_at: string`

    Time the destination was created.

    format: date-time

  - `delivery_health: BetaTelemetryDestinationDeliveryHealth`

    The most recent delivery results for this destination.

    - `traces: BetaTelemetryDestinationSignalDeliveryHealth`

      The most recent span delivery results for this destination.

      - `last_error: string or null`

        A message that describes the most recent failed delivery to the destination, or `null` if no delivery has failed yet.

        Examples are `temporary DNS failure`, `TLS failure`, `timeout`, `connection failure`, `invalid address`, `HTTP error (status 503)`, and `redirect (status 301)`. The message is `invalid address` both for a hostname that doesn't exist and for an address that isn't publicly routable. It never contains the endpoint's response body, a header value, a network address, or TLS details.

        `last_error` and `last_error_at` always change together. A later successful delivery doesn't clear them. If `last_success_at` is later than `last_error_at`, a delivery has succeeded since this failure.

        See the [OpenTelemetry export guide](https://platform.claude.com/docs/en/manage-claude/opentelemetry/api?sdk=http#delivery-errors) to learn the likely cause of each error.

      - `last_error_at: string or null`

        Time of the failure that `last_error` describes. Changes together with `last_error`. Null until a delivery first fails.

        format: date-time

      - `last_success_at: string or null`

        Time of the most recent successful delivery to the destination, or `null` if no delivery has succeeded yet.

        format: date-time

  - `display_name: string or null`

    Human-readable name for the destination. Null when none was set.

  - `endpoint_url: string`

    The base URL of the destination's OTLP/HTTP endpoint, exactly as registered.

    The API appends the per-signal path, such as `/v1/traces`, on delivery, unless `traces.endpoint_url` is set.

  - `header_names: array of string`

    Names of the registered request headers. Header values are write-only and are never returned.

  - `state: BetaTelemetryDestinationState`

    Whether the destination receives deliveries.

    - `BetaTelemetryDestinationStateEnabled object`

      The telemetry destination receives the spans of the workspaces that it covers.

      - `type: "enabled"`

    - `BetaTelemetryDestinationStateDisabled object`

      The API doesn't deliver anything to the telemetry destination.

      Spans produced while it is disabled aren't delivered later.

      - `type: "disabled"`

      - `reason: BetaTelemetryDestinationDisabledReason`

        Whether a caller or the API disabled the destination and, when the API did, why. Read-only.

        - `BetaTelemetryDestinationDisabledReasonCaller object`

          A caller disabled the destination with an update that set `state` to `disabled`.

          - `type: "caller"`

        - `BetaTelemetryDestinationDisabledReasonSustainedFailure object`

          The API disabled the destination because deliveries to it kept failing, with no successful delivery in between, for longer than a threshold. Anthropic configures the threshold, and it is not part of this contract. If the most recent failed delivery failed with an invalid address, the reason is `invalid_address` instead.

          - `type: "sustained_failure"`

        - `BetaTelemetryDestinationDisabledReasonInvalidAddress object`

          The API disabled the destination because deliveries to it failed for longer than the `sustained_failure` threshold, and the most recent failed delivery failed with an invalid address.

          An address is invalid in two cases: the DNS answer says that the endpoint's hostname doesn't exist or doesn't have an address, or the address that the API would connect to isn't publicly routable or is reserved, such as a loopback, link-local, private-network, or cloud-metadata address. The API doesn't connect to such an address. It retries the delivery a bounded number of times, as it does after a timeout.

          A DNS lookup that times out or hits a server failure counts as a temporary DNS failure, not an invalid address.

          - `type: "invalid_address"`

        - `BetaTelemetryDestinationDisabledReasonRedirect object`

          The API disabled the destination because the endpoint answered a delivery with a 3xx status. Redirects are never followed, and one such answer disables the destination at once.

          - `type: "redirect"`

  - `traces: BetaTelemetryDestinationTraces`

    The destination's settings for the traces it receives.

    - `content_mode: BetaTelemetryDestinationContentMode`

      What the exported spans contain.

      - `"metadata_only"`

        The spans contain identifiers, timing, status, token counts, and similar metadata. They don't contain prompt text, completion text, or tool inputs and outputs.

      - `"content"`

        The spans contain the same metadata as `metadata_only`, plus message and tool content.

        An organization with a data-handling restriction, such as under HIPAA, can't choose this mode. The API exports only metadata for such an organization, even to a destination that already has `content`.

    - `enabled: boolean`

      Whether the destination receives traces. When `enabled` is `false`, the destination keeps its other settings.

    - `endpoint_url: string or null`

      The full URL that the API posts traces to, exactly as registered, or `null` if the destination doesn't have one.

      When it is `null`, the API posts traces to the destination's `endpoint_url` with `/v1/traces` appended.

    - `max_content_bytes: number or null`

      The maximum number of bytes of content that one exported span can contain, or `null` if only the API's maximum applies.

      Content means model prompts and responses, and tool inputs and outputs. The API shortens longer content to this size before it delivers the span. A destination whose `content_mode` is `metadata_only` keeps this value. It applies once `content_mode` is `content`.

      format: int32

  - `updated_at: string`

    Time of the last change to the destination's configuration or state. Changes to `delivery_health` don't change it.

    An update that sets a header value always changes it, even when the value is the same as before. Adding a single workspace to the destination's list, or removing one from it, doesn't change it, but an update request that changes the list does.

    format: date-time

  - `workspaces: BetaTelemetryDestinationWorkspaces`

    Which of the organization's workspaces the destination covers.

    - `BetaTelemetryDestinationWorkspacesAll object`

      The destination covers every workspace of the organization, including the default workspace, archived workspaces, and workspaces created later. It doesn't have a list.

      - `type: "all"`

    - `BetaTelemetryDestinationWorkspacesInclude object`

      The destination covers the workspaces on its list, and no others.

      - `type: "include"`

    - `BetaTelemetryDestinationWorkspacesExclude object`

      The destination covers every workspace of the organization except the workspaces on its list. A workspace created later is covered until it is added to the list.

      - `type: "exclude"`
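
To confirm where traces go after an update, combine `endpoint_url` and `traces.endpoint_url` from the returned object. This is a minimal sketch: the `traces_url` function and the URLs are hypothetical.

```bash
# Hypothetical helper. Pass the literal word "null" for a null field.
# Usage: traces_url ENDPOINT_URL TRACES_ENDPOINT_URL
traces_url() {
  if [ "$2" != null ]; then
    printf '%s\n' "$2"                 # used exactly as registered, nothing appended
  else
    printf '%s/v1/traces\n' "$1"
  fi
}

traces_url https://otel.example.com null
# https://otel.example.com/v1/traces
traces_url https://otel.example.com https://otel.example.com/ingest/spans
# https://otel.example.com/ingest/spans
```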

### Example

```bash
curl https://api.anthropic.com/v1/organizations/telemetry_destinations/$DESTINATION_ID \
    -H 'Content-Type: application/json' \
    -H 'anthropic-version: 2026-10-21' \
    -H "Authorization: Bearer $ANTHROPIC_API_KEY" \
    -d '{}'
```

#### Response (200)

```json
{
  "id": "id",
  "created_at": "2019-12-27T18:11:19.117Z",
  "delivery_health": {
    "traces": {
      "last_error": "last_error",
      "last_error_at": "2019-12-27T18:11:19.117Z",
      "last_success_at": "2019-12-27T18:11:19.117Z"
    }
  },
  "display_name": "display_name",
  "endpoint_url": "endpoint_url",
  "header_names": [
    "string"
  ],
  "state": {
    "type": "enabled"
  },
  "traces": {
    "content_mode": "metadata_only",
    "enabled": true,
    "endpoint_url": "endpoint_url",
    "max_content_bytes": 0
  },
  "type": "telemetry_destination",
  "updated_at": "2019-12-27T18:11:19.117Z",
  "workspaces": {
    "type": "all"
  }
}
```
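
### Example (move to a new hostname)

A change of hostname or port removes the registered headers and requires a new value for an existing `traces.endpoint_url`, so this sketch sends all three fields in one request. The `move_destination` function and the `x-collector-token` header are hypothetical, and the sketch assumes that the URL and token need no JSON escaping.

```bash
# Hypothetical helper. Usage: move_destination DESTINATION_ID NEW_URL TOKEN
move_destination() {
  local body
  # x-collector-token is a hypothetical header that the new collector expects.
  # Setting traces.endpoint_url to null sends traces to NEW_URL plus /v1/traces.
  # Assumption: NEW_URL and TOKEN contain no quotes or backslashes.
  body=$(printf '{"endpoint_url": "%s", "headers": {"x-collector-token": "%s"}, "traces": {"endpoint_url": null}}' "$2" "$3")
  curl -sS --fail "https://api.anthropic.com/v1/organizations/telemetry_destinations/$1" \
      -H 'Content-Type: application/json' \
      -H 'anthropic-version: 2026-10-21' \
      -H "Authorization: Bearer $ANTHROPIC_API_KEY" \
      -d "$body"
}
```

If the new collector takes traces on another path, set `traces.endpoint_url` to a URL with the new hostname and port instead of `null`.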

### Example (Claude Platform on AWS)

```bash
curl https://aws-external-anthropic.$AWS_REGION.api.aws/v1/organizations/telemetry_destinations/$DESTINATION_ID \
    -H 'Content-Type: application/json' \
    -H 'anthropic-version: 2026-10-21' \
    --aws-sigv4 "aws:amz:$AWS_REGION:aws-external-anthropic" \
    --user "$AWS_ACCESS_KEY_ID:$AWS_SECRET_ACCESS_KEY" \
    -H "x-amz-security-token: $AWS_SESSION_TOKEN" \
    -H "anthropic-workspace-id: $ANTHROPIC_AWS_WORKSPACE_ID" \
    -d '{}'
```

### Example (Google Cloud, Anthropic managed)

```bash
curl https://claude.googleapis.com/v1/projects/$ANTHROPIC_GOOGLE_CLOUD_PROJECT/locations/global/claudeOrganization/invoke/v1/organizations/telemetry_destinations/$DESTINATION_ID \
    -H 'Content-Type: application/json' \
    -H 'anthropic-version: 2026-10-21' \
    -H "Authorization: Bearer $(gcloud auth application-default print-access-token)" \
    -d '{}'
```

## Delete a Telemetry Destination

**DELETE** `/v1/organizations/telemetry_destinations/{destination_id}`

Delete a destination and its workspace list.

The API stops sending spans to the destination. Spans from the workspaces it covered still go to any other destinations that cover those workspaces. A deleted destination can't be read, listed, or restored.

See the [OpenTelemetry export guide](https://platform.claude.com/docs/en/manage-claude/opentelemetry/api?sdk=http#delivery-and-health) to learn more about managing a destination.
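
Because a deleted destination can't be restored, you might save a copy of its settings first. This is a minimal sketch. The helper name `save_and_delete` is hypothetical, and the sketch assumes that a `GET` request on the same path returns the destination object.

```bash
# Hypothetical helper: save_and_delete DESTINATION_ID
# Writes the destination to DESTINATION_ID.json, then deletes it.
save_and_delete() {
  url="https://api.anthropic.com/v1/organizations/telemetry_destinations/$1"

  # Assumption: GET on this path returns the destination object.
  # If the read fails, stop without deleting.
  curl -fsS "$url" \
    -H 'anthropic-version: 2026-10-21' \
    -H "Authorization: Bearer $ANTHROPIC_API_KEY" > "$1.json" || return 1

  curl -fsS "$url" \
    -X DELETE \
    -H 'anthropic-version: 2026-10-21' \
    -H "Authorization: Bearer $ANTHROPIC_API_KEY"
}

# Usage: save_and_delete "$DESTINATION_ID"
```

The saved copy is incomplete: it holds header names but not header values, which are write-only, and the documented `workspaces` object holds only its `type`.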

### Path parameters

- `destination_id: string`

  ID of the destination (`tdst_...`).

### Headers

- `"anthropic-version": optional string`

  The version of the Claude API you want to use.

  Read more about versioning and our version history [here](https://platform.claude.com/docs/en/api/versioning?sdk=http).

- `"anthropic-beta": optional array of AnthropicBeta`

  Optional header to specify the beta version(s) you want to use.

  - `string`

  - `"computer-use-2024-10-22"`

  - `"computer-use-2025-01-24"`

  - `"output-128k-2025-02-19"`

  - `"mcp-client-2025-04-04"`

  - `"mcp-client-2025-11-20"`

  - `"dev-full-thinking-2025-05-14"`

  - `"interleaved-thinking-2025-05-14"`

  - `"code-execution-2025-05-22"`

  - `"context-1m-2025-08-07"`

  - `"context-management-2025-06-27"`

  - `"model-context-window-exceeded-2025-08-26"`

  - `"fast-mode-2026-02-01"`

  - `"output-300k-2026-03-24"`

  - `"user-profiles-2026-03-24"`

  - `"user-profiles-2026-08-18"`

  - `"user-profiles-2026-09-04"`

  - `"advisor-tool-2026-03-01"`

  - `"managed-agents-2026-04-01"`

  - `"dreaming-2026-04-21"`

  - `"thinking-token-count-2026-05-13"`

  - `"server-side-fallback-2026-06-01"`

  - `"server-side-fallback-2026-07-01"`

  - `"fallback-credit-2026-06-01"`

  - `"fallback-credit-2026-07-01"`

  - `"agent-memory-2026-07-22"`

  - `"mid-conversation-tool-changes-2026-07-01"`

  - `"compact-2026-01-12"`

  - `"computer-use-2025-11-24"`

  - `"mcp-tunnels-2026-06-22"`

  - `"structured-outputs-2025-11-13"`

  - `"task-budgets-2026-03-13"`

  - `"thinking-display-updates-2026-08-18"`

  - `"mid-conversation-output-config-2026-07-01"`

  - `"thinking-binding-controls-2026-08-01"`

  - `"mid-conversation-system-clear-at-2026-08-21"`

  - `"compact-2026-09-04"`

  - `"inline-tools-2026-09-15"`

  - `"mcp-client-2026-09-15"`

  - `"ce-plugins-2026-09-01"`

  - `"spend-limit-reads-2026-09-26"`

  - `"telemetry-destinations-2026-08-11"`

  - `"webhooks-2026-10-07"`

  - `"admin-user-sign-out-2026-10-08"`

  - `"message-threads-2026-08-12"`

  - `"analytics-usage-cost-2026-08-24"`

  - `"experimental-claude-tag-2026-10-21"`

  - `"admin-ip-allowlist-2026-10-22"`

  - `"ce-claude-code-managed-settings-2026-10-06"`

  - `"ce-connectors-2026-09-16"`

  - `"ce-project-tags-2026-10-09"`

  - `"efs-2026-10-01"`

  - `"google-managed-data-controls-2026-09-01"`

  - `"mcp-client-2026-11-21"`

  - `"platform-efs-attestation-2026-11-05"`

  - `"resumption-2026-10-08"`

  - `"thinking-display-titles-2026-12-01"`

  - `"user-profiles-billing-2026-10-01"`

### Returns

- `BetaDeletedTelemetryDestination object`

  Confirmation that a destination was deleted.

  - `type: "telemetry_destination_deleted"`

  - `telemetry_destination_id: string`

    ID of the deleted destination (`tdst_...`).

### Example

```bash
curl https://api.anthropic.com/v1/organizations/telemetry_destinations/$DESTINATION_ID \
    -X DELETE \
    -H 'anthropic-version: 2026-10-21' \
    -H "Authorization: Bearer $ANTHROPIC_API_KEY"
```

#### Response (200)

```json
{
  "telemetry_destination_id": "telemetry_destination_id",
  "type": "telemetry_destination_deleted"
}
```

### Example (Claude Platform on AWS)

```bash
curl https://aws-external-anthropic.$AWS_REGION.api.aws/v1/organizations/telemetry_destinations/$DESTINATION_ID \
    -X DELETE \
    -H 'anthropic-version: 2026-10-21' \
    --aws-sigv4 "aws:amz:$AWS_REGION:aws-external-anthropic" \
    --user "$AWS_ACCESS_KEY_ID:$AWS_SECRET_ACCESS_KEY" \
    -H "x-amz-security-token: $AWS_SESSION_TOKEN" \
    -H "anthropic-workspace-id: $ANTHROPIC_AWS_WORKSPACE_ID"
```

### Example (Google Cloud, Anthropic managed)

```bash
curl https://claude.googleapis.com/v1/projects/$ANTHROPIC_GOOGLE_CLOUD_PROJECT/locations/global/claudeOrganization/invoke/v1/organizations/telemetry_destinations/$DESTINATION_ID \
    -X DELETE \
    -H 'anthropic-version: 2026-10-21' \
    -H "Authorization: Bearer $(gcloud auth application-default print-access-token)"
```

## Test a Telemetry Destination

**POST** `/v1/organizations/telemetry_destinations/{destination_id}/test`

Send one test span, named `anthropic.test`, to the destination and report the destination's answer. The API sends the span once, with the destination's registered headers and without retries.

The response status is 200 whether or not the destination answered with a 2xx status. Its `result` has the type `success`, or the type `failure` with the reason in `error`.

A test doesn't change the destination's configuration, `state`, or `delivery_health`. You can also test a disabled destination. Wait 10 seconds between tests of the same destination; a request that comes sooner may be answered with status 429.
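
Because a failed test still returns status 200, a script has to read `result` rather than rely on the HTTP status alone. This is a minimal sketch. The helper name `test_destination`, its messages, and its exit codes are hypothetical, and it matches the JSON with text tools for brevity.

```bash
# Hypothetical helper: test_destination DESTINATION_ID
# Returns 0 (delivered), 1 (not delivered), 2 (rate limited), or 3 (request failed).
test_destination() {
  # -w appends the HTTP status on its own line after the body.
  response=$(curl -sS -w '\n%{http_code}' \
    "https://api.anthropic.com/v1/organizations/telemetry_destinations/$1/test" \
    -X POST \
    -H 'Content-Length: 0' \
    -H 'anthropic-version: 2026-10-21' \
    -H "Authorization: Bearer $ANTHROPIC_API_KEY") || return 3
  http_status=$(printf '%s\n' "$response" | tail -n 1)
  body=$(printf '%s\n' "$response" | sed '$d')

  if [ "$http_status" = 429 ]; then
    echo "rate limited: wait 10 seconds and try again" >&2
    return 2
  elif [ "$http_status" != 200 ]; then
    echo "request failed with status $http_status" >&2
    return 3
  fi

  # Status 200 only means that the test ran. result.type holds the outcome.
  if printf '%s' "$body" | tr -d ' \n' | grep -q '"type":"success"'; then
    echo "delivered"
  else
    printf '%s\n' "$body" | sed -n 's/.*"error": *"\([^"]*\)".*/not delivered: \1/p'
    return 1
  fi
}

# Usage: test_destination "$DESTINATION_ID"
```

A JSON parser such as `jq` is a more robust way to read `result.type` and `result.error`.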

### Path parameters

- `destination_id: string`

  ID of the destination to test (`tdst_...`).

### Headers

- `"anthropic-version": optional string`

  The version of the Claude API you want to use.

  Read more about versioning and our version history [here](https://platform.claude.com/docs/en/api/versioning?sdk=http).

- `"anthropic-beta": optional array of AnthropicBeta`

  Optional header to specify the beta version(s) you want to use.

  - `string`

  - `"computer-use-2024-10-22"`

  - `"computer-use-2025-01-24"`

  - `"output-128k-2025-02-19"`

  - `"mcp-client-2025-04-04"`

  - `"mcp-client-2025-11-20"`

  - `"dev-full-thinking-2025-05-14"`

  - `"interleaved-thinking-2025-05-14"`

  - `"code-execution-2025-05-22"`

  - `"context-1m-2025-08-07"`

  - `"context-management-2025-06-27"`

  - `"model-context-window-exceeded-2025-08-26"`

  - `"fast-mode-2026-02-01"`

  - `"output-300k-2026-03-24"`

  - `"user-profiles-2026-03-24"`

  - `"user-profiles-2026-08-18"`

  - `"user-profiles-2026-09-04"`

  - `"advisor-tool-2026-03-01"`

  - `"managed-agents-2026-04-01"`

  - `"dreaming-2026-04-21"`

  - `"thinking-token-count-2026-05-13"`

  - `"server-side-fallback-2026-06-01"`

  - `"server-side-fallback-2026-07-01"`

  - `"fallback-credit-2026-06-01"`

  - `"fallback-credit-2026-07-01"`

  - `"agent-memory-2026-07-22"`

  - `"mid-conversation-tool-changes-2026-07-01"`

  - `"compact-2026-01-12"`

  - `"computer-use-2025-11-24"`

  - `"mcp-tunnels-2026-06-22"`

  - `"structured-outputs-2025-11-13"`

  - `"task-budgets-2026-03-13"`

  - `"thinking-display-updates-2026-08-18"`

  - `"mid-conversation-output-config-2026-07-01"`

  - `"thinking-binding-controls-2026-08-01"`

  - `"mid-conversation-system-clear-at-2026-08-21"`

  - `"compact-2026-09-04"`

  - `"inline-tools-2026-09-15"`

  - `"mcp-client-2026-09-15"`

  - `"ce-plugins-2026-09-01"`

  - `"spend-limit-reads-2026-09-26"`

  - `"telemetry-destinations-2026-08-11"`

  - `"webhooks-2026-10-07"`

  - `"admin-user-sign-out-2026-10-08"`

  - `"message-threads-2026-08-12"`

  - `"analytics-usage-cost-2026-08-24"`

  - `"experimental-claude-tag-2026-10-21"`

  - `"admin-ip-allowlist-2026-10-22"`

  - `"ce-claude-code-managed-settings-2026-10-06"`

  - `"ce-connectors-2026-09-16"`

  - `"ce-project-tags-2026-10-09"`

  - `"efs-2026-10-01"`

  - `"google-managed-data-controls-2026-09-01"`

  - `"mcp-client-2026-11-21"`

  - `"platform-efs-attestation-2026-11-05"`

  - `"resumption-2026-10-08"`

  - `"thinking-display-titles-2026-12-01"`

  - `"user-profiles-billing-2026-10-01"`

### Returns

- `BetaTelemetryDestinationTestResponse object`

  The result of one test span sent to a destination.

  - `type: "telemetry_destination_test"`

  - `result: BetaTelemetryDestinationTestResult`

    The outcome of the test: `success` when the destination answered with a 2xx status, otherwise `failure` with the reason.

    - `BetaTelemetryDestinationTestSuccess object`

      The destination answered the test span with a 2xx status.

      - `type: "success"`

    - `BetaTelemetryDestinationTestFailure object`

      The test span was not delivered.

      - `type: "failure"`

      - `error: string`

        A message that describes why the test span was not delivered, including the HTTP status code when the destination returned one. Examples: `HTTP error (status 403)`, `timeout`, `TLS failure`. It has the same form as the destination's `delivery_health.last_error` and never contains the destination's response body, any header value, a network address, or TLS details.
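
The destination's HTTP status is available only inside the `error` text. The sketch below extracts it, assuming that messages keep the `(status NNN)` form shown in the examples. The helper name `error_status` is hypothetical.

```bash
# Hypothetical helper: error_status ERROR_MESSAGE
# Prints the HTTP status in the message, or nothing when the message has none.
# Assumption: the status always appears as "(status NNN)".
error_status() {
  printf '%s\n' "$1" | sed -n 's/.*(status \([0-9][0-9]*\)).*/\1/p'
}

error_status 'HTTP error (status 403)'  # prints 403
error_status 'timeout'                  # prints nothing
```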

### Example

```bash
curl https://api.anthropic.com/v1/organizations/telemetry_destinations/$DESTINATION_ID/test \
    -X POST \
    -H 'Content-Length: 0' \
    -H 'anthropic-version: 2026-10-21' \
    -H "Authorization: Bearer $ANTHROPIC_API_KEY"
```

#### Response (200)

```json
{
  "result": {
    "type": "success"
  },
  "type": "telemetry_destination_test"
}
```

### Example (Claude Platform on AWS)

```bash
curl https://aws-external-anthropic.$AWS_REGION.api.aws/v1/organizations/telemetry_destinations/$DESTINATION_ID/test \
    -X POST \
    -H 'anthropic-version: 2026-10-21' \
    --aws-sigv4 "aws:amz:$AWS_REGION:aws-external-anthropic" \
    --user "$AWS_ACCESS_KEY_ID:$AWS_SECRET_ACCESS_KEY" \
    -H "x-amz-security-token: $AWS_SESSION_TOKEN" \
    -H "anthropic-workspace-id: $ANTHROPIC_AWS_WORKSPACE_ID"
```

### Example (Google Cloud, Anthropic managed)

```bash
curl https://claude.googleapis.com/v1/projects/$ANTHROPIC_GOOGLE_CLOUD_PROJECT/locations/global/claudeOrganization/invoke/v1/organizations/telemetry_destinations/$DESTINATION_ID/test \
    -X POST \
    -H 'Content-Length: 0' \
    -H 'anthropic-version: 2026-10-21' \
    -H "Authorization: Bearer $(gcloud auth application-default print-access-token)"
```

## Domain types

### Beta Deleted Telemetry Destination

- `BetaDeletedTelemetryDestination object`

  Confirmation that a destination was deleted.

  - `type: "telemetry_destination_deleted"`

  - `telemetry_destination_id: string`

    ID of the deleted destination (`tdst_...`).

### Beta Telemetry Destination

- `BetaTelemetryDestination object`

  An OpenTelemetry destination: an OTLP/HTTP endpoint, the request headers sent with every delivery to it, what the exported spans contain, and which workspaces it covers. A destination belongs to an organization. A workspace's spans go to every enabled destination that covers it.

  - `type: "telemetry_destination"`

  - `id: string`

    The unique ID of the destination (`tdst_...`).

  - `created_at: string`

    Time the destination was created.

    format: date-time

  - `delivery_health: BetaTelemetryDestinationDeliveryHealth`

    The most recent delivery results for this destination.

    - `traces: BetaTelemetryDestinationSignalDeliveryHealth`

      The most recent results of span deliveries to this destination.

      - `last_error: string or null`

        A message that describes the most recent failed delivery to the destination, or `null` if no delivery has failed yet.

        Examples are `temporary DNS failure`, `TLS failure`, `timeout`, `connection failure`, `invalid address`, `HTTP error (status 503)`, and `redirect (status 301)`. The message is `invalid address` both for a hostname that doesn't exist and for an address that isn't publicly routable. It never contains the endpoint's response body, a header value, a network address, or TLS details.

        `last_error` and `last_error_at` always change together. A later successful delivery doesn't clear them. If `last_success_at` is later than `last_error_at`, a delivery has succeeded since this failure.

        See the [OpenTelemetry export guide](https://platform.claude.com/docs/en/manage-claude/opentelemetry/api?sdk=http#delivery-errors) to learn the likely cause of each error.

      - `last_error_at: string or null`

        Time of the failure that `last_error` describes, or `null` if no delivery has failed yet. Changes together with `last_error`.

        format: date-time

      - `last_success_at: string or null`

        Time of the most recent successful delivery to the destination, or `null` if no delivery has succeeded yet.

        format: date-time

  - `display_name: string or null`

    Human-readable name for the destination, or `null` if none was set.

  - `endpoint_url: string`

    The base URL of the destination's OTLP/HTTP endpoint, exactly as registered.

    The API appends the per-signal path, such as `/v1/traces`, on delivery, unless `traces.endpoint_url` is set.

  - `header_names: array of string`

    Names of the registered request headers. Header values are write-only and are never returned.

  - `state: BetaTelemetryDestinationState`

    Whether the destination receives deliveries.

    - `BetaTelemetryDestinationStateEnabled object`

      The telemetry destination receives the spans of the workspaces that it covers.

      - `type: "enabled"`

    - `BetaTelemetryDestinationStateDisabled object`

      The API doesn't deliver anything to the telemetry destination.

      Spans produced while it is disabled aren't delivered later.

      - `type: "disabled"`

      - `reason: BetaTelemetryDestinationDisabledReason`

        Whether a caller or the API disabled the destination and, when the API did, why. Read-only.

        - `BetaTelemetryDestinationDisabledReasonCaller object`

          A caller disabled the destination with an update that set `state` to `disabled`.

          - `type: "caller"`

        - `BetaTelemetryDestinationDisabledReasonSustainedFailure object`

          The API disabled the destination because deliveries to it kept failing, with no successful delivery in between, for longer than a threshold. Anthropic configures the threshold, and it is not part of this contract. If the most recent failure was an invalid address, the reason is `invalid_address` instead.

          - `type: "sustained_failure"`

        - `BetaTelemetryDestinationDisabledReasonInvalidAddress object`

          The API disabled the destination because deliveries to it failed for longer than the `sustained_failure` threshold, and the most recent failure was an invalid address.

          An address is invalid when the DNS answer says that the endpoint's hostname doesn't exist or has no address, or when the address that the API would connect to is reserved or isn't publicly routable, for example a loopback, link-local, private-network, or cloud-metadata address. The API doesn't connect to such an address, and it retries the delivery a bounded number of times, as it does after a timeout. A DNS lookup that times out or ends in a server failure counts as a temporary DNS failure, not an invalid address.

          - `type: "invalid_address"`

        - `BetaTelemetryDestinationDisabledReasonRedirect object`

          The API disabled the destination because the endpoint answered a delivery with a 3xx status. Redirects are never followed, and one such answer disables the destination at once.

          - `type: "redirect"`

  - `traces: BetaTelemetryDestinationTraces`

    The destination's settings for the traces it receives.

    - `content_mode: BetaTelemetryDestinationContentMode`

      What the exported spans contain.

      - `"metadata_only"`

        The spans contain identifiers, timing, status, token counts, and similar metadata. They don't contain prompt text, completion text, or tool inputs and outputs.

      - `"content"`

        The spans contain the same metadata as `metadata_only`, plus message and tool content.

        An organization with a data-handling restriction, such as under HIPAA, can't choose this mode. The API exports only metadata for such an organization, even to a destination that already has `content`.

    - `enabled: boolean`

      Whether the destination receives traces. A destination whose `enabled` is false keeps its other settings.

    - `endpoint_url: string or null`

      The full URL that the API posts traces to, exactly as registered, or `null` if the destination doesn't have one.

      When it is `null`, the API posts traces to the destination's `endpoint_url` with `/v1/traces` appended.

    - `max_content_bytes: number or null`

      The maximum number of bytes of content that one exported span can contain, or `null` if only the API's maximum applies.

      Content means model prompts and responses, and tool inputs and outputs. The API shortens longer content to this size before it delivers the span. A destination whose `content_mode` is `metadata_only` keeps this value, which takes effect once `content_mode` is `content`.

      format: int32

  - `updated_at: string`

    Time of the last change to the destination's configuration or state. Changes to `delivery_health` don't change `updated_at`.

    An update that sets a header value always changes `updated_at`, even when the value is the same as before. Adding or removing a single workspace on the destination's list doesn't change `updated_at`, but an update that changes the list does.

    format: date-time

  - `workspaces: BetaTelemetryDestinationWorkspaces`

    Which of the organization's workspaces the destination covers.

    - `BetaTelemetryDestinationWorkspacesAll object`

      The destination covers every workspace of the organization, including the default workspace, archived workspaces, and workspaces created later. It doesn't have a list.

      - `type: "all"`

    - `BetaTelemetryDestinationWorkspacesInclude object`

      The destination covers the workspaces on its list, and no others.

      - `type: "include"`

    - `BetaTelemetryDestinationWorkspacesExclude object`

      The destination covers every workspace of the organization except the workspaces on its list. A workspace created later is covered until it is added to the list.

      - `type: "exclude"`

### Beta Telemetry Destination Content Mode

- `BetaTelemetryDestinationContentMode = "metadata_only" or "content"`

  What the spans exported to a telemetry destination contain.

  See the [OpenTelemetry export guide](https://platform.claude.com/docs/en/manage-claude/opentelemetry?sdk=http#choose-a-content-mode) to learn what the spans contain in each content mode.

  - `"metadata_only"`

    The spans contain identifiers, timing, status, token counts, and similar metadata. They don't contain prompt text, completion text, or tool inputs and outputs.

  - `"content"`

    The spans contain the same metadata as `metadata_only`, plus message and tool content.

    An organization with a data-handling restriction, such as under HIPAA, can't choose this mode. The API exports only metadata for such an organization, even to a destination that already has `content`.
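
The content mode, a data-handling restriction, and `max_content_bytes` together decide how much content a span carries. This is a minimal local model, not the API's implementation. The helper name `exported_content` is hypothetical, and the API's own maximum isn't modeled.

```bash
# Hypothetical helper: exported_content MODE RESTRICTED MAX_BYTES CONTENT
# Prints how many bytes of content the span carries.
# RESTRICTED is true or false. Pass an empty MAX_BYTES when the value is null.
exported_content() {
  # metadata_only, or a restricted organization, exports no content.
  if [ "$1" != content ] || [ "$2" = true ]; then
    echo 0
    return 0
  fi

  size=$(( $(printf '%s' "$4" | wc -c) ))
  if [ -n "$3" ] && [ "$size" -gt "$3" ]; then
    # The API shortens longer content to this size.
    echo "$3"
  else
    echo "$size"
  fi
}

exported_content content false 5 'hello world'  # prints 5
exported_content content true 5 'hello world'   # prints 0
```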

### Beta Telemetry Destination Delivery Health

- `BetaTelemetryDestinationDeliveryHealth object`

  The most recent delivery results that the API records for a telemetry destination.

  Changes to the destination's configuration or state don't reset these fields. Changes to these fields don't change `updated_at`. The values can lag behind the latest deliveries.

  See the [OpenTelemetry export guide](https://platform.claude.com/docs/en/manage-claude/opentelemetry/api?sdk=http#delivery-and-health) to learn how the API delivers spans and when it disables a destination.

  - `traces: BetaTelemetryDestinationSignalDeliveryHealth`

    The most recent results of span deliveries to this destination.

    - `last_error: string or null`

      A message that describes the most recent failed delivery to the destination, or `null` if no delivery has failed yet.

      Examples are `temporary DNS failure`, `TLS failure`, `timeout`, `connection failure`, `invalid address`, `HTTP error (status 503)`, and `redirect (status 301)`. The message is `invalid address` both for a hostname that doesn't exist and for an address that isn't publicly routable. It never contains the endpoint's response body, a header value, a network address, or TLS details.

      `last_error` and `last_error_at` always change together. A later successful delivery doesn't clear them. If `last_success_at` is later than `last_error_at`, a delivery has succeeded since this failure.

      See the [OpenTelemetry export guide](https://platform.claude.com/docs/en/manage-claude/opentelemetry/api?sdk=http#delivery-errors) to learn the likely cause of each error.

    - `last_error_at: string or null`

      Time of the failure that `last_error` describes, or `null` if no delivery has failed yet. Changes together with `last_error`.

      format: date-time

    - `last_success_at: string or null`

      Time of the most recent successful delivery to the destination, or `null` if no delivery has succeeded yet.

      format: date-time
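
A successful delivery doesn't clear `last_error`, so a non-null error alone doesn't mean that deliveries are failing now. The sketch below compares the two timestamps instead. The helper name `delivery_status` and its labels are hypothetical. It compares the timestamps as strings, which assumes that both are in UTC with the same precision.

```bash
# Hypothetical helper: delivery_status LAST_ERROR_AT LAST_SUCCESS_AT
# Pass an empty string for a null value.
delivery_status() {
  if [ -z "$1" ] && [ -z "$2" ]; then
    echo "no deliveries recorded"
  elif [ -z "$1" ]; then
    echo "healthy"
  # Assumption: same-format UTC timestamps sort chronologically as strings.
  elif [ -n "$2" ] && [ "$2" \> "$1" ]; then
    echo "recovered"
  else
    echo "failing"
  fi
}

delivery_status 2019-12-27T18:11:19.117Z 2019-12-27T18:20:00.000Z  # prints recovered
```

The values can lag behind the latest deliveries, so treat the result as a recent snapshot rather than the live state.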

### Beta Telemetry Destination Disabled Reason

- `BetaTelemetryDestinationDisabledReason = BetaTelemetryDestinationDisabledReasonCaller or BetaTelemetryDestinationDisabledReasonSustainedFailure or BetaTelemetryDestinationDisabledReasonInvalidAddress or BetaTelemetryDestinationDisabledReasonRedirect`

  Why the destination is disabled: `caller` when a caller disabled it, or the reason the API disabled it automatically (`sustained_failure`, `invalid_address`, or `redirect`). An update that sets `state` to `enabled` reverses any automatic disable. An update that sets `state` to `disabled` on a destination that is already disabled keeps the existing reason.

  - `BetaTelemetryDestinationDisabledReasonCaller object`

    A caller disabled the destination with an update that set `state` to `disabled`.

    - `type: "caller"`

  - `BetaTelemetryDestinationDisabledReasonSustainedFailure object`

    The API disabled the destination because deliveries to it kept failing, with no successful delivery in between, for longer than a threshold. Anthropic configures the threshold, and it is not part of this contract. If the most recent failure was an invalid address, the reason is `invalid_address` instead.

    - `type: "sustained_failure"`

  - `BetaTelemetryDestinationDisabledReasonInvalidAddress object`

    The API disabled the destination because deliveries to it failed for longer than the `sustained_failure` threshold, and the most recent failure was an invalid address.

    An address is invalid when the DNS answer says that the endpoint's hostname doesn't exist or has no address, or when the address that the API would connect to is reserved or isn't publicly routable, for example a loopback, link-local, private-network, or cloud-metadata address. The API doesn't connect to such an address, and it retries the delivery a bounded number of times, as it does after a timeout. A DNS lookup that times out or ends in a server failure counts as a temporary DNS failure, not an invalid address.

    - `type: "invalid_address"`

  - `BetaTelemetryDestinationDisabledReasonRedirect object`

    The API disabled the destination because the endpoint answered a delivery with a 3xx status. Redirects are never followed, and one such answer disables the destination at once.

    - `type: "redirect"`

### Beta Telemetry Destination Disabled Reason Caller

- `BetaTelemetryDestinationDisabledReasonCaller object`

  A caller disabled the destination with an update that set `state` to `disabled`.

  - `type: "caller"`

### Beta Telemetry Destination Disabled Reason Invalid Address

- `BetaTelemetryDestinationDisabledReasonInvalidAddress object`

  The API disabled the destination because deliveries to it failed for longer than the `sustained_failure` threshold, and the most recent failure was an invalid address.

  An address is invalid when the DNS answer says that the endpoint's hostname doesn't exist or has no address, or when the address that the API would connect to is reserved or isn't publicly routable, for example a loopback, link-local, private-network, or cloud-metadata address. The API doesn't connect to such an address, and it retries the delivery a bounded number of times, as it does after a timeout. A DNS lookup that times out or ends in a server failure counts as a temporary DNS failure, not an invalid address.

  - `type: "invalid_address"`

### Beta Telemetry Destination Disabled Reason Redirect

- `BetaTelemetryDestinationDisabledReasonRedirect object`

  The API disabled the destination because the endpoint answered a delivery with a 3xx status. Redirects are never followed, and one such answer disables the destination at once.

  - `type: "redirect"`

### Beta Telemetry Destination Disabled Reason Sustained Failure

- `BetaTelemetryDestinationDisabledReasonSustainedFailure object`

  The API disabled the destination because deliveries to it kept failing, with no successful delivery in between, for longer than a threshold. Anthropic configures the threshold, and it is not part of this contract. If the most recent failure was an invalid address, the reason is `invalid_address` instead.

  - `type: "sustained_failure"`

### Beta Telemetry Destination Signal Delivery Health

- `BetaTelemetryDestinationSignalDeliveryHealth object`

  The most recent delivery results that the API records for one signal of a telemetry destination.

  Changes to the destination's configuration or state don't reset these fields. Changes to these fields don't change `updated_at`. The values can lag behind the latest deliveries.

  See the [OpenTelemetry export guide](https://platform.claude.com/docs/en/manage-claude/opentelemetry/api?sdk=http#delivery-and-health) to learn how the API delivers data and when it disables a destination.

  - `last_error: string or null`

    A message that describes the most recent failed delivery to the destination, or `null` if no delivery has failed yet.

    Examples are `temporary DNS failure`, `TLS failure`, `timeout`, `connection failure`, `invalid address`, `HTTP error (status 503)`, and `redirect (status 301)`. The message is `invalid address` both for a hostname that doesn't exist and for an address that isn't publicly routable. It never contains the endpoint's response body, a header value, a network address, or TLS details.

    `last_error` and `last_error_at` always change together. A later successful delivery doesn't clear them. If `last_success_at` is later than `last_error_at`, a delivery has succeeded since this failure.

    See the [OpenTelemetry export guide](https://platform.claude.com/docs/en/manage-claude/opentelemetry/api?sdk=http#delivery-errors) to learn the likely cause of each error.

  - `last_error_at: string or null`

    Time of the failure that `last_error` describes, or `null` if no delivery has failed yet. Changes together with `last_error`.

    format: date-time

  - `last_success_at: string or null`

    Time of the most recent successful delivery to the destination, or `null` if no delivery has succeeded yet.

    format: date-time

### Beta Telemetry Destination State

- `BetaTelemetryDestinationState = BetaTelemetryDestinationStateEnabled or BetaTelemetryDestinationStateDisabled`

  Whether a telemetry destination receives deliveries.

  A caller can set either state. The API also disables an enabled destination on its own in some cases. The `reason` of the disabled state says whether a caller or the API disabled the destination and, when the API did, why.

  See the [OpenTelemetry export guide](https://platform.claude.com/docs/en/manage-claude/opentelemetry/api?sdk=http#delivery-and-health) to learn when the API disables a destination.

  - `BetaTelemetryDestinationStateEnabled object`

    The telemetry destination receives the spans of the workspaces that it covers.

    - `type: "enabled"`

  - `BetaTelemetryDestinationStateDisabled object`

    The API doesn't deliver anything to the telemetry destination.

    Spans produced while it is disabled aren't delivered later.

    - `type: "disabled"`

    - `reason: BetaTelemetryDestinationDisabledReason`

      Whether a caller or the API disabled the destination and, when the API did, why. Read-only.

      - `BetaTelemetryDestinationDisabledReasonCaller object`

        A caller disabled the destination with an update that set `state` to `disabled`.

        - `type: "caller"`

      - `BetaTelemetryDestinationDisabledReasonSustainedFailure object`

        The API disabled the destination because deliveries to it kept failing, with no successful delivery in between, for longer than a threshold. Anthropic configures the threshold, and it is not part of this contract. If the most recent failure was an invalid address, the reason is `invalid_address` instead.

        - `type: "sustained_failure"`

      - `BetaTelemetryDestinationDisabledReasonInvalidAddress object`

        The API disabled the destination because deliveries to it failed for longer than the `sustained_failure` threshold, and the most recent failure was an invalid address.

        An address is invalid when the DNS answer says that the endpoint's hostname doesn't exist or has no address, or when the address that the API would connect to is reserved or isn't publicly routable, for example a loopback, link-local, private-network, or cloud-metadata address. The API doesn't connect to such an address, and it retries the delivery a bounded number of times, as it does after a timeout. A DNS lookup that times out or ends in a server failure counts as a temporary DNS failure, not an invalid address.

        - `type: "invalid_address"`

      - `BetaTelemetryDestinationDisabledReasonRedirect object`

        The API disabled the destination because the endpoint answered a delivery with a 3xx status. Redirects are never followed, and one such answer disables the destination at once.

        - `type: "redirect"`

### Beta Telemetry Destination State Disabled

- `BetaTelemetryDestinationStateDisabled object`

  The API doesn't deliver anything to the telemetry destination.

  Spans produced while it is disabled aren't delivered later.

  - `type: "disabled"`

  - `reason: BetaTelemetryDestinationDisabledReason`

    Whether a caller or the API disabled the destination and, when the API did, why. Read-only.

    - `BetaTelemetryDestinationDisabledReasonCaller object`

      A caller disabled the destination with an update that set `state` to `disabled`.

      - `type: "caller"`

    - `BetaTelemetryDestinationDisabledReasonSustainedFailure object`

      The API disabled the destination because deliveries to it kept failing, with no successful delivery in between, for longer than a threshold. Anthropic configures the threshold, and it is not part of this contract. If the most recent failure was an invalid address, the reason is `invalid_address` instead.

      - `type: "sustained_failure"`

    - `BetaTelemetryDestinationDisabledReasonInvalidAddress object`

      The API disabled the destination because deliveries to it failed for longer than the `sustained_failure` threshold, and the most recent failure was an invalid address.

      An address is invalid when the DNS answer says that the endpoint's hostname doesn't exist or has no address, or when the address that the API would connect to is reserved or isn't publicly routable, for example a loopback, link-local, private-network, or cloud-metadata address. The API doesn't connect to such an address, and it retries the delivery a bounded number of times, as it does after a timeout. A DNS lookup that times out or ends in a server failure counts as a temporary DNS failure, not an invalid address.

      - `type: "invalid_address"`

    - `BetaTelemetryDestinationDisabledReasonRedirect object`

      The API disabled the destination because the endpoint answered a delivery with a 3xx status. Redirects are never followed, and one such answer disables the destination at once.

      - `type: "redirect"`
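
The three reasons that the API sets can be read as one decision. This is a minimal sketch of those rules, not the API's implementation. The function name `api_disable_reason`, its two inputs, and the `other` and `none` values are hypothetical.

```bash
# Hypothetical model of the documented rules, not the API's implementation.
# $1: kind of the most recent failed delivery: redirect, invalid_address, or other
# $2: yes if deliveries failed, with no success in between, past the threshold
api_disable_reason() {
  if [ "$1" = redirect ]; then
    echo redirect            # one 3xx answer disables the destination at once
  elif [ "$2" != yes ]; then
    echo none                # hypothetical value: the destination stays enabled
  elif [ "$1" = invalid_address ]; then
    echo invalid_address
  else
    echo sustained_failure
  fi
}

api_disable_reason redirect no   # prints "redirect"
api_disable_reason other yes     # prints "sustained_failure"
```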

### Beta Telemetry Destination State Disabled Params

- `BetaTelemetryDestinationStateDisabledParams object`

  Stop deliveries to the telemetry destination.

  Spans produced while the destination is disabled aren't delivered later. A destination that is already disabled keeps its `reason`.

  - `type: "disabled"`

### Beta Telemetry Destination State Enabled

- `BetaTelemetryDestinationStateEnabled object`

  The telemetry destination receives the spans of the workspaces that it covers.

  - `type: "enabled"`

### Beta Telemetry Destination State Enabled Params

- `BetaTelemetryDestinationStateEnabledParams object`

  Resume deliveries to the telemetry destination.

  This doesn't reset `delivery_health`.

  - `type: "enabled"`

### Beta Telemetry Destination State Params

- `BetaTelemetryDestinationStateParams = BetaTelemetryDestinationStateEnabledParams or BetaTelemetryDestinationStateDisabledParams`

  The state to set on a telemetry destination, specified by `type` alone.

  A caller can't set the `reason` of a disabled state. Only the API sets it.

  - `BetaTelemetryDestinationStateEnabledParams object`

    Resume deliveries to the telemetry destination.

    This doesn't reset `delivery_health`.

    - `type: "enabled"`

  - `BetaTelemetryDestinationStateDisabledParams object`

    Stop deliveries to the telemetry destination.

    Spans produced while the destination is disabled aren't delivered later. A destination that is already disabled keeps its `reason`.

    - `type: "disabled"`
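
Because the state is set by `type` alone, an update body only needs that one field. This is a minimal sketch, assuming the update takes these params under a top-level `state` key. The helper name `state_body` is hypothetical.

```bash
# Hypothetical helper: print an update body that sets only the state.
# Assumption: the params go under a top-level "state" key.
# No "reason" is sent, because only the API sets it.
state_body() {
  case "$1" in
    enabled|disabled) printf '{"state":{"type":"%s"}}\n' "$1" ;;
    *) echo "state must be enabled or disabled" >&2; return 1 ;;
  esac
}

state_body disabled   # prints {"state":{"type":"disabled"}}
```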

### Beta Telemetry Destination Test Failure

- `BetaTelemetryDestinationTestFailure object`

  The test span was not delivered.

  - `type: "failure"`

  - `error: string`

    A message that describes why the test span was not delivered, including the HTTP status code when the destination returned one. Examples: `HTTP error (status 403)`, `timeout`, `TLS failure`. It has the same form as the destination's `delivery_health.last_error` and never contains the destination's response body, any header value, a network address, or TLS details.

### Beta Telemetry Destination Test Response

- `BetaTelemetryDestinationTestResponse object`

  The result of one test span sent to a destination.

  - `type: "telemetry_destination_test"`

  - `result: BetaTelemetryDestinationTestResult`

    The outcome of the test: `success` when the destination answered with a 2xx status, otherwise `failure` with the reason.

    - `BetaTelemetryDestinationTestSuccess object`

      The destination answered the test span with a 2xx status.

      - `type: "success"`

    - `BetaTelemetryDestinationTestFailure object`

      The test span was not delivered.

      - `type: "failure"`

      - `error: string`

        A message that describes why the test span was not delivered, including the HTTP status code when the destination returned one. Examples: `HTTP error (status 403)`, `timeout`, `TLS failure`. It has the same form as the destination's `delivery_health.last_error` and never contains the destination's response body, any header value, a network address, or TLS details.
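
The outcome is in `result.type`, and `result.error` exists only on a failure, so a script has to branch on the type first. This is a minimal sketch, assuming `jq` is installed. The function name `report_test` and its messages are hypothetical.

```bash
# Hypothetical helper: read a test response on stdin and report the outcome.
# Returns 1 when the test span was not delivered. Assumes jq is installed.
report_test() {
  local response
  response=$(cat)
  if [ "$(printf '%s' "$response" | jq -r '.result.type')" = success ]; then
    echo "delivered"
  else
    # Only the failure variant carries an error message.
    printf 'not delivered: %s\n' "$(printf '%s' "$response" | jq -r '.result.error')"
    return 1
  fi
}
```

Piping a response with `"result": {"type": "failure", "error": "timeout"}` into `report_test` prints `not delivered: timeout`.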

### Beta Telemetry Destination Test Result

- `BetaTelemetryDestinationTestResult = BetaTelemetryDestinationTestSuccess or BetaTelemetryDestinationTestFailure`

  The outcome of a test: `success`, or `failure` with the reason.

  - `BetaTelemetryDestinationTestSuccess object`

    The destination answered the test span with a 2xx status.

    - `type: "success"`

  - `BetaTelemetryDestinationTestFailure object`

    The test span was not delivered.

    - `type: "failure"`

    - `error: string`

      A message that describes why the test span was not delivered, including the HTTP status code when the destination returned one. Examples: `HTTP error (status 403)`, `timeout`, `TLS failure`. It has the same form as the destination's `delivery_health.last_error` and never contains the destination's response body, any header value, a network address, or TLS details.

### Beta Telemetry Destination Test Success

- `BetaTelemetryDestinationTestSuccess object`

  The destination answered the test span with a 2xx status.

  - `type: "success"`

### Beta Telemetry Destination Traces

- `BetaTelemetryDestinationTraces object`

  A telemetry destination's settings for the traces it receives.

  - `content_mode: BetaTelemetryDestinationContentMode`

    What the exported spans contain.

    - `"metadata_only"`

      The spans contain identifiers, timing, status, token counts, and similar metadata. They don't contain prompt text, completion text, or tool inputs and outputs.

    - `"content"`

      The spans contain the same metadata as `metadata_only`, plus message and tool content.

      An organization with a data-handling restriction, such as one under HIPAA, can't choose this mode. The API exports only metadata for such an organization, even to a destination whose `content_mode` is already `content`.

  - `enabled: boolean`

    Whether the destination receives traces. A destination whose `enabled` is `false` keeps its other settings.

  - `endpoint_url: string or null`

    The full URL that the API posts traces to, exactly as registered, or `null` if the destination doesn't have one.

    When it is `null`, the API posts traces to the destination's `endpoint_url` with `/v1/traces` appended.

  - `max_content_bytes: number or null`

    The maximum number of bytes of content that one exported span can contain, or `null` if only the API's maximum applies.

    Content means model prompts and responses, and tool inputs and outputs. The API shortens longer content to this size before it delivers the span. A destination whose `content_mode` is `metadata_only` keeps this value, which takes effect once `content_mode` is `content`.

    format: int32
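
The URL that receives traces depends on whether the traces settings have their own `endpoint_url`. This is a minimal sketch of that rule. The helper name `traces_url` and the `otel.example.com` URLs are hypothetical, and the sketch assumes the destination's URL has no trailing slash.

```bash
# Hypothetical helper: print the URL that traces are posted to.
# $1: the destination's endpoint_url (assumed to have no trailing slash)
# $2: the traces endpoint_url, empty or "null" when it isn't set
traces_url() {
  if [ -n "${2:-}" ] && [ "$2" != null ]; then
    printf '%s\n' "$2"             # used exactly as registered
  else
    printf '%s/v1/traces\n' "$1"   # default path appended
  fi
}

traces_url https://otel.example.com null   # prints https://otel.example.com/v1/traces
```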

### Beta Telemetry Destination Traces Params

- `BetaTelemetryDestinationTracesParams object`

  The settings for the traces that a telemetry destination receives, as a create or update request sets them. An omitted field takes its default on create and keeps its stored value on update.

  - `content_mode: optional BetaTelemetryDestinationContentMode or null`

    What the exported spans contain. Defaults to `metadata_only` on create.

    On update, `null` sets `metadata_only`.

    - `"metadata_only"`

      The spans contain identifiers, timing, status, token counts, and similar metadata. They don't contain prompt text, completion text, or tool inputs and outputs.

    - `"content"`

      The spans contain the same metadata as `metadata_only`, plus message and tool content.

      An organization with a data-handling restriction, such as one under HIPAA, can't choose this mode. The API exports only metadata for such an organization, even to a destination whose `content_mode` is already `content`.

  - `enabled: optional boolean`

    Whether the destination receives traces. Defaults to `true` on create. It cannot be `null`.

  - `endpoint_url: optional string or null`

    The full URL of your collector's traces endpoint, for a collector that takes traces on a path other than `/v1/traces`. The API posts traces to it exactly as given and appends nothing.

    The rules for the destination's `endpoint_url` also apply here, except that any path is allowed. The URL must have the same scheme, host, and port as the destination's `endpoint_url`. At most 2,048 characters.

    On create, `null` is the same as leaving it out. On update, `null` removes it, and the API then posts traces to the destination's `endpoint_url` with `/v1/traces` appended. Changing only this URL keeps the registered headers.

    maxLength: 2048

  - `max_content_bytes: optional number or null`

    The maximum number of bytes of content that one exported span can contain, from 1 up to the API's maximum. `null` sets no bound, so only the API's maximum applies.

    On create, leaving it out is the same as `null`. The error for a value above the maximum states the maximum.

    format: int32
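
Two of the `endpoint_url` constraints above (the length limit and the matching scheme, host, and port) can be checked before sending a request. This is a minimal sketch with hypothetical helper names and URLs. It compares the text of the URLs, so it doesn't normalize letter case or default ports, and it doesn't cover the API's other URL rules.

```bash
# Hypothetical helper: print scheme://host[:port], the text before the path.
origin() {
  printf '%s\n' "$1" | cut -d/ -f1-3
}

# Hypothetical pre-check. $1: destination endpoint_url, $2: traces endpoint_url.
# Succeeds when $2 is at most 2,048 characters and shares $1's origin text.
traces_url_ok() {
  [ "${#2}" -le 2048 ] && [ "$(origin "$1")" = "$(origin "$2")" ]
}

if traces_url_ok https://otel.example.com:4318 https://otel.example.com:4318/ingest/traces; then
  echo ok   # same scheme, host, and port; only the path differs
fi
```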

### Beta Telemetry Destination Workspaces

- `BetaTelemetryDestinationWorkspaces = BetaTelemetryDestinationWorkspacesAll or BetaTelemetryDestinationWorkspacesInclude or BetaTelemetryDestinationWorkspacesExclude`

  Which of the organization's workspaces a telemetry destination covers.

  Several destinations can cover the same workspace. Each destination receives the workspace's spans while that destination is enabled.

  The workspace list of an `include` or `exclude` destination isn't part of the destination object. To read it, list the destination's workspaces. To change it, add or remove one workspace at a time, or replace the whole list with an update. A list holds at most 1,000 workspaces.

  - `BetaTelemetryDestinationWorkspacesAll object`

    The destination covers every workspace of the organization, including the default workspace, archived workspaces, and workspaces created later. It doesn't have a list.

    - `type: "all"`

  - `BetaTelemetryDestinationWorkspacesInclude object`

    The destination covers the workspaces on its list, and no others.

    - `type: "include"`

  - `BetaTelemetryDestinationWorkspacesExclude object`

    The destination covers every workspace of the organization except the workspaces on its list. A workspace created later is covered until it is added to the list.

    - `type: "exclude"`
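
The three types reduce to one membership check against the list. This is a minimal sketch of that check. The function name `covers` and the workspace IDs are hypothetical.

```bash
# Hypothetical helper: succeed when the destination covers the workspace.
# $1: workspaces type, $2: workspace ID, remaining args: the destination's list
covers() {
  local type="$1" workspace="$2" listed=no id
  shift 2
  for id in "$@"; do
    if [ "$id" = "$workspace" ]; then listed=yes; fi
  done
  case "$type" in
    all) return 0 ;;                  # no list, every workspace is covered
    include) [ "$listed" = yes ] ;;   # only listed workspaces
    exclude) [ "$listed" = no ] ;;    # every workspace except listed ones
    *) return 2 ;;                    # unknown type
  esac
}

# A new workspace isn't on the exclude list yet, so it is covered.
if covers exclude wrkspc_new wrkspc_a wrkspc_b; then echo covered; fi
```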

### Beta Telemetry Destination Workspaces All

- `BetaTelemetryDestinationWorkspacesAll object`

  The destination covers every workspace of the organization, including the default workspace, archived workspaces, and workspaces created later. It doesn't have a list.

  - `type: "all"`

### Beta Telemetry Destination Workspaces All Params

- `BetaTelemetryDestinationWorkspacesAllParams object`

  Cover every workspace of the organization. Doesn't take `workspace_ids`.

  An update that sets `all` empties the destination's workspace list.

  - `type: "all"`

### Beta Telemetry Destination Workspaces Exclude

- `BetaTelemetryDestinationWorkspacesExclude object`

  The destination covers every workspace of the organization except the workspaces on its list. A workspace created later is covered until it is added to the list.

  - `type: "exclude"`

### Beta Telemetry Destination Workspaces Exclude Params

- `BetaTelemetryDestinationWorkspacesExcludeParams object`

  Cover every workspace of the organization except the workspaces on the list.

  - `type: "exclude"`

  - `workspace_ids: optional array of string`

    The IDs of the workspaces on the destination's list (`wrkspc_...`). At most 100 per request.

    On create, these workspaces become the destination's list. If you leave `workspace_ids` out, the list starts empty. If the API refuses one of the IDs, it doesn't create the destination.

    On update, `workspace_ids` replaces the whole list, and an empty array empties it. A workspace that stays on the list keeps its entry and its `created_at`.

    If an update leaves `workspace_ids` out and the type stays the same, the list doesn't change. If it leaves `workspace_ids` out and the type changes, the new list starts empty: after a change to `include`, the destination doesn't cover any workspace until one is added, and after a change to `exclude`, it covers every workspace.

    An ID sent more than once is added once. An archived workspace can't be added to a list. An update can keep an archived workspace that is already on the list.

### Beta Telemetry Destination Workspaces Include

- `BetaTelemetryDestinationWorkspacesInclude object`

  The destination covers the workspaces on its list, and no others.

  - `type: "include"`

### Beta Telemetry Destination Workspaces Include Params

- `BetaTelemetryDestinationWorkspacesIncludeParams object`

  Cover only the workspaces on the list.

  - `type: "include"`

  - `workspace_ids: optional array of string`

    The IDs of the workspaces on the destination's list (`wrkspc_...`). At most 100 per request.

    On create, these workspaces become the destination's list. If you leave `workspace_ids` out, the list starts empty. If the API refuses one of the IDs, it doesn't create the destination.

    On update, `workspace_ids` replaces the whole list, and an empty array empties it. A workspace that stays on the list keeps its entry and its `created_at`.

    If an update leaves `workspace_ids` out and the type stays the same, the list doesn't change. If it leaves `workspace_ids` out and the type changes, the new list starts empty: after a change to `include`, the destination doesn't cover any workspace until one is added, and after a change to `exclude`, it covers every workspace.

    An ID sent more than once is added once. An archived workspace can't be added to a list. An update can keep an archived workspace that is already on the list.
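
A request body for this type can be built from a set of IDs while enforcing the limit of 100 per request. This is a minimal sketch, assuming the params go under a top-level `workspaces` key and the IDs need no JSON escaping. The helper name `include_body` and the IDs are hypothetical.

```bash
# Hypothetical helper: print a body that covers only the given workspaces.
# Assumptions: top-level "workspaces" key; IDs need no JSON escaping.
include_body() {
  if [ "$#" -gt 100 ]; then
    echo "at most 100 workspace IDs per request" >&2
    return 1
  fi
  local ids="" id
  for id in "$@"; do
    ids="$ids${ids:+,}\"$id\""   # add a comma before every ID except the first
  done
  printf '{"workspaces":{"type":"include","workspace_ids":[%s]}}\n' "$ids"
}

include_body wrkspc_a wrkspc_b
```

Called with no IDs, the helper prints an empty array, which empties the list on update.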

### Beta Telemetry Destination Workspaces Params

- `BetaTelemetryDestinationWorkspacesParams = BetaTelemetryDestinationWorkspacesAllParams or BetaTelemetryDestinationWorkspacesIncludeParams or BetaTelemetryDestinationWorkspacesExcludeParams`

  Which of the organization's workspaces a telemetry destination covers, as a create or update request sets it.

  - `BetaTelemetryDestinationWorkspacesAllParams object`

    Cover every workspace of the organization. Doesn't take `workspace_ids`.

    An update that sets `all` empties the destination's workspace list.

    - `type: "all"`

  - `BetaTelemetryDestinationWorkspacesIncludeParams object`

    Cover only the workspaces on the list.

    - `type: "include"`

    - `workspace_ids: optional array of string`

      The IDs of the workspaces on the destination's list (`wrkspc_...`). At most 100 per request.

      On create, these workspaces become the destination's list. If you leave `workspace_ids` out, the list starts empty. If the API refuses one of the IDs, it doesn't create the destination.

      On update, `workspace_ids` replaces the whole list, and an empty array empties it. A workspace that stays on the list keeps its entry and its `created_at`.

      If an update leaves `workspace_ids` out and the type stays the same, the list doesn't change. If it leaves `workspace_ids` out and the type changes, the new list starts empty: after a change to `include`, the destination doesn't cover any workspace until one is added, and after a change to `exclude`, it covers every workspace.

      An ID sent more than once is added once. An archived workspace can't be added to a list. An update can keep an archived workspace that is already on the list.

  - `BetaTelemetryDestinationWorkspacesExcludeParams object`

    Cover every workspace of the organization except the workspaces on the list.

    - `type: "exclude"`

    - `workspace_ids: optional array of string`

      The IDs of the workspaces on the destination's list (`wrkspc_...`). At most 100 per request.

      On create, these workspaces become the destination's list. If you leave `workspace_ids` out, the list starts empty. If the API refuses one of the IDs, it doesn't create the destination.

      On update, `workspace_ids` replaces the whole list, and an empty array empties it. A workspace that stays on the list keeps its entry and its `created_at`.

      If an update leaves `workspace_ids` out and the type stays the same, the list doesn't change. If it leaves `workspace_ids` out and the type changes, the new list starts empty: after a change to `include`, the destination doesn't cover any workspace until one is added, and after a change to `exclude`, it covers every workspace.

      An ID sent more than once is added once. An archived workspace can't be added to a list. An update can keep an archived workspace that is already on the list.
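
The update rules above determine which IDs the list holds afterward. This is a minimal sketch of those rules, not the API's implementation. The function name `list_after_update`, the `omitted` marker, and the IDs are hypothetical. The sketch ignores the archived-workspace check and says nothing about the order in which the API returns entries.

```bash
# Hypothetical model of the list after an update.
# $1: old type, $2: new type, $3: old list (space-separated IDs)
# $4: workspace_ids as sent (space-separated), or "omitted" when left out
list_after_update() {
  if [ "$2" = all ]; then
    echo ""     # setting "all" empties the list
  elif [ "$4" != omitted ]; then
    # The sent IDs replace the list, and a repeated ID is kept once.
    # $4 is unquoted on purpose so that it splits into one ID per line.
    printf '%s\n' $4 | awk 'NF && !seen[$0]++' | paste -sd' ' -
  elif [ "$1" = "$2" ]; then
    echo "$3"   # same type, IDs left out: no change
  else
    echo ""     # type changed, IDs left out: the new list starts empty
  fi
}

list_after_update include include "wrkspc_a" "wrkspc_b wrkspc_b wrkspc_c"   # prints "wrkspc_b wrkspc_c"
```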

## Telemetry Destinations › Workspaces

### List Telemetry Destination Workspaces

**GET** `/v1/organizations/telemetry_destinations/{destination_id}/workspaces`

List the workspaces on a destination's workspace list, newest entry first.

A destination whose `workspaces.type` is `all` doesn't have a list, so its page is empty. The list includes archived workspaces.

See the [OpenTelemetry export guide](https://platform.claude.com/docs/en/manage-claude/opentelemetry/api?sdk=http#choose-workspaces-for-a-destination) to learn more about choosing the workspaces of a destination.

#### Path parameters

- `destination_id: string`

  ID of the destination (`tdst_...`).

#### Query parameters

- `limit: optional number`

  Number of entries to return per page, between 1 and 1,000. Defaults to 20.

  format: int32

- `page: optional string`

  Opaque cursor from a previous response's `next_page`. Leave it out to get the first page.

#### Headers

- `"anthropic-version": optional string`

  The version of the Claude API you want to use.

  Read more about versioning and our version history [here](https://platform.claude.com/docs/en/api/versioning?sdk=http).

- `"anthropic-beta": optional array of AnthropicBeta`

  Optional header to specify the beta version(s) you want to use.

  - `string`

  - `"computer-use-2024-10-22"`

  - `"computer-use-2025-01-24"`

  - `"output-128k-2025-02-19"`

  - `"mcp-client-2025-04-04"`

  - `"mcp-client-2025-11-20"`

  - `"dev-full-thinking-2025-05-14"`

  - `"interleaved-thinking-2025-05-14"`

  - `"code-execution-2025-05-22"`

  - `"context-1m-2025-08-07"`

  - `"context-management-2025-06-27"`

  - `"model-context-window-exceeded-2025-08-26"`

  - `"fast-mode-2026-02-01"`

  - `"output-300k-2026-03-24"`

  - `"user-profiles-2026-03-24"`

  - `"user-profiles-2026-08-18"`

  - `"user-profiles-2026-09-04"`

  - `"advisor-tool-2026-03-01"`

  - `"managed-agents-2026-04-01"`

  - `"dreaming-2026-04-21"`

  - `"thinking-token-count-2026-05-13"`

  - `"server-side-fallback-2026-06-01"`

  - `"server-side-fallback-2026-07-01"`

  - `"fallback-credit-2026-06-01"`

  - `"fallback-credit-2026-07-01"`

  - `"agent-memory-2026-07-22"`

  - `"mid-conversation-tool-changes-2026-07-01"`

  - `"compact-2026-01-12"`

  - `"computer-use-2025-11-24"`

  - `"mcp-tunnels-2026-06-22"`

  - `"structured-outputs-2025-11-13"`

  - `"task-budgets-2026-03-13"`

  - `"thinking-display-updates-2026-08-18"`

  - `"mid-conversation-output-config-2026-07-01"`

  - `"thinking-binding-controls-2026-08-01"`

  - `"mid-conversation-system-clear-at-2026-08-21"`

  - `"compact-2026-09-04"`

  - `"inline-tools-2026-09-15"`

  - `"mcp-client-2026-09-15"`

  - `"ce-plugins-2026-09-01"`

  - `"spend-limit-reads-2026-09-26"`

  - `"telemetry-destinations-2026-08-11"`

  - `"webhooks-2026-10-07"`

  - `"admin-user-sign-out-2026-10-08"`

  - `"message-threads-2026-08-12"`

  - `"analytics-usage-cost-2026-08-24"`

  - `"experimental-claude-tag-2026-10-21"`

  - `"admin-ip-allowlist-2026-10-22"`

  - `"ce-claude-code-managed-settings-2026-10-06"`

  - `"ce-connectors-2026-09-16"`

  - `"ce-project-tags-2026-10-09"`

  - `"efs-2026-10-01"`

  - `"google-managed-data-controls-2026-09-01"`

  - `"mcp-client-2026-11-21"`

  - `"platform-efs-attestation-2026-11-05"`

  - `"resumption-2026-10-08"`

  - `"thinking-display-titles-2026-12-01"`

  - `"user-profiles-billing-2026-10-01"`

#### Returns

- `data: array of BetaTelemetryDestinationWorkspace`

  Entries on this page, newest first.

  - `type: "telemetry_destination_workspace"`

  - `created_at: string`

    Time the workspace was added to the list.

    format: date-time

  - `telemetry_destination_id: string`

    ID of the telemetry destination (`tdst_...`).

  - `workspace_id: string`

    ID of the workspace (`wrkspc_...`).

- `next_page: string or null`

  Cursor for the next page. `null` on the last page.

#### Example

```bash
curl https://api.anthropic.com/v1/organizations/telemetry_destinations/$DESTINATION_ID/workspaces \
    -H 'anthropic-version: 2026-10-21' \
    -H "Authorization: Bearer $ANTHROPIC_API_KEY"
```

##### Response (200)

```json
{
  "data": [
    {
      "created_at": "2019-12-27T18:11:19.117Z",
      "telemetry_destination_id": "telemetry_destination_id",
      "type": "telemetry_destination_workspace",
      "workspace_id": "workspace_id"
    }
  ],
  "next_page": "next_page"
}
```
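
To read a whole list, pass each `next_page` back as `page` until it is `null`. This is a minimal sketch that reuses the headers from the request above, assuming `jq` is installed. The function name `list_all_workspaces` is hypothetical.

```bash
# Hypothetical helper: print every workspace ID on a destination's list.
# $1: destination ID. Assumes jq is installed.
list_all_workspaces() {
  local page="" body
  while :; do
    # -G sends the --data-urlencode values as query parameters.
    # The page parameter is added only after the first request.
    body=$(curl -fsS -G "https://api.anthropic.com/v1/organizations/telemetry_destinations/$1/workspaces" \
      --data-urlencode "limit=1000" \
      ${page:+--data-urlencode "page=$page"} \
      -H 'anthropic-version: 2026-10-21' \
      -H "Authorization: Bearer $ANTHROPIC_API_KEY") || return 1
    printf '%s' "$body" | jq -r '.data[].workspace_id'
    # "// empty" turns a null cursor into an empty string.
    page=$(printf '%s' "$body" | jq -r '.next_page // empty')
    [ -n "$page" ] || break
  done
}
```

Run it as `list_all_workspaces "$DESTINATION_ID"`. The cursor is opaque, so the sketch URL-encodes it and doesn't inspect it.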

#### Example (Claude Platform on AWS)

```bash
curl https://aws-external-anthropic.$AWS_REGION.api.aws/v1/organizations/telemetry_destinations/$DESTINATION_ID/workspaces \
    -H 'anthropic-version: 2026-10-21' \
    --aws-sigv4 "aws:amz:$AWS_REGION:aws-external-anthropic" \
    --user "$AWS_ACCESS_KEY_ID:$AWS_SECRET_ACCESS_KEY" \
    -H "x-amz-security-token: $AWS_SESSION_TOKEN" \
    -H "anthropic-workspace-id: $ANTHROPIC_AWS_WORKSPACE_ID"
```

#### Example (Google Cloud, Anthropic managed)

```bash
curl https://claude.googleapis.com/v1/projects/$ANTHROPIC_GOOGLE_CLOUD_PROJECT/locations/global/claudeOrganization/invoke/v1/organizations/telemetry_destinations/$DESTINATION_ID/workspaces \
    -H 'anthropic-version: 2026-10-21' \
    -H "Authorization: Bearer $(gcloud auth application-default print-access-token)"
```

### Add a Telemetry Destination Workspace

**POST** `/v1/organizations/telemetry_destinations/{destination_id}/workspaces/{workspace_id}`

Add one workspace to a destination's workspace list.

Under `include`, the workspace's spans start going to the destination. Under `exclude`, they stop. A list holds at most 1,000 workspaces.

Adding a workspace that is already on the list changes nothing and returns the existing entry. An archived workspace that isn't on the list yet can't be added. A destination whose `workspaces.type` is `all` doesn't have a list, so the API returns 400. To change which workspaces such a destination covers, update its `workspaces`.

See the [OpenTelemetry export guide](https://platform.claude.com/docs/en/manage-claude/opentelemetry/api?sdk=http#choose-workspaces-for-a-destination) to learn more about choosing the workspaces of a destination.

#### Path parameters

- `destination_id: string`

  ID of the destination (`tdst_...`).

- `workspace_id: string`

  ID of the workspace to add (`wrkspc_...`).

#### Headers

- `"anthropic-version": optional string`

  The version of the Claude API you want to use.

  Read more about versioning and our version history [here](https://platform.claude.com/docs/en/api/versioning?sdk=http).

- `"anthropic-beta": optional array of AnthropicBeta`

  Optional header to specify the beta version(s) you want to use.

  - `string`

  - `"computer-use-2024-10-22"`

  - `"computer-use-2025-01-24"`

  - `"output-128k-2025-02-19"`

  - `"mcp-client-2025-04-04"`

  - `"mcp-client-2025-11-20"`

  - `"dev-full-thinking-2025-05-14"`

  - `"interleaved-thinking-2025-05-14"`

  - `"code-execution-2025-05-22"`

  - `"context-1m-2025-08-07"`

  - `"context-management-2025-06-27"`

  - `"model-context-window-exceeded-2025-08-26"`

  - `"fast-mode-2026-02-01"`

  - `"output-300k-2026-03-24"`

  - `"user-profiles-2026-03-24"`

  - `"user-profiles-2026-08-18"`

  - `"user-profiles-2026-09-04"`

  - `"advisor-tool-2026-03-01"`

  - `"managed-agents-2026-04-01"`

  - `"dreaming-2026-04-21"`

  - `"thinking-token-count-2026-05-13"`

  - `"server-side-fallback-2026-06-01"`

  - `"server-side-fallback-2026-07-01"`

  - `"fallback-credit-2026-06-01"`

  - `"fallback-credit-2026-07-01"`

  - `"agent-memory-2026-07-22"`

  - `"mid-conversation-tool-changes-2026-07-01"`

  - `"compact-2026-01-12"`

  - `"computer-use-2025-11-24"`

  - `"mcp-tunnels-2026-06-22"`

  - `"structured-outputs-2025-11-13"`

  - `"task-budgets-2026-03-13"`

  - `"thinking-display-updates-2026-08-18"`

  - `"mid-conversation-output-config-2026-07-01"`

  - `"thinking-binding-controls-2026-08-01"`

  - `"mid-conversation-system-clear-at-2026-08-21"`

  - `"compact-2026-09-04"`

  - `"inline-tools-2026-09-15"`

  - `"mcp-client-2026-09-15"`

  - `"ce-plugins-2026-09-01"`

  - `"spend-limit-reads-2026-09-26"`

  - `"telemetry-destinations-2026-08-11"`

  - `"webhooks-2026-10-07"`

  - `"admin-user-sign-out-2026-10-08"`

  - `"message-threads-2026-08-12"`

  - `"analytics-usage-cost-2026-08-24"`

  - `"experimental-claude-tag-2026-10-21"`

  - `"admin-ip-allowlist-2026-10-22"`

  - `"ce-claude-code-managed-settings-2026-10-06"`

  - `"ce-connectors-2026-09-16"`

  - `"ce-project-tags-2026-10-09"`

  - `"efs-2026-10-01"`

  - `"google-managed-data-controls-2026-09-01"`

  - `"mcp-client-2026-11-21"`

  - `"platform-efs-attestation-2026-11-05"`

  - `"resumption-2026-10-08"`

  - `"thinking-display-titles-2026-12-01"`

  - `"user-profiles-billing-2026-10-01"`

#### Returns

- `BetaTelemetryDestinationWorkspace object`

  A workspace on a telemetry destination's workspace list.

  Under `include`, the destination covers the workspace. Under `exclude`, the destination doesn't cover it. The entry doesn't have an `id`. Its `telemetry_destination_id` and `workspace_id` together identify it.

  - `type: "telemetry_destination_workspace"`

  - `created_at: string`

    Time the workspace was added to the list.

    format: date-time

  - `telemetry_destination_id: string`

    ID of the telemetry destination (`tdst_...`).

  - `workspace_id: string`

    ID of the workspace (`wrkspc_...`).

#### Example

```bash
curl https://api.anthropic.com/v1/organizations/telemetry_destinations/$DESTINATION_ID/workspaces/$WORKSPACE_ID \
    -X POST \
    -H 'Content-Length: 0' \
    -H 'anthropic-version: 2026-10-21' \
    -H "Authorization: Bearer $ANTHROPIC_API_KEY"
```

##### Response (200)

```json
{
  "created_at": "2019-12-27T18:11:19.117Z",
  "telemetry_destination_id": "telemetry_destination_id",
  "type": "telemetry_destination_workspace",
  "workspace_id": "workspace_id"
}
```
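
A create or update request takes at most 100 `workspace_ids`, while a list holds up to 1,000, so a longer list can be filled by adding workspaces one at a time. This is a minimal sketch that reuses the request above. The function name `add_workspaces` and its output are hypothetical.

```bash
# Hypothetical helper: add several workspaces, one request each.
# $1: destination ID, remaining args: workspace IDs
add_workspaces() {
  local destination="$1" id
  shift
  for id in "$@"; do
    # -f makes curl fail on an HTTP error status, which stops the loop.
    curl -fsS -o /dev/null -X POST \
      "https://api.anthropic.com/v1/organizations/telemetry_destinations/$destination/workspaces/$id" \
      -H 'Content-Length: 0' \
      -H 'anthropic-version: 2026-10-21' \
      -H "Authorization: Bearer $ANTHROPIC_API_KEY" || return 1
    echo "on list: $id"
  done
}
```

Adding a workspace that is already on the list changes nothing, so rerunning the same command after a failure is safe.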

#### Example (Claude Platform on AWS)

```bash
curl https://aws-external-anthropic.$AWS_REGION.api.aws/v1/organizations/telemetry_destinations/$DESTINATION_ID/workspaces/$WORKSPACE_ID \
    -X POST \
    -H 'anthropic-version: 2026-10-21' \
    --aws-sigv4 "aws:amz:$AWS_REGION:aws-external-anthropic" \
    --user "$AWS_ACCESS_KEY_ID:$AWS_SECRET_ACCESS_KEY" \
    -H "x-amz-security-token: $AWS_SESSION_TOKEN" \
    -H "anthropic-workspace-id: $ANTHROPIC_AWS_WORKSPACE_ID"
```

#### Example (Google Cloud, Anthropic managed)

```bash
curl https://claude.googleapis.com/v1/projects/$ANTHROPIC_GOOGLE_CLOUD_PROJECT/locations/global/claudeOrganization/invoke/v1/organizations/telemetry_destinations/$DESTINATION_ID/workspaces/$WORKSPACE_ID \
    -X POST \
    -H 'Content-Length: 0' \
    -H 'anthropic-version: 2026-10-21' \
    -H "Authorization: Bearer $(gcloud auth application-default print-access-token)"
```

### Remove a Telemetry Destination Workspace

**DELETE** `/v1/organizations/telemetry_destinations/{destination_id}/workspaces/{workspace_id}`

Remove one workspace from a destination's workspace list.

Under `include`, the workspace's spans stop going to the destination. Under `exclude`, they start. An archived workspace can be removed too.

The API returns 404 when the workspace isn't on the list. A destination whose `workspaces.type` is `all` doesn't have a list, so the API returns 400.

See the [OpenTelemetry export guide](https://platform.claude.com/docs/en/manage-claude/opentelemetry/api?sdk=http#choose-workspaces-for-a-destination) to learn more about choosing the workspaces of a destination.

#### Path parameters

- `destination_id: string`

  ID of the destination (`tdst_...`).

- `workspace_id: string`

  ID of the workspace to remove (`wrkspc_...`).

#### Headers

- `"anthropic-version": optional string`

  The version of the Claude API you want to use.

  Read more about versioning and our version history [here](https://platform.claude.com/docs/en/api/versioning?sdk=http).

- `"anthropic-beta": optional array of AnthropicBeta`

  Optional header to specify the beta version(s) you want to use.

  - `string`

  - `"computer-use-2024-10-22"`

  - `"computer-use-2025-01-24"`

  - `"output-128k-2025-02-19"`

  - `"mcp-client-2025-04-04"`

  - `"mcp-client-2025-11-20"`

  - `"dev-full-thinking-2025-05-14"`

  - `"interleaved-thinking-2025-05-14"`

  - `"code-execution-2025-05-22"`

  - `"context-1m-2025-08-07"`

  - `"context-management-2025-06-27"`

  - `"model-context-window-exceeded-2025-08-26"`

  - `"fast-mode-2026-02-01"`

  - `"output-300k-2026-03-24"`

  - `"user-profiles-2026-03-24"`

  - `"user-profiles-2026-08-18"`

  - `"user-profiles-2026-09-04"`

  - `"advisor-tool-2026-03-01"`

  - `"managed-agents-2026-04-01"`

  - `"dreaming-2026-04-21"`

  - `"thinking-token-count-2026-05-13"`

  - `"server-side-fallback-2026-06-01"`

  - `"server-side-fallback-2026-07-01"`

  - `"fallback-credit-2026-06-01"`

  - `"fallback-credit-2026-07-01"`

  - `"agent-memory-2026-07-22"`

  - `"mid-conversation-tool-changes-2026-07-01"`

  - `"compact-2026-01-12"`

  - `"computer-use-2025-11-24"`

  - `"mcp-tunnels-2026-06-22"`

  - `"structured-outputs-2025-11-13"`

  - `"task-budgets-2026-03-13"`

  - `"thinking-display-updates-2026-08-18"`

  - `"mid-conversation-output-config-2026-07-01"`

  - `"thinking-binding-controls-2026-08-01"`

  - `"mid-conversation-system-clear-at-2026-08-21"`

  - `"compact-2026-09-04"`

  - `"inline-tools-2026-09-15"`

  - `"mcp-client-2026-09-15"`

  - `"ce-plugins-2026-09-01"`

  - `"spend-limit-reads-2026-09-26"`

  - `"telemetry-destinations-2026-08-11"`

  - `"webhooks-2026-10-07"`

  - `"admin-user-sign-out-2026-10-08"`

  - `"message-threads-2026-08-12"`

  - `"analytics-usage-cost-2026-08-24"`

  - `"experimental-claude-tag-2026-10-21"`

  - `"admin-ip-allowlist-2026-10-22"`

  - `"ce-claude-code-managed-settings-2026-10-06"`

  - `"ce-connectors-2026-09-16"`

  - `"ce-project-tags-2026-10-09"`

  - `"efs-2026-10-01"`

  - `"google-managed-data-controls-2026-09-01"`

  - `"mcp-client-2026-11-21"`

  - `"platform-efs-attestation-2026-11-05"`

  - `"resumption-2026-10-08"`

  - `"thinking-display-titles-2026-12-01"`

  - `"user-profiles-billing-2026-10-01"`

#### Returns

- `BetaDeletedTelemetryDestinationWorkspace object`

  Confirmation that a workspace was removed from a destination's list.

  - `type: "telemetry_destination_workspace_deleted"`

  - `telemetry_destination_id: string`

    ID of the telemetry destination (`tdst_...`).

  - `workspace_id: string`

    ID of the workspace that was removed (`wrkspc_...`).

#### Example

```bash
curl https://api.anthropic.com/v1/organizations/telemetry_destinations/$DESTINATION_ID/workspaces/$WORKSPACE_ID \
    -X DELETE \
    -H 'anthropic-version: 2026-10-21' \
    -H "Authorization: Bearer $ANTHROPIC_API_KEY"
```

##### Response (200)

```json
{
  "telemetry_destination_id": "telemetry_destination_id",
  "type": "telemetry_destination_workspace_deleted",
  "workspace_id": "workspace_id"
}
```
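
Removing a workspace that isn't on the list returns 404, so a cleanup script may want to treat that status as done. This is a minimal sketch that reuses the request above. The function name `remove_workspace` and its messages are hypothetical, and it assumes the destination ID is valid so that a 404 refers to the list entry.

```bash
# Hypothetical helper. $1: destination ID, $2: workspace ID
# Assumption: the destination exists, so 404 means the entry is absent.
remove_workspace() {
  local code
  # -w '%{http_code}' prints the status code; the response body is discarded.
  code=$(curl -sS -o /dev/null -w '%{http_code}' -X DELETE \
    "https://api.anthropic.com/v1/organizations/telemetry_destinations/$1/workspaces/$2" \
    -H 'anthropic-version: 2026-10-21' \
    -H "Authorization: Bearer $ANTHROPIC_API_KEY") || return 1
  case "$code" in
    200) echo "removed" ;;
    404) echo "not on the list" ;;
    *) echo "request failed with status $code" >&2; return 1 ;;   # for example 400 for type "all"
  esac
}
```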

#### Example (Claude Platform on AWS)

```bash
curl https://aws-external-anthropic.$AWS_REGION.api.aws/v1/organizations/telemetry_destinations/$DESTINATION_ID/workspaces/$WORKSPACE_ID \
    -X DELETE \
    -H 'anthropic-version: 2026-10-21' \
    --aws-sigv4 "aws:amz:$AWS_REGION:aws-external-anthropic" \
    --user "$AWS_ACCESS_KEY_ID:$AWS_SECRET_ACCESS_KEY" \
    -H "x-amz-security-token: $AWS_SESSION_TOKEN" \
    -H "anthropic-workspace-id: $ANTHROPIC_AWS_WORKSPACE_ID"
```

#### Example (Google Cloud, Anthropic managed)

```bash
curl https://claude.googleapis.com/v1/projects/$ANTHROPIC_GOOGLE_CLOUD_PROJECT/locations/global/claudeOrganization/invoke/v1/organizations/telemetry_destinations/$DESTINATION_ID/workspaces/$WORKSPACE_ID \
    -X DELETE \
    -H 'anthropic-version: 2026-10-21' \
    -H "Authorization: Bearer $(gcloud auth application-default print-access-token)"
```