---
title: Test a Telemetry Destination
url: https://platform.claude.com/docs/en/api/beta/organization/telemetry_destinations/test
---

# Test a Telemetry Destination

**POST** `/v1/organizations/telemetry_destinations/{destination_id}/test`

Send one test span, named `anthropic.test`, to the destination with its registered headers, and report the destination's answer. The span is sent once, without retries.

The response status is 200 whether or not the destination answered with a 2xx status. Check `result` for the outcome: its type is either `success`, or `failure` with the reason in `error`.

A test does not change the destination's configuration, `state`, or `delivery_health`, and a disabled destination can also be tested. Wait 10 seconds between tests of the same destination; a request sent sooner may be answered with status 429.
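
A client that runs tests from a script may want to handle the 429 case. The following is a minimal sketch, assuming one extra attempt after a 10-second wait is enough. The function name `test_destination` and the single-retry policy are hypothetical; the URL and headers are the ones used in the curl example on this page.

```bash
# Hypothetical helper: request one test, retrying once if the API answers 429.
# Prints the response body and returns 0 only when the HTTP status is 200.
test_destination() {
  local destination_id="$1" attempt response status
  for attempt in 1 2; do
    # -w appends the HTTP status code as the last line of the output.
    response=$(curl -sS -w '\n%{http_code}' -X POST \
      "https://api.anthropic.com/v1/organizations/telemetry_destinations/${destination_id}/test" \
      -H 'Content-Length: 0' \
      -H 'anthropic-version: 2026-10-21' \
      -H "Authorization: Bearer ${ANTHROPIC_API_KEY}") || return 1
    status=$(printf '%s\n' "$response" | tail -n 1)

    # Assumption: one wait of 10 seconds is enough before trying again.
    if [ "$status" = "429" ] && [ "$attempt" -eq 1 ]; then
      sleep 10
      continue
    fi

    # Print everything except the status line.
    printf '%s\n' "$response" | sed '$d'
    if [ "$status" = "200" ]; then return 0; else return 1; fi
  done
}
```

A zero exit code from `test_destination "$DESTINATION_ID"` only means the API accepted the request. Whether the span reached the destination still depends on `result.type` in the printed body.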

## Path parameters

- `destination_id: string`

  ID of the destination to test (starts with `tdst_`).
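
A script can catch an empty or mistyped ID before it sends a request. This is a minimal sketch that checks only the documented `tdst_` prefix; the function name `is_destination_id` and the value `tdst_example` are hypothetical, and passing the check does not mean the destination exists.

```bash
# Hypothetical helper: succeed when the argument is "tdst_" plus at least one character.
is_destination_id() {
  case "$1" in
    tdst_?*) return 0 ;;
    *) return 1 ;;
  esac
}

# "tdst_example" is a made-up ID used only for illustration.
if is_destination_id "tdst_example"; then
  echo "prefix looks valid"
fi
```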

## Headers

- `"anthropic-version": optional string`

  The version of the Claude API you want to use.

  For details, see [versioning and version history](https://platform.claude.com/docs/en/api/versioning?sdk=http).

- `"anthropic-beta": optional array of AnthropicBeta`

  Optional header that specifies one or more beta versions to use.

  - `string`

  - `"computer-use-2024-10-22"`

  - `"computer-use-2025-01-24"`

  - `"output-128k-2025-02-19"`

  - `"mcp-client-2025-04-04"`

  - `"mcp-client-2025-11-20"`

  - `"dev-full-thinking-2025-05-14"`

  - `"interleaved-thinking-2025-05-14"`

  - `"code-execution-2025-05-22"`

  - `"context-1m-2025-08-07"`

  - `"context-management-2025-06-27"`

  - `"model-context-window-exceeded-2025-08-26"`

  - `"fast-mode-2026-02-01"`

  - `"output-300k-2026-03-24"`

  - `"user-profiles-2026-03-24"`

  - `"user-profiles-2026-08-18"`

  - `"user-profiles-2026-09-04"`

  - `"advisor-tool-2026-03-01"`

  - `"managed-agents-2026-04-01"`

  - `"dreaming-2026-04-21"`

  - `"thinking-token-count-2026-05-13"`

  - `"server-side-fallback-2026-06-01"`

  - `"server-side-fallback-2026-07-01"`

  - `"fallback-credit-2026-06-01"`

  - `"fallback-credit-2026-07-01"`

  - `"agent-memory-2026-07-22"`

  - `"mid-conversation-tool-changes-2026-07-01"`

  - `"compact-2026-01-12"`

  - `"computer-use-2025-11-24"`

  - `"mcp-tunnels-2026-06-22"`

  - `"structured-outputs-2025-11-13"`

  - `"task-budgets-2026-03-13"`

  - `"thinking-display-updates-2026-08-18"`

  - `"mid-conversation-output-config-2026-07-01"`

  - `"thinking-binding-controls-2026-08-01"`

  - `"mid-conversation-system-clear-at-2026-08-21"`

  - `"compact-2026-09-04"`

  - `"inline-tools-2026-09-15"`

  - `"mcp-client-2026-09-15"`

  - `"ce-plugins-2026-09-01"`

  - `"spend-limit-reads-2026-09-26"`

  - `"telemetry-destinations-2026-08-11"`

  - `"webhooks-2026-10-07"`

  - `"admin-user-sign-out-2026-10-08"`

  - `"message-threads-2026-08-12"`

  - `"analytics-usage-cost-2026-08-24"`

  - `"experimental-claude-tag-2026-10-21"`

  - `"admin-ip-allowlist-2026-10-22"`

  - `"ce-claude-code-managed-settings-2026-10-06"`

  - `"ce-connectors-2026-09-16"`

  - `"ce-project-tags-2026-10-09"`

  - `"efs-2026-10-01"`

  - `"google-managed-data-controls-2026-09-01"`

  - `"mcp-client-2026-11-21"`

  - `"platform-efs-attestation-2026-11-05"`

  - `"resumption-2026-10-08"`

  - `"thinking-display-titles-2026-12-01"`

  - `"user-profiles-billing-2026-10-01"`
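
Because `anthropic-beta` takes an array, a raw HTTP request has to place the values in a header line. The sketch below assumes the values are joined with commas in a single header. The function name `beta_header` is hypothetical, and the two values are picked from the list only as examples; this page does not state that either one is required.

```bash
# Hypothetical helper: build one anthropic-beta header line from its arguments.
beta_header() {
  # Assumption: multiple beta values are comma-separated.
  # "$*" joins the arguments with the first character of IFS.
  local IFS=,
  printf 'anthropic-beta: %s\n' "$*"
}

beta_header telemetry-destinations-2026-08-11 webhooks-2026-10-07
# anthropic-beta: telemetry-destinations-2026-08-11,webhooks-2026-10-07
```

The output can be passed to curl directly, for example `-H "$(beta_header telemetry-destinations-2026-08-11)"`.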

## Returns

- `BetaTelemetryDestinationTestResponse object`

  The result of one test span sent to a destination.

  - `type: "telemetry_destination_test"`

  - `result: BetaTelemetryDestinationTestResult`

    The outcome of the test: `success` when the destination answered with a 2xx status, otherwise `failure` with the reason in `error`.

    - `BetaTelemetryDestinationTestSuccess object`

      The destination answered the test span with a 2xx status.

      - `type: "success"`

    - `BetaTelemetryDestinationTestFailure object`

      The test span was not delivered.

      - `type: "failure"`

      - `error: string`

        A message that describes why the test span was not delivered, including the HTTP status code when the destination returned one. Examples: `HTTP error (status 403)`, `timeout`, `TLS failure`. It has the same form as the destination's `delivery_health.last_error` and never contains the destination's response body, any header value, a network address, or TLS details.
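
Since both outcomes arrive with status 200, a caller has to branch on `result.type`. The following is a minimal sketch using `grep` and `sed`, assuming each key and its value sit on the same line and that `error` contains no escaped quotes. The function name `summarize_result` and the sample body are hypothetical, with the body assembled from the fields and the example message listed above.

```bash
# Hypothetical helper: print a one-line summary of a 200 response body.
# Returns 0 for a success result and 1 otherwise.
summarize_result() {
  local body="$1" error
  if printf '%s\n' "$body" | grep -Eq '"type"[[:space:]]*:[[:space:]]*"success"'; then
    echo "delivered"
    return 0
  fi
  # Assumption: the error string has no escaped quotes, so [^"]* captures all of it.
  error=$(printf '%s\n' "$body" | sed -n 's/.*"error"[[:space:]]*:[[:space:]]*"\([^"]*\)".*/\1/p')
  echo "not delivered: ${error}"
  return 1
}

# Illustrative failure body, not captured API output.
sample='{"result": {"type": "failure", "error": "HTTP error (status 403)"}, "type": "telemetry_destination_test"}'
summarize_result "$sample" || true
# not delivered: HTTP error (status 403)
```

Pattern matching keeps the sketch free of extra tools; a real JSON parser is the safer choice for production scripts.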

## Example

```bash
# Send an empty POST; set DESTINATION_ID and ANTHROPIC_API_KEY first.
curl "https://api.anthropic.com/v1/organizations/telemetry_destinations/$DESTINATION_ID/test" \
    -X POST \
    -H 'Content-Length: 0' \
    -H 'anthropic-version: 2026-10-21' \
    -H "Authorization: Bearer $ANTHROPIC_API_KEY"
```

### Response (200)

```json
{
  "result": {
    "type": "success"
  },
  "type": "telemetry_destination_test"
}
```

## Example (Claude Platform on AWS)

```bash
# Sign the request with AWS Signature Version 4 (--aws-sigv4 needs curl 7.75.0 or later).
curl "https://aws-external-anthropic.$AWS_REGION.api.aws/v1/organizations/telemetry_destinations/$DESTINATION_ID/test" \
    -X POST \
    -H 'anthropic-version: 2026-10-21' \
    --aws-sigv4 "aws:amz:$AWS_REGION:aws-external-anthropic" \
    --user "$AWS_ACCESS_KEY_ID:$AWS_SECRET_ACCESS_KEY" \
    -H "x-amz-security-token: $AWS_SESSION_TOKEN" \
    -H "anthropic-workspace-id: $ANTHROPIC_AWS_WORKSPACE_ID"
```

## Example (Google Cloud, Anthropic managed)

```bash
# Authenticate with an access token from gcloud Application Default Credentials.
curl "https://claude.googleapis.com/v1/projects/$ANTHROPIC_GOOGLE_CLOUD_PROJECT/locations/global/claudeOrganization/invoke/v1/organizations/telemetry_destinations/$DESTINATION_ID/test" \
    -X POST \
    -H 'Content-Length: 0' \
    -H 'anthropic-version: 2026-10-21' \
    -H "Authorization: Bearer $(gcloud auth application-default print-access-token)"
```