---
title: Tunnel Certificates
url: https://platform.claude.com/docs/en/api/beta/organization/mcp_tunnels/tunnel_certificates
---

# Tunnel Certificates

## Create Tunnel Certificate

**POST** `/v1/organizations/tunnels/{tunnel_id}/certificates`

**Deprecated.** This Admin API endpoint is superseded by `/v1/tunnels` on the Claude API and will be removed after a migration window. New integrations should use [`/v1/tunnels`](https://platform.claude.com/docs/en/api/beta/tunnels?sdk=http) with the `anthropic-beta: mcp-tunnels-2026-06-22` header and a Workload Identity Federation (WIF) token carrying the `workspace:manage_tunnels` scope. Existing integrations continue to work with the `mcp-tunnels-2026-05-19` header and `org:manage_tunnels` scope during the migration window.

Register a public CA certificate for the tunnel.

Anthropic verifies the gateway's server certificate against this CA
when it terminates the inner TLS session. The PEM body must contain
exactly one X.509 certificate and no private-key material. A tunnel
holds at most two non-archived certificates.
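
These constraints can be checked locally before sending a request. The following is a minimal sketch, assuming the CA certificate is stored in a PEM file; `check_ca_pem` is a hypothetical helper name. It only inspects PEM markers and file size, so it does not replace the server's own validation.

```bash
# check_ca_pem is a hypothetical helper, not part of any Anthropic tooling.
# It prints "ok" or the first problem found, and returns non-zero on a problem.
check_ca_pem() {
  local file="$1" cert_count size

  # Exactly one certificate: count the lines holding a PEM begin marker.
  cert_count=$(grep -c -- '-----BEGIN CERTIFICATE-----' "$file" || true)
  if [ "$cert_count" != "1" ]; then
    echo "expected exactly 1 certificate, found ${cert_count:-0}"
    return 1
  fi

  # No private-key material: matches any PEM label ending in "PRIVATE KEY".
  if grep -q -- 'PRIVATE KEY-----' "$file"; then
    echo "file contains private-key material"
    return 1
  fi

  # Assumption: the file is ASCII, so its byte count equals its length.
  size=$(( $(wc -c < "$file") ))
  if [ "$size" -gt 8192 ]; then
    echo "file exceeds the 8192-character limit"
    return 1
  fi

  echo "ok"
}
```

For example, `check_ca_pem ca.pem` rejects a full chain file because it contains more than one certificate. The 8192 limit is the `maxLength` of `ca_certificate_pem`.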

### Path parameters

- `tunnel_id: string`

  ID of the Tunnel.

### Headers

- `"anthropic-version": optional string`

  The version of the Claude API you want to use.

  For details and the version history, see [API versioning](https://platform.claude.com/docs/en/api/versioning?sdk=http).

- `"anthropic-beta": array of AnthropicBeta`

  This endpoint is in beta: requests must send `mcp-tunnels-2026-05-19` in this header. That value is not among the enumerated values below; send it as a plain `string`.

  - `string`

  - `"computer-use-2024-10-22"`

  - `"computer-use-2025-01-24"`

  - `"output-128k-2025-02-19"`

  - `"mcp-client-2025-04-04"`

  - `"mcp-client-2025-11-20"`

  - `"dev-full-thinking-2025-05-14"`

  - `"interleaved-thinking-2025-05-14"`

  - `"code-execution-2025-05-22"`

  - `"context-1m-2025-08-07"`

  - `"context-management-2025-06-27"`

  - `"model-context-window-exceeded-2025-08-26"`

  - `"fast-mode-2026-02-01"`

  - `"output-300k-2026-03-24"`

  - `"user-profiles-2026-03-24"`

  - `"user-profiles-2026-08-18"`

  - `"user-profiles-2026-09-04"`

  - `"advisor-tool-2026-03-01"`

  - `"managed-agents-2026-04-01"`

  - `"dreaming-2026-04-21"`

  - `"thinking-token-count-2026-05-13"`

  - `"server-side-fallback-2026-06-01"`

  - `"server-side-fallback-2026-07-01"`

  - `"fallback-credit-2026-06-01"`

  - `"fallback-credit-2026-07-01"`

  - `"agent-memory-2026-07-22"`

  - `"mid-conversation-tool-changes-2026-07-01"`

  - `"compact-2026-01-12"`

  - `"computer-use-2025-11-24"`

  - `"mcp-tunnels-2026-06-22"`

  - `"structured-outputs-2025-11-13"`

  - `"task-budgets-2026-03-13"`

  - `"thinking-display-updates-2026-08-18"`

  - `"mid-conversation-output-config-2026-07-01"`

  - `"thinking-binding-controls-2026-08-01"`

  - `"mid-conversation-system-clear-at-2026-08-21"`

  - `"compact-2026-09-04"`

  - `"inline-tools-2026-09-15"`

  - `"mcp-client-2026-09-15"`

  - `"ce-plugins-2026-09-01"`

  - `"spend-limit-reads-2026-09-26"`

  - `"telemetry-destinations-2026-08-11"`

  - `"webhooks-2026-10-07"`

  - `"admin-user-sign-out-2026-10-08"`

  - `"message-threads-2026-08-12"`

  - `"analytics-usage-cost-2026-08-24"`

  - `"experimental-claude-tag-2026-10-21"`

  - `"admin-ip-allowlist-2026-10-22"`

  - `"ce-claude-code-managed-settings-2026-10-06"`

  - `"ce-connectors-2026-09-16"`

  - `"ce-project-tags-2026-10-09"`

  - `"efs-2026-10-01"`

  - `"google-managed-data-controls-2026-09-01"`

  - `"mcp-client-2026-11-21"`

  - `"platform-efs-attestation-2026-11-05"`

  - `"resumption-2026-10-08"`

  - `"thinking-display-titles-2026-12-01"`

  - `"user-profiles-billing-2026-10-01"`

### Body parameters

- `ca_certificate_pem: string`

  PEM-encoded X.509 CA certificate. Must contain exactly one certificate and
  no private-key material.

  maxLength: 8192
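
A PEM file spans several lines, so each line break has to be written as `\n` inside the JSON string. One way to build and send the body is sketched here, assuming the file holds a single certificate; `pem_to_request_body` and `create_certificate` are hypothetical helper names.

```bash
# Hypothetical helper: prints a JSON request body for the PEM file in $1.
# Only lines between the certificate markers are copied. They hold base64
# text, so no quotes or backslashes need escaping.
pem_to_request_body() {
  awk '
    BEGIN { printf "{\"ca_certificate_pem\": \"" }
    /-----BEGIN CERTIFICATE-----/,/-----END CERTIFICATE-----/ {
      sub(/\r$/, "")
      printf "%s%s", $0, "\\n"
    }
    END { printf "\"}\n" }
  ' "$1"
}

# Hypothetical helper: streams the generated body to the endpoint.
# Assumes TUNNEL_ID and ANTHROPIC_API_KEY are set in the environment.
create_certificate() {
  pem_to_request_body "$1" |
    curl -sS "https://api.anthropic.com/v1/organizations/tunnels/$TUNNEL_ID/certificates" \
      -H 'Content-Type: application/json' \
      -H 'anthropic-version: 2026-10-21' \
      -H 'anthropic-beta: mcp-tunnels-2026-05-19' \
      -H "Authorization: Bearer $ANTHROPIC_API_KEY" \
      --data-binary @-
}
```

Calling `create_certificate ca.pem` avoids pasting the certificate into the command line by hand.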

### Returns

- `BetaOrganizationTunnelCertificate object`

  - `type: "tunnel_certificate"`

    Object type. Always `tunnel_certificate` for Tunnel Certificates.

    default: tunnel_certificate

  - `id: string`

    ID of the Tunnel Certificate.

  - `archived_at: string or null`

    RFC 3339 datetime string indicating when the certificate was archived, or
    `null` if it is not archived.

    format: date-time

  - `created_at: string`

    RFC 3339 datetime string indicating when the certificate was registered.

    format: date-time

  - `expires_at: string or null`

    RFC 3339 datetime string indicating when the certificate expires, or
    `null` if it does not expire.

    format: date-time

  - `fingerprint: string`

    The certificate's SHA-256 fingerprint, as a lowercase hex string.

  - `tunnel_id: string`

    ID of the Tunnel this certificate is registered against.
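
To confirm that the registered certificate matches your local file, you can compute the fingerprint yourself and compare it with `fingerprint`. This sketch assumes the hash is taken over the certificate's DER bytes, which is the usual convention but is not stated on this page. It also assumes GNU `base64` and `sha256sum` are available; `pem_sha256` is a hypothetical helper name.

```bash
# Hypothetical helper: prints the lowercase hex SHA-256 of a PEM certificate.
# Assumption: the API hashes the DER encoding (the decoded base64 body).
pem_sha256() {
  sed -n '/-----BEGIN CERTIFICATE-----/,/-----END CERTIFICATE-----/p' "$1" |
    grep -v -- '-----' |   # drop the BEGIN and END marker lines
    tr -d '\r\n' |         # join the base64 lines
    base64 -d |            # decode base64 into DER bytes
    sha256sum |            # prints "<hex digest>  -"
    cut -d ' ' -f 1        # keep only the digest
}
```

A mismatch between `pem_sha256 ca.pem` and the returned `fingerprint` suggests that a different certificate was uploaded, or that the DER assumption does not hold.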

### Errors

Any method can also return the general [HTTP errors](https://platform.claude.com/docs/en/api/errors?sdk=http).

Each code below is the value of `error.details.error_code` in the response body.

- `sandbox_egress_restricted` (HTTP status 403)

  The request came from a Claude sandbox with restricted network access, and such sandboxes cannot call this endpoint. Send the request from outside the sandbox, or from a sandbox with unrestricted network access.
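
A script can branch on the status and `error.details.error_code` together to tell this case apart from other 403 responses. The sketch below pulls the code out with `sed` under the assumption that `error_code` appears once in the body; a JSON parser is more robust. `describe_failure` and its messages are hypothetical.

```bash
# Hypothetical helper: $1 is the HTTP status, the response body is on stdin.
describe_failure() {
  local http_status="$1" code

  # Assumption: "error_code" occurs once, so a pattern match can find it.
  code=$(tr -d '\n' |
    sed -n 's/.*"error_code"[[:space:]]*:[[:space:]]*"\([^"]*\)".*/\1/p')

  case "$http_status:$code" in
    403:sandbox_egress_restricted)
      echo "resend from outside the restricted sandbox" ;;
    *)
      echo "HTTP $http_status (error_code: ${code:-none})" ;;
  esac
}
```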

### Example

```bash
curl "https://api.anthropic.com/v1/organizations/tunnels/$TUNNEL_ID/certificates" \
    -H 'Content-Type: application/json' \
    -H 'anthropic-version: 2026-10-21' \
    -H 'anthropic-beta: mcp-tunnels-2026-05-19' \
    -H "Authorization: Bearer $ANTHROPIC_API_KEY" \
    -d '{
          "ca_certificate_pem": "-----BEGIN CERTIFICATE-----\nMIIBexampleEXAMPLEexampleEXAMPLEexampleEXAMPLEexampleEXAMPLEexa\n...illustrative placeholder, not a real certificate...\n-----END CERTIFICATE-----\n"
        }'
```

#### Response (200)

```json
{
  "id": "tcrt_01JmWq4ZxnBvR7tKpY2sLdH9",
  "archived_at": "2024-11-01T23:59:27.427722Z",
  "created_at": "2024-10-30T23:58:27.427722Z",
  "expires_at": "2024-10-30T23:58:27.427722Z",
  "fingerprint": "9f86d081884c7d659a2feaa0c55ad015a3bf4f1b2b0b822cd15d6c15b0f00a08",
  "tunnel_id": "tnl_01Hx9Kp2RtQvMn3sWbYdLcF8",
  "type": "tunnel_certificate"
}
```

## List Tunnel Certificates

**GET** `/v1/organizations/tunnels/{tunnel_id}/certificates`

**Deprecated.** This Admin API endpoint is superseded by `/v1/tunnels` on the Claude API and will be removed after a migration window. New integrations should use [`/v1/tunnels`](https://platform.claude.com/docs/en/api/beta/tunnels?sdk=http) with the `anthropic-beta: mcp-tunnels-2026-06-22` header and a WIF token carrying the `workspace:manage_tunnels` scope. Existing integrations continue to work with the `mcp-tunnels-2026-05-19` header and `org:manage_tunnels` scope during the migration window.

List the certificates registered on a tunnel.

Archived certificates are excluded unless `include_archived` is set to `true`.

### Path parameters

- `tunnel_id: string`

  ID of the Tunnel.

### Query parameters

- `include_archived: optional boolean`

  Include archived certificates in the results. Archived certificates are
  excluded by default.

  default: false

- `limit: optional number`

  Maximum number of certificates to return.

  default: 20, minimum: 1, maximum: 1000

- `page: optional string`

  A tunnel has at most two non-archived certificates, so this list is not
  paginated.
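
The query parameters above can be combined into a request URL as in this minimal sketch. It assumes the boolean is serialized as `true` or `false`; `list_certificates_url` is a hypothetical helper name.

```bash
# Hypothetical helper: prints the list URL.
# Usage: list_certificates_url TUNNEL_ID [include_archived] [limit]
list_certificates_url() {
  # Defaults mirror the documented ones: false and 20.
  local tunnel_id="$1" include_archived="${2:-false}" limit="${3:-20}"

  # Reject non-numeric input before the range check.
  case "$limit" in
    *[!0-9]*) echo "limit must be an integer" >&2; return 1 ;;
  esac
  if [ "$limit" -lt 1 ] || [ "$limit" -gt 1000 ]; then
    echo "limit must be between 1 and 1000" >&2
    return 1
  fi

  # Assumption: the boolean is sent as the literal text true or false.
  printf '%s?include_archived=%s&limit=%s\n' \
    "https://api.anthropic.com/v1/organizations/tunnels/$tunnel_id/certificates" \
    "$include_archived" "$limit"
}
```

Quote the result when passing it to `curl`, as in `curl "$(list_certificates_url "$TUNNEL_ID" true 100)"` plus the required headers.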

### Headers

- `"anthropic-version": optional string`

  The version of the Claude API you want to use.

  For details and the version history, see [API versioning](https://platform.claude.com/docs/en/api/versioning?sdk=http).

- `"anthropic-beta": array of AnthropicBeta`

  This endpoint is in beta: requests must send `mcp-tunnels-2026-05-19` in this header. That value is not among the enumerated values below; send it as a plain `string`.

  - `string`

  - `"computer-use-2024-10-22"`

  - `"computer-use-2025-01-24"`

  - `"output-128k-2025-02-19"`

  - `"mcp-client-2025-04-04"`

  - `"mcp-client-2025-11-20"`

  - `"dev-full-thinking-2025-05-14"`

  - `"interleaved-thinking-2025-05-14"`

  - `"code-execution-2025-05-22"`

  - `"context-1m-2025-08-07"`

  - `"context-management-2025-06-27"`

  - `"model-context-window-exceeded-2025-08-26"`

  - `"fast-mode-2026-02-01"`

  - `"output-300k-2026-03-24"`

  - `"user-profiles-2026-03-24"`

  - `"user-profiles-2026-08-18"`

  - `"user-profiles-2026-09-04"`

  - `"advisor-tool-2026-03-01"`

  - `"managed-agents-2026-04-01"`

  - `"dreaming-2026-04-21"`

  - `"thinking-token-count-2026-05-13"`

  - `"server-side-fallback-2026-06-01"`

  - `"server-side-fallback-2026-07-01"`

  - `"fallback-credit-2026-06-01"`

  - `"fallback-credit-2026-07-01"`

  - `"agent-memory-2026-07-22"`

  - `"mid-conversation-tool-changes-2026-07-01"`

  - `"compact-2026-01-12"`

  - `"computer-use-2025-11-24"`

  - `"mcp-tunnels-2026-06-22"`

  - `"structured-outputs-2025-11-13"`

  - `"task-budgets-2026-03-13"`

  - `"thinking-display-updates-2026-08-18"`

  - `"mid-conversation-output-config-2026-07-01"`

  - `"thinking-binding-controls-2026-08-01"`

  - `"mid-conversation-system-clear-at-2026-08-21"`

  - `"compact-2026-09-04"`

  - `"inline-tools-2026-09-15"`

  - `"mcp-client-2026-09-15"`

  - `"ce-plugins-2026-09-01"`

  - `"spend-limit-reads-2026-09-26"`

  - `"telemetry-destinations-2026-08-11"`

  - `"webhooks-2026-10-07"`

  - `"admin-user-sign-out-2026-10-08"`

  - `"message-threads-2026-08-12"`

  - `"analytics-usage-cost-2026-08-24"`

  - `"experimental-claude-tag-2026-10-21"`

  - `"admin-ip-allowlist-2026-10-22"`

  - `"ce-claude-code-managed-settings-2026-10-06"`

  - `"ce-connectors-2026-09-16"`

  - `"ce-project-tags-2026-10-09"`

  - `"efs-2026-10-01"`

  - `"google-managed-data-controls-2026-09-01"`

  - `"mcp-client-2026-11-21"`

  - `"platform-efs-attestation-2026-11-05"`

  - `"resumption-2026-10-08"`

  - `"thinking-display-titles-2026-12-01"`

  - `"user-profiles-billing-2026-10-01"`

### Returns

- `data: array of BetaOrganizationTunnelCertificate`

  - `type: "tunnel_certificate"`

    Object type. Always `tunnel_certificate` for Tunnel Certificates.

    default: tunnel_certificate

  - `id: string`

    ID of the Tunnel Certificate.

  - `archived_at: string or null`

    RFC 3339 datetime string indicating when the certificate was archived, or
    `null` if it is not archived.

    format: date-time

  - `created_at: string`

    RFC 3339 datetime string indicating when the certificate was registered.

    format: date-time

  - `expires_at: string or null`

    RFC 3339 datetime string indicating when the certificate expires, or
    `null` if it does not expire.

    format: date-time

  - `fingerprint: string`

    The certificate's SHA-256 fingerprint, as a lowercase hex string.

  - `tunnel_id: string`

    ID of the Tunnel this certificate is registered against.

- `next_page: string or null`

  Opaque cursor for the next page, or `null` if there are no more results.

### Errors

Any method can also return the general [HTTP errors](https://platform.claude.com/docs/en/api/errors?sdk=http).

Each code below is the value of `error.details.error_code` in the response body.

- `sandbox_egress_restricted` (HTTP status 403)

  The request came from a Claude sandbox with restricted network access, and such sandboxes cannot call this endpoint. Send the request from outside the sandbox, or from a sandbox with unrestricted network access.

### Example

```bash
curl "https://api.anthropic.com/v1/organizations/tunnels/$TUNNEL_ID/certificates" \
    -H 'anthropic-version: 2026-10-21' \
    -H 'anthropic-beta: mcp-tunnels-2026-05-19' \
    -H "Authorization: Bearer $ANTHROPIC_API_KEY"
```

#### Response (200)

```json
{
  "data": [
    {
      "id": "tcrt_01JmWq4ZxnBvR7tKpY2sLdH9",
      "archived_at": "2024-11-01T23:59:27.427722Z",
      "created_at": "2024-10-30T23:58:27.427722Z",
      "expires_at": "2024-10-30T23:58:27.427722Z",
      "fingerprint": "9f86d081884c7d659a2feaa0c55ad015a3bf4f1b2b0b822cd15d6c15b0f00a08",
      "tunnel_id": "tnl_01Hx9Kp2RtQvMn3sWbYdLcF8",
      "type": "tunnel_certificate"
    }
  ],
  "next_page": "page_MjAyNS0wNS0xNFQwMDowMDowMFo="
}
```
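
Because a tunnel holds at most two non-archived certificates, the list response tells you whether there is room to register another. This sketch counts entries whose `archived_at` is `null` with a text match rather than a JSON parser, which is a simplification; `free_certificate_slots` is a hypothetical helper name.

```bash
# Hypothetical helper: reads a list response on stdin and prints how many
# more certificates fit under the limit of two non-archived certificates.
free_certificate_slots() {
  local active

  # grep -o prints one line per match, so compact JSON is counted correctly.
  # "|| true" covers the case where nothing matches.
  active=$({ grep -o '"archived_at"[[:space:]]*:[[:space:]]*null' || true; } | wc -l)

  echo $(( 2 - active ))
}
```

Piping the `curl` output into `free_certificate_slots` works with or without `include_archived`, since archived entries carry a timestamp and are not counted.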

## Get Tunnel Certificate

**GET** `/v1/organizations/tunnels/{tunnel_id}/certificates/{certificate_id}`

**Deprecated.** This Admin API endpoint is superseded by `/v1/tunnels` on the Claude API and will be removed after a migration window. New integrations should use [`/v1/tunnels`](https://platform.claude.com/docs/en/api/beta/tunnels?sdk=http) with the `anthropic-beta: mcp-tunnels-2026-06-22` header and a WIF token carrying the `workspace:manage_tunnels` scope. Existing integrations continue to work with the `mcp-tunnels-2026-05-19` header and `org:manage_tunnels` scope during the migration window.

Retrieve, by its ID, a single certificate registered on a tunnel.

### Path parameters

- `tunnel_id: string`

  ID of the Tunnel.

- `certificate_id: string`

  ID of the Tunnel Certificate.

### Headers

- `"anthropic-version": optional string`

  The version of the Claude API you want to use.

  For details and the version history, see [API versioning](https://platform.claude.com/docs/en/api/versioning?sdk=http).

- `"anthropic-beta": array of AnthropicBeta`

  This endpoint is in beta: requests must send `mcp-tunnels-2026-05-19` in this header. That value is not among the enumerated values below; send it as a plain `string`.

  - `string`

  - `"computer-use-2024-10-22"`

  - `"computer-use-2025-01-24"`

  - `"output-128k-2025-02-19"`

  - `"mcp-client-2025-04-04"`

  - `"mcp-client-2025-11-20"`

  - `"dev-full-thinking-2025-05-14"`

  - `"interleaved-thinking-2025-05-14"`

  - `"code-execution-2025-05-22"`

  - `"context-1m-2025-08-07"`

  - `"context-management-2025-06-27"`

  - `"model-context-window-exceeded-2025-08-26"`

  - `"fast-mode-2026-02-01"`

  - `"output-300k-2026-03-24"`

  - `"user-profiles-2026-03-24"`

  - `"user-profiles-2026-08-18"`

  - `"user-profiles-2026-09-04"`

  - `"advisor-tool-2026-03-01"`

  - `"managed-agents-2026-04-01"`

  - `"dreaming-2026-04-21"`

  - `"thinking-token-count-2026-05-13"`

  - `"server-side-fallback-2026-06-01"`

  - `"server-side-fallback-2026-07-01"`

  - `"fallback-credit-2026-06-01"`

  - `"fallback-credit-2026-07-01"`

  - `"agent-memory-2026-07-22"`

  - `"mid-conversation-tool-changes-2026-07-01"`

  - `"compact-2026-01-12"`

  - `"computer-use-2025-11-24"`

  - `"mcp-tunnels-2026-06-22"`

  - `"structured-outputs-2025-11-13"`

  - `"task-budgets-2026-03-13"`

  - `"thinking-display-updates-2026-08-18"`

  - `"mid-conversation-output-config-2026-07-01"`

  - `"thinking-binding-controls-2026-08-01"`

  - `"mid-conversation-system-clear-at-2026-08-21"`

  - `"compact-2026-09-04"`

  - `"inline-tools-2026-09-15"`

  - `"mcp-client-2026-09-15"`

  - `"ce-plugins-2026-09-01"`

  - `"spend-limit-reads-2026-09-26"`

  - `"telemetry-destinations-2026-08-11"`

  - `"webhooks-2026-10-07"`

  - `"admin-user-sign-out-2026-10-08"`

  - `"message-threads-2026-08-12"`

  - `"analytics-usage-cost-2026-08-24"`

  - `"experimental-claude-tag-2026-10-21"`

  - `"admin-ip-allowlist-2026-10-22"`

  - `"ce-claude-code-managed-settings-2026-10-06"`

  - `"ce-connectors-2026-09-16"`

  - `"ce-project-tags-2026-10-09"`

  - `"efs-2026-10-01"`

  - `"google-managed-data-controls-2026-09-01"`

  - `"mcp-client-2026-11-21"`

  - `"platform-efs-attestation-2026-11-05"`

  - `"resumption-2026-10-08"`

  - `"thinking-display-titles-2026-12-01"`

  - `"user-profiles-billing-2026-10-01"`

### Returns

- `BetaOrganizationTunnelCertificate object`

  - `type: "tunnel_certificate"`

    Object type. Always `tunnel_certificate` for Tunnel Certificates.

    default: tunnel_certificate

  - `id: string`

    ID of the Tunnel Certificate.

  - `archived_at: string or null`

    RFC 3339 datetime string indicating when the certificate was archived, or
    `null` if it is not archived.

    format: date-time

  - `created_at: string`

    RFC 3339 datetime string indicating when the certificate was registered.

    format: date-time

  - `expires_at: string or null`

    RFC 3339 datetime string indicating when the certificate expires, or
    `null` if it does not expire.

    format: date-time

  - `fingerprint: string`

    The certificate's SHA-256 fingerprint, as a lowercase hex string.

  - `tunnel_id: string`

    ID of the Tunnel this certificate is registered against.

### Errors

Any method can also return the general [HTTP errors](https://platform.claude.com/docs/en/api/errors?sdk=http).

Each code below is the value of `error.details.error_code` in the response body.

- `sandbox_egress_restricted` (HTTP status 403)

  The request came from a Claude sandbox with restricted network access, and such sandboxes cannot call this endpoint. Send the request from outside the sandbox, or from a sandbox with unrestricted network access.

### Example

```bash
curl "https://api.anthropic.com/v1/organizations/tunnels/$TUNNEL_ID/certificates/$CERTIFICATE_ID" \
    -H 'anthropic-version: 2026-10-21' \
    -H 'anthropic-beta: mcp-tunnels-2026-05-19' \
    -H "Authorization: Bearer $ANTHROPIC_API_KEY"
```

#### Response (200)

```json
{
  "id": "tcrt_01JmWq4ZxnBvR7tKpY2sLdH9",
  "archived_at": "2024-11-01T23:59:27.427722Z",
  "created_at": "2024-10-30T23:58:27.427722Z",
  "expires_at": "2024-10-30T23:58:27.427722Z",
  "fingerprint": "9f86d081884c7d659a2feaa0c55ad015a3bf4f1b2b0b822cd15d6c15b0f00a08",
  "tunnel_id": "tnl_01Hx9Kp2RtQvMn3sWbYdLcF8",
  "type": "tunnel_certificate"
}
```

## Archive Tunnel Certificate

**POST** `/v1/organizations/tunnels/{tunnel_id}/certificates/{certificate_id}/archive`

**Deprecated.** This Admin API endpoint is superseded by `/v1/tunnels` on the Claude API and will be removed after a migration window. New integrations should use [`/v1/tunnels`](https://platform.claude.com/docs/en/api/beta/tunnels?sdk=http) with the `anthropic-beta: mcp-tunnels-2026-06-22` header and a WIF token carrying the `workspace:manage_tunnels` scope. Existing integrations continue to work with the `mcp-tunnels-2026-05-19` header and `org:manage_tunnels` scope during the migration window.

Archive a certificate, removing it from the set Anthropic trusts for this tunnel.

The certificate record is retained. Archiving the last non-archived
certificate is permitted; the tunnel rejects MCP traffic until a new
certificate is added.
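
To avoid a window with no trusted certificate, one possible rotation order is to register the new CA, move the gateway to a server certificate issued by it, and only then archive the old CA. This is a sketch rather than a prescribed procedure. It assumes the tunnel currently has one non-archived certificate; `tunnel_post`, `rotate_certificate`, and the cutover command are hypothetical.

```bash
# Hypothetical helper: POSTs to a path under the tunnel.
# Assumes TUNNEL_ID and ANTHROPIC_API_KEY are set in the environment.
tunnel_post() {
  local api_path="$1"
  shift
  # --fail makes curl return non-zero on HTTP status 400 and above.
  curl -sS --fail -X POST \
    "https://api.anthropic.com/v1/organizations/tunnels/$TUNNEL_ID/$api_path" \
    -H 'anthropic-version: 2026-10-21' \
    -H 'anthropic-beta: mcp-tunnels-2026-05-19' \
    -H "Authorization: Bearer $ANTHROPIC_API_KEY" \
    "$@"
}

# Hypothetical helper.
# Usage: rotate_certificate BODY_FILE OLD_CERTIFICATE_ID CUTOVER_COMMAND
rotate_certificate() {
  local body_file="$1" old_id="$2" cutover="$3"

  # Register the new CA. Assumption: one of the two slots is free.
  tunnel_post certificates \
    -H 'Content-Type: application/json' \
    --data-binary "@$body_file" || return 1

  # Run your own command that switches the gateway's server certificate.
  "$cutover" || return 1

  # Archive the old CA only after both earlier steps succeed.
  tunnel_post "certificates/$old_id/archive" -H 'Content-Length: 0'
}
```

If registration or the cutover fails, the function stops before archiving, so the old CA stays trusted.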

### Path parameters

- `tunnel_id: string`

  ID of the Tunnel.

- `certificate_id: string`

  ID of the Tunnel Certificate.

### Headers

- `"anthropic-version": optional string`

  The version of the Claude API you want to use.

  For details and the version history, see [API versioning](https://platform.claude.com/docs/en/api/versioning?sdk=http).

- `"anthropic-beta": array of AnthropicBeta`

  This endpoint is in beta: requests must send `mcp-tunnels-2026-05-19` in this header. That value is not among the enumerated values below; send it as a plain `string`.

  - `string`

  - `"computer-use-2024-10-22"`

  - `"computer-use-2025-01-24"`

  - `"output-128k-2025-02-19"`

  - `"mcp-client-2025-04-04"`

  - `"mcp-client-2025-11-20"`

  - `"dev-full-thinking-2025-05-14"`

  - `"interleaved-thinking-2025-05-14"`

  - `"code-execution-2025-05-22"`

  - `"context-1m-2025-08-07"`

  - `"context-management-2025-06-27"`

  - `"model-context-window-exceeded-2025-08-26"`

  - `"fast-mode-2026-02-01"`

  - `"output-300k-2026-03-24"`

  - `"user-profiles-2026-03-24"`

  - `"user-profiles-2026-08-18"`

  - `"user-profiles-2026-09-04"`

  - `"advisor-tool-2026-03-01"`

  - `"managed-agents-2026-04-01"`

  - `"dreaming-2026-04-21"`

  - `"thinking-token-count-2026-05-13"`

  - `"server-side-fallback-2026-06-01"`

  - `"server-side-fallback-2026-07-01"`

  - `"fallback-credit-2026-06-01"`

  - `"fallback-credit-2026-07-01"`

  - `"agent-memory-2026-07-22"`

  - `"mid-conversation-tool-changes-2026-07-01"`

  - `"compact-2026-01-12"`

  - `"computer-use-2025-11-24"`

  - `"mcp-tunnels-2026-06-22"`

  - `"structured-outputs-2025-11-13"`

  - `"task-budgets-2026-03-13"`

  - `"thinking-display-updates-2026-08-18"`

  - `"mid-conversation-output-config-2026-07-01"`

  - `"thinking-binding-controls-2026-08-01"`

  - `"mid-conversation-system-clear-at-2026-08-21"`

  - `"compact-2026-09-04"`

  - `"inline-tools-2026-09-15"`

  - `"mcp-client-2026-09-15"`

  - `"ce-plugins-2026-09-01"`

  - `"spend-limit-reads-2026-09-26"`

  - `"telemetry-destinations-2026-08-11"`

  - `"webhooks-2026-10-07"`

  - `"admin-user-sign-out-2026-10-08"`

  - `"message-threads-2026-08-12"`

  - `"analytics-usage-cost-2026-08-24"`

  - `"experimental-claude-tag-2026-10-21"`

  - `"admin-ip-allowlist-2026-10-22"`

  - `"ce-claude-code-managed-settings-2026-10-06"`

  - `"ce-connectors-2026-09-16"`

  - `"ce-project-tags-2026-10-09"`

  - `"efs-2026-10-01"`

  - `"google-managed-data-controls-2026-09-01"`

  - `"mcp-client-2026-11-21"`

  - `"platform-efs-attestation-2026-11-05"`

  - `"resumption-2026-10-08"`

  - `"thinking-display-titles-2026-12-01"`

  - `"user-profiles-billing-2026-10-01"`

### Returns

- `BetaOrganizationTunnelCertificate object`

  - `type: "tunnel_certificate"`

    Object type. Always `tunnel_certificate` for Tunnel Certificates.

    default: tunnel_certificate

  - `id: string`

    ID of the Tunnel Certificate.

  - `archived_at: string or null`

    RFC 3339 datetime string indicating when the certificate was archived, or
    `null` if it is not archived.

    format: date-time

  - `created_at: string`

    RFC 3339 datetime string indicating when the certificate was registered.

    format: date-time

  - `expires_at: string or null`

    RFC 3339 datetime string indicating when the certificate expires, or
    `null` if it does not expire.

    format: date-time

  - `fingerprint: string`

    The certificate's SHA-256 fingerprint, as a lowercase hex string.

  - `tunnel_id: string`

    ID of the Tunnel this certificate is registered against.

### Errors

Any method can also return the general [HTTP errors](https://platform.claude.com/docs/en/api/errors?sdk=http).

Each code below is the value of `error.details.error_code` in the response body.

- `sandbox_egress_restricted` (HTTP status 403)

  The request came from a Claude sandbox with restricted network access, and such sandboxes cannot call this endpoint. Send the request from outside the sandbox, or from a sandbox with unrestricted network access.

### Example

```bash
curl "https://api.anthropic.com/v1/organizations/tunnels/$TUNNEL_ID/certificates/$CERTIFICATE_ID/archive" \
    -X POST \
    -H 'Content-Length: 0' \
    -H 'anthropic-version: 2026-10-21' \
    -H 'anthropic-beta: mcp-tunnels-2026-05-19' \
    -H "Authorization: Bearer $ANTHROPIC_API_KEY"
```

#### Response (200)

```json
{
  "id": "tcrt_01JmWq4ZxnBvR7tKpY2sLdH9",
  "archived_at": "2024-11-01T23:59:27.427722Z",
  "created_at": "2024-10-30T23:58:27.427722Z",
  "expires_at": "2024-10-30T23:58:27.427722Z",
  "fingerprint": "9f86d081884c7d659a2feaa0c55ad015a3bf4f1b2b0b822cd15d6c15b0f00a08",
  "tunnel_id": "tnl_01Hx9Kp2RtQvMn3sWbYdLcF8",
  "type": "tunnel_certificate"
}
```

## Domain types

### Beta Organization Tunnel Certificate

- `BetaOrganizationTunnelCertificate object`

  - `type: "tunnel_certificate"`

    Object type. Always `tunnel_certificate` for Tunnel Certificates.

    default: tunnel_certificate

  - `id: string`

    ID of the Tunnel Certificate.

  - `archived_at: string or null`

    RFC 3339 datetime string indicating when the certificate was archived, or
    `null` if it is not archived.

    format: date-time

  - `created_at: string`

    RFC 3339 datetime string indicating when the certificate was registered.

    format: date-time

  - `expires_at: string or null`

    RFC 3339 datetime string indicating when the certificate expires, or
    `null` if it does not expire.

    format: date-time

  - `fingerprint: string`

    The certificate's SHA-256 fingerprint, as a lowercase hex string.

  - `tunnel_id: string`

    ID of the Tunnel this certificate is registered against.
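
The object has no status field, but `archived_at` and `expires_at` together are enough to derive one. The sketch below assumes timestamps are in UTC with a `Z` suffix, as in the sample responses. The labels `archived`, `expired`, and `active`, along with both function names, are hypothetical and are not returned by the API.

```bash
# Hypothetical helper: reduces a UTC RFC 3339 timestamp to YYYYMMDDhhmmss,
# dropping fractional seconds, so timestamps compare as integers.
timestamp_digits() {
  printf '%s' "$1" | cut -c 1-19 | tr -cd '0-9'
}

# Hypothetical helper.
# Usage: certificate_state ARCHIVED_AT EXPIRES_AT [NOW]
# Pass the literal text "null" for fields that are null in the response.
certificate_state() {
  local archived_at="$1" expires_at="$2" now="${3:-}"
  [ -n "$now" ] || now=$(date -u +%Y-%m-%dT%H:%M:%SZ)

  if [ "$archived_at" != "null" ]; then
    echo "archived"
  elif [ "$expires_at" = "null" ]; then
    echo "active"    # a null expires_at means the certificate does not expire
  elif [ "$(timestamp_digits "$expires_at")" -le "$(timestamp_digits "$now")" ]; then
    echo "expired"
  else
    echo "active"
  fi
}
```

The archive check comes first because an archived certificate is no longer trusted for the tunnel, whatever its expiry date.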