---
title: Tunnels
url: https://platform.claude.com/docs/en/api/beta/tunnels
---

# Tunnels

## Create Tunnel

**POST** `/v1/tunnels`

The Tunnels API is in research preview. It requires the `anthropic-beta: mcp-tunnels-2026-06-22` header and may change without a deprecation period. It supersedes the Admin API endpoints at `/v1/organizations/tunnels`, which remain available during a migration window.

Creates a tunnel. Creation allocates a fresh hostname and provisions the tunnel. It is not idempotent, so repeating the request creates another tunnel. The new tunnel rejects MCP traffic until at least one CA certificate is added.

### Headers

- `"anthropic-version": optional string`

  The version of the Claude API you want to use.

  Read more about [versioning and our version history](https://platform.claude.com/docs/en/api/versioning?sdk=http).

- `"anthropic-beta": optional array of AnthropicBeta`

  This endpoint is in beta: although the header is typed as optional, requests must send `mcp-tunnels-2026-06-22` in it.

  - `string`

  - `"computer-use-2024-10-22"`

  - `"computer-use-2025-01-24"`

  - `"output-128k-2025-02-19"`

  - `"mcp-client-2025-04-04"`

  - `"mcp-client-2025-11-20"`

  - `"dev-full-thinking-2025-05-14"`

  - `"interleaved-thinking-2025-05-14"`

  - `"code-execution-2025-05-22"`

  - `"context-1m-2025-08-07"`

  - `"context-management-2025-06-27"`

  - `"model-context-window-exceeded-2025-08-26"`

  - `"fast-mode-2026-02-01"`

  - `"output-300k-2026-03-24"`

  - `"user-profiles-2026-03-24"`

  - `"user-profiles-2026-08-18"`

  - `"user-profiles-2026-09-04"`

  - `"advisor-tool-2026-03-01"`

  - `"managed-agents-2026-04-01"`

  - `"dreaming-2026-04-21"`

  - `"thinking-token-count-2026-05-13"`

  - `"server-side-fallback-2026-06-01"`

  - `"server-side-fallback-2026-07-01"`

  - `"fallback-credit-2026-06-01"`

  - `"fallback-credit-2026-07-01"`

  - `"agent-memory-2026-07-22"`

  - `"mid-conversation-tool-changes-2026-07-01"`

  - `"compact-2026-01-12"`

  - `"computer-use-2025-11-24"`

  - `"mcp-tunnels-2026-06-22"`

  - `"structured-outputs-2025-11-13"`

  - `"task-budgets-2026-03-13"`

  - `"thinking-display-updates-2026-08-18"`

  - `"mid-conversation-output-config-2026-07-01"`

  - `"thinking-binding-controls-2026-08-01"`

  - `"mid-conversation-system-clear-at-2026-08-21"`

  - `"compact-2026-09-04"`

  - `"inline-tools-2026-09-15"`

  - `"mcp-client-2026-09-15"`

  - `"ce-plugins-2026-09-01"`

  - `"spend-limit-reads-2026-09-26"`

  - `"telemetry-destinations-2026-08-11"`

  - `"webhooks-2026-10-07"`

  - `"admin-user-sign-out-2026-10-08"`

  - `"message-threads-2026-08-12"`

  - `"analytics-usage-cost-2026-08-24"`

  - `"experimental-claude-tag-2026-10-21"`

  - `"admin-ip-allowlist-2026-10-22"`

  - `"ce-claude-code-managed-settings-2026-10-06"`

  - `"ce-connectors-2026-09-16"`

  - `"ce-project-tags-2026-10-09"`

  - `"efs-2026-10-01"`

  - `"google-managed-data-controls-2026-09-01"`

  - `"mcp-client-2026-11-21"`

  - `"platform-efs-attestation-2026-11-05"`

  - `"resumption-2026-10-08"`

  - `"thinking-display-titles-2026-12-01"`

  - `"user-profiles-billing-2026-10-01"`

- `"anthropic-workspace-id": optional string`

  Optional header to select the Workspace for this request. The value is a Workspace ID (for example, `wrkspc_011CZkZaBF1tNoB5wlCeusgy`).

  Only needed for credentials that can act on more than one Workspace. A credential that belongs to a specific Workspace may omit it; if sent, it must match that Workspace.
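
The headers above can be collected into one small wrapper. This is a minimal sketch: the function name `tunnels_curl` and the `ANTHROPIC_WORKSPACE_ID` variable are hypothetical, while the header values are the ones used in this page's examples.

```bash
# Hypothetical wrapper: sends the shared headers, then any extra curl arguments.
# Usage: tunnels_curl ENDPOINT [CURL_ARGS...]
tunnels_curl() {
  local endpoint="$1"
  shift
  # Assumption: ANTHROPIC_WORKSPACE_ID is a variable you set yourself.
  # The Workspace header is added only when it is non-empty.
  if [ -n "${ANTHROPIC_WORKSPACE_ID:-}" ]; then
    set -- -H "anthropic-workspace-id: $ANTHROPIC_WORKSPACE_ID" "$@"
  fi
  curl "https://api.anthropic.com$endpoint" \
      -H 'anthropic-version: 2026-10-21' \
      -H 'anthropic-beta: mcp-tunnels-2026-06-22' \
      -H "Authorization: Bearer $ANTHROPIC_API_KEY" \
      "$@"
}
```

For example, `tunnels_curl /v1/tunnels` omits the Workspace header when the variable is unset, which suits a credential that belongs to a single Workspace.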

### Body parameters

- `display_name: optional string or null`

  Optional human-readable name for the tunnel (1-255 characters).

  minLength: 1, maxLength: 255

### Returns

- `BetaTunnel object`

  An MCP tunnel.

  - `type: "tunnel"`

  - `id: string`

    Unique identifier for the tunnel, prefixed with `tnl_`.

  - `archived_at: string or null`

    RFC 3339 datetime string indicating when the tunnel was archived. Null if it is not archived.

    format: date-time

  - `created_at: string`

    RFC 3339 datetime string indicating when the tunnel was created.

    format: date-time

  - `display_name: string or null`

    Human-readable name for the tunnel (1-255 characters). Null if unset or withheld.

  - `domain: string`

    Anthropic-assigned hostname for the tunnel. MCP server URLs whose host is a subdomain of this value are routed through the tunnel. Globally unique and never reused, even after the tunnel is archived.

### Example

```bash
curl https://api.anthropic.com/v1/tunnels \
    -H 'Content-Type: application/json' \
    -H 'anthropic-version: 2026-10-21' \
    -H 'anthropic-beta: mcp-tunnels-2026-06-22' \
    -H "Authorization: Bearer $ANTHROPIC_API_KEY" \
    -d '{
          "display_name": "Internal MCP servers"
        }'
```

#### Response (200)

```json
{
  "id": "id",
  "archived_at": "2019-12-27T18:11:19.117Z",
  "created_at": "2019-12-27T18:11:19.117Z",
  "display_name": "display_name",
  "domain": "domain",
  "type": "tunnel"
}
```
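
A script usually needs the new tunnel's `id` and `domain` for later calls. A minimal sketch, assuming `jq` is installed; the function name `create_tunnel` is hypothetical.

```bash
# Hypothetical helper: creates a tunnel and prints "<id> <domain>".
# Assumes jq is installed.
create_tunnel() {
  local name="$1" body response
  # Check the 1-255 character limit before sending anything.
  if [ "${#name}" -lt 1 ] || [ "${#name}" -gt 255 ]; then
    echo 'display_name must be 1-255 characters' >&2
    return 1
  fi
  # jq escapes quotes and other special characters in the name.
  body=$(jq -cn --arg name "$name" '{display_name: $name}') || return 1
  # No automatic retry: creation is not idempotent.
  response=$(curl --silent --show-error --fail https://api.anthropic.com/v1/tunnels \
      -H 'Content-Type: application/json' \
      -H 'anthropic-version: 2026-10-21' \
      -H 'anthropic-beta: mcp-tunnels-2026-06-22' \
      -H "Authorization: Bearer $ANTHROPIC_API_KEY" \
      -d "$body") || return 1
  printf '%s\n' "$response" | jq -r '"\(.id) \(.domain)"'
}
```

If a request times out, listing tunnels before trying again can show whether the first attempt already created one.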

## Get Tunnel

**GET** `/v1/tunnels/{tunnel_id}`

Fetches a tunnel by ID.

### Path parameters

- `tunnel_id: string`

  ID of the tunnel (`tnl_...`).

### Headers

- `"anthropic-version": optional string`

  The version of the Claude API you want to use.

  Read more about [versioning and our version history](https://platform.claude.com/docs/en/api/versioning?sdk=http).

- `"anthropic-beta": optional array of AnthropicBeta`

  This endpoint is in beta: although the header is typed as optional, requests must send `mcp-tunnels-2026-06-22` in it.

- `"anthropic-workspace-id": optional string`

  Optional header to select the Workspace for this request. The value is a Workspace ID (for example, `wrkspc_011CZkZaBF1tNoB5wlCeusgy`).

  Only needed for credentials that can act on more than one Workspace. A credential that belongs to a specific Workspace may omit it; if sent, it must match that Workspace.

### Returns

- `BetaTunnel object`

  An MCP tunnel.

  - `type: "tunnel"`

  - `id: string`

    Unique identifier for the tunnel, prefixed with `tnl_`.

  - `archived_at: string or null`

    RFC 3339 datetime string indicating when the tunnel was archived. Null if it is not archived.

    format: date-time

  - `created_at: string`

    RFC 3339 datetime string indicating when the tunnel was created.

    format: date-time

  - `display_name: string or null`

    Human-readable name for the tunnel (1-255 characters). Null if unset or withheld.

  - `domain: string`

    Anthropic-assigned hostname for the tunnel. MCP server URLs whose host is a subdomain of this value are routed through the tunnel. Globally unique and never reused, even after the tunnel is archived.

### Example

```bash
curl "https://api.anthropic.com/v1/tunnels/$TUNNEL_ID" \
    -H 'anthropic-version: 2026-10-21' \
    -H 'anthropic-beta: mcp-tunnels-2026-06-22' \
    -H "Authorization: Bearer $ANTHROPIC_API_KEY"
```

#### Response (200)

```json
{
  "id": "id",
  "archived_at": "2019-12-27T18:11:19.117Z",
  "created_at": "2019-12-27T18:11:19.117Z",
  "display_name": "display_name",
  "domain": "domain",
  "type": "tunnel"
}
```
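
Because `archived_at` is null until a tunnel is archived, it can serve as a status check. A minimal sketch, assuming `jq` is installed; the function name `tunnel_state` and the labels `active` and `archived` are hypothetical and not API values.

```bash
# Hypothetical helper: prints "active" or "archived" (illustrative labels).
# Assumes jq is installed.
tunnel_state() {
  local tunnel_id="$1" response
  response=$(curl --silent --show-error --fail "https://api.anthropic.com/v1/tunnels/$tunnel_id" \
      -H 'anthropic-version: 2026-10-21' \
      -H 'anthropic-beta: mcp-tunnels-2026-06-22' \
      -H "Authorization: Bearer $ANTHROPIC_API_KEY") || return 1
  # A null archived_at means the tunnel has not been archived.
  printf '%s\n' "$response" | jq -r 'if .archived_at == null then "active" else "archived" end'
}
```

Here `active` only means "not archived"; a tunnel with no CA certificate still rejects MCP traffic.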

## List Tunnels

**GET** `/v1/tunnels`

Lists tunnels. Results are ordered by creation time, newest first; archived tunnels are excluded unless `include_archived` is set to `true`.

### Query parameters

- `include_archived: optional boolean`

  Whether to include archived tunnels in the results. Defaults to `false`.

- `limit: optional number`

  Maximum number of tunnels to return per page. Defaults to 20, maximum 1000.

  format: int32, maximum: 1000

- `page: optional string`

  Opaque pagination cursor: the `next_page` value from a previous `list_tunnels` response.

### Headers

- `"anthropic-version": optional string`

  The version of the Claude API you want to use.

  Read more about [versioning and our version history](https://platform.claude.com/docs/en/api/versioning?sdk=http).

- `"anthropic-beta": optional array of AnthropicBeta`

  This endpoint is in beta: although the header is typed as optional, requests must send `mcp-tunnels-2026-06-22` in it.

- `"anthropic-workspace-id": optional string`

  Optional header to select the Workspace for this request. The value is a Workspace ID (for example, `wrkspc_011CZkZaBF1tNoB5wlCeusgy`).

  Only needed for credentials that can act on more than one Workspace. A credential that belongs to a specific Workspace may omit it; if sent, it must match that Workspace.

### Returns

- `data: array of BetaTunnel`

  List of tunnels, ordered by `created_at` descending.

  - `type: "tunnel"`

  - `id: string`

    Unique identifier for the tunnel, prefixed with `tnl_`.

  - `archived_at: string or null`

    RFC 3339 datetime string indicating when the tunnel was archived. Null if it is not archived.

    format: date-time

  - `created_at: string`

    RFC 3339 datetime string indicating when the tunnel was created.

    format: date-time

  - `display_name: string or null`

    Human-readable name for the tunnel (1-255 characters). Null if unset or withheld.

  - `domain: string`

    Anthropic-assigned hostname for the tunnel. MCP server URLs whose host is a subdomain of this value are routed through the tunnel. Globally unique and never reused, even after the tunnel is archived.

- `next_page: string or null`

  Pagination cursor for the next page, or null if there are no more results.

### Example

```bash
curl https://api.anthropic.com/v1/tunnels \
    -H 'anthropic-version: 2026-10-21' \
    -H 'anthropic-beta: mcp-tunnels-2026-06-22' \
    -H "Authorization: Bearer $ANTHROPIC_API_KEY"
```

#### Response (200)

```json
{
  "data": [
    {
      "id": "id",
      "archived_at": "2019-12-27T18:11:19.117Z",
      "created_at": "2019-12-27T18:11:19.117Z",
      "display_name": "display_name",
      "domain": "domain",
      "type": "tunnel"
    }
  ],
  "next_page": "next_page"
}
```
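
To walk every page, feed each response's `next_page` back in as `page` until it is null. A minimal sketch, assuming `jq` is installed and that the boolean is sent as the literal `true`; the function name `list_all_tunnels` is hypothetical.

```bash
# Hypothetical helper: prints the ID of every tunnel, archived ones included.
# Assumes jq is installed.
list_all_tunnels() {
  local page='' response
  while :; do
    # Assumption: include_archived accepts the literal "true".
    set -- --data-urlencode 'limit=1000' --data-urlencode 'include_archived=true'
    if [ -n "$page" ]; then
      set -- "$@" --data-urlencode "page=$page"
    fi
    # --get moves the URL-encoded data into the query string.
    response=$(curl --silent --show-error --fail --get https://api.anthropic.com/v1/tunnels "$@" \
        -H 'anthropic-version: 2026-10-21' \
        -H 'anthropic-beta: mcp-tunnels-2026-06-22' \
        -H "Authorization: Bearer $ANTHROPIC_API_KEY") || return 1
    printf '%s\n' "$response" | jq -r '.data[].id'
    # A null next_page becomes an empty string and ends the loop.
    page=$(printf '%s\n' "$response" | jq -r '.next_page // empty')
    [ -n "$page" ] || break
  done
}
```

The cursor is opaque, so the sketch URL-encodes it and passes it back unchanged rather than parsing it.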

## Archive Tunnel

**POST** `/v1/tunnels/{tunnel_id}/archive`

Archives a tunnel. Archival is irreversible: every non-archived certificate on the tunnel is archived in the same operation, the hostname is retired and never re-allocated, and the tunnel token is invalidated. Retrying against an already-archived tunnel changes nothing and returns the tunnel.

### Path parameters

- `tunnel_id: string`

  ID of the tunnel (`tnl_...`).

### Headers

- `"anthropic-version": optional string`

  The version of the Claude API you want to use.

  Read more about [versioning and our version history](https://platform.claude.com/docs/en/api/versioning?sdk=http).

- `"anthropic-beta": optional array of AnthropicBeta`

  This endpoint is in beta: although the header is typed as optional, requests must send `mcp-tunnels-2026-06-22` in it.

- `"anthropic-workspace-id": optional string`

  Optional header to select the Workspace for this request. The value is a Workspace ID (for example, `wrkspc_011CZkZaBF1tNoB5wlCeusgy`).

  Only needed for credentials that can act on more than one Workspace. A credential that belongs to a specific Workspace may omit it; if sent, it must match that Workspace.

### Returns

- `BetaTunnel object`

  An MCP tunnel.

  - `type: "tunnel"`

  - `id: string`

    Unique identifier for the tunnel, prefixed with `tnl_`.

  - `archived_at: string or null`

    RFC 3339 datetime string indicating when the tunnel was archived. Null if it is not archived.

    format: date-time

  - `created_at: string`

    RFC 3339 datetime string indicating when the tunnel was created.

    format: date-time

  - `display_name: string or null`

    Human-readable name for the tunnel (1-255 characters). Null if unset or withheld.

  - `domain: string`

    Anthropic-assigned hostname for the tunnel. MCP server URLs whose host is a subdomain of this value are routed through the tunnel. Globally unique and never reused, even after the tunnel is archived.

### Example

```bash
curl "https://api.anthropic.com/v1/tunnels/$TUNNEL_ID/archive" \
    -X POST \
    -H 'Content-Length: 0' \
    -H 'anthropic-version: 2026-10-21' \
    -H 'anthropic-beta: mcp-tunnels-2026-06-22' \
    -H "Authorization: Bearer $ANTHROPIC_API_KEY"
```

#### Response (200)

```json
{
  "id": "id",
  "archived_at": "2019-12-27T18:11:19.117Z",
  "created_at": "2019-12-27T18:11:19.117Z",
  "display_name": "display_name",
  "domain": "domain",
  "type": "tunnel"
}
```
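
Archival is irreversible but safe to retry, which suggests confirming once and then letting the client retry transient failures. A minimal sketch; the function name `archive_tunnel`, the confirmation prompt, and the retry count are hypothetical choices.

```bash
# Hypothetical helper: asks for confirmation, then archives the tunnel.
archive_tunnel() {
  local tunnel_id="$1" answer
  printf 'Archiving is irreversible. Type %s to confirm: ' "$tunnel_id" >&2
  read -r answer
  if [ "$answer" != "$tunnel_id" ]; then
    echo 'aborted' >&2
    return 1
  fi
  # Retrying is safe: archiving an archived tunnel changes nothing.
  # The retry count of 3 is an arbitrary choice.
  curl --silent --show-error --fail --retry 3 \
      "https://api.anthropic.com/v1/tunnels/$tunnel_id/archive" \
      -X POST \
      -H 'Content-Length: 0' \
      -H 'anthropic-version: 2026-10-21' \
      -H 'anthropic-beta: mcp-tunnels-2026-06-22' \
      -H "Authorization: Bearer $ANTHROPIC_API_KEY"
}
```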

## Reveal Tunnel Token

**POST** `/v1/tunnels/{tunnel_id}/reveal_token`

Reveals a tunnel's connector token. The value is fetched live on each call; Anthropic does not store it. Repeated calls return the same value until the token is rotated. The endpoint uses POST so that the token does not appear in intermediary access logs.

### Path parameters

- `tunnel_id: string`

  ID of the tunnel (`tnl_...`).

### Headers

- `"anthropic-version": optional string`

  The version of the Claude API you want to use.

  Read more about [versioning and our version history](https://platform.claude.com/docs/en/api/versioning?sdk=http).

- `"anthropic-beta": optional array of AnthropicBeta`

  This endpoint is in beta: although the header is typed as optional, requests must send `mcp-tunnels-2026-06-22` in it.

- `"anthropic-workspace-id": optional string`

  Optional header to select the Workspace for this request. The value is a Workspace ID (for example, `wrkspc_011CZkZaBF1tNoB5wlCeusgy`).

  Only needed for credentials that can act on more than one Workspace. A credential that belongs to a specific Workspace may omit it; if sent, it must match that Workspace.

### Returns

- `BetaTunnelToken object`

  A tunnel's connector token.

  - `type: "tunnel_token"`

  - `id: string`

    Stable identifier for the current token value. Changes when the token is rotated.

  - `tunnel_token: string`

    The connector token used to run the tunnel. Treat as a credential.

### Example

```bash
curl "https://api.anthropic.com/v1/tunnels/$TUNNEL_ID/reveal_token" \
    -X POST \
    -H 'Content-Length: 0' \
    -H 'anthropic-version: 2026-10-21' \
    -H 'anthropic-beta: mcp-tunnels-2026-06-22' \
    -H "Authorization: Bearer $ANTHROPIC_API_KEY"
```

#### Response (200)

```json
{
  "id": "id",
  "tunnel_token": "tunnel_token",
  "type": "tunnel_token"
}
```
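
Since the token is a credential, it is better written to a restricted file than printed to a terminal or CI log. A minimal sketch, assuming `jq` is installed and that a local file is an acceptable place to keep it; the function name `save_tunnel_token` is hypothetical.

```bash
# Hypothetical helper: writes the connector token to an owner-only file.
# Assumes jq is installed and that a local file is acceptable storage.
save_tunnel_token() {
  local tunnel_id="$1" dest="$2" response token
  response=$(curl --silent --show-error --fail \
      "https://api.anthropic.com/v1/tunnels/$tunnel_id/reveal_token" \
      -X POST \
      -H 'Content-Length: 0' \
      -H 'anthropic-version: 2026-10-21' \
      -H 'anthropic-beta: mcp-tunnels-2026-06-22' \
      -H "Authorization: Bearer $ANTHROPIC_API_KEY") || return 1
  # -e makes jq fail if tunnel_token is missing or null.
  token=$(printf '%s\n' "$response" | jq -er '.tunnel_token') || return 1
  # umask only affects new files, so remove any existing copy first.
  (umask 077 && rm -f -- "$dest" && printf '%s' "$token" > "$dest")
}
```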

## Rotate Tunnel Token

**POST** `/v1/tunnels/{tunnel_id}/rotate_token`

Rotates a tunnel's connector token. Rotation invalidates the current token for new connections and returns a fresh value; established connections are not severed. A connector restarted after rotation must use the new value.

### Path parameters

- `tunnel_id: string`

  ID of the tunnel (`tnl_...`).

### Headers

- `"anthropic-version": optional string`

  The version of the Claude API you want to use.

  Read more about [versioning and our version history](https://platform.claude.com/docs/en/api/versioning?sdk=http).

- `"anthropic-beta": optional array of AnthropicBeta`

  This endpoint is in beta: although the header is typed as optional, requests must send `mcp-tunnels-2026-06-22` in it.

- `"anthropic-workspace-id": optional string`

  Optional header to select the Workspace for this request. The value is a Workspace ID (for example, `wrkspc_011CZkZaBF1tNoB5wlCeusgy`).

  Only needed for credentials that can act on more than one Workspace. A credential that belongs to a specific Workspace may omit it; if sent, it must match that Workspace.

### Body parameters

- `reason: optional string or null`

  Optional free-text reason for the rotation, recorded for audit.

  maxLength: 1024

### Returns

- `BetaTunnelToken object`

  A tunnel's connector token.

  - `type: "tunnel_token"`

  - `id: string`

    Stable identifier for the current token value. Changes when the token is rotated.

  - `tunnel_token: string`

    The connector token used to run the tunnel. Treat as a credential.

### Example

```bash
curl "https://api.anthropic.com/v1/tunnels/$TUNNEL_ID/rotate_token" \
    -H 'Content-Type: application/json' \
    -H 'anthropic-version: 2026-10-21' \
    -H 'anthropic-beta: mcp-tunnels-2026-06-22' \
    -H "Authorization: Bearer $ANTHROPIC_API_KEY" \
    -d '{}'
```

#### Response (200)

```json
{
  "id": "id",
  "tunnel_token": "tunnel_token",
  "type": "tunnel_token"
}
```
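
A rotation typically records a `reason` and stores the new value where the connector will read it on its next start. A minimal sketch, assuming `jq` is installed and that the connector reads its token from a file; the function name `rotate_tunnel_token` is hypothetical.

```bash
# Hypothetical helper: rotates the token, stores it, and prints the new token id.
# Assumes jq is installed and that the connector reads its token from TOKEN_FILE.
# Usage: rotate_tunnel_token TUNNEL_ID TOKEN_FILE REASON
rotate_tunnel_token() {
  local tunnel_id="$1" dest="$2" reason="$3" body response token
  if [ "${#reason}" -gt 1024 ]; then
    echo 'reason must be at most 1024 characters' >&2
    return 1
  fi
  body=$(jq -cn --arg reason "$reason" '{reason: $reason}') || return 1
  response=$(curl --silent --show-error --fail \
      "https://api.anthropic.com/v1/tunnels/$tunnel_id/rotate_token" \
      -H 'Content-Type: application/json' \
      -H 'anthropic-version: 2026-10-21' \
      -H 'anthropic-beta: mcp-tunnels-2026-06-22' \
      -H "Authorization: Bearer $ANTHROPIC_API_KEY" \
      -d "$body") || return 1
  token=$(printf '%s\n' "$response" | jq -er '.tunnel_token') || return 1
  # Replace the stored token with an owner-only file.
  (umask 077 && rm -f -- "$dest" && printf '%s' "$token" > "$dest") || return 1
  # Print the id, which changes on rotation, instead of the token itself.
  printf '%s\n' "$response" | jq -r '.id'
}
```

Established connections keep running, so the stored value needs to be updated before any connector restarts.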

## Domain types

### Beta Tunnel

- `BetaTunnel object`

  An MCP tunnel.

  - `type: "tunnel"`

  - `id: string`

    Unique identifier for the tunnel, prefixed with `tnl_`.

  - `archived_at: string or null`

    RFC 3339 datetime string indicating when the tunnel was archived. Null if it is not archived.

    format: date-time

  - `created_at: string`

    RFC 3339 datetime string indicating when the tunnel was created.

    format: date-time

  - `display_name: string or null`

    Human-readable name for the tunnel (1-255 characters). Null if unset or withheld.

  - `domain: string`

    Anthropic-assigned hostname for the tunnel. MCP server URLs whose host is a subdomain of this value are routed through the tunnel. Globally unique and never reused, even after the tunnel is archived.
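
The routing rule for `domain` can be sketched as a host-suffix check. This is an illustration rather than the service's matching logic: the function name `routes_through_tunnel` and the domain `abc.tunnel.example` are hypothetical, and it assumes lowercase hostnames and that the bare domain does not count as its own subdomain.

```bash
# Hypothetical helper: succeeds if the URL's host is a subdomain of the domain.
# Assumes lowercase hostnames; the bare domain is treated as not matching.
routes_through_tunnel() {
  local host="${1#*://}" domain="$2"  # drop the scheme
  host="${host%%/*}"                  # drop the path
  host="${host%%:*}"                  # drop the port
  case "$host" in
    ?*."$domain") return 0 ;;
    *) return 1 ;;
  esac
}

# abc.tunnel.example is a made-up domain.
routes_through_tunnel https://mcp.abc.tunnel.example/mcp abc.tunnel.example && echo 'routed'
routes_through_tunnel https://evilabc.tunnel.example/mcp abc.tunnel.example || echo 'not routed'
```

Matching on the leading dot matters: a host that merely ends with the same characters is not a subdomain.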

### Beta Tunnel Token

- `BetaTunnelToken object`

  A tunnel's connector token.

  - `type: "tunnel_token"`

  - `id: string`

    Stable identifier for the current token value. Changes when the token is rotated.

  - `tunnel_token: string`

    The connector token used to run the tunnel. Treat as a credential.

## Tunnels › Certificates

### Create Tunnel Certificate

**POST** `/v1/tunnels/{tunnel_id}/certificates`

Registers a public CA certificate on a tunnel. Anthropic verifies the gateway's server certificate against this CA when it terminates the inner TLS session. A tunnel holds at most two non-archived certificates.

#### Path parameters

- `tunnel_id: string`

  ID of the tunnel (`tnl_...`).

#### Headers

- `"anthropic-version": optional string`

  The version of the Claude API you want to use.

  Read more about [versioning and our version history](https://platform.claude.com/docs/en/api/versioning?sdk=http).

- `"anthropic-beta": optional array of AnthropicBeta`

  This endpoint is in beta: although the header is typed as optional, requests must send `mcp-tunnels-2026-06-22` in it.

- `"anthropic-workspace-id": optional string`

  Optional header to select the Workspace for this request. The value is a Workspace ID (for example, `wrkspc_011CZkZaBF1tNoB5wlCeusgy`).

  Only needed for credentials that can act on more than one Workspace. A credential that belongs to a specific Workspace may omit it; if sent, it must match that Workspace.
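
The header rules above can be sketched as a small wrapper that always sends the beta header and adds `anthropic-workspace-id` only when a Workspace is specified. The function name `tunnels_curl` is hypothetical; the Workspace ID is read from the variable `ANTHROPIC_WORKSPACE_ID`, and the other header values match the examples on this page.

```bash
# Hypothetical helper: calls curl with the headers used by the Tunnels API.
tunnels_curl() {
  # Send the workspace header only if ANTHROPIC_WORKSPACE_ID is set.
  if [ -n "${ANTHROPIC_WORKSPACE_ID:-}" ]; then
    set -- -H "anthropic-workspace-id: $ANTHROPIC_WORKSPACE_ID" "$@"
  fi
  curl -sS --fail \
      -H 'anthropic-version: 2026-10-21' \
      -H 'anthropic-beta: mcp-tunnels-2026-06-22' \
      -H "Authorization: Bearer $ANTHROPIC_API_KEY" \
      "$@"
}
```

With a credential that belongs to a single Workspace, leave the variable unset and call, for example, `tunnels_curl "https://api.anthropic.com/v1/tunnels/$TUNNEL_ID/certificates"`.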

#### Body parameters

- `ca_certificate_pem: string`

  PEM-encoded X.509 CA certificate. Must contain exactly one certificate and no private-key material. Maximum 8KB.

  maxLength: 8192
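
A minimal sketch of a local check for these constraints before uploading. The function name `check_ca_pem` is hypothetical, and the sketch assumes the file is plain ASCII PEM, so its byte count equals its string length. It approximates the documented limits and is not the server's validation logic.

```bash
# Hypothetical helper: returns 0 if the PEM file meets the documented limits.
check_ca_pem() {
  local pem_file="$1" certs size
  [ -r "$pem_file" ] || { echo "cannot read $pem_file" >&2; return 1; }

  # Exactly one certificate block.
  certs=$(grep -c -e '-----BEGIN CERTIFICATE-----' "$pem_file" || true)
  if [ "$certs" -ne 1 ]; then
    echo "expected exactly one certificate, found $certs" >&2
    return 1
  fi

  # No private-key block of any type (RSA, EC, PKCS#8, encrypted).
  if grep -q -e 'PRIVATE KEY-----' "$pem_file"; then
    echo "file contains private-key material" >&2
    return 1
  fi

  # At most 8192 characters (assumes ASCII, so bytes equal characters).
  size=$(wc -c < "$pem_file")
  if [ "$size" -gt 8192 ]; then
    echo "file is $size bytes; the maximum is 8192" >&2
    return 1
  fi
}
```

The check inspects only the PEM armor lines and the file size. It does not parse the certificate or confirm that it is a CA certificate.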

#### Returns

- `BetaTunnelCertificate object`

  A CA certificate attached to a tunnel.

  - `type: "tunnel_certificate"`

  - `id: string`

    Unique identifier for the certificate, prefixed with `tcrt_`.

  - `archived_at: string or null`

    RFC 3339 datetime string indicating when the certificate was archived, or `null` if it is still in the trusted set.

    format: date-time

  - `created_at: string`

    RFC 3339 datetime string indicating when the certificate was registered.

    format: date-time

  - `expires_at: string or null`

    RFC 3339 datetime string indicating when the certificate expires, or `null` if it does not expire.

    format: date-time

  - `fingerprint: string`

    Lowercase hex SHA-256 fingerprint of the certificate's DER encoding.

  - `tunnel_id: string`

    ID of the tunnel the certificate is registered against.
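
To confirm that the registered certificate is the one you meant to upload, you can compute the fingerprint locally and compare it with `fingerprint`. A PEM body is the base64 form of the DER encoding, so decoding it and hashing the bytes should give the same value. This sketch assumes GNU coreutils; the name `pem_fingerprint` is hypothetical.

```bash
# Hypothetical helper: prints the lowercase hex SHA-256 of a PEM certificate's DER bytes.
# Assumes GNU coreutils (base64 -d, sha256sum) and one certificate in the file.
pem_fingerprint() {
  sed -n '/-----BEGIN CERTIFICATE-----/,/-----END CERTIFICATE-----/p' "$1" |
    sed '/^-----/d' |   # drop the BEGIN and END armor lines
    tr -d '\r' |        # tolerate CRLF line endings
    base64 -d |         # base64 body to raw DER bytes
    sha256sum |
    cut -d ' ' -f 1     # keep only the hex digest
}
```

Hashing the PEM file directly gives a different value, because the armor lines and line breaks are not part of the DER encoding.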

#### Example

```bash
curl https://api.anthropic.com/v1/tunnels/$TUNNEL_ID/certificates \
    -H 'Content-Type: application/json' \
    -H 'anthropic-version: 2026-10-21' \
    -H 'anthropic-beta: mcp-tunnels-2026-06-22' \
    -H "Authorization: Bearer $ANTHROPIC_API_KEY" \
    -d '{
          "ca_certificate_pem": "ca_certificate_pem"
        }'
```

##### Response (200)

```json
{
  "id": "id",
  "archived_at": "2019-12-27T18:11:19.117Z",
  "created_at": "2019-12-27T18:11:19.117Z",
  "expires_at": "2019-12-27T18:11:19.117Z",
  "fingerprint": "fingerprint",
  "tunnel_id": "tunnel_id",
  "type": "tunnel_certificate"
}
```
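
A real PEM file spans several lines, and JSON strings cannot contain raw line breaks, so each one must be escaped as `\n` in the request body. One way to build the body from a file is sketched here; `pem_to_body` and `upload_ca` are hypothetical names.

```bash
# Hypothetical helper: prints a JSON request body for the certificate in file $1.
pem_to_body() {
  local escaped
  # Keep only the certificate block, strip CRs, and end each line with a literal \n.
  escaped=$(awk '/-----BEGIN CERTIFICATE-----/,/-----END CERTIFICATE-----/ {
    sub(/\r$/, ""); printf "%s%s", $0, "\\n"
  }' "$1")
  printf '{"ca_certificate_pem": "%s"}' "$escaped"
}

# Hypothetical helper: registers the PEM file $2 on tunnel $1.
upload_ca() {
  pem_to_body "$2" | curl -sS --fail \
      "https://api.anthropic.com/v1/tunnels/$1/certificates" \
      -H 'Content-Type: application/json' \
      -H 'anthropic-version: 2026-10-21' \
      -H 'anthropic-beta: mcp-tunnels-2026-06-22' \
      -H "Authorization: Bearer $ANTHROPIC_API_KEY" \
      --data-binary @-
}
```

Escaping line breaks is enough here because a certificate block contains no quotes or backslashes. For example, `upload_ca "$TUNNEL_ID" ca.pem` registers a hypothetical `ca.pem`.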

### Get Tunnel Certificate

**GET** `/v1/tunnels/{tunnel_id}/certificates/{certificate_id}`

The Tunnels API is in research preview. It requires the `anthropic-beta: mcp-tunnels-2026-06-22` header and may change without a deprecation period. It supersedes the Admin API endpoints at `/v1/organizations/tunnels`, which remain available during a migration window.

Fetches a tunnel certificate by ID.

#### Path parameters

- `tunnel_id: string`

  ID of the tunnel (`tnl_...`).

- `certificate_id: string`

  ID of the certificate (`tcrt_...`).

#### Headers

- `"anthropic-version": optional string`

  The version of the Claude API you want to use.

  Read more about versioning and our version history [here](https://platform.claude.com/docs/en/api/versioning?sdk=http).

- `"anthropic-beta": optional array of AnthropicBeta`

  This endpoint is in beta: requests must send `mcp-tunnels-2026-06-22` in this header.

  - `string`

  - `"computer-use-2024-10-22"`

  - `"computer-use-2025-01-24"`

  - `"output-128k-2025-02-19"`

  - `"mcp-client-2025-04-04"`

  - `"mcp-client-2025-11-20"`

  - `"dev-full-thinking-2025-05-14"`

  - `"interleaved-thinking-2025-05-14"`

  - `"code-execution-2025-05-22"`

  - `"context-1m-2025-08-07"`

  - `"context-management-2025-06-27"`

  - `"model-context-window-exceeded-2025-08-26"`

  - `"fast-mode-2026-02-01"`

  - `"output-300k-2026-03-24"`

  - `"user-profiles-2026-03-24"`

  - `"user-profiles-2026-08-18"`

  - `"user-profiles-2026-09-04"`

  - `"advisor-tool-2026-03-01"`

  - `"managed-agents-2026-04-01"`

  - `"dreaming-2026-04-21"`

  - `"thinking-token-count-2026-05-13"`

  - `"server-side-fallback-2026-06-01"`

  - `"server-side-fallback-2026-07-01"`

  - `"fallback-credit-2026-06-01"`

  - `"fallback-credit-2026-07-01"`

  - `"agent-memory-2026-07-22"`

  - `"mid-conversation-tool-changes-2026-07-01"`

  - `"compact-2026-01-12"`

  - `"computer-use-2025-11-24"`

  - `"mcp-tunnels-2026-06-22"`

  - `"structured-outputs-2025-11-13"`

  - `"task-budgets-2026-03-13"`

  - `"thinking-display-updates-2026-08-18"`

  - `"mid-conversation-output-config-2026-07-01"`

  - `"thinking-binding-controls-2026-08-01"`

  - `"mid-conversation-system-clear-at-2026-08-21"`

  - `"compact-2026-09-04"`

  - `"inline-tools-2026-09-15"`

  - `"mcp-client-2026-09-15"`

  - `"ce-plugins-2026-09-01"`

  - `"spend-limit-reads-2026-09-26"`

  - `"telemetry-destinations-2026-08-11"`

  - `"webhooks-2026-10-07"`

  - `"admin-user-sign-out-2026-10-08"`

  - `"message-threads-2026-08-12"`

  - `"analytics-usage-cost-2026-08-24"`

  - `"experimental-claude-tag-2026-10-21"`

  - `"admin-ip-allowlist-2026-10-22"`

  - `"ce-claude-code-managed-settings-2026-10-06"`

  - `"ce-connectors-2026-09-16"`

  - `"ce-project-tags-2026-10-09"`

  - `"efs-2026-10-01"`

  - `"google-managed-data-controls-2026-09-01"`

  - `"mcp-client-2026-11-21"`

  - `"platform-efs-attestation-2026-11-05"`

  - `"resumption-2026-10-08"`

  - `"thinking-display-titles-2026-12-01"`

  - `"user-profiles-billing-2026-10-01"`

- `"anthropic-workspace-id": optional string`

  Optional header to select the Workspace for this request. The value is a Workspace ID (for example, `wrkspc_011CZkZaBF1tNoB5wlCeusgy`).

  Only needed for credentials that can act on more than one Workspace. A credential that belongs to a specific Workspace may omit it; if sent, it must match that Workspace.

#### Returns

- `BetaTunnelCertificate object`

  A CA certificate attached to a tunnel.

  - `type: "tunnel_certificate"`

  - `id: string`

    Unique identifier for the certificate, prefixed with `tcrt_`.

  - `archived_at: string or null`

    RFC 3339 datetime string indicating when the certificate was archived, or `null` if it is still in the trusted set.

    format: date-time

  - `created_at: string`

    RFC 3339 datetime string indicating when the certificate was registered.

    format: date-time

  - `expires_at: string or null`

    RFC 3339 datetime string indicating when the certificate expires, or `null` if it does not expire.

    format: date-time

  - `fingerprint: string`

    Lowercase hex SHA-256 fingerprint of the certificate's DER encoding.

  - `tunnel_id: string`

    ID of the tunnel the certificate is registered against.

#### Example

```bash
curl https://api.anthropic.com/v1/tunnels/$TUNNEL_ID/certificates/$CERTIFICATE_ID \
    -H 'anthropic-version: 2026-10-21' \
    -H 'anthropic-beta: mcp-tunnels-2026-06-22' \
    -H "Authorization: Bearer $ANTHROPIC_API_KEY"
```

##### Response (200)

```json
{
  "id": "id",
  "archived_at": "2019-12-27T18:11:19.117Z",
  "created_at": "2019-12-27T18:11:19.117Z",
  "expires_at": "2019-12-27T18:11:19.117Z",
  "fingerprint": "fingerprint",
  "tunnel_id": "tunnel_id",
  "type": "tunnel_certificate"
}
```
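
Because `archived_at` is `null` only while a certificate is in the trusted set, a script can use it to report the certificate's state. A minimal sketch follows; the name `cert_status` and its `active` and `archived` labels are hypothetical, and it matches the field with `grep` instead of a JSON parser.

```bash
# Hypothetical helper: prints "active" or "archived" for certificate $2 on tunnel $1.
cert_status() {
  local body
  # Return an error on a failed request instead of reporting a wrong state.
  body=$(curl -sS --fail \
      "https://api.anthropic.com/v1/tunnels/$1/certificates/$2" \
      -H 'anthropic-version: 2026-10-21' \
      -H 'anthropic-beta: mcp-tunnels-2026-06-22' \
      -H "Authorization: Bearer $ANTHROPIC_API_KEY") || return 1

  # A null archived_at means the certificate is still in the trusted set.
  if printf '%s\n' "$body" | grep -Eq '"archived_at":[[:space:]]*null'; then
    echo active
  else
    echo archived
  fi
}
```

The sketch ignores `expires_at`, so an `active` result does not mean the certificate is unexpired.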

### List Tunnel Certificates

**GET** `/v1/tunnels/{tunnel_id}/certificates`

The Tunnels API is in research preview. It requires the `anthropic-beta: mcp-tunnels-2026-06-22` header and may change without a deprecation period. It supersedes the Admin API endpoints at `/v1/organizations/tunnels`, which remain available during a migration window.

Lists the certificates registered on a tunnel. Archived certificates are excluded unless `include_archived` is `true`.

#### Path parameters

- `tunnel_id: string`

  ID of the tunnel (`tnl_...`).

#### Query parameters

- `include_archived: optional boolean`

  Whether to include archived certificates in the results. Defaults to `false`.

- `limit: optional number`

  Maximum number of certificates to return per page. Defaults to 20; the maximum is 1000.

  format: int32, maximum: 1000

- `page: optional string`

  Opaque pagination cursor, taken from the `next_page` field of a previous `list_tunnel_certificates` response.

#### Headers

- `"anthropic-version": optional string`

  The version of the Claude API you want to use.

  Read more about versioning and our version history [here](https://platform.claude.com/docs/en/api/versioning?sdk=http).

- `"anthropic-beta": optional array of AnthropicBeta`

  This endpoint is in beta: requests must send `mcp-tunnels-2026-06-22` in this header.

  - `string`

  - `"computer-use-2024-10-22"`

  - `"computer-use-2025-01-24"`

  - `"output-128k-2025-02-19"`

  - `"mcp-client-2025-04-04"`

  - `"mcp-client-2025-11-20"`

  - `"dev-full-thinking-2025-05-14"`

  - `"interleaved-thinking-2025-05-14"`

  - `"code-execution-2025-05-22"`

  - `"context-1m-2025-08-07"`

  - `"context-management-2025-06-27"`

  - `"model-context-window-exceeded-2025-08-26"`

  - `"fast-mode-2026-02-01"`

  - `"output-300k-2026-03-24"`

  - `"user-profiles-2026-03-24"`

  - `"user-profiles-2026-08-18"`

  - `"user-profiles-2026-09-04"`

  - `"advisor-tool-2026-03-01"`

  - `"managed-agents-2026-04-01"`

  - `"dreaming-2026-04-21"`

  - `"thinking-token-count-2026-05-13"`

  - `"server-side-fallback-2026-06-01"`

  - `"server-side-fallback-2026-07-01"`

  - `"fallback-credit-2026-06-01"`

  - `"fallback-credit-2026-07-01"`

  - `"agent-memory-2026-07-22"`

  - `"mid-conversation-tool-changes-2026-07-01"`

  - `"compact-2026-01-12"`

  - `"computer-use-2025-11-24"`

  - `"mcp-tunnels-2026-06-22"`

  - `"structured-outputs-2025-11-13"`

  - `"task-budgets-2026-03-13"`

  - `"thinking-display-updates-2026-08-18"`

  - `"mid-conversation-output-config-2026-07-01"`

  - `"thinking-binding-controls-2026-08-01"`

  - `"mid-conversation-system-clear-at-2026-08-21"`

  - `"compact-2026-09-04"`

  - `"inline-tools-2026-09-15"`

  - `"mcp-client-2026-09-15"`

  - `"ce-plugins-2026-09-01"`

  - `"spend-limit-reads-2026-09-26"`

  - `"telemetry-destinations-2026-08-11"`

  - `"webhooks-2026-10-07"`

  - `"admin-user-sign-out-2026-10-08"`

  - `"message-threads-2026-08-12"`

  - `"analytics-usage-cost-2026-08-24"`

  - `"experimental-claude-tag-2026-10-21"`

  - `"admin-ip-allowlist-2026-10-22"`

  - `"ce-claude-code-managed-settings-2026-10-06"`

  - `"ce-connectors-2026-09-16"`

  - `"ce-project-tags-2026-10-09"`

  - `"efs-2026-10-01"`

  - `"google-managed-data-controls-2026-09-01"`

  - `"mcp-client-2026-11-21"`

  - `"platform-efs-attestation-2026-11-05"`

  - `"resumption-2026-10-08"`

  - `"thinking-display-titles-2026-12-01"`

  - `"user-profiles-billing-2026-10-01"`

- `"anthropic-workspace-id": optional string`

  Optional header to select the Workspace for this request. The value is a Workspace ID (for example, `wrkspc_011CZkZaBF1tNoB5wlCeusgy`).

  Only needed for credentials that can act on more than one Workspace. A credential that belongs to a specific Workspace may omit it; if sent, it must match that Workspace.

#### Returns

- `data: array of BetaTunnelCertificate`

  List of certificates, ordered by `created_at` descending.

  - `type: "tunnel_certificate"`

  - `id: string`

    Unique identifier for the certificate, prefixed with `tcrt_`.

  - `archived_at: string or null`

    RFC 3339 datetime string indicating when the certificate was archived, or `null` if it is still in the trusted set.

    format: date-time

  - `created_at: string`

    RFC 3339 datetime string indicating when the certificate was registered.

    format: date-time

  - `expires_at: string or null`

    RFC 3339 datetime string indicating when the certificate expires, or `null` if it does not expire.

    format: date-time

  - `fingerprint: string`

    Lowercase hex SHA-256 fingerprint of the certificate's DER encoding.

  - `tunnel_id: string`

    ID of the tunnel the certificate is registered against.

- `next_page: string or null`

  Pagination cursor for the next page, or `null` if there are no more results.

#### Example

```bash
curl https://api.anthropic.com/v1/tunnels/$TUNNEL_ID/certificates \
    -H 'anthropic-version: 2026-10-21' \
    -H 'anthropic-beta: mcp-tunnels-2026-06-22' \
    -H "Authorization: Bearer $ANTHROPIC_API_KEY"
```

##### Response (200)

```json
{
  "data": [
    {
      "id": "id",
      "archived_at": "2019-12-27T18:11:19.117Z",
      "created_at": "2019-12-27T18:11:19.117Z",
      "expires_at": "2019-12-27T18:11:19.117Z",
      "fingerprint": "fingerprint",
      "tunnel_id": "tunnel_id",
      "type": "tunnel_certificate"
    }
  ],
  "next_page": "next_page"
}
```
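
Retrieving every certificate means repeating the request until `next_page` is `null`. This sketch assumes the `next_page` value is sent back unchanged as the `page` query parameter and contains no escaped quotes. The name `list_all_certificates` is hypothetical, and `grep` and `sed` stand in for a JSON parser.

```bash
# Hypothetical helper: prints every certificate ID on tunnel $1, archived ones included.
list_all_certificates() {
  local tunnel_id="$1" page='' body
  while :; do
    # -G sends the --data-urlencode values as URL-encoded query parameters.
    set -- -G --data-urlencode 'include_archived=true' --data-urlencode 'limit=1000'
    if [ -n "$page" ]; then
      # Assumption: next_page is passed back verbatim as `page`.
      set -- "$@" --data-urlencode "page=$page"
    fi

    body=$(curl -sS --fail "$@" \
        "https://api.anthropic.com/v1/tunnels/$tunnel_id/certificates" \
        -H 'anthropic-version: 2026-10-21' \
        -H 'anthropic-beta: mcp-tunnels-2026-06-22' \
        -H "Authorization: Bearer $ANTHROPIC_API_KEY") || return 1

    # Print each tcrt_ ID on this page; an empty page prints nothing.
    printf '%s\n' "$body" |
      { grep -o '"id":[[:space:]]*"tcrt_[^"]*"' || true; } |
      cut -d '"' -f 4

    # A null next_page does not match the quoted pattern, which ends the loop.
    page=$(printf '%s\n' "$body" |
      sed -n 's/.*"next_page":[[:space:]]*"\([^"]*\)".*/\1/p')
    [ -n "$page" ] || break
  done
}
```

The cursor is opaque, so the sketch URL-encodes it rather than assuming it is safe to place in a query string.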

### Archive Tunnel Certificate

**POST** `/v1/tunnels/{tunnel_id}/certificates/{certificate_id}/archive`

The Tunnels API is in research preview. It requires the `anthropic-beta: mcp-tunnels-2026-06-22` header and may change without a deprecation period. It supersedes the Admin API endpoints at `/v1/organizations/tunnels`, which remain available during a migration window.

Archives a tunnel certificate, removing it from the set Anthropic trusts for the tunnel. The certificate record is retained. Archiving the last non-archived certificate is permitted; the tunnel rejects MCP traffic until a new certificate is added.

#### Path parameters

- `tunnel_id: string`

  ID of the tunnel (`tnl_...`).

- `certificate_id: string`

  ID of the certificate to archive (`tcrt_...`).

#### Headers

- `"anthropic-version": optional string`

  The version of the Claude API you want to use.

  Read more about versioning and our version history [here](https://platform.claude.com/docs/en/api/versioning?sdk=http).

- `"anthropic-beta": optional array of AnthropicBeta`

  This endpoint is in beta: requests must send `mcp-tunnels-2026-06-22` in this header.

  - `string`

  - `"computer-use-2024-10-22"`

  - `"computer-use-2025-01-24"`

  - `"output-128k-2025-02-19"`

  - `"mcp-client-2025-04-04"`

  - `"mcp-client-2025-11-20"`

  - `"dev-full-thinking-2025-05-14"`

  - `"interleaved-thinking-2025-05-14"`

  - `"code-execution-2025-05-22"`

  - `"context-1m-2025-08-07"`

  - `"context-management-2025-06-27"`

  - `"model-context-window-exceeded-2025-08-26"`

  - `"fast-mode-2026-02-01"`

  - `"output-300k-2026-03-24"`

  - `"user-profiles-2026-03-24"`

  - `"user-profiles-2026-08-18"`

  - `"user-profiles-2026-09-04"`

  - `"advisor-tool-2026-03-01"`

  - `"managed-agents-2026-04-01"`

  - `"dreaming-2026-04-21"`

  - `"thinking-token-count-2026-05-13"`

  - `"server-side-fallback-2026-06-01"`

  - `"server-side-fallback-2026-07-01"`

  - `"fallback-credit-2026-06-01"`

  - `"fallback-credit-2026-07-01"`

  - `"agent-memory-2026-07-22"`

  - `"mid-conversation-tool-changes-2026-07-01"`

  - `"compact-2026-01-12"`

  - `"computer-use-2025-11-24"`

  - `"mcp-tunnels-2026-06-22"`

  - `"structured-outputs-2025-11-13"`

  - `"task-budgets-2026-03-13"`

  - `"thinking-display-updates-2026-08-18"`

  - `"mid-conversation-output-config-2026-07-01"`

  - `"thinking-binding-controls-2026-08-01"`

  - `"mid-conversation-system-clear-at-2026-08-21"`

  - `"compact-2026-09-04"`

  - `"inline-tools-2026-09-15"`

  - `"mcp-client-2026-09-15"`

  - `"ce-plugins-2026-09-01"`

  - `"spend-limit-reads-2026-09-26"`

  - `"telemetry-destinations-2026-08-11"`

  - `"webhooks-2026-10-07"`

  - `"admin-user-sign-out-2026-10-08"`

  - `"message-threads-2026-08-12"`

  - `"analytics-usage-cost-2026-08-24"`

  - `"experimental-claude-tag-2026-10-21"`

  - `"admin-ip-allowlist-2026-10-22"`

  - `"ce-claude-code-managed-settings-2026-10-06"`

  - `"ce-connectors-2026-09-16"`

  - `"ce-project-tags-2026-10-09"`

  - `"efs-2026-10-01"`

  - `"google-managed-data-controls-2026-09-01"`

  - `"mcp-client-2026-11-21"`

  - `"platform-efs-attestation-2026-11-05"`

  - `"resumption-2026-10-08"`

  - `"thinking-display-titles-2026-12-01"`

  - `"user-profiles-billing-2026-10-01"`

- `"anthropic-workspace-id": optional string`

  Optional header to select the Workspace for this request. The value is a Workspace ID (for example, `wrkspc_011CZkZaBF1tNoB5wlCeusgy`).

  Only needed for credentials that can act on more than one Workspace. A credential that belongs to a specific Workspace may omit it; if sent, it must match that Workspace.

#### Returns

- `BetaTunnelCertificate object`

  A CA certificate attached to a tunnel.

  - `type: "tunnel_certificate"`

  - `id: string`

    Unique identifier for the certificate, prefixed with `tcrt_`.

  - `archived_at: string or null`

    RFC 3339 datetime string indicating when the certificate was archived, or `null` if it is still in the trusted set.

    format: date-time

  - `created_at: string`

    RFC 3339 datetime string indicating when the certificate was registered.

    format: date-time

  - `expires_at: string or null`

    RFC 3339 datetime string indicating when the certificate expires, or `null` if it does not expire.

    format: date-time

  - `fingerprint: string`

    Lowercase hex SHA-256 fingerprint of the certificate's DER encoding.

  - `tunnel_id: string`

    ID of the tunnel the certificate is registered against.

#### Example

```bash
curl https://api.anthropic.com/v1/tunnels/$TUNNEL_ID/certificates/$CERTIFICATE_ID/archive \
    -X POST \
    -H 'Content-Length: 0' \
    -H 'anthropic-version: 2026-10-21' \
    -H 'anthropic-beta: mcp-tunnels-2026-06-22' \
    -H "Authorization: Bearer $ANTHROPIC_API_KEY"
```

##### Response (200)

```json
{
  "id": "id",
  "archived_at": "2019-12-27T18:11:19.117Z",
  "created_at": "2019-12-27T18:11:19.117Z",
  "expires_at": "2019-12-27T18:11:19.117Z",
  "fingerprint": "fingerprint",
  "tunnel_id": "tunnel_id",
  "type": "tunnel_certificate"
}
```
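
Since archiving the last non-archived certificate makes the tunnel reject MCP traffic, order matters when replacing a CA: add the new certificate first, and archive the old one only if that request succeeds. A minimal sketch, assuming a tunnel can hold both certificates at once and that a file already contains the JSON body with `ca_certificate_pem`; the name `rotate_certificate` is hypothetical.

```bash
# Hypothetical helper: rotate_certificate TUNNEL_ID OLD_CERTIFICATE_ID BODY_FILE
# Assumes BODY_FILE holds {"ca_certificate_pem": "..."} for the new CA.
rotate_certificate() {
  local base="https://api.anthropic.com/v1/tunnels/$1/certificates"
  local old_id="$2" body_file="$3"

  # Headers shared by both requests.
  set -- -H 'anthropic-version: 2026-10-21' \
      -H 'anthropic-beta: mcp-tunnels-2026-06-22' \
      -H "Authorization: Bearer $ANTHROPIC_API_KEY"

  # Step 1: register the new certificate; stop here if the request fails.
  curl -sS --fail -o /dev/null "$base" "$@" \
      -H 'Content-Type: application/json' \
      --data-binary "@$body_file" || return 1

  # Step 2: archive the old certificate now that another one is trusted.
  curl -sS --fail "$base/$old_id/archive" "$@" \
      -X POST \
      -H 'Content-Length: 0'
}
```

If the first request fails, the old certificate stays in the trusted set. In practice, you would likely switch any certificates issued by the old CA over to the new one between the two steps.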