---
title: Unpause Deployment
url: https://platform.claude.com/docs/en/api/beta/deployments/unpause
---

# Unpause Deployment

**POST** `/v1/deployments/{deployment_id}/unpause`

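Unpauses a paused deployment so that its autonomous triggers are no longer suppressed, and returns the deployment object.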

## Path parameters

- `deployment_id: string`

  Unique identifier of the deployment to unpause.

## Headers

- `"anthropic-version": optional string`

  The version of the Claude API you want to use.

  Read more about [versioning and our version history](https://platform.claude.com/docs/en/api/versioning?sdk=http).

- `"anthropic-beta": optional array of AnthropicBeta`

  This endpoint is in beta: requests must send `managed-agents-2026-04-01` in this header.

  - `string`

  - `"computer-use-2024-10-22"`

  - `"computer-use-2025-01-24"`

  - `"output-128k-2025-02-19"`

  - `"mcp-client-2025-04-04"`

  - `"mcp-client-2025-11-20"`

  - `"dev-full-thinking-2025-05-14"`

  - `"interleaved-thinking-2025-05-14"`

  - `"code-execution-2025-05-22"`

  - `"context-1m-2025-08-07"`

  - `"context-management-2025-06-27"`

  - `"model-context-window-exceeded-2025-08-26"`

  - `"fast-mode-2026-02-01"`

  - `"output-300k-2026-03-24"`

  - `"user-profiles-2026-03-24"`

  - `"user-profiles-2026-08-18"`

  - `"user-profiles-2026-09-04"`

  - `"advisor-tool-2026-03-01"`

  - `"managed-agents-2026-04-01"`

  - `"dreaming-2026-04-21"`

  - `"thinking-token-count-2026-05-13"`

  - `"server-side-fallback-2026-06-01"`

  - `"server-side-fallback-2026-07-01"`

  - `"fallback-credit-2026-06-01"`

  - `"fallback-credit-2026-07-01"`

  - `"agent-memory-2026-07-22"`

  - `"mid-conversation-tool-changes-2026-07-01"`

  - `"compact-2026-01-12"`

  - `"computer-use-2025-11-24"`

  - `"mcp-tunnels-2026-06-22"`

  - `"structured-outputs-2025-11-13"`

  - `"task-budgets-2026-03-13"`

  - `"thinking-display-updates-2026-08-18"`

  - `"mid-conversation-output-config-2026-07-01"`

  - `"thinking-binding-controls-2026-08-01"`

  - `"mid-conversation-system-clear-at-2026-08-21"`

  - `"compact-2026-09-04"`

  - `"inline-tools-2026-09-15"`

  - `"mcp-client-2026-09-15"`

  - `"ce-plugins-2026-09-01"`

  - `"spend-limit-reads-2026-09-26"`

  - `"telemetry-destinations-2026-08-11"`

  - `"webhooks-2026-10-07"`

  - `"admin-user-sign-out-2026-10-08"`

  - `"message-threads-2026-08-12"`

  - `"analytics-usage-cost-2026-08-24"`

  - `"experimental-claude-tag-2026-10-21"`

  - `"admin-ip-allowlist-2026-10-22"`

  - `"ce-claude-code-managed-settings-2026-10-06"`

  - `"ce-connectors-2026-09-16"`

  - `"ce-project-tags-2026-10-09"`

  - `"efs-2026-10-01"`

  - `"google-managed-data-controls-2026-09-01"`

  - `"mcp-client-2026-11-21"`

  - `"platform-efs-attestation-2026-11-05"`

  - `"resumption-2026-10-08"`

  - `"thinking-display-titles-2026-12-01"`

  - `"user-profiles-billing-2026-10-01"`

- `"anthropic-workspace-id": optional string`

  Optional header to select the Workspace for this request. The value is a Workspace ID (for example, `wrkspc_011CZkZaBF1tNoB5wlCeusgy`).

  Only needed for credentials that can act on more than one Workspace. A credential that belongs to a specific Workspace may omit it; if sent, it must match that Workspace.
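
The header rules above can be sketched as a small shell helper that always sends the required beta value and adds the Workspace header only when an ID is supplied. The function name `print_headers` is hypothetical, the version value is the one used in this page's examples, and several beta names are joined with commas in one header.

```bash
# print_headers (hypothetical helper): print one HTTP header per line.
#   $1     Workspace ID, or "" to omit anthropic-workspace-id
#   $2...  optional extra beta names
print_headers() {
  local workspace_id="$1"
  shift

  # The managed-agents beta is required for this endpoint.
  local betas="managed-agents-2026-04-01"
  local extra
  for extra in "$@"; do
    # Multiple beta names are joined with commas.
    betas="$betas,$extra"
  done

  echo "anthropic-version: 2026-10-21"
  echo "anthropic-beta: $betas"

  # Only needed for credentials that can act on more than one Workspace.
  if [ -n "$workspace_id" ]; then
    echo "anthropic-workspace-id: $workspace_id"
  fi
}

print_headers "wrkspc_011CZkZaBF1tNoB5wlCeusgy"
```

With curl 7.55.0 or later, the output can be piped into a request with `-H @-`, which reads headers from standard input.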

## Returns

- `BetaManagedAgentsDeployment object`

  A deployment is a configured instance of an agent. It binds the agent to everything needed to run it autonomously: an environment, credentials, initial events, and an optional schedule.

  - `type: "deployment"`

  - `id: string`

    Unique identifier for this deployment.

  - `agent: BetaManagedAgentsAgentReference`

    Reference to the agent this deployment runs, resolved to a concrete version.

    - `type: "agent"`

    - `id: string`

    - `version: number`

      format: int32

  - `archived_at: string or null`

    Time the deployment was archived. Null if not archived.

    format: date-time

  - `async_tools: BetaManagedAgentsSessionAsyncTools`

    Whether the agent can keep working and respond to messages while its tool calls run. Applies to each session created from this deployment.

    - `BetaManagedAgentsSessionAsyncToolsEnabled object`

      The agent can keep working while its tool calls run.

      - `type: "enabled"`

    - `BetaManagedAgentsSessionAsyncToolsDisabled object`

      The agent waits for the results of its tool calls before resuming work.

      - `type: "disabled"`

  - `created_at: string`

    Time the deployment was created.

    format: date-time

  - `description: string or null`

    Description of what the deployment does.

  - `environment_id: string`

    ID of the `environment` where sessions run.

  - `initial_events: array of BetaManagedAgentsDeploymentInitialEvent`

    Events sent to each session immediately after creation.

    - `BetaManagedAgentsDeploymentUserMessageEvent object`

      A user message sent to the session.

      - `type: "user.message"`

      - `content: array of BetaManagedAgentsTextBlock or BetaManagedAgentsImageBlock or BetaManagedAgentsDocumentBlock or BetaManagedAgentsRedactedBlock`

        Array of content blocks for the user message.

        - `BetaManagedAgentsTextBlock object`

          Regular text content.

          - `type: "text"`

          - `text: string`

            The text content.

            minLength: 1

        - `BetaManagedAgentsImageBlock object`

          Image content, either specified directly as base64 data or referenced by URL or file ID.

          - `type: "image"`

          - `source: BetaManagedAgentsBase64ImageSource or BetaManagedAgentsURLImageSource or BetaManagedAgentsFileImageSource`

            The source of the image data.

            - `BetaManagedAgentsBase64ImageSource object`

              Base64-encoded image data.

              - `type: "base64"`

              - `data: string`

                Base64-encoded image data.

                minLength: 1

              - `media_type: string`

                MIME type of the image (e.g., "image/png", "image/jpeg", "image/gif", "image/webp").

                minLength: 1

            - `BetaManagedAgentsURLImageSource object`

              Image referenced by URL.

              - `type: "url"`

              - `url: string`

                URL of the image to fetch.

                minLength: 1

            - `BetaManagedAgentsFileImageSource object`

              Image referenced by file ID.

              - `type: "file"`

              - `file_id: string`

                ID of a previously uploaded file.

                minLength: 1

        - `BetaManagedAgentsDocumentBlock object`

          Document content, either specified directly as base64 data or plain text, or referenced by URL or file ID.

          - `type: "document"`

          - `source: BetaManagedAgentsBase64DocumentSource or BetaManagedAgentsPlainTextDocumentSource or BetaManagedAgentsURLDocumentSource or BetaManagedAgentsFileDocumentSource`

            The source of the document data.

            - `BetaManagedAgentsBase64DocumentSource object`

              Base64-encoded document data.

              - `type: "base64"`

              - `data: string`

                Base64-encoded document data.

                minLength: 1

              - `media_type: string`

                MIME type of the document (e.g., "application/pdf").

                minLength: 1

            - `BetaManagedAgentsPlainTextDocumentSource object`

              Plain text document content.

              - `type: "text"`

              - `data: string`

                The plain text content.

                minLength: 1

              - `media_type: "text/plain"`

                MIME type of the text content. Must be "text/plain".

            - `BetaManagedAgentsURLDocumentSource object`

              Document referenced by URL.

              - `type: "url"`

              - `url: string`

                URL of the document to fetch.

                minLength: 1

            - `BetaManagedAgentsFileDocumentSource object`

              Document referenced by file ID.

              - `type: "file"`

              - `file_id: string`

                ID of a previously uploaded file.

                minLength: 1

          - `context: optional string or null`

            Additional context about the document for the model.

          - `title: optional string or null`

            The title of the document.

        - `BetaManagedAgentsRedactedBlock object`

          Placeholder for content withheld by Anthropic model policy.

          - `type: "redacted"`

    - `BetaManagedAgentsDeploymentUserDefineOutcomeEvent object`

      An outcome the agent should work toward. The agent begins work on receipt.

      - `type: "user.define_outcome"`

      - `description: string`

        What the agent should produce. This is the task specification.

      - `rubric: BetaManagedAgentsFileRubric or BetaManagedAgentsTextRubric`

        How to grade the outcome, given as inline text or a file reference.

        - `BetaManagedAgentsFileRubric object`

          Rubric referenced by a file uploaded via the Files API.

          - `type: "file"`

          - `file_id: string`

            ID of the rubric file.

        - `BetaManagedAgentsTextRubric object`

          Rubric content provided inline as text.

          - `type: "text"`

          - `content: string`

            Rubric content, in plain text or Markdown. The grader treats it as freeform text.

      - `max_iterations: optional number or null`

        Maximum number of evaluation and revision cycles before giving up. Defaults to 3; the maximum is 20.

        format: int32

    - `BetaManagedAgentsDeploymentSystemMessageEvent object`

      Privileged context for the accompanying turn and all subsequent turns, appended to the session's system context as a `role: "system"` turn rather than replacing the top-level system prompt.

      - `type: "system.message"`

      - `content: array of BetaManagedAgentsSystemContentBlock`

        System content blocks to append. Text-only.

        - `type: "text"`

        - `text: string`

          The text content.

          minLength: 1

  - `metadata: map[string]`

    Arbitrary key-value metadata. Maximum 16 pairs.

  - `name: string`

    Human-readable name.

  - `paused_reason: BetaManagedAgentsDeploymentPausedReason or null`

    Why the deployment is `paused`. Non-null exactly when `status` is `paused`; null otherwise.

    - `BetaManagedAgentsManualDeploymentPausedReason object`

      The caller invoked the pause endpoint on the deployment.

      - `type: "manual"`

    - `BetaManagedAgentsErrorDeploymentPausedReason object`

      A scheduled run failed with an error that automatically pauses the deployment.

      - `type: "error"`

      - `error: BetaManagedAgentsDeploymentPausedReasonErrorObject`

        The failed run's error.

        - `BetaManagedAgentsEnvironmentArchivedDeploymentPausedReasonErrorObject object`

          The deployment's environment was archived.

          - `type: "environment_archived_error"`

        - `BetaManagedAgentsAgentArchivedDeploymentPausedReasonErrorObject object`

          The deployment's agent was archived.

          - `type: "agent_archived_error"`

        - `BetaManagedAgentsEnvironmentNotFoundDeploymentPausedReasonErrorObject object`

          The deployment's environment no longer exists.

          - `type: "environment_not_found_error"`

        - `BetaManagedAgentsVaultNotFoundDeploymentPausedReasonErrorObject object`

          A vault referenced by the deployment no longer exists.

          - `type: "vault_not_found_error"`

        - `BetaManagedAgentsFileNotFoundDeploymentPausedReasonErrorObject object`

          A file resource referenced by the deployment no longer exists.

          - `type: "file_not_found_error"`

        - `BetaManagedAgentsSessionResourceNotFoundDeploymentPausedReasonErrorObject object`

          A referenced resource no longer exists and its kind was not reported.

          - `type: "session_resource_not_found_error"`

        - `BetaManagedAgentsWorkspaceArchivedDeploymentPausedReasonErrorObject object`

          The deployment's workspace was archived.

          - `type: "workspace_archived_error"`

        - `BetaManagedAgentsOrganizationDisabledDeploymentPausedReasonErrorObject object`

          The deployment's organization is disabled.

          - `type: "organization_disabled_error"`

        - `BetaManagedAgentsMemoryStoreArchivedDeploymentPausedReasonErrorObject object`

          A memory store referenced by the deployment is archived.

          - `type: "memory_store_archived_error"`

        - `BetaManagedAgentsSkillNotFoundDeploymentPausedReasonErrorObject object`

          A skill referenced by the deployment's agent no longer exists.

          - `type: "skill_not_found_error"`

        - `BetaManagedAgentsVaultArchivedDeploymentPausedReasonErrorObject object`

          A vault referenced by the deployment is archived.

          - `type: "vault_archived_error"`

        - `BetaManagedAgentsUnknownDeploymentPausedReasonErrorObject object`

          An unrecognized error auto-paused the deployment. A fallback variant; matches a run whose `error.type` is `unknown_error`.

          - `type: "unknown_error"`

        - `BetaManagedAgentsSelfHostedResourcesUnsupportedDeploymentPausedReasonErrorObject object`

          The deployment configures resources, but its environment is self-hosted and cannot mount them.

          - `type: "self_hosted_resources_unsupported_error"`

        - `BetaManagedAgentsMCPEgressBlockedDeploymentPausedReasonErrorObject object`

          An MCP server host used by the deployment's agent is blocked by the environment's network policy.

          - `type: "mcp_egress_blocked_error"`

  - `resources: array of BetaManagedAgentsSessionResourceConfig`

    Resources attached to sessions created from this deployment. Echoes the input minus write-only credentials.

    - `BetaManagedAgentsGitHubRepositoryResourceConfig object`

      A GitHub repository mounted into each session's container. The authorization token is write-only and never returned.

      - `type: "github_repository"`

      - `url: string`

        GitHub URL of the repository.

      - `checkout: optional BetaManagedAgentsBranchCheckout or BetaManagedAgentsCommitCheckout or null`

        Branch or commit to check out. Defaults to the repository's default branch.

        - `BetaManagedAgentsBranchCheckout object`

          - `type: "branch"`

          - `name: string`

            Branch name to check out.

            minLength: 1, maxLength: 255

        - `BetaManagedAgentsCommitCheckout object`

          - `type: "commit"`

          - `sha: string`

            Full commit SHA to check out.

            minLength: 7, maxLength: 64, pattern: ^[0-9a-fA-F]+$

      - `mount_path: optional string or null`

        Mount path in the container. Defaults to `/workspace/<repo-name>`.

    - `BetaManagedAgentsFileResourceConfig object`

      A file mounted into each session's container.

      - `type: "file"`

      - `file_id: string`

        ID of a previously uploaded file.

      - `mount_path: optional string or null`

        Mount path in the container. Defaults to `/mnt/session/uploads/<file_id>`.

    - `BetaManagedAgentsMemoryStoreResourceConfig object`

      A memory store attached to each session created from this deployment.

      - `type: "memory_store"`

      - `memory_store_id: string`

        The memory store ID (`memstore_...`). Must belong to the caller's organization and workspace.

      - `access: optional "read_write" or "read_only" or null`

        Access mode for the mounted store. Defaults to `read_write`. `read_only` mounts the store as a read-only filesystem.

        - `"read_write"`

        - `"read_only"`

      - `instructions: optional string or null`

        Per-attachment guidance for the agent on how to use this store. Rendered into the memory section of the system prompt. Maximum 4096 characters.

  - `schedule: BetaManagedAgentsSchedule or null`

    Recurring cron schedule. When set, the deployment runs on that schedule; null means it runs only when triggered manually. The cron variant includes computed timestamps (upcoming run times and last run).

    - `type: "cron"`

    - `expression: string`

      5-field POSIX cron expression: minute hour day-of-month month day-of-week (e.g., `0 9 * * 1-5` for weekdays at 9am). Day-of-week is 0-7, where 0 and 7 both mean Sunday. Extended cron syntax (seconds or year fields, and the special characters `L`, `W`, `#`, and `?`) is not supported, nor are predefined shortcuts such as `@daily`.

      minLength: 1, maxLength: 256

    - `timezone: string`

      IANA timezone identifier (e.g., "America/Los_Angeles", "UTC").

      minLength: 1

    - `last_run_at: optional string or null`

      Time the most recent scheduled run actually started. Null until one completes; preserved after the deployment is archived. Manual runs do not update this.

      format: date-time

    - `upcoming_runs_at: optional array of string`

      Up to 5 timestamps of upcoming cron occurrences. Non-empty for active and paused deployments (for a paused deployment, it reflects what the schedule would do if unpaused); empty once the deployment is archived (`archived_at` set). Each occurrence is offset by a small per-schedule jitter, so a run starts at or shortly after its listed time.

  - `status: BetaManagedAgentsDeploymentStatus`

    Computed status of the deployment: `active` or `paused`. Archived deployments report `active` with `archived_at` set.

    - `"active"`

      The deployment is active and can run sessions. Archived deployments also report this status; check `archived_at` to distinguish them.

    - `"paused"`

      The deployment is paused. Autonomous triggers are suppressed; manual runs are still permitted.

  - `updated_at: string`

    Time the deployment was last updated.

    format: date-time

  - `vault_ids: array of string`

    Vault IDs supplying stored credentials for sessions created from this deployment.

  - `budget: optional BetaManagedAgentsBudgetLimit or null`

    Spend ceiling applied to each session created from this deployment. Absent when no budget is set.

    - `type: "limit"`

    - `max_list_cost: BetaMonetaryAmount`

      Maximum list cost the session may accrue. List price is used regardless of any negotiated discount, so the cap takes effect at or before the point where the actual charge reaches it.

      - `amount: string`

        Amount in minor units of the currency, as an integer decimal string with no leading zeros: "2500" is $25.00 and "50" is fifty cents. The value is a string rather than a number so that no floating-point rounding is ever applied.

        maxLength: 19, pattern: ^(0|[1-9]\d*)$

      - `currency: BetaCurrency`

        Uppercase ISO 4217 currency code. `USD` is currently the only supported value; the accepted set is closed and grows only when a new currency is priced.
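
Because archived deployments also report `active`, `status` alone does not describe a deployment's state. The sketch below combines `status`, `archived_at`, and `paused_reason` into one label. The function names and label strings are hypothetical, and `classify_json` assumes `jq` is installed.

```bash
# classify_deployment (hypothetical helper): print a label for a deployment.
#   $1 status   $2 archived_at   $3 paused_reason.type   $4 paused_reason.error.type
# Missing or null fields are passed as the literal string "null".
classify_deployment() {
  local state="$1" archived_at="$2" reason="$3" error_type="$4"

  if [ "$archived_at" != "null" ]; then
    # Check this first: archived deployments also report "active".
    echo "archived"
  elif [ "$state" = "active" ]; then
    echo "active"
  elif [ "$reason" = "manual" ]; then
    echo "paused manually"
  else
    # paused_reason.type is "error": report the failed run's error type.
    echo "paused by $error_type"
  fi
}

# classify_json (hypothetical helper, assumes jq): read a deployment object
# on stdin. The substitution is left unquoted on purpose so the four
# space-free values split into four arguments.
classify_json() {
  classify_deployment $(jq -r '[
    .status,
    (.archived_at // "null"),
    (.paused_reason.type // "null"),
    (.paused_reason.error.type // "null")
  ] | join(" ")')
}

classify_deployment paused null error vault_archived_error  # paused by vault_archived_error
```

For an error pause, it is likely worth resolving the reported cause before unpausing, since a later scheduled run could presumably fail the same way and pause the deployment again.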

## Example

```bash
curl https://api.anthropic.com/v1/deployments/$DEPLOYMENT_ID/unpause \
    -X POST \
    -H 'Content-Length: 0' \
    -H 'anthropic-version: 2026-10-21' \
    -H 'anthropic-beta: managed-agents-2026-04-01' \
    -H "Authorization: Bearer $ANTHROPIC_API_KEY"
```
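
By default, curl exits with status 0 even when the server returns an HTTP error, so a script has to inspect the status code itself. A minimal sketch wraps the same request and fails on anything other than 200; the function name `unpause_deployment` is hypothetical, and treating every non-200 code as a failure is an assumption.

```bash
# unpause_deployment (hypothetical helper): print the response body and
# return non-zero unless the API answered with HTTP 200.
unpause_deployment() {
  local deployment_id="$1" response http_code

  # -w appends the HTTP status code on its own final line.
  response="$(curl -sS -w '\n%{http_code}' \
    "https://api.anthropic.com/v1/deployments/$deployment_id/unpause" \
    -X POST \
    -H 'Content-Length: 0' \
    -H 'anthropic-version: 2026-10-21' \
    -H 'anthropic-beta: managed-agents-2026-04-01' \
    -H "Authorization: Bearer $ANTHROPIC_API_KEY")"

  http_code="$(printf '%s\n' "$response" | tail -n 1)"
  # Everything except the last line is the response body.
  printf '%s\n' "$response" | sed '$d'

  # Assumption: any status other than 200 counts as a failure.
  if [ "$http_code" != "200" ]; then
    echo "unpause failed with HTTP $http_code" >&2
    return 1
  fi
}
```

Calling `unpause_deployment "$DEPLOYMENT_ID"` prints the body in both cases, so any error details remain visible.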

### Response (200)

```json
{
  "id": "depl_011CZkZcDH3vPqd7xnEfwTai",
  "agent": {
    "id": "agent_011CZkYpogX7uDKUyvBTophP",
    "type": "agent",
    "version": 1
  },
  "archived_at": null,
  "async_tools": {
    "type": "disabled"
  },
  "created_at": "2026-03-15T10:00:00Z",
  "description": "Compiles yesterday's orders into a report every weekday morning.",
  "environment_id": "env_011CZkZ9X2dpNyB7HsEFoRfW",
  "initial_events": [
    {
      "content": [
        {
          "text": "Compile yesterday's orders into report.md.",
          "type": "text"
        }
      ],
      "type": "user.message"
    }
  ],
  "metadata": {},
  "name": "Daily order report",
  "paused_reason": null,
  "resources": [],
  "schedule": {
    "expression": "0 9 * * 1-5",
    "timezone": "America/Los_Angeles",
    "type": "cron",
    "last_run_at": "2026-03-16T16:00:09Z",
    "upcoming_runs_at": [
      "2026-03-17T16:00:00Z",
      "2026-03-18T16:00:00Z"
    ]
  },
  "status": "active",
  "type": "deployment",
  "updated_at": "2026-03-15T10:00:00Z",
  "vault_ids": [
    "vlt_011CZkZDLs7fYzm1hXNPeRjv"
  ],
  "budget": {
    "max_list_cost": {
      "amount": "2500",
      "currency": "USD"
    },
    "type": "limit"
  }
}
```
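
The `budget.max_list_cost.amount` value in this response is a string of minor units. One way to display it is sketched below; the function name `format_usd` is hypothetical, and it assumes `USD` with two minor-unit digits.

```bash
# format_usd (hypothetical helper): format a minor-unit amount as dollars.
# Assumption: the currency is USD, which has two minor-unit digits.
format_usd() {
  local amount="$1" dollars cents

  # Enforce the documented pattern and maxLength of 19.
  if ! printf '%s\n' "$amount" | grep -Eq '^(0|[1-9][0-9]*)$' \
      || [ "${#amount}" -gt 19 ]; then
    echo "invalid amount: $amount" >&2
    return 1
  fi

  # Left-pad to three digits so there is always a dollars part.
  while [ "${#amount}" -lt 3 ]; do
    amount="0$amount"
  done

  dollars="${amount%??}"        # all but the last two digits
  cents="${amount#"$dollars"}"  # the last two digits
  printf '$%s.%s\n' "$dollars" "$cents"
}

format_usd 2500  # $25.00
format_usd 50    # $0.50
```

The helper uses string slicing instead of arithmetic: this avoids floating-point rounding, and a 19-digit value can exceed the signed 64-bit range that shell arithmetic typically uses.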

## Example (Claude Platform on AWS)

```bash
curl https://aws-external-anthropic.$AWS_REGION.api.aws/v1/deployments/$DEPLOYMENT_ID/unpause \
    -X POST \
    -H 'anthropic-version: 2026-10-21' \
    -H 'anthropic-beta: managed-agents-2026-04-01' \
    --aws-sigv4 "aws:amz:$AWS_REGION:aws-external-anthropic" \
    --user "$AWS_ACCESS_KEY_ID:$AWS_SECRET_ACCESS_KEY" \
    -H "x-amz-security-token: $AWS_SESSION_TOKEN" \
    -H "anthropic-workspace-id: $ANTHROPIC_AWS_WORKSPACE_ID"
```

## Example (Google Cloud, Anthropic managed)

```bash
curl https://claude.googleapis.com/v1/projects/$ANTHROPIC_GOOGLE_CLOUD_PROJECT/locations/global/workspaces/$ANTHROPIC_GOOGLE_CLOUD_WORKSPACE_ID/invoke/v1/deployments/$DEPLOYMENT_ID/unpause \
    -X POST \
    -H 'Content-Length: 0' \
    -H 'anthropic-version: 2026-10-21' \
    -H 'anthropic-beta: managed-agents-2026-04-01' \
    -H "Authorization: Bearer $(gcloud auth application-default print-access-token)"
```
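
All three examples share the path `/v1/deployments/{deployment_id}/unpause` and use different base URLs. A sketch that selects the URL per platform follows; the function name `unpause_url` and the platform keys `anthropic`, `aws`, and `gcp` are hypothetical, while the base URLs and environment variables come from the examples above.

```bash
# unpause_url (hypothetical helper): print the unpause URL for a platform.
#   $1 platform key (hypothetical: anthropic, aws, or gcp)
#   $2 deployment ID
unpause_url() {
  local platform="$1" deployment_id="$2" base

  case "$platform" in
    anthropic)
      base="https://api.anthropic.com"
      ;;
    aws)
      base="https://aws-external-anthropic.$AWS_REGION.api.aws"
      ;;
    gcp)
      # The Workspace ID is part of the URL on Google Cloud.
      base="https://claude.googleapis.com/v1/projects/$ANTHROPIC_GOOGLE_CLOUD_PROJECT"
      base="$base/locations/global/workspaces/$ANTHROPIC_GOOGLE_CLOUD_WORKSPACE_ID/invoke"
      ;;
    *)
      echo "unknown platform: $platform" >&2
      return 1
      ;;
  esac

  echo "$base/v1/deployments/$deployment_id/unpause"
}

unpause_url anthropic depl_011CZkZcDH3vPqd7xnEfwTai
```

The helper covers only the URL; authentication still differs per platform, as shown in each example.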