---
title: Update a Credential
url: https://platform.claude.com/docs/en/api/beta/vaults/credentials/update
---

# Update a Credential

**POST** `/v1/vaults/{vault_id}/credentials/{credential_id}`

Updates the `auth` settings, `display_name`, or `metadata` of a credential stored in a vault.

## Path parameters

- `vault_id: string`

  Identifier of the vault containing the credential.

- `credential_id: string`

  Unique identifier of the credential to update.

## Headers

- `"anthropic-version": optional string`

  The version of the Claude API you want to use.

  Read more about versioning and our version history in the [versioning documentation](https://platform.claude.com/docs/en/api/versioning?sdk=http).

- `"anthropic-beta": optional array of AnthropicBeta`

  This endpoint is in beta, so requests must include `managed-agents-2026-04-01` in this header even though the header is typed as optional.

  - `string`

  - `"computer-use-2024-10-22"`

  - `"computer-use-2025-01-24"`

  - `"output-128k-2025-02-19"`

  - `"mcp-client-2025-04-04"`

  - `"mcp-client-2025-11-20"`

  - `"dev-full-thinking-2025-05-14"`

  - `"interleaved-thinking-2025-05-14"`

  - `"code-execution-2025-05-22"`

  - `"context-1m-2025-08-07"`

  - `"context-management-2025-06-27"`

  - `"model-context-window-exceeded-2025-08-26"`

  - `"fast-mode-2026-02-01"`

  - `"output-300k-2026-03-24"`

  - `"user-profiles-2026-03-24"`

  - `"user-profiles-2026-08-18"`

  - `"user-profiles-2026-09-04"`

  - `"advisor-tool-2026-03-01"`

  - `"managed-agents-2026-04-01"`

  - `"dreaming-2026-04-21"`

  - `"thinking-token-count-2026-05-13"`

  - `"server-side-fallback-2026-06-01"`

  - `"server-side-fallback-2026-07-01"`

  - `"fallback-credit-2026-06-01"`

  - `"fallback-credit-2026-07-01"`

  - `"agent-memory-2026-07-22"`

  - `"mid-conversation-tool-changes-2026-07-01"`

  - `"compact-2026-01-12"`

  - `"computer-use-2025-11-24"`

  - `"mcp-tunnels-2026-06-22"`

  - `"structured-outputs-2025-11-13"`

  - `"task-budgets-2026-03-13"`

  - `"thinking-display-updates-2026-08-18"`

  - `"mid-conversation-output-config-2026-07-01"`

  - `"thinking-binding-controls-2026-08-01"`

  - `"mid-conversation-system-clear-at-2026-08-21"`

  - `"compact-2026-09-04"`

  - `"inline-tools-2026-09-15"`

  - `"mcp-client-2026-09-15"`

  - `"ce-plugins-2026-09-01"`

  - `"spend-limit-reads-2026-09-26"`

  - `"telemetry-destinations-2026-08-11"`

  - `"webhooks-2026-10-07"`

  - `"admin-user-sign-out-2026-10-08"`

  - `"message-threads-2026-08-12"`

  - `"analytics-usage-cost-2026-08-24"`

  - `"experimental-claude-tag-2026-10-21"`

  - `"admin-ip-allowlist-2026-10-22"`

  - `"ce-claude-code-managed-settings-2026-10-06"`

  - `"ce-connectors-2026-09-16"`

  - `"ce-project-tags-2026-10-09"`

  - `"efs-2026-10-01"`

  - `"google-managed-data-controls-2026-09-01"`

  - `"mcp-client-2026-11-21"`

  - `"platform-efs-attestation-2026-11-05"`

  - `"resumption-2026-10-08"`

  - `"thinking-display-titles-2026-12-01"`

  - `"user-profiles-billing-2026-10-01"`

- `"anthropic-workspace-id": optional string`

  Optional header to select the Workspace for this request. The value is a Workspace ID (for example, `wrkspc_011CZkZaBF1tNoB5wlCeusgy`).

  Only needed when the credential that authenticates the request (not the vault credential being updated) can act on more than one Workspace. Requests made with a credential that belongs to a specific Workspace may omit the header; if sent, it must match that Workspace.
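
The header rules above can be collected in one place. This is a minimal sketch, assuming the `anthropic-version` value used in this page's examples. The `credential_headers` function is a hypothetical helper, and it leaves authentication out because that header differs by platform.

```bash
# Hypothetical helper: print one "Name: value" header per line.
# $1 (optional): Workspace ID for the anthropic-workspace-id header.
credential_headers() {
  printf '%s\n' 'Content-Type: application/json'
  # Assumption: same version string as the examples on this page.
  printf '%s\n' 'anthropic-version: 2026-10-21'
  # Required while the endpoint is in beta.
  printf '%s\n' 'anthropic-beta: managed-agents-2026-04-01'
  # Add the Workspace header only when an ID was passed.
  if [ -n "${1:-}" ]; then
    printf 'anthropic-workspace-id: %s\n' "$1"
  fi
}

credential_headers wrkspc_011CZkZaBF1tNoB5wlCeusgy
```

With curl 7.55.0 or later, you can save this output to a file and pass it with `-H @filename`.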

## Body parameters

- `auth: optional BetaManagedAgentsMCPOAuthUpdateParams or BetaManagedAgentsStaticBearerUpdateParams or BetaManagedAgentsEnvironmentVariableUpdateParams`

  New authentication settings for the credential. The `type` must match the credential's current type, which can't be changed.

  - `BetaManagedAgentsMCPOAuthUpdateParams object`

    Parameters for updating an MCP OAuth credential. The `mcp_server_url` is immutable.

    - `type: "mcp_oauth"`

    - `access_token: optional string or null`

      The new OAuth access token to replace the stored one.

      minLength: 1, maxLength: 8192, pattern: `^[^\x00-\x1f\x7f]*$`

    - `expires_at: optional string or null`

      When the credential's access token expires, in RFC 3339 format. Omit it to keep the stored expiry.

      If you send a new `access_token`, send its `expires_at` too, or the new token keeps the old expiry.

      Must be in the future.

      format: date-time

    - `refresh: optional BetaManagedAgentsMCPOAuthRefreshUpdateParams or null`

      Updated refresh token configuration.

      - `refresh_token: optional string or null`

        The new OAuth refresh token to replace the stored one.

        minLength: 1, maxLength: 8192

      - `scope: optional string or null`

        The new OAuth scope for refresh requests. Send an empty string to clear the stored scope.

        maxLength: 8192

      - `token_endpoint_auth: optional BetaManagedAgentsTokenEndpointAuthBasicUpdateParam or BetaManagedAgentsTokenEndpointAuthPostUpdateParam`

        - `BetaManagedAgentsTokenEndpointAuthBasicUpdateParam object`

          Updated HTTP Basic authentication parameters for the token endpoint.

          - `type: "client_secret_basic"`

          - `client_secret: optional string or null`

            A new OAuth client secret to replace the stored one.

            The credential must already use `client_secret_basic` or `client_secret_post`. It keeps its current `token_endpoint_auth` type, even if the `type` sent with this secret is the other one.

            minLength: 1, maxLength: 512

        - `BetaManagedAgentsTokenEndpointAuthPostUpdateParam object`

          Updated POST body authentication parameters for the token endpoint.

          - `type: "client_secret_post"`

          - `client_secret: optional string or null`

            A new OAuth client secret to replace the stored one.

            The credential must already use `client_secret_basic` or `client_secret_post`. It keeps its current `token_endpoint_auth` type, even if the `type` sent with this secret is the other one.

            minLength: 1, maxLength: 512

  - `BetaManagedAgentsStaticBearerUpdateParams object`

    Parameters for updating a static bearer token credential. The `mcp_server_url` is immutable.

    - `type: "static_bearer"`

    - `token: optional string or null`

      The new static bearer token to replace the stored one.

      minLength: 1, maxLength: 8192, pattern: `^[^\x00-\x1f\x7f]*$`

  - `BetaManagedAgentsEnvironmentVariableUpdateParams object`

    Parameters for updating an environment variable credential. `secret_name` is immutable.

    - `type: "environment_variable"`

    - `injection_location: optional BetaManagedAgentsInjectionLocationUpdateParams`

      Updated setting for where in the outbound request the secret value is substituted.

      - `body: optional boolean`

        Whether to substitute the secret when the placeholder appears in the request body.

      - `header: optional boolean`

        Whether to substitute the secret when the placeholder appears in a request header value.

    - `networking: optional BetaManagedAgentsCredentialNetworkingParams or null`

      The new networking scope, which replaces the stored one as a whole.

      - `BetaManagedAgentsUnrestrictedCredentialNetworkingParams object`

        Substitute the secret on requests to any host that the session's Environment network policy permits egress to. That policy is then the only limit on where the secret can be sent.

        - `type: "unrestricted"`

      - `BetaManagedAgentsLimitedCredentialNetworkingParams object`

        Substitute the secret only on requests to the listed hosts.

        - `type: "limited"`

        - `allowed_hosts: array of string`

          The destination hosts for which the credential's secret is substituted into outbound requests.

          Each entry is a bare hostname (`api.example.com`), an IPv4 address (`192.0.2.1`), or a `*.` wildcard (`*.example.com`). URLs, ports, paths, and IPv6 addresses aren't accepted. The list can have up to 16 entries.

    - `secret_value: optional string or null`

      The new secret value to replace the stored one.

      minLength: 1, maxLength: 4096, pattern: `^[^\x00-\x1f\x7f]*$`

- `display_name: optional string or null`

  Updated human-readable name for the credential. 1-255 characters.

  minLength: 1, maxLength: 255

- `metadata: optional map[string] or null`

  Metadata patch. Set a key to a string to upsert it, or to null to delete it. Omitted keys are preserved.
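
Because a new `access_token` keeps the old expiry unless `expires_at` is sent with it, it helps to build the two together. This is a minimal sketch of an `mcp_oauth` rotation body. The `json_escape` and `oauth_rotation_body` helpers and the token values are hypothetical, and the escaping assumes the values contain no control characters.

```bash
# Hypothetical helper: escape backslashes and double quotes for a JSON string.
# Assumption: the input contains no control characters.
json_escape() {
  printf '%s' "$1" | sed -e 's/\\/\\\\/g' -e 's/"/\\"/g'
}

# Hypothetical helper: print an update body that rotates both OAuth tokens.
# $1: new access token, $2: its RFC 3339 expiry, $3: new refresh token.
oauth_rotation_body() {
  # Refuse to build a body that would pair a new token with the old expiry.
  if [ -z "${2:-}" ]; then
    echo 'expires_at is needed alongside a new access_token' >&2
    return 1
  fi
  cat <<EOF
{
  "auth": {
    "type": "mcp_oauth",
    "access_token": "$(json_escape "$1")",
    "expires_at": "$(json_escape "$2")",
    "refresh": {
      "refresh_token": "$(json_escape "$3")"
    }
  }
}
EOF
}

# Placeholder values; the expiry must be in the future.
oauth_rotation_body 'new-access-token' '2030-01-01T00:00:00Z' 'new-refresh-token'
```

Piping the output into curl with `-d @-` keeps the tokens out of curl's command-line arguments.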
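
For an `environment_variable` credential, `networking` replaces the stored scope as a whole, so the body has to list every host that should stay allowed. This sketch checks the `allowed_hosts` rules on the client before building the body. Both helper names are hypothetical, and the regular expression only approximates the server's validation.

```bash
# Hypothetical helper: accept a bare hostname, IPv4 address, or "*." wildcard.
# Assumption: this regex approximates the server rules. It rejects URLs,
# ports, paths, and IPv6 addresses because ":" and "/" are not allowed.
valid_host_entry() {
  printf '%s\n' "$1" | grep -Eq '^(\*\.)?[A-Za-z0-9-]+(\.[A-Za-z0-9-]+)*$'
}

# Hypothetical helper: print a body with a "limited" scope for the given hosts.
limited_networking_body() {
  if [ "$#" -gt 16 ]; then
    echo 'allowed_hosts can have at most 16 entries' >&2
    return 1
  fi
  hosts=''
  for entry in "$@"; do
    if ! valid_host_entry "$entry"; then
      echo "invalid allowed_hosts entry: $entry" >&2
      return 1
    fi
    # Append the quoted entry, adding a comma after any earlier entries.
    hosts="${hosts:+$hosts, }\"$entry\""
  done
  printf '{"auth": {"type": "environment_variable", "networking": {"type": "limited", "allowed_hosts": [%s]}}}\n' "$hosts"
}

# Quote the wildcard so the shell does not expand it as a glob.
limited_networking_body api.example.com 192.0.2.1 '*.example.com'
```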

## Returns

- `BetaManagedAgentsCredential object`

  A credential stored in a vault. Sensitive fields are never returned in responses.

  - `type: "vault_credential"`

  - `id: string`

    The unique ID of the credential (`vcrd_...`).

  - `archived_at: string or null`

    When the credential was archived. Null if not archived.

    format: date-time

  - `auth: BetaManagedAgentsMCPOAuthAuthResponse or BetaManagedAgentsStaticBearerAuthResponse or BetaManagedAgentsEnvironmentVariableAuthResponse`

    Authentication configuration for this credential.

    - `BetaManagedAgentsMCPOAuthAuthResponse object`

      OAuth credential details for an MCP server.

      - `type: "mcp_oauth"`

      - `mcp_server_url: string`

        URL of the MCP server this credential authenticates against.

      - `expires_at: optional string or null`

        When the credential's access token expires, in RFC 3339 format. Absent if the expiry isn't known.

        format: date-time

      - `refresh: optional BetaManagedAgentsMCPOAuthRefreshResponse or null`

        Refresh token configuration, if the credential supports token refresh.

        - `client_id: string`

          The OAuth client ID used when refreshing the access token.

        - `token_endpoint: string`

          Token endpoint URL used to refresh the access token.

        - `token_endpoint_auth: BetaManagedAgentsTokenEndpointAuthNoneResponse or BetaManagedAgentsTokenEndpointAuthBasicResponse or BetaManagedAgentsTokenEndpointAuthPostResponse`

          - `BetaManagedAgentsTokenEndpointAuthNoneResponse object`

            Token endpoint requires no client authentication.

            - `type: "none"`

          - `BetaManagedAgentsTokenEndpointAuthBasicResponse object`

            Token endpoint uses HTTP Basic authentication with client credentials.

            - `type: "client_secret_basic"`

          - `BetaManagedAgentsTokenEndpointAuthPostResponse object`

            Token endpoint uses POST body authentication with client credentials.

            - `type: "client_secret_post"`

        - `resource: optional string or null`

          OAuth resource indicator (RFC 8707).

        - `scope: optional string or null`

          OAuth scope for the refresh request.

    - `BetaManagedAgentsStaticBearerAuthResponse object`

      Static bearer token credential details for an MCP server.

      - `type: "static_bearer"`

      - `mcp_server_url: string`

        URL of the MCP server this credential authenticates against.

    - `BetaManagedAgentsEnvironmentVariableAuthResponse object`

      Environment variable credential details. The secret value is never returned.

      - `type: "environment_variable"`

      - `injection_location: BetaManagedAgentsInjectionLocationResponse`

        Where in the outbound request the secret value is substituted.

        - `body: boolean`

          Whether the placeholder is substituted in the request body.

        - `header: boolean`

          Whether the placeholder is substituted in request header values.

      - `networking: BetaManagedAgentsUnrestrictedCredentialNetworkingResponse or BetaManagedAgentsLimitedCredentialNetworkingResponse`

        The outbound hosts for which the secret value is substituted.

        - `BetaManagedAgentsUnrestrictedCredentialNetworkingResponse object`

          The secret is substituted on any host the session's Environment network policy permits egress to.

          - `type: "unrestricted"`

        - `BetaManagedAgentsLimitedCredentialNetworkingResponse object`

          The secret is substituted only on requests to the listed hosts.

          - `type: "limited"`

          - `allowed_hosts: array of string`

            The destination hosts for which the credential's secret is substituted into outbound requests.

            A hostname or IPv4 entry must match the request host exactly. A wildcard entry such as `*.example.com` matches any subdomain of `example.com` but not `example.com` itself.

      - `secret_name: string`

        Name of the environment variable.

  - `created_at: string`

    When the credential was created, in RFC 3339 format.

    format: date-time

  - `metadata: map[string]`

    Arbitrary key-value metadata attached to the credential.

  - `updated_at: string`

    When the credential was last updated, in RFC 3339 format.

    format: date-time

  - `vault_id: string`

    Identifier of the vault this credential belongs to.

  - `display_name: optional string or null`

    Human-readable name for the credential.
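
The `allowed_hosts` matching rule described above can be sketched as follows, to check which requests a returned `limited` scope would cover. The `host_matches` function is a hypothetical illustration, not the service's implementation. It assumes lowercase hosts and that a wildcard covers subdomains at any depth.

```bash
# Hypothetical helper: succeed if allowed_hosts entry $1 covers request host $2.
# Assumptions: both values are lowercase; wildcards match at any depth.
host_matches() {
  case $1 in
    '*.'*)
      # Drop the leading "*", leaving a suffix such as ".example.com".
      suffix=${1#\*}
      # Require at least one character before the suffix, so the bare
      # domain itself does not match.
      case $2 in
        ?*"$suffix") return 0 ;;
        *) return 1 ;;
      esac
      ;;
    *)
      # Entries without a wildcard need an exact match.
      [ "$1" = "$2" ]
      ;;
  esac
}

for host in api.example.com example.com; do
  if host_matches '*.example.com' "$host"; then
    echo "$host: match"
  else
    echo "$host: no match"
  fi
done
# api.example.com: match
# example.com: no match
```

To cover both a domain and its subdomains, list `example.com` and `*.example.com` as separate entries.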

## Example

```bash
curl "https://api.anthropic.com/v1/vaults/$VAULT_ID/credentials/$CREDENTIAL_ID" \
    -H 'Content-Type: application/json' \
    -H 'anthropic-version: 2026-10-21' \
    -H 'anthropic-beta: managed-agents-2026-04-01' \
    -H "Authorization: Bearer $ANTHROPIC_API_KEY" \
    -d '{
          "display_name": "Example credential",
          "metadata": {
            "environment": "production"
          }
        }'
```

### Response (200)

```json
{
  "id": "vcrd_011CZkZEMt8gZan2iYPQfSkw",
  "archived_at": null,
  "auth": {
    "mcp_server_url": "https://example-server.modelcontextprotocol.io/sse",
    "type": "static_bearer"
  },
  "created_at": "2026-03-15T10:00:00Z",
  "metadata": {
    "environment": "production"
  },
  "type": "vault_credential",
  "updated_at": "2026-03-15T10:00:00Z",
  "vault_id": "vlt_011CZkZDLs7fYzm1hXNPeRjv",
  "display_name": "Example credential"
}
```
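
The credential in this response is a `static_bearer` credential, so an `auth` update for it must use the same `type`. This minimal sketch rotates its token and patches `metadata` in one request. The helper names and the `owner` metadata key are hypothetical, and the token is assumed to contain no double quotes or backslashes.

```bash
# Hypothetical helper: print a body that rotates the token ($1), upserts
# "environment", and deletes the hypothetical "owner" key by sending null.
# Assumption: the token contains no double quotes or backslashes.
bearer_rotation_body() {
  printf '{"auth": {"type": "static_bearer", "token": "%s"}, "metadata": {"environment": "staging", "owner": null}}\n' "$1"
}

# Hypothetical helper: POST the JSON body read from stdin.
# Uses the same URL and headers as the request above.
update_credential() {
  curl -sS "https://api.anthropic.com/v1/vaults/$VAULT_ID/credentials/$CREDENTIAL_ID" \
    -H 'Content-Type: application/json' \
    -H 'anthropic-version: 2026-10-21' \
    -H 'anthropic-beta: managed-agents-2026-04-01' \
    -H "Authorization: Bearer $ANTHROPIC_API_KEY" \
    -d @-
}

# Print the body with a placeholder token; nothing is sent here.
bearer_rotation_body 'new-bearer-token'
```

To send it, run `bearer_rotation_body "$NEW_TOKEN" | update_credential`, where `NEW_TOKEN` is a variable you set. The response won't echo the token, because sensitive fields are never returned.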

## Example (Claude Platform on AWS)

```bash
curl "https://aws-external-anthropic.$AWS_REGION.api.aws/v1/vaults/$VAULT_ID/credentials/$CREDENTIAL_ID" \
    -H 'Content-Type: application/json' \
    -H 'anthropic-version: 2026-10-21' \
    -H 'anthropic-beta: managed-agents-2026-04-01' \
    --aws-sigv4 "aws:amz:$AWS_REGION:aws-external-anthropic" \
    --user "$AWS_ACCESS_KEY_ID:$AWS_SECRET_ACCESS_KEY" \
    -H "x-amz-security-token: $AWS_SESSION_TOKEN" \
    -H "anthropic-workspace-id: $ANTHROPIC_AWS_WORKSPACE_ID" \
    -d '{
          "display_name": "Example credential",
          "metadata": {
            "environment": "production"
          }
        }'
```
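
AWS issues a session token only for temporary credentials, so the `x-amz-security-token` header doesn't apply to long-term access keys. This sketch adds the header only when `AWS_SESSION_TOKEN` is set. The `aws_update_credential` function is a hypothetical wrapper around the request above.

```bash
# Hypothetical helper: POST the JSON body read from stdin, signed with SigV4.
aws_update_credential() {
  # Collect curl arguments in the positional parameters.
  set -- \
    -H 'Content-Type: application/json' \
    -H 'anthropic-version: 2026-10-21' \
    -H 'anthropic-beta: managed-agents-2026-04-01' \
    -H "anthropic-workspace-id: $ANTHROPIC_AWS_WORKSPACE_ID" \
    --aws-sigv4 "aws:amz:$AWS_REGION:aws-external-anthropic" \
    --user "$AWS_ACCESS_KEY_ID:$AWS_SECRET_ACCESS_KEY"
  # Temporary credentials also need the session token header.
  if [ -n "${AWS_SESSION_TOKEN:-}" ]; then
    set -- "$@" -H "x-amz-security-token: $AWS_SESSION_TOKEN"
  fi
  curl -sS "$@" -d @- \
    "https://aws-external-anthropic.$AWS_REGION.api.aws/v1/vaults/$VAULT_ID/credentials/$CREDENTIAL_ID"
}
```

For example, `echo '{"display_name": "Example credential"}' | aws_update_credential` renames the credential. The `--aws-sigv4` option requires curl 7.75.0 or later.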

## Example (Google Cloud, Anthropic managed)

```bash
curl "https://claude.googleapis.com/v1/projects/$ANTHROPIC_GOOGLE_CLOUD_PROJECT/locations/global/workspaces/$ANTHROPIC_GOOGLE_CLOUD_WORKSPACE_ID/invoke/v1/vaults/$VAULT_ID/credentials/$CREDENTIAL_ID" \
    -H 'Content-Type: application/json' \
    -H 'anthropic-version: 2026-10-21' \
    -H 'anthropic-beta: managed-agents-2026-04-01' \
    -H "Authorization: Bearer $(gcloud auth application-default print-access-token)" \
    -d '{
          "display_name": "Example credential",
          "metadata": {
            "environment": "production"
          }
        }'
```
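
The three platform examples on this page end in the same `/v1/vaults/{vault_id}/credentials/{credential_id}` path and differ in the URL prefix and authentication. This sketch builds the URL for each one from the prefixes shown above. The `credential_url` function and its platform labels (`anthropic`, `aws`, `gcp`) are hypothetical.

```bash
# Hypothetical helper: print the update URL.
# $1: platform label (anthropic, aws, gcp; labels invented for this sketch)
# $2: vault ID, $3: credential ID
credential_url() {
  resource="v1/vaults/$2/credentials/$3"
  case $1 in
    anthropic)
      echo "https://api.anthropic.com/$resource"
      ;;
    aws)
      echo "https://aws-external-anthropic.$AWS_REGION.api.aws/$resource"
      ;;
    gcp)
      # On Google Cloud, the project and Workspace are part of the URL.
      echo "https://claude.googleapis.com/v1/projects/$ANTHROPIC_GOOGLE_CLOUD_PROJECT/locations/global/workspaces/$ANTHROPIC_GOOGLE_CLOUD_WORKSPACE_ID/invoke/$resource"
      ;;
    *)
      echo "unknown platform: $1" >&2
      return 1
      ;;
  esac
}

credential_url anthropic vlt_011CZkZDLs7fYzm1hXNPeRjv vcrd_011CZkZEMt8gZan2iYPQfSkw
# https://api.anthropic.com/v1/vaults/vlt_011CZkZDLs7fYzm1hXNPeRjv/credentials/vcrd_011CZkZEMt8gZan2iYPQfSkw
```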