---
title: Update a Memory (Amazon Bedrock)
url: https://platform.claude.com/docs/en/api/beta/bedrock/memory_stores/memories/update
---

# Update a Memory (Amazon Bedrock)

**POST** `/anthropic/v1/memory_stores/{memory_store_id}/memories/{memory_id}`

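Updates the content of a memory, its path, or both. The update can be made conditional on the SHA-256 digest of the stored content.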

## Path parameters

- `memory_store_id: string`

  The ID of the memory store that holds the memory (`memstore_...`).

- `memory_id: string`

  The ID of the memory to update (`mem_...`).

## Query parameters

- `view: optional BetaManagedAgentsMemoryView`

  Whether a `memory` or `memory_version` in the response includes its `content`. Defaults to `full` on retrieve operations and to `basic` on list, create, and update operations.

  With `full`, list operations return at most 20 items per page.

  - `"basic"`

    Return the object with `content` set to `null`. The `content_size_bytes` and `content_sha256` fields remain populated, so sync clients can diff without fetching content.

  - `"full"`

    Return the object with `content` populated. On list endpoints, `view=full` caps `limit` at 20.
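
A minimal sketch of how the path parameters and `view` combine into a request URL, assuming the host format from the example request on this page. The `memory_url` helper, the region, and both IDs are hypothetical.

```bash
# Hypothetical helper: print the update URL for a memory.
# Arguments: region, memory store ID, memory ID, optional view.
memory_url() {
  local region=$1 store_id=$2 memory_id=$3 view=${4:-}
  local url="https://bedrock.${region}.amazonaws.com/anthropic/v1/memory_stores/${store_id}/memories/${memory_id}"
  case $view in
    '') ;;                                    # No view: updates default to basic.
    basic | full) url="${url}?view=${view}" ;;
    *) echo "view must be basic or full" >&2; return 1 ;;
  esac
  printf '%s\n' "$url"
}

# Placeholder region and IDs, for illustration only.
memory_url us-east-1 memstore_example mem_example full
```

Pass `full` when you need the stored text echoed back. Otherwise, omit `view` and rely on `content_size_bytes` and `content_sha256`.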

## Headers

- `"anthropic-version": optional string`

  The version of the Claude API you want to use.

  See [API versioning](https://platform.claude.com/docs/en/api/versioning?sdk=http) for details and the version history.

- `"anthropic-beta": optional array of AnthropicBeta`

  This endpoint is in beta, so requests must send `managed-agents-2026-04-01` in this header even though the header is typed as optional.

  - `string`

  - `"computer-use-2024-10-22"`

  - `"computer-use-2025-01-24"`

  - `"output-128k-2025-02-19"`

  - `"mcp-client-2025-04-04"`

  - `"mcp-client-2025-11-20"`

  - `"dev-full-thinking-2025-05-14"`

  - `"interleaved-thinking-2025-05-14"`

  - `"code-execution-2025-05-22"`

  - `"context-1m-2025-08-07"`

  - `"context-management-2025-06-27"`

  - `"model-context-window-exceeded-2025-08-26"`

  - `"fast-mode-2026-02-01"`

  - `"output-300k-2026-03-24"`

  - `"user-profiles-2026-03-24"`

  - `"user-profiles-2026-08-18"`

  - `"user-profiles-2026-09-04"`

  - `"advisor-tool-2026-03-01"`

  - `"managed-agents-2026-04-01"`

  - `"dreaming-2026-04-21"`

  - `"thinking-token-count-2026-05-13"`

  - `"server-side-fallback-2026-06-01"`

  - `"server-side-fallback-2026-07-01"`

  - `"fallback-credit-2026-06-01"`

  - `"fallback-credit-2026-07-01"`

  - `"agent-memory-2026-07-22"`

  - `"mid-conversation-tool-changes-2026-07-01"`

  - `"compact-2026-01-12"`

  - `"computer-use-2025-11-24"`

  - `"mcp-tunnels-2026-06-22"`

  - `"structured-outputs-2025-11-13"`

  - `"task-budgets-2026-03-13"`

  - `"thinking-display-updates-2026-08-18"`

  - `"mid-conversation-output-config-2026-07-01"`

  - `"thinking-binding-controls-2026-08-01"`

  - `"mid-conversation-system-clear-at-2026-08-21"`

  - `"compact-2026-09-04"`

  - `"inline-tools-2026-09-15"`

  - `"mcp-client-2026-09-15"`

  - `"ce-plugins-2026-09-01"`

  - `"spend-limit-reads-2026-09-26"`

  - `"telemetry-destinations-2026-08-11"`

  - `"webhooks-2026-10-07"`

  - `"admin-user-sign-out-2026-10-08"`

  - `"message-threads-2026-08-12"`

  - `"analytics-usage-cost-2026-08-24"`

  - `"experimental-claude-tag-2026-10-21"`

  - `"admin-ip-allowlist-2026-10-22"`

  - `"ce-claude-code-managed-settings-2026-10-06"`

  - `"ce-connectors-2026-09-16"`

  - `"ce-project-tags-2026-10-09"`

  - `"efs-2026-10-01"`

  - `"google-managed-data-controls-2026-09-01"`

  - `"mcp-client-2026-11-21"`

  - `"platform-efs-attestation-2026-11-05"`

  - `"resumption-2026-10-08"`

  - `"thinking-display-titles-2026-12-01"`

  - `"user-profiles-billing-2026-10-01"`
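
A minimal sketch of building this header so that the required value is always present, assuming that several values are sent as one comma-separated header. The `beta_header` helper is hypothetical, and the extra beta name is a placeholder used only to show the format.

```bash
# Hypothetical helper: print an anthropic-beta header line.
# Assumption: multiple values are joined with commas in a single header.
beta_header() {
  local required="managed-agents-2026-04-01"
  local value=$required name
  for name in "$@"; do
    # Skip the required value so that it is not listed twice.
    if [ "$name" != "$required" ]; then
      value="${value},${name}"
    fi
  done
  printf 'anthropic-beta: %s\n' "$value"
}

beta_header           # Required value only.
beta_header feature1  # Required value plus one extra name (placeholder).
```

The output can be passed to curl as `-H "$(beta_header)"`.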

## Body parameters

- `content: optional string or null`

  New UTF-8 text content for the memory. Maximum 100 kB (102,400 bytes). Omit to leave the content unchanged (e.g., for a rename-only update).

- `path: optional string or null`

  The new path of the memory, which renames it. Omit it to keep the current path.

  The memory keeps its `id`. A path starts with `/` and has 1 to 20 segments. A segment can't be empty and can't be `.` or `..`. A path can't contain control characters, format characters, or the line and paragraph separators U+2028 and U+2029. It must be in Unicode Normalization Form C and at most 1,024 bytes long. Paths are case-sensitive.

  minLength: 2, maxLength: 1024, pattern: `^(/[^/ ]+)+$`

- `precondition: optional BetaManagedAgentsPrecondition`

  The condition that the memory must meet for the update to apply. Omit it to update unconditionally.

  If the condition fails, the request fails with HTTP status 409.

  - `type: "content_sha256"`

  - `content_sha256: optional string`

    Expected `content_sha256` of the stored memory (64 lowercase hexadecimal characters). Typically the `content_sha256` returned by a prior read or list call. Because the server applies no content normalization, clients can also compute this locally as the SHA-256 of the UTF-8 content bytes.

    pattern: `^[a-f0-9]{64}$`
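
The `path` and `content` limits above can be partly checked before a request is sent. This is a minimal sketch with hypothetical helpers (`check_path`, `check_content_file`). It applies the listed pattern as written, so it rejects spaces. It does not attempt to check format characters, U+2028, U+2029, or Normalization Form C, so the server remains the final authority.

```bash
# Hypothetical helper: return 0 if the path passes the local checks.
check_path() {
  local path=$1 segment
  local pattern='^(/[^/ ]+)+$'
  local -a segments
  # At most 1,024 bytes (wc -c counts bytes, not characters).
  (( $(printf '%s' "$path" | wc -c) <= 1024 )) || return 1
  # No control characters, as classified by the current locale.
  [[ $path != *[[:cntrl:]]* ]] || return 1
  # Leading slash and no empty segments.
  [[ $path =~ $pattern ]] || return 1
  # At most 20 segments, none of them "." or "..".
  IFS=/ read -r -a segments <<< "${path#/}"
  (( ${#segments[@]} <= 20 )) || return 1
  for segment in "${segments[@]}"; do
    [[ $segment != . && $segment != .. ]] || return 1
  done
}

# Hypothetical helper: return 0 if the file fits the 102,400-byte limit.
check_content_file() {
  (( $(wc -c < "$1") <= 102400 ))
}

for candidate in /projects/foo/notes.md /projects//notes.md /projects/../notes.md; do
  if check_path "$candidate"; then
    echo "ok: $candidate"
  else
    echo "rejected: $candidate"
  fi
done
```

Both limits are stated in bytes, so a path or file with multi-byte UTF-8 characters reaches them with fewer characters.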

## Returns

- `BetaManagedAgentsMemory object`

  A text document at a path inside a memory store.

  `content` is `null` when the response uses `view=basic`. `content_size_bytes` and `content_sha256` are always set, so you can detect changes without fetching the content. To retrieve, update, or delete a memory, pass its ID, which stays the same when its path changes.

  See the [memory guide](https://platform.claude.com/docs/en/managed-agents/memory?sdk=http#view-and-edit-memories) to learn more about working with memories.

  - `type: "memory"`

  - `id: string`

    The unique ID of the memory (`mem_...`). It stays the same when the memory's path changes.

    To retrieve, update, or delete the memory, pass this ID.

  - `content_sha256: string`

    Lowercase hex SHA-256 digest of the UTF-8 `content` bytes (64 characters). The server applies no normalization, so clients can compute the same hash locally for staleness checks and as the value for a `content_sha256` precondition on update. Always populated, regardless of `view`.

  - `content_size_bytes: number`

    The size of the memory's `content` in UTF-8 bytes. It is set regardless of `view`.

    format: int32

  - `created_at: string`

    When this memory was created, in RFC 3339 format.

    format: date-time

  - `memory_store_id: string`

    ID of the memory store this memory belongs to (a `memstore_...` value).

  - `memory_version_id: string`

    The ID of the memory version that holds the memory's current content (`memver_...`).

    Memory versions don't have a flag that marks the latest one. Compare their IDs with this field instead.

    See the [memory guide](https://platform.claude.com/docs/en/managed-agents/memory?sdk=http#audit-memory-changes) to learn more about memory versions.

  - `path: string`

    Hierarchical path of the memory within the store, e.g. `/projects/foo/notes.md`. Always starts with `/`. Paths are case-sensitive and unique within a store. Maximum 1,024 bytes.

  - `updated_at: string`

    When the memory was last changed, in RFC 3339 format.

    To find out who made the change, look at `created_by` on the memory version that `memory_version_id` references.

    format: date-time

  - `content: optional string or null`

    The memory's UTF-8 text content, or `null` when the response uses `view=basic`.

    The maximum size is 100 kB (102,400 bytes).
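
Because `content_size_bytes` and `content_sha256` are always set, a client can tell whether a local copy is stale without fetching `content`. A minimal sketch, assuming GNU `sha256sum` is available (`shasum -a 256` is an alternative). The `is_current` helper is hypothetical, and the size and digest stand in for values read from a response.

```bash
# Hypothetical helper: return 0 if the file matches the reported size and digest.
# Arguments: file, content_size_bytes, content_sha256.
is_current() {
  local file=$1 size=$2 sha=$3 digest
  # Compare sizes first, which avoids hashing when the lengths differ.
  (( $(wc -c < "$file") == size )) || return 1
  digest=$(sha256sum < "$file")
  # sha256sum prints the digest followed by a file name field; keep the digest.
  [[ ${digest%% *} == "$sha" ]]
}

# Stand-ins for response fields: the size and SHA-256 of the text "hello".
reported_size=5
reported_sha=2cf24dba5fb0a30e26e83b2ac5b9e29e1b161e5c1fa7425e73043362938b9824

copy=$(mktemp)
printf 'hello' > "$copy"
is_current "$copy" "$reported_size" "$reported_sha" && echo "current"

printf '\n' >> "$copy"  # A trailing newline changes both the size and the digest.
is_current "$copy" "$reported_size" "$reported_sha" || echo "stale"
rm -f "$copy"
```

The server applies no normalization, so hash the exact bytes. A trailing newline or a different line ending yields a different digest.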

## Example

```bash
curl https://bedrock.$AWS_REGION.amazonaws.com/anthropic/v1/memory_stores/$MEMORY_STORE_ID/memories/$MEMORY_ID \
    -H 'Content-Type: application/json' \
    -H 'anthropic-version: 2026-10-21' \
    -H 'anthropic-beta: managed-agents-2026-04-01' \
    --aws-sigv4 "aws:amz:$AWS_REGION:bedrock" \
    --user "$AWS_ACCESS_KEY_ID:$AWS_SECRET_ACCESS_KEY" \
    -H "x-amz-security-token: $AWS_SESSION_TOKEN" \
    -d '{}'
```

### Response (200)

```json
{
  "id": "id",
  "content_sha256": "content_sha256",
  "content_size_bytes": 0,
  "created_at": "2019-12-27T18:11:19.117Z",
  "memory_store_id": "memory_store_id",
  "memory_version_id": "memory_version_id",
  "path": "path",
  "type": "memory",
  "updated_at": "2019-12-27T18:11:19.117Z",
  "content": "content"
}
```
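
A minimal sketch of a rename-only update guarded by a `content_sha256` precondition, assuming the same environment variables and headers as the example request. The `rename_body` and `conditional_rename` helpers, the `response.json` file name, the exit codes, and the sample path and digest are hypothetical.

```bash
# Hypothetical helper: print a JSON body that renames a memory only if its
# stored content still has the expected digest. content is omitted, so the
# text is left unchanged.
rename_body() {
  local escaped_path
  # Valid paths have no control characters, so escaping \ and " is enough for JSON.
  escaped_path=$(printf '%s' "$1" | sed 's/[\\"]/\\&/g')
  printf '{"path":"%s","precondition":{"type":"content_sha256","content_sha256":"%s"}}' \
    "$escaped_path" "$2"
}

# Hypothetical helper: send the rename and map the HTTP status to an exit code.
# Returns 0 on 200, 2 on 409, and 1 on any other outcome.
conditional_rename() {
  local status
  status=$(curl -sS -o response.json -w '%{http_code}' \
    "https://bedrock.$AWS_REGION.amazonaws.com/anthropic/v1/memory_stores/$MEMORY_STORE_ID/memories/$MEMORY_ID" \
    -H 'Content-Type: application/json' \
    -H 'anthropic-version: 2026-10-21' \
    -H 'anthropic-beta: managed-agents-2026-04-01' \
    --aws-sigv4 "aws:amz:$AWS_REGION:bedrock" \
    --user "$AWS_ACCESS_KEY_ID:$AWS_SECRET_ACCESS_KEY" \
    -H "x-amz-security-token: $AWS_SESSION_TOKEN" \
    -d "$(rename_body "$1" "$2")") || return 1
  case $status in
    200) echo "renamed" ;;
    409) echo "conflict: see response.json" >&2; return 2 ;;
    *) echo "unexpected status $status" >&2; return 1 ;;
  esac
}

# Print the body for a sample path and digest without sending a request.
rename_body /projects/foo/archive.md \
  2cf24dba5fb0a30e26e83b2ac5b9e29e1b161e5c1fa7425e73043362938b9824
echo
```

After a 409, check the response body for the cause, read the memory again to get its current `content_sha256`, and retry only if the change still makes sense. The digest covers only the content bytes, so this precondition should not be expected to detect a concurrent rename. To send `content` as well, build the body with a JSON encoder instead of `sed`, since the text can contain newlines and other control characters.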