---
title: Update a Memory
url: https://platform.claude.com/docs/en/api/beta/memory_stores/memories/update
---

# Update a Memory

See the [Amazon Bedrock version](/docs/en/api/http/beta/bedrock/memory_stores/memories/update.md) of this page.

**POST** `/v1/memory_stores/{memory_store_id}/memories/{memory_id}`

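Update a memory's content, its path, or both. An optional precondition applies the update only if the stored content still has the hash you expect.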

## Path parameters

- `memory_store_id: string`

  The ID of the memory store that holds the memory (`memstore_...`).

- `memory_id: string`

  The ID of the memory to update (`mem_...`).

## Query parameters

- `view: optional BetaManagedAgentsMemoryView`

  Whether a `memory` or `memory_version` in the response includes its `content`. Defaults to `full` on retrieve operations and to `basic` on list, create, and update operations.

  With `full`, list operations return at most 20 items per page.

  - `"basic"`

    Return the object with `content` set to `null`. The `content_size_bytes` and `content_sha256` fields remain populated, so sync clients can diff without fetching content.

  - `"full"`

    Return the object with `content` populated. On list endpoints, `view=full` caps `limit` at 20.
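
Because updates default to `basic`, you have to ask for `full` to get the new content back. A minimal sketch, assuming `MEMORY_STORE_ID`, `MEMORY_ID`, and `ANTHROPIC_API_KEY` are set in the environment. The function name `update_memory_with_view` is hypothetical.

```bash
# Hypothetical helper: send an update and choose the response view.
# Usage: update_memory_with_view <basic|full> <json-body>
update_memory_with_view() {
  # The URL is quoted so the shell doesn't treat "?" as a glob character.
  curl "https://api.anthropic.com/v1/memory_stores/${MEMORY_STORE_ID}/memories/${MEMORY_ID}?view=$1" \
    -H 'Content-Type: application/json' \
    -H 'anthropic-version: 2026-10-21' \
    -H 'anthropic-beta: agent-memory-2026-07-22' \
    -H "Authorization: Bearer $ANTHROPIC_API_KEY" \
    -d "$2"
}
```

For example, `update_memory_with_view full '{"content": "Updated notes."}'` should return the memory with `content` populated, while passing `basic` should return it with `content` set to `null`.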

## Headers

- `"anthropic-version": optional string`

  The version of the Claude API you want to use.

  Read more about [versioning and our version history](https://platform.claude.com/docs/en/api/versioning?sdk=http).

- `"anthropic-beta": optional array of AnthropicBeta`

  This endpoint is in beta: requests must send `agent-memory-2026-07-22` or `managed-agents-2026-04-01` in this header.

  - `string`

  - `"computer-use-2024-10-22"`

  - `"computer-use-2025-01-24"`

  - `"output-128k-2025-02-19"`

  - `"mcp-client-2025-04-04"`

  - `"mcp-client-2025-11-20"`

  - `"dev-full-thinking-2025-05-14"`

  - `"interleaved-thinking-2025-05-14"`

  - `"code-execution-2025-05-22"`

  - `"context-1m-2025-08-07"`

  - `"context-management-2025-06-27"`

  - `"model-context-window-exceeded-2025-08-26"`

  - `"fast-mode-2026-02-01"`

  - `"output-300k-2026-03-24"`

  - `"user-profiles-2026-03-24"`

  - `"user-profiles-2026-08-18"`

  - `"user-profiles-2026-09-04"`

  - `"advisor-tool-2026-03-01"`

  - `"managed-agents-2026-04-01"`

  - `"dreaming-2026-04-21"`

  - `"thinking-token-count-2026-05-13"`

  - `"server-side-fallback-2026-06-01"`

  - `"server-side-fallback-2026-07-01"`

  - `"fallback-credit-2026-06-01"`

  - `"fallback-credit-2026-07-01"`

  - `"agent-memory-2026-07-22"`

  - `"mid-conversation-tool-changes-2026-07-01"`

  - `"compact-2026-01-12"`

  - `"computer-use-2025-11-24"`

  - `"mcp-tunnels-2026-06-22"`

  - `"structured-outputs-2025-11-13"`

  - `"task-budgets-2026-03-13"`

  - `"thinking-display-updates-2026-08-18"`

  - `"mid-conversation-output-config-2026-07-01"`

  - `"thinking-binding-controls-2026-08-01"`

  - `"mid-conversation-system-clear-at-2026-08-21"`

  - `"compact-2026-09-04"`

  - `"inline-tools-2026-09-15"`

  - `"mcp-client-2026-09-15"`

  - `"ce-plugins-2026-09-01"`

  - `"spend-limit-reads-2026-09-26"`

  - `"telemetry-destinations-2026-08-11"`

  - `"webhooks-2026-10-07"`

  - `"admin-user-sign-out-2026-10-08"`

  - `"message-threads-2026-08-12"`

  - `"analytics-usage-cost-2026-08-24"`

  - `"experimental-claude-tag-2026-10-21"`

  - `"admin-ip-allowlist-2026-10-22"`

  - `"ce-claude-code-managed-settings-2026-10-06"`

  - `"ce-connectors-2026-09-16"`

  - `"ce-project-tags-2026-10-09"`

  - `"efs-2026-10-01"`

  - `"google-managed-data-controls-2026-09-01"`

  - `"mcp-client-2026-11-21"`

  - `"platform-efs-attestation-2026-11-05"`

  - `"resumption-2026-10-08"`

  - `"thinking-display-titles-2026-12-01"`

  - `"user-profiles-billing-2026-10-01"`

- `"anthropic-workspace-id": optional string`

  Optional header to select the Workspace for this request. The value is a Workspace ID (for example, `wrkspc_011CZkZaBF1tNoB5wlCeusgy`).

  Only needed for credentials that can act on more than one Workspace. A credential that belongs to a specific Workspace may omit it; if sent, it must match that Workspace.
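
The header rules above can be sketched as follows: the beta header is always sent, and the Workspace header is sent only when a Workspace ID is configured. The function name `post_memory_update` and the variable `ANTHROPIC_WORKSPACE_ID` are hypothetical names chosen for illustration.

```bash
# Hypothetical helper: send an update, adding the Workspace header only when needed.
# Usage: post_memory_update <json-body>
post_memory_update() {
  body=$1

  # Headers sent on every request. The beta header is required for this endpoint.
  set -- \
    -H 'Content-Type: application/json' \
    -H 'anthropic-version: 2026-10-21' \
    -H 'anthropic-beta: agent-memory-2026-07-22' \
    -H "Authorization: Bearer $ANTHROPIC_API_KEY"

  # ANTHROPIC_WORKSPACE_ID is an assumed variable name (a wrkspc_... value).
  if [ -n "${ANTHROPIC_WORKSPACE_ID:-}" ]; then
    set -- "$@" -H "anthropic-workspace-id: $ANTHROPIC_WORKSPACE_ID"
  fi

  curl "https://api.anthropic.com/v1/memory_stores/$MEMORY_STORE_ID/memories/$MEMORY_ID" \
    "$@" \
    -d "$body"
}
```

Leaving the variable unset suits a credential that belongs to one Workspace, since a value sent with such a credential must match that Workspace.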

## Body parameters

- `content: optional string or null`

  New UTF-8 text content for the memory. Maximum 100 kB (102,400 bytes). Omit to leave the content unchanged (e.g., for a rename-only update).

- `path: optional string or null`

  The new path of the memory, which renames it. Omit it to keep the current path.

  The memory keeps its `id`. A path starts with `/` and has 1 to 20 segments. A segment can't be empty and can't be `.` or `..`. A path can't contain control characters, format characters, or the line and paragraph separators U+2028 and U+2029. It must be in Unicode Normalization Form C and at most 1,024 bytes long. Paths are case-sensitive.

  minLength: 2, maxLength: 1024, pattern: `^(/[^/ ]+)+$`

- `precondition: optional BetaManagedAgentsPrecondition`

  The condition that the memory must meet for the update to apply. Omit it to update unconditionally.

  If the condition fails, the request fails with HTTP status 409.

  - `type: "content_sha256"`

  - `content_sha256: optional string`

    Expected `content_sha256` of the stored memory (64 lowercase hexadecimal characters). Typically the `content_sha256` returned by a prior read or list call. Because the server applies no content normalization, clients can also compute this locally as the SHA-256 of the UTF-8 content bytes.

    pattern: `^[a-f0-9]{64}$`
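
Most of the `path` and `content` limits above can be checked before sending a request. This is a partial sketch of such a check, not the server's validation: it makes no attempt to verify Normalization Form C, format characters, or U+2028 and U+2029. The function names are hypothetical.

```bash
# Hypothetical helper: succeed if a path passes the limits checked here.
check_memory_path() {
  p=$1

  # Reject control characters (including newlines) first.
  case $p in *[[:cntrl:]]*) return 1 ;; esac

  # The length limit is in bytes, so count bytes rather than characters.
  bytes=$(($(printf '%s' "$p" | wc -c)))
  [ "$bytes" -ge 2 ] && [ "$bytes" -le 1024 ] || return 1

  # The documented pattern: a leading slash and no empty segments.
  printf '%s\n' "$p" | grep -Eq '^(/[^/ ]+)+$' || return 1

  # Each slash starts one segment, so the slash count is the segment count.
  segments=$(($(printf '%s' "$p" | tr -cd '/' | wc -c)))
  [ "$segments" -le 20 ] || return 1

  # Reject "." and ".." segments.
  case "$p/" in */./* | */../*) return 1 ;; esac
  return 0
}

# Hypothetical helper: succeed if a file fits the 102,400-byte content limit.
check_memory_content() {
  [ "$(($(wc -c < "$1")))" -le 102400 ]
}

check_memory_path '/projects/foo/notes.md' && echo 'accepted'  # prints "accepted"
check_memory_path '/projects/../notes.md' || echo 'rejected'   # prints "rejected"
```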

## Returns

- `BetaManagedAgentsMemory object`

  A text document at a path inside a memory store.

  `content` is `null` when the response uses `view=basic`. `content_size_bytes` and `content_sha256` are always set, so you can detect changes without fetching the content. To retrieve, update, or delete a memory, pass its ID, which stays the same when its path changes.

  See the [memory guide](https://platform.claude.com/docs/en/managed-agents/memory?sdk=http#view-and-edit-memories) to learn more about working with memories.

  - `type: "memory"`

  - `id: string`

    The unique ID of the memory (`mem_...`). It stays the same when the memory's path changes.

    To retrieve, update, or delete the memory, pass this ID.

  - `content_sha256: string`

    Lowercase hex SHA-256 digest of the UTF-8 `content` bytes (64 characters). The server applies no normalization, so clients can compute the same hash locally for staleness checks and as the value for a `content_sha256` precondition on update. Always populated, regardless of `view`.

  - `content_size_bytes: number`

    The size of the memory's `content` in UTF-8 bytes. It is set regardless of `view`.

    format: int32

  - `created_at: string`

    When this memory was created, in RFC 3339 format.

    format: date-time

  - `memory_store_id: string`

    ID of the memory store this memory belongs to (a `memstore_...` value).

  - `memory_version_id: string`

    The ID of the memory version that holds the memory's current content (`memver_...`).

    Memory versions don't have a flag that marks the latest one. To find it, look for the version whose ID matches this field.

    See the [memory guide](https://platform.claude.com/docs/en/managed-agents/memory?sdk=http#audit-memory-changes) to learn more about memory versions.

  - `path: string`

    Hierarchical path of the memory within the store, e.g. `/projects/foo/notes.md`. Always starts with `/`. Paths are case-sensitive and unique within a store. Maximum 1,024 bytes.

  - `updated_at: string`

    When the memory was last changed, in RFC 3339 format.

    To find out who made the change, look at `created_by` on the memory version that `memory_version_id` references.

    format: date-time

  - `content: optional string or null`

    The memory's UTF-8 text content, or `null` when the response uses `view=basic`.

    The maximum size is 100 kB (102,400 bytes).
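
Since `content_size_bytes` and `content_sha256` are always set, a local copy can be checked for staleness without fetching the content. A minimal sketch, assuming the GNU `sha256sum` tool is available (on macOS, `shasum -a 256` can stand in for it). The function name `local_copy_is_current` is hypothetical.

```bash
# Hypothetical helper: succeed if a local file matches the stored memory.
# Usage: local_copy_is_current <file> <content_size_bytes> <content_sha256>
local_copy_is_current() {
  # Cheap check first: a different size means different content.
  [ "$(($(wc -c < "$1")))" -eq "$2" ] || return 1
  # Hash the raw bytes; the server applies no normalization.
  [ "$(sha256sum < "$1" | cut -d ' ' -f 1)" = "$3" ]
}

# Illustrative values: the size and SHA-256 of the three bytes "abc".
size=3
hash=ba7816bf8f01cfea414140de5dae2223b00361a396177a9cb410ff61f20015ad

copy=$(mktemp)
printf 'abc' > "$copy"
local_copy_is_current "$copy" "$size" "$hash" && echo 'current'  # prints "current"

# A trailing newline is a different byte sequence, so the copy is stale.
printf 'abc\n' > "$copy"
local_copy_is_current "$copy" "$size" "$hash" || echo 'stale'    # prints "stale"
rm -f "$copy"
```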

## Example

```bash
curl https://api.anthropic.com/v1/memory_stores/$MEMORY_STORE_ID/memories/$MEMORY_ID \
    -H 'Content-Type: application/json' \
    -H 'anthropic-version: 2026-10-21' \
    -H 'anthropic-beta: agent-memory-2026-07-22' \
    -H "Authorization: Bearer $ANTHROPIC_API_KEY" \
    -d '{}'
```
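
The request above sends an empty body, so it sets neither `content` nor `path`. A sketch of a rename-only update, which omits `content` so the text stays unchanged. The function name `rename_memory` is hypothetical, and it assumes the new path contains no `"` or `\` characters that would need JSON escaping.

```bash
# Hypothetical helper: move a memory to a new path. Its id stays the same.
# Usage: rename_memory <new-path>
rename_memory() {
  # Assumes the path needs no JSON escaping. Only "path" is sent.
  body=$(printf '{"path": "%s"}' "$1")
  curl "https://api.anthropic.com/v1/memory_stores/$MEMORY_STORE_ID/memories/$MEMORY_ID" \
    -H 'Content-Type: application/json' \
    -H 'anthropic-version: 2026-10-21' \
    -H 'anthropic-beta: agent-memory-2026-07-22' \
    -H "Authorization: Bearer $ANTHROPIC_API_KEY" \
    -d "$body"
}
```

For example, `rename_memory /projects/foo/notes.md` sends `{"path": "/projects/foo/notes.md"}`.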

### Response (200)

```json
{
  "id": "id",
  "content_sha256": "content_sha256",
  "content_size_bytes": 0,
  "created_at": "2019-12-27T18:11:19.117Z",
  "memory_store_id": "memory_store_id",
  "memory_version_id": "memory_version_id",
  "path": "path",
  "type": "memory",
  "updated_at": "2019-12-27T18:11:19.117Z",
  "content": "content"
}
```
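
To avoid overwriting someone else's change, send the `content_sha256` from your last read as a `precondition`. A minimal sketch of this check-then-write pattern, which treats HTTP 409 as a failed precondition. The function name `update_if_unchanged` and its return codes are hypothetical.

```bash
# Hypothetical helper: replace the content only if the stored hash still matches.
# Usage: update_if_unchanged <expected-sha256> <json-encoded-content>
# Returns 0 on success, 2 on HTTP 409, and 1 on any other status.
update_if_unchanged() {
  # $2 must already be a JSON string, including its surrounding quotes.
  body=$(printf '{"content": %s, "precondition": {"type": "content_sha256", "content_sha256": "%s"}}' "$2" "$1")

  # Discard the response body and keep only the HTTP status code.
  http_code=$(curl -s -o /dev/null -w '%{http_code}' \
    "https://api.anthropic.com/v1/memory_stores/$MEMORY_STORE_ID/memories/$MEMORY_ID" \
    -H 'Content-Type: application/json' \
    -H 'anthropic-version: 2026-10-21' \
    -H 'anthropic-beta: agent-memory-2026-07-22' \
    -H "Authorization: Bearer $ANTHROPIC_API_KEY" \
    -d "$body")

  case $http_code in
    200) echo 'updated' ;;
    409) echo 'precondition failed: the memory changed since it was read' >&2; return 2 ;;
    *) echo "unexpected status: $http_code" >&2; return 1 ;;
  esac
}
```

For example, `update_if_unchanged "$LAST_SHA256" '"Updated notes."'`, where `LAST_SHA256` is an assumed variable holding the hash from an earlier read. After a 409, retrieve the memory again, reapply your change, and retry with the new hash.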

## Example (Claude Platform on AWS)

```bash
curl https://aws-external-anthropic.$AWS_REGION.api.aws/v1/memory_stores/$MEMORY_STORE_ID/memories/$MEMORY_ID \
    -H 'Content-Type: application/json' \
    -H 'anthropic-version: 2026-10-21' \
    -H 'anthropic-beta: agent-memory-2026-07-22' \
    --aws-sigv4 "aws:amz:$AWS_REGION:aws-external-anthropic" \
    --user "$AWS_ACCESS_KEY_ID:$AWS_SECRET_ACCESS_KEY" \
    -H "x-amz-security-token: $AWS_SESSION_TOKEN" \
    -H "anthropic-workspace-id: $ANTHROPIC_AWS_WORKSPACE_ID" \
    -d '{}'
```

## Example (Google Cloud, Anthropic managed)

```bash
curl https://claude.googleapis.com/v1/projects/$ANTHROPIC_GOOGLE_CLOUD_PROJECT/locations/global/workspaces/$ANTHROPIC_GOOGLE_CLOUD_WORKSPACE_ID/invoke/v1/memory_stores/$MEMORY_STORE_ID/memories/$MEMORY_ID \
    -H 'Content-Type: application/json' \
    -H 'anthropic-version: 2026-10-21' \
    -H 'anthropic-beta: agent-memory-2026-07-22' \
    -H "Authorization: Bearer $(gcloud auth application-default print-access-token)" \
    -d '{}'
```