---
title: Update a Memory Store (Amazon Bedrock)
url: https://platform.claude.com/docs/en/api/beta/bedrock/memory_stores/update
---

# Update a Memory Store (Amazon Bedrock)

**POST** `/anthropic/v1/memory_stores/{memory_store_id}`

Updates the name, description, or metadata of a memory store.

## Path parameters

- `memory_store_id: string`

  The ID of the memory store to update (`memstore_...`). The request fails with HTTP status 400 if the store is archived.
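
A minimal sketch of how a caller might detect this failure. The host, headers, and signing flags follow this page's Example section. The function name `update_memory_store` is hypothetical.

```bash
# Hypothetical helper: POST an update, print the response body, and
# return nonzero unless the status is 200.
# Usage: update_memory_store MEMORY_STORE_ID JSON_BODY
update_memory_store() {
  local body_file http_status
  body_file=$(mktemp) || return 1

  # -o writes the body to a file, so stdout carries only the status from -w.
  http_status=$(curl -sS -o "$body_file" -w '%{http_code}' \
    "https://bedrock.$AWS_REGION.amazonaws.com/anthropic/v1/memory_stores/$1" \
    -H 'Content-Type: application/json' \
    -H 'anthropic-version: 2026-10-21' \
    -H 'anthropic-beta: managed-agents-2026-04-01' \
    --aws-sigv4 "aws:amz:$AWS_REGION:bedrock" \
    --user "$AWS_ACCESS_KEY_ID:$AWS_SECRET_ACCESS_KEY" \
    -H "x-amz-security-token: $AWS_SESSION_TOKEN" \
    -d "$2")

  cat "$body_file"
  rm -f "$body_file"

  case $http_status in
    200) return 0 ;;
    400) echo "HTTP 400: the store may be archived" >&2; return 1 ;;
    *)   echo "Unexpected HTTP status: $http_status" >&2; return 1 ;;
  esac
}
```

For example, `update_memory_store "$MEMORY_STORE_ID" '{"name": "Team Notes"}'` renames the store and prints the response body whether or not the call succeeds.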

## Headers

- `"anthropic-version": optional string`

  The version of the Claude API you want to use.

  Read more about [versioning and our version history](https://platform.claude.com/docs/en/api/versioning?sdk=http).

- `"anthropic-beta": optional array of AnthropicBeta`

  This endpoint is in beta: requests must send `managed-agents-2026-04-01` in this header.

  - `string`

  - `"computer-use-2024-10-22"`

  - `"computer-use-2025-01-24"`

  - `"output-128k-2025-02-19"`

  - `"mcp-client-2025-04-04"`

  - `"mcp-client-2025-11-20"`

  - `"dev-full-thinking-2025-05-14"`

  - `"interleaved-thinking-2025-05-14"`

  - `"code-execution-2025-05-22"`

  - `"context-1m-2025-08-07"`

  - `"context-management-2025-06-27"`

  - `"model-context-window-exceeded-2025-08-26"`

  - `"fast-mode-2026-02-01"`

  - `"output-300k-2026-03-24"`

  - `"user-profiles-2026-03-24"`

  - `"user-profiles-2026-08-18"`

  - `"user-profiles-2026-09-04"`

  - `"advisor-tool-2026-03-01"`

  - `"managed-agents-2026-04-01"`

  - `"dreaming-2026-04-21"`

  - `"thinking-token-count-2026-05-13"`

  - `"server-side-fallback-2026-06-01"`

  - `"server-side-fallback-2026-07-01"`

  - `"fallback-credit-2026-06-01"`

  - `"fallback-credit-2026-07-01"`

  - `"agent-memory-2026-07-22"`

  - `"mid-conversation-tool-changes-2026-07-01"`

  - `"compact-2026-01-12"`

  - `"computer-use-2025-11-24"`

  - `"mcp-tunnels-2026-06-22"`

  - `"structured-outputs-2025-11-13"`

  - `"task-budgets-2026-03-13"`

  - `"thinking-display-updates-2026-08-18"`

  - `"mid-conversation-output-config-2026-07-01"`

  - `"thinking-binding-controls-2026-08-01"`

  - `"mid-conversation-system-clear-at-2026-08-21"`

  - `"compact-2026-09-04"`

  - `"inline-tools-2026-09-15"`

  - `"mcp-client-2026-09-15"`

  - `"ce-plugins-2026-09-01"`

  - `"spend-limit-reads-2026-09-26"`

  - `"telemetry-destinations-2026-08-11"`

  - `"webhooks-2026-10-07"`

  - `"admin-user-sign-out-2026-10-08"`

  - `"message-threads-2026-08-12"`

  - `"analytics-usage-cost-2026-08-24"`

  - `"experimental-claude-tag-2026-10-21"`

  - `"admin-ip-allowlist-2026-10-22"`

  - `"ce-claude-code-managed-settings-2026-10-06"`

  - `"ce-connectors-2026-09-16"`

  - `"ce-project-tags-2026-10-09"`

  - `"efs-2026-10-01"`

  - `"google-managed-data-controls-2026-09-01"`

  - `"mcp-client-2026-11-21"`

  - `"platform-efs-attestation-2026-11-05"`

  - `"resumption-2026-10-08"`

  - `"thinking-display-titles-2026-12-01"`

  - `"user-profiles-billing-2026-10-01"`
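
Because `anthropic-beta` is an array and must always include `managed-agents-2026-04-01`, it can help to build the header in one place. Multiple values are sent comma-separated in a single header. The function name `beta_header` is hypothetical, and the extra value `feature1` is only a placeholder.

```bash
# Hypothetical helper: print an anthropic-beta header line that always
# starts with the required value, followed by any extra betas passed in.
beta_header() {
  local value='managed-agents-2026-04-01' beta
  for beta in "$@"; do
    # Array values are joined with commas.
    value="$value,$beta"
  done
  printf 'anthropic-beta: %s\n' "$value"
}

beta_header
# anthropic-beta: managed-agents-2026-04-01

beta_header feature1
# anthropic-beta: managed-agents-2026-04-01,feature1
```

Pass the result to curl with `-H "$(beta_header)"`.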

## Body parameters

- `description: optional string or null`

  New description for the store, up to 1,024 characters. Pass an empty string to clear it.

  maxLength: 1024

- `metadata: optional map[string] or null`

  Changes to apply to the memory store's metadata. Keys you leave out keep their values.

  Set a key to a string to add or replace it, or to `null` to remove it. After the change, the metadata can hold at most 16 key-value pairs. Keys are 1 to 64 characters long, and values are at most 512 characters long.

- `name: optional string or null`

  The new name of the memory store, 1 to 255 characters long, without control characters.

  Sessions created after the change use the new name for the store's directory under `/mnt/memory/`.

  minLength: 1, maxLength: 255
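
The rules above can be sketched as a few request bodies plus a local preview of the metadata merge. The names, metadata keys, and the `preview_metadata` function are hypothetical. The preview assumes `jq` is installed and only approximates the documented behavior; it checks the 16-pair limit but not key or value lengths.

```bash
# Hypothetical request bodies, each usable as: curl ... -d "$rename_body"
rename_body='{"name": "Team Notes"}'

# An empty string clears the description.
clear_description_body='{"description": ""}'

# Replace "env", add "owner", remove "team"; keys left out keep their values.
metadata_body='{"metadata": {"env": "prod", "owner": "alice", "team": null}}'

# Hypothetical helper (assumes jq): approximate the metadata after an update.
# Usage: preview_metadata CURRENT_JSON CHANGES_JSON
preview_metadata() {
  jq -cn --argjson current "$1" --argjson changes "$2" '
    $current + $changes
    | with_entries(select(.value != null))
    | if length > 16 then error("more than 16 key-value pairs") else . end'
}
```

For example, `preview_metadata '{"env": "staging", "team": "search"}' '{"env": "prod", "owner": "alice", "team": null}'` prints `{"env":"prod","owner":"alice"}`.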

## Returns

- `BetaManagedAgentsBedrockMemoryStore object`

  A `memory_store` on Amazon Bedrock: a named container for agent memories. Attach a store to a session via `resources[]`.

  - `type: "memory_store"`

  - `id: string`

    The unique ID of the memory store (`memstore_...`). Use it to attach the store to a session.

    pattern: ^memstore_(local_)?[0-9A-Za-z]{24}$

  - `archived_at: string or null`

    When the memory store was archived. Null if it has not been archived.

    format: date-time

  - `backend: BetaManagedAgentsMemoryStoreBackend`

    Where the store's memories are kept. This value never changes.

    - `BetaManagedAgentsManagedMemoryStoreBackend object`

      The service manages the memories. You supply no S3 bucket, and nothing is mounted in the sandbox.

      - `type: "managed"`

  - `created_at: string`

    When the memory store was created.

    format: date-time

  - `created_by: BetaManagedAgentsCallerIdentity or null`

    The caller that created the memory store. Null when no creator was recorded.

    - `BetaManagedAgentsPersonActor object`

      A person who signed in through an identity provider.

      - `type: "person_actor"`

      - `issuer: string`

        The person's identity provider.

        maxLength: 512

      - `subject: string`

        The person's subject at that identity provider.

        maxLength: 1024

    - `BetaManagedAgentsRoleActor object`

      An IAM role.

      - `type: "role_actor"`

      - `arn: string`

        The IAM role's ARN.

        maxLength: 768

      - `role_id: string`

        The IAM role's unique ID.

        maxLength: 128

    - `BetaManagedAgentsIAMUserActor object`

      An IAM user.

      - `type: "iam_user_actor"`

      - `arn: string`

        The IAM user's ARN at the time of the request. Renaming the user changes its ARN but not its ID.

        maxLength: 768

      - `iam_user_id: string`

        The IAM user's unique ID.

        maxLength: 128

    - `BetaManagedAgentsRootUserActor object`

      The root user of an AWS account.

      - `type: "root_user_actor"`

      - `arn: string`

        The root user's ARN.

        maxLength: 768

  - `description: string`

    Free-text description of what the store contains. Empty string when unset.

  - `metadata: map[string]`

    Key-value pairs for your own use.

  - `name: string`

    Human-readable name for the store.

  - `resource_arn: string or null`

    The ARN of the memory store itself, not of an IAM role. This value never changes. Null for a store that was created without one.

    maxLength: 512

  - `updated_at: string`

    When the memory store was last changed. Archiving the store also updates this value, but only the first time the store is archived.

    format: date-time
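
The `id` pattern above can also catch a malformed ID before it goes into a request path. A minimal sketch, where the function name `is_memory_store_id` is hypothetical and the regular expression is the documented one:

```bash
# Hypothetical helper: succeed when the argument matches the documented id pattern.
# LC_ALL=C keeps the character ranges limited to ASCII.
is_memory_store_id() {
  printf '%s\n' "$1" | LC_ALL=C grep -Eq '^memstore_(local_)?[0-9A-Za-z]{24}$'
}

if is_memory_store_id 'memstore_01Wf3kQ8tZxB2mVr7HcJ4aNd'; then
  echo 'valid'  # prints "valid": the suffix is 24 alphanumeric characters
fi
```

A match only confirms the format; it does not show that the store exists or is unarchived.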

## Example

```bash
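# --aws-sigv4 requires curl 7.75.0 or later, and -d makes the request a POST.
# The x-amz-security-token header is needed only with temporary credentials.
curl "https://bedrock.$AWS_REGION.amazonaws.com/anthropic/v1/memory_stores/$MEMORY_STORE_ID" \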
    -H 'Content-Type: application/json' \
    -H 'anthropic-version: 2026-10-21' \
    -H 'anthropic-beta: managed-agents-2026-04-01' \
    --aws-sigv4 "aws:amz:$AWS_REGION:bedrock" \
    --user "$AWS_ACCESS_KEY_ID:$AWS_SECRET_ACCESS_KEY" \
    -H "x-amz-security-token: $AWS_SESSION_TOKEN" \
    -d '{}'
```

### Response (200)

```json
{
  "id": "memstore_01Wf3kQ8tZxB2mVr7HcJ4aNd",
  "archived_at": null,
  "backend": {
    "type": "managed"
  },
  "created_at": "2026-03-15T10:00:00Z",
  "created_by": {
    "arn": "arn:aws:iam::111122223333:role/ExampleRole",
    "role_id": "AROAEXAMPLEID",
    "type": "role_actor"
  },
  "description": "Per-user preferences and project context.",
  "metadata": {},
  "name": "User Preferences",
  "resource_arn": null,
  "type": "memory_store",
  "updated_at": "2026-03-15T10:00:00Z"
}
```
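
The fields inside `created_by` depend on its `type`, and the value can be null, so a client reading this response has to branch on it. A minimal sketch, assuming `jq` is installed; the function name `creator_id`, the `unknown` fallback, and the choice of field for each type are illustrative.

```bash
# Hypothetical helper (assumes jq): read a memory store response on stdin
# and print an identifier for its creator.
creator_id() {
  jq -r '
    .created_by
    | if . == null then "unknown"
      elif .type == "person_actor" then "\(.issuer) \(.subject)"
      elif .type == "role_actor" then .role_id
      elif .type == "iam_user_actor" then .iam_user_id
      elif .type == "root_user_actor" then .arn
      else "unknown"
      end'
}
```

Piping the response above into `creator_id` prints `AROAEXAMPLEID`. The sketch uses `iam_user_id` rather than `arn` for IAM users because renaming a user changes its ARN, it uses `arn` for the root user, which has no separate ID field, and it treats a `type` it doesn't know as an unknown caller.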