---
title: Update a Memory Store
url: https://platform.claude.com/docs/en/api/beta/memory_stores/update
---

# Update a Memory Store

See the [Amazon Bedrock version](/docs/en/api/http/beta/bedrock/memory_stores/update.md) of this page.

**POST** `/v1/memory_stores/{memory_store_id}`

Updates the name, description, or metadata of a memory store.

## Path parameters

- `memory_store_id: string`

  The ID of the memory store to update (`memstore_...`).

  The request fails with HTTP status 400 if the store is archived.
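
A caller can detect the archived case from the status code. This minimal sketch sends an update and reports only the outcome. The function names `describe_update_status` and `try_update` are hypothetical, and it assumes a 400 can also have other causes, such as an invalid body.

```bash
# Hypothetical helper: turn the HTTP status of an update call into a message.
describe_update_status() {
  case "$1" in
    200) echo "updated" ;;
    # Assumption: archiving is one possible cause of a 400, not the only one.
    400) echo "rejected: the store may be archived" ;;
    *) echo "unexpected status $1" ;;
  esac
}

# Hypothetical wrapper. Arguments: memory store ID, JSON body.
try_update() {
  # Discard the response body and capture only the status code.
  http_status=$(curl -s -o /dev/null -w '%{http_code}' \
    "https://api.anthropic.com/v1/memory_stores/$1" \
    -H 'Content-Type: application/json' \
    -H 'anthropic-version: 2026-10-21' \
    -H 'anthropic-beta: agent-memory-2026-07-22' \
    -H "Authorization: Bearer $ANTHROPIC_API_KEY" \
    -d "$2")
  describe_update_status "$http_status"
}
```

Call it as `try_update "$MEMORY_STORE_ID" '{"description": ""}'`.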

## Headers

- `"anthropic-version": optional string`

  The version of the Claude API you want to use.

  Read more about [versioning and our version history](https://platform.claude.com/docs/en/api/versioning?sdk=http).

- `"anthropic-beta": optional array of AnthropicBeta`

  Although the header is typed as optional, this endpoint is in beta, so requests must send `agent-memory-2026-07-22` or `managed-agents-2026-04-01` in this header.

  - `string`

  - `"computer-use-2024-10-22"`

  - `"computer-use-2025-01-24"`

  - `"output-128k-2025-02-19"`

  - `"mcp-client-2025-04-04"`

  - `"mcp-client-2025-11-20"`

  - `"dev-full-thinking-2025-05-14"`

  - `"interleaved-thinking-2025-05-14"`

  - `"code-execution-2025-05-22"`

  - `"context-1m-2025-08-07"`

  - `"context-management-2025-06-27"`

  - `"model-context-window-exceeded-2025-08-26"`

  - `"fast-mode-2026-02-01"`

  - `"output-300k-2026-03-24"`

  - `"user-profiles-2026-03-24"`

  - `"user-profiles-2026-08-18"`

  - `"user-profiles-2026-09-04"`

  - `"advisor-tool-2026-03-01"`

  - `"managed-agents-2026-04-01"`

  - `"dreaming-2026-04-21"`

  - `"thinking-token-count-2026-05-13"`

  - `"server-side-fallback-2026-06-01"`

  - `"server-side-fallback-2026-07-01"`

  - `"fallback-credit-2026-06-01"`

  - `"fallback-credit-2026-07-01"`

  - `"agent-memory-2026-07-22"`

  - `"mid-conversation-tool-changes-2026-07-01"`

  - `"compact-2026-01-12"`

  - `"computer-use-2025-11-24"`

  - `"mcp-tunnels-2026-06-22"`

  - `"structured-outputs-2025-11-13"`

  - `"task-budgets-2026-03-13"`

  - `"thinking-display-updates-2026-08-18"`

  - `"mid-conversation-output-config-2026-07-01"`

  - `"thinking-binding-controls-2026-08-01"`

  - `"mid-conversation-system-clear-at-2026-08-21"`

  - `"compact-2026-09-04"`

  - `"inline-tools-2026-09-15"`

  - `"mcp-client-2026-09-15"`

  - `"ce-plugins-2026-09-01"`

  - `"spend-limit-reads-2026-09-26"`

  - `"telemetry-destinations-2026-08-11"`

  - `"webhooks-2026-10-07"`

  - `"admin-user-sign-out-2026-10-08"`

  - `"message-threads-2026-08-12"`

  - `"analytics-usage-cost-2026-08-24"`

  - `"experimental-claude-tag-2026-10-21"`

  - `"admin-ip-allowlist-2026-10-22"`

  - `"ce-claude-code-managed-settings-2026-10-06"`

  - `"ce-connectors-2026-09-16"`

  - `"ce-project-tags-2026-10-09"`

  - `"efs-2026-10-01"`

  - `"google-managed-data-controls-2026-09-01"`

  - `"mcp-client-2026-11-21"`

  - `"platform-efs-attestation-2026-11-05"`

  - `"resumption-2026-10-08"`

  - `"thinking-display-titles-2026-12-01"`

  - `"user-profiles-billing-2026-10-01"`

- `"anthropic-workspace-id": optional string`

  Optional header to select the Workspace for this request. The value is a Workspace ID (for example, `wrkspc_011CZkZaBF1tNoB5wlCeusgy`).

  Only needed for credentials that can act on more than one Workspace. A credential that belongs to a specific Workspace may omit it; if sent, it must match that Workspace.
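
One way to assemble these headers is to always send the version and beta values and add the Workspace header only when a Workspace ID is configured. In this sketch, the function `send_update` and the variable `ANTHROPIC_WORKSPACE_ID` are hypothetical names.

```bash
# Hypothetical helper. Arguments: memory store ID, JSON body.
send_update() {
  store_id=$1
  body=$2

  # Reuse the positional parameters as the list of curl header arguments.
  set -- \
    -H 'Content-Type: application/json' \
    -H 'anthropic-version: 2026-10-21' \
    -H 'anthropic-beta: agent-memory-2026-07-22' \
    -H "Authorization: Bearer $ANTHROPIC_API_KEY"

  # ANTHROPIC_WORKSPACE_ID is a hypothetical variable; the header is skipped when it is empty or unset.
  if [ -n "${ANTHROPIC_WORKSPACE_ID:-}" ]; then
    set -- "$@" -H "anthropic-workspace-id: $ANTHROPIC_WORKSPACE_ID"
  fi

  curl "https://api.anthropic.com/v1/memory_stores/$store_id" "$@" -d "$body"
}
```

With a credential that belongs to a single Workspace, leave the variable unset so that no mismatched Workspace ID is sent.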

## Body parameters

- `description: optional string or null`

  New description for the store, up to 1,024 characters. Pass an empty string to clear it.

  maxLength: 1024

- `metadata: optional map[string] or null`

  Changes to apply to the memory store's metadata. Keys you leave out keep their values.

  Set a key to a string to add or replace it, or to `null` to remove it. After the change, the metadata can hold at most 16 key-value pairs. Keys are 1 to 64 characters long, and values are at most 512 characters long.

- `name: optional string or null`

  The new name of the memory store, 1 to 255 characters long, without control characters.

  Sessions created after the change use the new name for the store's directory under `/mnt/memory/`.

  minLength: 1, maxLength: 255
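
These limits can be checked locally before sending a request. The following is a minimal sketch with hypothetical function names. It assumes that the shell's `${#var}` count matches how the API counts characters, which may not hold for non-ASCII text.

```bash
# Hypothetical helper: succeed if the length of $1 is between $2 and $3, inclusive.
# Assumption: the shell's length count matches the API's character count.
within_length() {
  [ "${#1}" -ge "$2" ] && [ "${#1}" -le "$3" ]
}

# name: 1 to 255 characters, without control characters.
valid_name() {
  within_length "$1" 1 255 || return 1
  case "$1" in
    *[[:cntrl:]]*) return 1 ;;
  esac
}

# description: up to 1,024 characters; an empty string is allowed and clears it.
valid_description() {
  within_length "$1" 0 1024
}

# metadata: key ($1) of 1 to 64 characters, string value ($2) of at most 512.
valid_metadata_pair() {
  within_length "$1" 1 64 && within_length "$2" 0 512
}
```

The sketch doesn't check the 16-pair limit, because that limit applies to the metadata after the change and so depends on the keys the store already has.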

## Returns

- `BetaManagedAgentsMemoryStore object`

  A `memory_store`: a named container for agent memories, scoped to a workspace. Attach a store to a session via `resources[]` to mount it as a directory the agent can read and write.

  - `type: "memory_store"`

  - `id: string`

    The unique ID of the memory store (`memstore_...`). Use it to attach the store to a session.

  - `archived_at: string or null`

    When the memory store was archived, in RFC 3339 format, or `null` if it hasn't been archived.

    Archiving can't be undone. An archived store can't be attached to new sessions or updated, and you can't create or update its memories. You can still read and delete its memories, redact their versions, and delete the store.

    See the [memory guide](https://platform.claude.com/docs/en/managed-agents/memory?sdk=http#archive-a-store) to learn more about archiving.

    format: date-time

  - `created_at: string`

    When the memory store was created, in RFC 3339 format.

    format: date-time

  - `description: string`

    Free-text description of what the store contains, up to 1,024 characters. It is included in the agent's system prompt when the store is attached, so word it to be useful to the agent. Empty string when unset.

  - `metadata: map[string]`

    Key-value pairs for your own use, such as the end user that the store belongs to.

    A store has at most 16 pairs. Keys are 1 to 64 characters long, and values are at most 512 characters long. You can't filter lists by metadata.

  - `name: string`

    Human-readable name for the store, 1 to 255 characters long. The store's mount-path slug under `/mnt/memory/` is derived from this name.

  - `updated_at: string`

    When the memory store was last changed, in RFC 3339 format.

    Changing the store's `name`, `description`, or `metadata`, or archiving the store, updates this timestamp. Changes to the store's memories don't.

    format: date-time
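
Because an archived store can't be updated or attached to new sessions, a script might inspect `archived_at` on a store object it already holds. This rough sketch uses a text match instead of a JSON parser and assumes the key and its value are on the same line. The function name `is_active` and the sample object are hypothetical.

```bash
# Hypothetical helper: succeed if the store JSON in $1 has "archived_at": null.
# Assumption: the key and its value appear on the same line.
is_active() {
  printf '%s\n' "$1" | grep -Eq '"archived_at"[[:space:]]*:[[:space:]]*null'
}

# Hypothetical store object, trimmed to two fields.
store='{"type": "memory_store", "archived_at": null}'

if is_active "$store"; then
  echo "store can be updated"
else
  echo "store is archived"
fi
```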

## Example

```bash
# -d sends the JSON body and makes curl use POST. All body fields are optional.
curl "https://api.anthropic.com/v1/memory_stores/$MEMORY_STORE_ID" \
    -H 'Content-Type: application/json' \
    -H 'anthropic-version: 2026-10-21' \
    -H 'anthropic-beta: agent-memory-2026-07-22' \
    -H "Authorization: Bearer $ANTHROPIC_API_KEY" \
    -d '{}'
```

### Response (200)

```json
{
  "id": "id",
  "archived_at": "2019-12-27T18:11:19.117Z",
  "created_at": "2019-12-27T18:11:19.117Z",
  "description": "description",
  "metadata": {
    "foo": "string"
  },
  "name": "name",
  "type": "memory_store",
  "updated_at": "2019-12-27T18:11:19.117Z"
}
```
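
The request above sends an empty body. As a sketch of a request that changes something, this one renames the store, clears its description, sets one metadata key, and removes another. The function name, the store name, and the metadata keys and values are hypothetical.

```bash
# Hypothetical example: "support-notes", "team", and "legacy_id" are illustrative values.
# The empty description clears it, "team" is added or replaced, and null removes "legacy_id".
rename_and_retag_store() {
  curl "https://api.anthropic.com/v1/memory_stores/$MEMORY_STORE_ID" \
      -H 'Content-Type: application/json' \
      -H 'anthropic-version: 2026-10-21' \
      -H 'anthropic-beta: agent-memory-2026-07-22' \
      -H "Authorization: Bearer $ANTHROPIC_API_KEY" \
      -d '{
        "name": "support-notes",
        "description": "",
        "metadata": {"team": "support", "legacy_id": null}
      }'
}
```

If the store's metadata were `{"owner": "user_1", "legacy_id": "42"}` before the call, it should be `{"owner": "user_1", "team": "support"}` afterward, because `owner` is left out of the request and keeps its value.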

## Example (Claude Platform on AWS)

```bash
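# Signs the request with AWS SigV4. The session token header applies to temporary AWS credentials.
curl "https://aws-external-anthropic.$AWS_REGION.api.aws/v1/memory_stores/$MEMORY_STORE_ID" \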
    -H 'Content-Type: application/json' \
    -H 'anthropic-version: 2026-10-21' \
    -H 'anthropic-beta: agent-memory-2026-07-22' \
    --aws-sigv4 "aws:amz:$AWS_REGION:aws-external-anthropic" \
    --user "$AWS_ACCESS_KEY_ID:$AWS_SECRET_ACCESS_KEY" \
    -H "x-amz-security-token: $AWS_SESSION_TOKEN" \
    -H "anthropic-workspace-id: $ANTHROPIC_AWS_WORKSPACE_ID" \
    -d '{}'
```

## Example (Google Cloud, Anthropic managed)

```bash
# Authenticates with an access token from Application Default Credentials.
curl "https://claude.googleapis.com/v1/projects/$ANTHROPIC_GOOGLE_CLOUD_PROJECT/locations/global/workspaces/$ANTHROPIC_GOOGLE_CLOUD_WORKSPACE_ID/invoke/v1/memory_stores/$MEMORY_STORE_ID" \
    -H 'Content-Type: application/json' \
    -H 'anthropic-version: 2026-10-21' \
    -H 'anthropic-beta: agent-memory-2026-07-22' \
    -H "Authorization: Bearer $(gcloud auth application-default print-access-token)" \
    -d '{}'
```