---
title: Update a Telemetry Destination
url: https://platform.claude.com/docs/en/api/beta/organization/telemetry_destinations/update
---

# Update a Telemetry Destination

**POST** `/v1/organizations/telemetry_destinations/{destination_id}`

Change a telemetry destination's settings, its state, or which workspaces it covers.

Send at least one field. Omitted fields keep their stored values, with one exception: a change of the endpoint's hostname or port removes the registered headers. Only `display_name`, `traces`, `traces.endpoint_url`, `traces.content_mode`, `traces.max_content_bytes`, and individual `headers` values accept `null`.
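
A minimal sketch of the difference between sending `null` and omitting a field. The URL and request headers come from this page. The `update_destination` helper and the `CLEAR_BODY` variable are hypothetical names used only for illustration.

```bash
# Hypothetical helper: POST a partial update.
# $1 = destination ID, $2 = JSON body.
update_destination() {
  curl -sS "https://api.anthropic.com/v1/organizations/telemetry_destinations/$1" \
      -H 'Content-Type: application/json' \
      -H 'anthropic-version: 2026-10-21' \
      -H "Authorization: Bearer $ANTHROPIC_API_KEY" \
      -d "$2"
}

# Hypothetical body: null clears display_name and removes the content bound.
# The omitted fields (endpoint_url, headers, state, workspaces, and the other
# traces settings) keep their stored values.
CLEAR_BODY='{"display_name": null, "traces": {"max_content_bytes": null}}'
```

To send it, run `update_destination "$DESTINATION_ID" "$CLEAR_BODY"`.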

If another request changes the destination while the update runs, the API returns a 409 `conflict_error`. Read the destination again, then retry the update.
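
One way to handle the conflict is a read, rebuild, and retry loop. This sketch assumes that a GET on the same path returns the destination, which this page doesn't state. The `update_with_retry` and `disable_body` functions and the limit of three attempts are hypothetical.

```bash
# Hypothetical helper: read the destination, build a body from it, and POST it.
# Retries only on HTTP 409, at most three attempts (an assumed limit).
# $1 = destination ID
# $2 = command that reads the destination JSON on stdin and prints the update body
update_with_retry() (
  url="https://api.anthropic.com/v1/organizations/telemetry_destinations/$1"
  build_body=$2
  for attempt in 1 2 3; do
    # Assumption: a GET on the same path returns the current destination.
    current=$(curl -sS --fail "$url" \
        -H 'anthropic-version: 2026-10-21' \
        -H "Authorization: Bearer $ANTHROPIC_API_KEY") || exit 1
    body=$(printf '%s' "$current" | "$build_body")
    # -w appends the HTTP status code on its own last line.
    response=$(curl -sS -w '\n%{http_code}' "$url" \
        -H 'Content-Type: application/json' \
        -H 'anthropic-version: 2026-10-21' \
        -H "Authorization: Bearer $ANTHROPIC_API_KEY" \
        -d "$body")
    code=$(printf '%s\n' "$response" | tail -n 1)
    [ "$code" = 409 ] || break
    echo "attempt $attempt: 409 conflict_error" >&2
  done
  # Print the last response body without the status line.
  printf '%s\n' "$response" | sed '$d'
  # Succeed only if the last attempt returned 200.
  [ "$code" = 200 ]
)

# Hypothetical builder: discards the current destination and always disables it.
disable_body() {
  cat >/dev/null
  printf '%s' '{"state": {"type": "disabled"}}'
}
```

To use it, run `update_with_retry "$DESTINATION_ID" disable_body`. The body is rebuilt on every attempt, so a builder that inspects its input can account for the change that caused the conflict.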

See the [OpenTelemetry export guide](https://platform.claude.com/docs/en/manage-claude/opentelemetry/api?sdk=http#delivery-and-health) to learn more about changing a destination.

## Path parameters

- `destination_id: string`

  ID of the destination (`tdst_...`).

## Headers

- `"anthropic-version": optional string`

  The version of the Claude API you want to use.

  Read more in the [versioning and version history](https://platform.claude.com/docs/en/api/versioning?sdk=http) documentation.

- `"anthropic-beta": optional array of AnthropicBeta`

  Optional header to specify the beta version(s) you want to use.

  - `string`

  - `"computer-use-2024-10-22"`

  - `"computer-use-2025-01-24"`

  - `"output-128k-2025-02-19"`

  - `"mcp-client-2025-04-04"`

  - `"mcp-client-2025-11-20"`

  - `"dev-full-thinking-2025-05-14"`

  - `"interleaved-thinking-2025-05-14"`

  - `"code-execution-2025-05-22"`

  - `"context-1m-2025-08-07"`

  - `"context-management-2025-06-27"`

  - `"model-context-window-exceeded-2025-08-26"`

  - `"fast-mode-2026-02-01"`

  - `"output-300k-2026-03-24"`

  - `"user-profiles-2026-03-24"`

  - `"user-profiles-2026-08-18"`

  - `"user-profiles-2026-09-04"`

  - `"advisor-tool-2026-03-01"`

  - `"managed-agents-2026-04-01"`

  - `"dreaming-2026-04-21"`

  - `"thinking-token-count-2026-05-13"`

  - `"server-side-fallback-2026-06-01"`

  - `"server-side-fallback-2026-07-01"`

  - `"fallback-credit-2026-06-01"`

  - `"fallback-credit-2026-07-01"`

  - `"agent-memory-2026-07-22"`

  - `"mid-conversation-tool-changes-2026-07-01"`

  - `"compact-2026-01-12"`

  - `"computer-use-2025-11-24"`

  - `"mcp-tunnels-2026-06-22"`

  - `"structured-outputs-2025-11-13"`

  - `"task-budgets-2026-03-13"`

  - `"thinking-display-updates-2026-08-18"`

  - `"mid-conversation-output-config-2026-07-01"`

  - `"thinking-binding-controls-2026-08-01"`

  - `"mid-conversation-system-clear-at-2026-08-21"`

  - `"compact-2026-09-04"`

  - `"inline-tools-2026-09-15"`

  - `"mcp-client-2026-09-15"`

  - `"ce-plugins-2026-09-01"`

  - `"spend-limit-reads-2026-09-26"`

  - `"telemetry-destinations-2026-08-11"`

  - `"webhooks-2026-10-07"`

  - `"admin-user-sign-out-2026-10-08"`

  - `"message-threads-2026-08-12"`

  - `"analytics-usage-cost-2026-08-24"`

  - `"experimental-claude-tag-2026-10-21"`

  - `"admin-ip-allowlist-2026-10-22"`

  - `"ce-claude-code-managed-settings-2026-10-06"`

  - `"ce-connectors-2026-09-16"`

  - `"ce-project-tags-2026-10-09"`

  - `"efs-2026-10-01"`

  - `"google-managed-data-controls-2026-09-01"`

  - `"mcp-client-2026-11-21"`

  - `"platform-efs-attestation-2026-11-05"`

  - `"resumption-2026-10-08"`

  - `"thinking-display-titles-2026-12-01"`

  - `"user-profiles-billing-2026-10-01"`

## Body parameters

- `display_name: optional string or null`

  New human-readable name, 1 to 255 characters. `null` clears it.

- `endpoint_url: optional string`

  The new base URL of the destination's OTLP/HTTP endpoint. The same rules as on create apply.

  A change of hostname or port first removes every registered header, so send the headers for the new endpoint in the same request. If the destination has a `traces.endpoint_url`, the same request must also set it to a URL with the new hostname and port, or to `null`. A change of the path alone keeps the headers.

  maxLength: 2048

- `headers: optional map[string] or null`

  Headers to set or remove. The API merges them into the destination's headers by name.

  Names compare case-insensitively. A string value sets or replaces that header. A `null` value removes it. Headers that you omit don't change. The field itself can't be `null`.

  A request that sets a header value must also include `endpoint_url`. The current URL is accepted.

  The resulting set must stay within the same limits as on create. When the request sets a value, each stored value that it doesn't set counts as 4,096 bytes toward the 16,384-byte limit, because you can't read its real length. Four such values already add up to 16,384 bytes. So to change one header of a destination that has four or more other headers, send the values of the others again in the same request.

- `state: optional BetaTelemetryDestinationStateParams`

  Whether the destination receives deliveries after the update. The field can't be `null`.

  - `BetaTelemetryDestinationStateEnabledParams object`

    Start deliveries to the telemetry destination again.

    This doesn't reset `delivery_health`.

    - `type: "enabled"`

  - `BetaTelemetryDestinationStateDisabledParams object`

    Stop deliveries to the telemetry destination.

    Spans produced while it is disabled aren't delivered later. A destination that is already disabled keeps its `reason`.

    - `type: "disabled"`

- `traces: optional BetaTelemetryDestinationTracesParams or null`

  The traces settings to change. Omitted settings keep their stored values.

  `null` sets every traces setting to its create default.

  - `content_mode: optional BetaTelemetryDestinationContentMode or null`

    What the exported spans contain. Defaults to `metadata_only` on create.

    On update, `null` sets `metadata_only`.

    - `"metadata_only"`

      The spans contain identifiers, timing, status, token counts, and similar metadata. They don't contain prompt text, completion text, or tool inputs and outputs.

    - `"content"`

      The spans contain the same metadata as `metadata_only`, plus message and tool content.

      An organization with a data-handling restriction, such as under HIPAA, can't choose this mode. The API exports only metadata for such an organization, even to a destination that already has `content`.

  - `enabled: optional boolean`

    Whether the destination receives traces. Defaults to `true` on create. The field can't be `null`.

  - `endpoint_url: optional string or null`

    The full URL of your collector's traces endpoint, for a collector that takes traces on a path other than `/v1/traces`. The API posts traces to it exactly as given and appends nothing.

    The same rules as for the destination's `endpoint_url` apply, except that any path is allowed. It must have the same scheme, host, and port as the destination's `endpoint_url`. At most 2,048 characters.

    On create, `null` is the same as leaving it out. On update, `null` removes it. The API then posts traces to the destination's `endpoint_url` with `/v1/traces` appended. A change of this URL alone keeps the registered headers.

    maxLength: 2048

  - `max_content_bytes: optional number or null`

    The maximum number of bytes of content that one exported span can contain, from 1 up to the API's maximum. `null` sets no bound, so only the API's maximum applies.

    On create, leaving it out is the same as `null`. The error for a value above the maximum states the maximum.

    format: int32

- `workspaces: optional BetaTelemetryDestinationWorkspacesParams`

  The new workspace scope, in the same form as on create. The field can't be `null`.

  While the destination's list has more than 750 workspaces, the API refuses an update that changes the type or sends `workspace_ids`.

  - `BetaTelemetryDestinationWorkspacesAllParams object`

    Cover every workspace of the organization. Doesn't take `workspace_ids`.

    An update that sets `all` empties the destination's workspace list.

    - `type: "all"`

  - `BetaTelemetryDestinationWorkspacesIncludeParams object`

    Cover only the workspaces on the list.

    - `type: "include"`

    - `workspace_ids: optional array of string`

      The IDs of the workspaces on the destination's list (`wrkspc_...`). At most 100 per request.

      On create, these workspaces become the destination's list. If you leave `workspace_ids` out, the list starts empty. If the API refuses one of the IDs, it doesn't create the destination.

      On update, `workspace_ids` replaces the whole list. A workspace that stays on the list keeps its entry and its `created_at`. An empty array empties the list.

      If you leave `workspace_ids` out and the type stays the same, the list doesn't change. If you leave it out and the type changes, the new list starts empty. After a change to `include` without `workspace_ids`, the destination doesn't cover any workspace until one is added. After a change to `exclude` without `workspace_ids`, it covers every workspace.

      An ID sent more than once is added once. An archived workspace can't be added to a list. An update can keep an archived workspace that is already on the list.

  - `BetaTelemetryDestinationWorkspacesExcludeParams object`

    Cover every workspace of the organization except the workspaces on the list.

    - `type: "exclude"`

    - `workspace_ids: optional array of string`

      The IDs of the workspaces on the destination's list (`wrkspc_...`). At most 100 per request.

      On create, these workspaces become the destination's list. If you leave `workspace_ids` out, the list starts empty. If the API refuses one of the IDs, it doesn't create the destination.

      On update, `workspace_ids` replaces the whole list. A workspace that stays on the list keeps its entry and its `created_at`. An empty array empties the list.

      If you leave `workspace_ids` out and the type stays the same, the list doesn't change. If you leave it out and the type changes, the new list starts empty. After a change to `include` without `workspace_ids`, the destination doesn't cover any workspace until one is added. After a change to `exclude` without `workspace_ids`, it covers every workspace.

      An ID sent more than once is added once. An archived workspace can't be added to a list. An update can keep an archived workspace that is already on the list.
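
A move to a new hostname or port touches three fields in one request: `endpoint_url`, `headers`, and `traces.endpoint_url`. A minimal sketch of such a body follows. The `move_body` function, the `x-collector-token` header, the token value, and the `example.com` URLs are hypothetical.

```bash
# Hypothetical helper: print the body for a move to a new hostname or port.
# $1 = new base URL, $2 = header value for the new endpoint,
# $3 = new traces URL (leave it out to send null).
# Assumption: the arguments contain no characters that need JSON escaping.
move_body() {
  if [ -n "${3:-}" ]; then traces="\"$3\""; else traces=null; fi
  # x-collector-token is a hypothetical header name. It is sent because the
  # move removes every header registered for the old endpoint.
  printf '{"endpoint_url": "%s", "headers": {"x-collector-token": "%s"}, "traces": {"endpoint_url": %s}}\n' \
      "$1" "$2" "$traces"
}

# Remove the traces URL, so traces go to the new base URL plus /v1/traces.
move_body https://otel-new.example.com example-token

# Keep a custom traces path, now on the new hostname.
move_body https://otel-new.example.com example-token https://otel-new.example.com/ingest/spans
```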
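
The size rule for `headers` can be estimated before you send a request. Header names and values together count toward the 16,384-byte limit. The `header_budget` function, the header names, and the token value are hypothetical.

```bash
# Hypothetical helper: estimate the bytes counted toward the 16,384-byte limit.
# $1 = number of stored values that the request doesn't set,
# remaining arguments = every header name in the resulting set,
# and the values that the request sets.
header_budget() {
  total=$(($1 * 4096))
  shift
  for item in "$@"; do
    total=$((total + $(printf '%s' "$item" | wc -c)))
  done
  echo "$total"
}

header_budget 3 x-a x-b x-c x-token example-token  # 12317: within the limit
header_budget 4 x-a x-b x-c x-d x-token example-token  # 16416: over the limit
```

In the second case, sending the four other values again replaces each 4,096-byte estimate with the value's real length.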
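
The rules for how `workspaces` changes the destination's list can be sketched as a small local model. It leaves out the 100-ID, 750-workspace, and archived-workspace checks, and it doesn't imply any order for the stored list. The `list_after_update` function and the workspace IDs are hypothetical.

```bash
# Hypothetical model: print the destination's list after an update, in brackets.
# $1 = old type, $2 = old list (space-separated IDs), $3 = new type,
# $4 = workspace_ids as sent (leave it out when the request omits the field).
list_after_update() {
  result=
  if [ "$3" = all ]; then
    result=                # all empties the list
  elif [ "$#" -ge 4 ]; then
    for id in $4; do       # workspace_ids replaces the list, without duplicates
      case " $result " in
        *" $id "*) ;;
        *) result="${result:+$result }$id" ;;
      esac
    done
  elif [ "$1" = "$3" ]; then
    result=$2              # same type, field omitted: the list doesn't change
  fi                       # new type, field omitted: the list starts empty
  printf '[%s]\n' "$result"
}

# wrkspc_A, wrkspc_B, and wrkspc_C are hypothetical IDs.
list_after_update include 'wrkspc_A wrkspc_B' include  # [wrkspc_A wrkspc_B]
list_after_update include 'wrkspc_A wrkspc_B' exclude  # []
list_after_update include 'wrkspc_A wrkspc_B' include 'wrkspc_B wrkspc_C wrkspc_B'  # [wrkspc_B wrkspc_C]
```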

## Returns

- `BetaTelemetryDestination object`

  An OpenTelemetry destination: an OTLP/HTTP endpoint, the request headers sent with every delivery to it, what the exported spans contain, and which workspaces it covers. A destination belongs to an organization. A workspace's spans go to every enabled destination that covers it.

  - `type: "telemetry_destination"`

  - `id: string`

    The unique ID of the destination (`tdst_...`).

  - `created_at: string`

    Time the destination was created.

    format: date-time

  - `delivery_health: BetaTelemetryDestinationDeliveryHealth`

    The most recent delivery results for this destination.

    - `traces: BetaTelemetryDestinationSignalDeliveryHealth`

      The most recent results of span deliveries to this destination.

      - `last_error: string or null`

        A message that describes the most recent failed delivery to the destination, or `null` if no delivery has failed yet.

        Examples are `temporary DNS failure`, `TLS failure`, `timeout`, `connection failure`, `invalid address`, `HTTP error (status 503)`, and `redirect (status 301)`. The message is `invalid address` both for a hostname that doesn't exist and for an address that isn't publicly routable. It never contains the endpoint's response body, a header value, a network address, or TLS details.

        `last_error` and `last_error_at` always change together. A later successful delivery doesn't clear them. If `last_success_at` is later than `last_error_at`, a delivery has succeeded since this failure.

        See the [OpenTelemetry export guide](https://platform.claude.com/docs/en/manage-claude/opentelemetry/api?sdk=http#delivery-errors) to learn the likely cause of each error.

      - `last_error_at: string or null`

        Time of the failure that `last_error` describes. Changes together with `last_error`. `null` until a delivery first fails.

        format: date-time

      - `last_success_at: string or null`

        Time of the most recent successful delivery to the destination, or `null` if no delivery has succeeded yet.

        format: date-time

  - `display_name: string or null`

    Human-readable name for the destination, or `null` if none is set.

  - `endpoint_url: string`

    The base URL of the destination's OTLP/HTTP endpoint, exactly as registered.

    The API appends the per-signal path, such as `/v1/traces`, on delivery, unless `traces.endpoint_url` is set.

  - `header_names: array of string`

    Names of the registered request headers. Header values are write-only and are never returned.

  - `state: BetaTelemetryDestinationState`

    Whether the destination receives deliveries.

    - `BetaTelemetryDestinationStateEnabled object`

      The telemetry destination receives the spans of the workspaces that it covers.

      - `type: "enabled"`

    - `BetaTelemetryDestinationStateDisabled object`

      The API doesn't deliver anything to the telemetry destination.

      Spans produced while it is disabled aren't delivered later.

      - `type: "disabled"`

      - `reason: BetaTelemetryDestinationDisabledReason`

        Whether a caller or the API disabled the destination and, when the API did, why. Read-only.

        - `BetaTelemetryDestinationDisabledReasonCaller object`

          A caller disabled the destination with an update that set `state` to `disabled`.

          - `type: "caller"`

        - `BetaTelemetryDestinationDisabledReasonSustainedFailure object`

          The API disabled the destination because deliveries to it failed, with no successful delivery in between, for longer than a threshold. Anthropic configures the threshold, and it is not part of this contract. If the most recent failed delivery failed with an invalid address, the reason is `invalid_address` instead.

          - `type: "sustained_failure"`

        - `BetaTelemetryDestinationDisabledReasonInvalidAddress object`

          The API disabled the destination because deliveries to it failed for longer than the same threshold as for `sustained_failure`, and the most recent failed delivery failed with an invalid address.

          An address is invalid when the DNS answer says that the endpoint's hostname doesn't exist or doesn't have an address. It is also invalid when the address that the API would connect to isn't publicly routable or is reserved, for example a loopback, link-local, private-network, or cloud-metadata address. The API doesn't connect to such an address. It retries the delivery a bounded number of times, as it does after a timeout.

          A DNS lookup that times out or ends in a server failure is a temporary DNS failure, not an invalid address.

          - `type: "invalid_address"`

        - `BetaTelemetryDestinationDisabledReasonRedirect object`

          The API disabled the destination because the endpoint answered a delivery with a 3xx status. Redirects are never followed, and one such answer disables the destination at once.

          - `type: "redirect"`

  - `traces: BetaTelemetryDestinationTraces`

    The destination's settings for the traces it receives.

    - `content_mode: BetaTelemetryDestinationContentMode`

      What the exported spans contain.

      - `"metadata_only"`

        The spans contain identifiers, timing, status, token counts, and similar metadata. They don't contain prompt text, completion text, or tool inputs and outputs.

      - `"content"`

        The spans contain the same metadata as `metadata_only`, plus message and tool content.

        An organization with a data-handling restriction, such as under HIPAA, can't choose this mode. The API exports only metadata for such an organization, even to a destination that already has `content`.

    - `enabled: boolean`

      Whether the destination receives traces. A destination whose `enabled` is `false` keeps its other settings.

    - `endpoint_url: string or null`

      The full URL that the API posts traces to, exactly as registered, or `null` if the destination doesn't have one.

      When it is `null`, the API posts traces to the destination's `endpoint_url` with `/v1/traces` appended.

    - `max_content_bytes: number or null`

      The maximum number of bytes of content that one exported span can contain, or `null` if only the API's maximum applies.

      Content means model prompts and responses, and tool inputs and outputs. The API shortens longer content to this size before it delivers the span. A destination whose `content_mode` is `metadata_only` keeps this value. It applies once `content_mode` is `content`.

      format: int32

  - `updated_at: string`

    Time of the last change to the destination's configuration or state. Changes to `delivery_health` don't change it.

    An update that sets a header value always changes it, even when the value is the same as before. Adding or removing a single workspace on the destination's list doesn't change it. An update that changes the list does.

    format: date-time

  - `workspaces: BetaTelemetryDestinationWorkspaces`

    Which of the organization's workspaces the destination covers.

    - `BetaTelemetryDestinationWorkspacesAll object`

      The destination covers every workspace of the organization, including the default workspace, archived workspaces, and workspaces created later. It doesn't have a list.

      - `type: "all"`

    - `BetaTelemetryDestinationWorkspacesInclude object`

      The destination covers the workspaces on its list, and no others.

      - `type: "include"`

    - `BetaTelemetryDestinationWorkspacesExclude object`

      The destination covers every workspace of the organization except the workspaces on its list. A workspace created later is covered until it is added to the list.

      - `type: "exclude"`
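
Because a successful delivery doesn't clear `last_error`, a client has to compare the two timestamps in `delivery_health.traces`. A minimal sketch follows, assuming that both timestamps are UTC with the same precision, so that string order matches time order. The `delivery_status` function, its four labels, and the timestamps are hypothetical.

```bash
# Hypothetical helper: summarize delivery_health.traces with a made-up label.
# $1 = last_error_at, $2 = last_success_at (pass '' for null).
# Assumption: same-format UTC timestamps, so string comparison orders them.
delivery_status() {
  if [ -z "$1" ]; then
    if [ -z "$2" ]; then echo 'no results yet'; else echo 'healthy'; fi
  elif [ -n "$2" ] && [ "$2" \> "$1" ]; then
    echo 'recovered'  # a delivery has succeeded since the last failure
  else
    echo 'failing'    # no delivery has succeeded since the last failure
  fi
}

delivery_status 2026-01-01T10:00:00.000Z 2026-01-01T11:00:00.000Z  # recovered
delivery_status 2026-01-01T12:00:00.000Z 2026-01-01T11:00:00.000Z  # failing
```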
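
The URL that receives traces depends on both `endpoint_url` and `traces.endpoint_url`. This sketch assumes a base URL without a trailing slash, because this page doesn't say how the API handles one. The `traces_url` function and the `example.com` URLs are hypothetical.

```bash
# Hypothetical helper: print the URL that traces are posted to.
# $1 = endpoint_url, $2 = traces.endpoint_url (leave it out for null).
traces_url() {
  if [ -n "${2:-}" ]; then
    printf '%s\n' "$2"            # used exactly as registered
  else
    printf '%s/v1/traces\n' "$1"  # assumption: $1 has no trailing slash
  fi
}

traces_url https://otel.example.com
# https://otel.example.com/v1/traces
traces_url https://otel.example.com https://otel.example.com/ingest/spans
# https://otel.example.com/ingest/spans
```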
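
The three `workspaces` types can be sketched as a coverage check. The returned `workspaces` object contains only `type`, so this sketch assumes that you already know the destination's list. The `covers` function and the workspace IDs are hypothetical.

```bash
# Hypothetical helper: print yes if the destination covers the workspace.
# $1 = workspaces.type, $2 = list (space-separated IDs), $3 = workspace ID.
covers() {
  case " $2 " in
    *" $3 "*) listed=yes ;;
    *) listed=no ;;
  esac
  case $1 in
    all) echo yes ;;            # every workspace, no list
    include) echo "$listed" ;;  # only the workspaces on the list
    exclude) if [ "$listed" = yes ]; then echo no; else echo yes; fi ;;
  esac
}

# wrkspc_A and wrkspc_new are hypothetical IDs.
covers include wrkspc_A wrkspc_new  # no
covers exclude wrkspc_A wrkspc_new  # yes
```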

## Example

```bash
curl https://api.anthropic.com/v1/organizations/telemetry_destinations/$DESTINATION_ID \
    -H 'Content-Type: application/json' \
    -H 'anthropic-version: 2026-10-21' \
    -H "Authorization: Bearer $ANTHROPIC_API_KEY" \
    -d '{}'
```

### Response (200)

```json
{
  "id": "id",
  "created_at": "2019-12-27T18:11:19.117Z",
  "delivery_health": {
    "traces": {
      "last_error": "last_error",
      "last_error_at": "2019-12-27T18:11:19.117Z",
      "last_success_at": "2019-12-27T18:11:19.117Z"
    }
  },
  "display_name": "display_name",
  "endpoint_url": "endpoint_url",
  "header_names": [
    "string"
  ],
  "state": {
    "type": "enabled"
  },
  "traces": {
    "content_mode": "metadata_only",
    "enabled": true,
    "endpoint_url": "endpoint_url",
    "max_content_bytes": 0
  },
  "type": "telemetry_destination",
  "updated_at": "2019-12-27T18:11:19.117Z",
  "workspaces": {
    "type": "all"
  }
}
```

## Example (Claude Platform on AWS)

```bash
curl https://aws-external-anthropic.$AWS_REGION.api.aws/v1/organizations/telemetry_destinations/$DESTINATION_ID \
    -H 'Content-Type: application/json' \
    -H 'anthropic-version: 2026-10-21' \
    --aws-sigv4 "aws:amz:$AWS_REGION:aws-external-anthropic" \
    --user "$AWS_ACCESS_KEY_ID:$AWS_SECRET_ACCESS_KEY" \
    -H "x-amz-security-token: $AWS_SESSION_TOKEN" \
    -H "anthropic-workspace-id: $ANTHROPIC_AWS_WORKSPACE_ID" \
    -d '{}'
```

## Example (Google Cloud, Anthropic managed)

```bash
curl https://claude.googleapis.com/v1/projects/$ANTHROPIC_GOOGLE_CLOUD_PROJECT/locations/global/claudeOrganization/invoke/v1/organizations/telemetry_destinations/$DESTINATION_ID \
    -H 'Content-Type: application/json' \
    -H 'anthropic-version: 2026-10-21' \
    -H "Authorization: Bearer $(gcloud auth application-default print-access-token)" \
    -d '{}'
```