---
title: Update a Vault
url: https://platform.claude.com/docs/en/api/beta/vaults/update
---

# Update a Vault

**POST** `/v1/vaults/{vault_id}`

Updates a vault's display name, its metadata, or both, and returns the updated vault.

## Path parameters

- `vault_id: string`

  Unique identifier of the vault to update.
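
A minimal sketch of filling in the path parameter and catching an obviously wrong ID before sending a request. The helper name `vault_update_path` is hypothetical, and the prefix check assumes every vault ID follows the `vlt_...` form listed for the `id` field of the returned object.

```bash
# Hypothetical helper: print the request path for a vault ID.
vault_update_path() {
  case "$1" in
    # Assumption: vault IDs start with "vlt_" followed by at least one character.
    vlt_?*) printf '/v1/vaults/%s\n' "$1" ;;
    *)
      echo "unexpected vault ID: $1" >&2
      return 1
      ;;
  esac
}

vault_update_path "vlt_011CZkZDLs7fYzm1hXNPeRjv"
# /v1/vaults/vlt_011CZkZDLs7fYzm1hXNPeRjv
```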

## Headers

- `"anthropic-version": optional string`

  The version of the Claude API to use.

  For details, see [versioning and version history](https://platform.claude.com/docs/en/api/versioning?sdk=http).

- `"anthropic-beta": optional array of AnthropicBeta`

  This endpoint is in beta, so requests must include `managed-agents-2026-04-01` in this header even though the header is listed as optional.

  - `string`

  - `"computer-use-2024-10-22"`

  - `"computer-use-2025-01-24"`

  - `"output-128k-2025-02-19"`

  - `"mcp-client-2025-04-04"`

  - `"mcp-client-2025-11-20"`

  - `"dev-full-thinking-2025-05-14"`

  - `"interleaved-thinking-2025-05-14"`

  - `"code-execution-2025-05-22"`

  - `"context-1m-2025-08-07"`

  - `"context-management-2025-06-27"`

  - `"model-context-window-exceeded-2025-08-26"`

  - `"fast-mode-2026-02-01"`

  - `"output-300k-2026-03-24"`

  - `"user-profiles-2026-03-24"`

  - `"user-profiles-2026-08-18"`

  - `"user-profiles-2026-09-04"`

  - `"advisor-tool-2026-03-01"`

  - `"managed-agents-2026-04-01"`

  - `"dreaming-2026-04-21"`

  - `"thinking-token-count-2026-05-13"`

  - `"server-side-fallback-2026-06-01"`

  - `"server-side-fallback-2026-07-01"`

  - `"fallback-credit-2026-06-01"`

  - `"fallback-credit-2026-07-01"`

  - `"agent-memory-2026-07-22"`

  - `"mid-conversation-tool-changes-2026-07-01"`

  - `"compact-2026-01-12"`

  - `"computer-use-2025-11-24"`

  - `"mcp-tunnels-2026-06-22"`

  - `"structured-outputs-2025-11-13"`

  - `"task-budgets-2026-03-13"`

  - `"thinking-display-updates-2026-08-18"`

  - `"mid-conversation-output-config-2026-07-01"`

  - `"thinking-binding-controls-2026-08-01"`

  - `"mid-conversation-system-clear-at-2026-08-21"`

  - `"compact-2026-09-04"`

  - `"inline-tools-2026-09-15"`

  - `"mcp-client-2026-09-15"`

  - `"ce-plugins-2026-09-01"`

  - `"spend-limit-reads-2026-09-26"`

  - `"telemetry-destinations-2026-08-11"`

  - `"webhooks-2026-10-07"`

  - `"admin-user-sign-out-2026-10-08"`

  - `"message-threads-2026-08-12"`

  - `"analytics-usage-cost-2026-08-24"`

  - `"experimental-claude-tag-2026-10-21"`

  - `"admin-ip-allowlist-2026-10-22"`

  - `"ce-claude-code-managed-settings-2026-10-06"`

  - `"ce-connectors-2026-09-16"`

  - `"ce-project-tags-2026-10-09"`

  - `"efs-2026-10-01"`

  - `"google-managed-data-controls-2026-09-01"`

  - `"mcp-client-2026-11-21"`

  - `"platform-efs-attestation-2026-11-05"`

  - `"resumption-2026-10-08"`

  - `"thinking-display-titles-2026-12-01"`

  - `"user-profiles-billing-2026-10-01"`

- `"anthropic-workspace-id": optional string`

  Selects the Workspace for this request. The value is a Workspace ID (for example, `wrkspc_011CZkZaBF1tNoB5wlCeusgy`).

  Only needed for credentials that can act on more than one Workspace. A credential that belongs to a specific Workspace may omit it; if sent, it must match that Workspace.
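
One way to assemble these headers is sketched here: the beta header is always sent, and the Workspace header is added only when an ID is supplied. The helper name `vault_headers` is hypothetical, the version value is the one used in the examples on this page, and authentication headers are left out because they differ by platform.

```bash
# Hypothetical helper: print the non-authentication headers, one per line.
# The optional first argument is a Workspace ID.
vault_headers() {
  echo 'Content-Type: application/json'
  echo 'anthropic-version: 2026-10-21'
  # Required while the endpoint is in beta.
  echo 'anthropic-beta: managed-agents-2026-04-01'
  # Sent only when a Workspace ID is given.
  if [ -n "${1:-}" ]; then
    echo "anthropic-workspace-id: $1"
  fi
}

vault_headers                                    # three headers
vault_headers "wrkspc_011CZkZaBF1tNoB5wlCeusgy"  # four headers
```

curl 7.55.0 and later can read headers from a file, so the output can be saved (for example, to a hypothetical `headers.txt`) and passed with `-H @headers.txt`.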

## Body parameters

- `display_name: optional string or null`

  New human-readable name for the vault. Must be 1 to 255 characters long.

  minLength: 1, maxLength: 255

- `metadata: optional map[string] or null`

  Patch applied to the vault's existing metadata. Set a key to a string to upsert it, or to `null` to delete it. Omitted keys are preserved.
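
The two rules above can be modeled locally, which may help predict what a request will do. This is a sketch rather than the server's logic: both helper names and the `team` and `owner` keys are hypothetical, metadata is represented as `key=value` lines instead of JSON, and a bare key with no `=` stands in for `null`. It does not cover passing `null` for a whole parameter.

```bash
# Hypothetical helper: succeed if the name is 1 to 255 characters long.
valid_display_name() {
  [ "${#1}" -ge 1 ] && [ "${#1}" -le 255 ]
}

# Hypothetical helper: apply a patch ($2) to existing metadata ($1).
apply_metadata_patch() {
  printf '%s\n%s\n' "$1" "$2" | awk -F= '
    NF == 0 { next }                        # skip blank lines
    NF == 1 { delete m[$1]; next }          # bare key models null: delete it
    { m[$1] = substr($0, length($1) + 2) }  # string value: upsert it
    END { for (k in m) print k "=" m[k] }   # untouched keys are preserved
  ' | sort
}

current='environment=production
team=search'

# Models {"owner": "platform", "environment": null}
patch='owner=platform
environment'

apply_metadata_patch "$current" "$patch"
# owner=platform
# team=search
```

Here `owner` is created, `environment` is deleted, and `team` survives because the patch never mentions it.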

## Returns

- `BetaManagedAgentsVault object`

  A vault that stores credentials for use by agents during sessions.

  - `type: "vault"`

  - `id: string`

    The unique ID of the vault (`vlt_...`).

  - `archived_at: string or null`

    When the vault was archived, or `null` if it is not archived.

    format: date-time

  - `created_at: string`

    When the vault was created, as an RFC 3339 timestamp.

    format: date-time

  - `display_name: string`

    Human-readable name for the vault.

  - `metadata: map[string]`

    Arbitrary key-value metadata attached to the vault.

  - `updated_at: string`

    When the vault was last updated, as an RFC 3339 timestamp.

    format: date-time
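
Because `archived_at` is either a timestamp or `null`, it can tell a caller whether the returned vault is archived. A rough sketch follows; the helper name `vault_state` and its three output labels are hypothetical, and it uses pattern matching rather than real JSON parsing to avoid extra dependencies.

```bash
# Hypothetical helper: read a vault object on stdin and print its state.
vault_state() {
  local body
  body=$(tr -d '\n')  # join lines so the patterns can span them
  if printf '%s\n' "$body" | grep -Eq '"archived_at"[[:space:]]*:[[:space:]]*null'; then
    echo active
  elif printf '%s\n' "$body" | grep -Eq '"archived_at"[[:space:]]*:[[:space:]]*"'; then
    echo archived
  else
    # No archived_at field, so the input is probably not a vault object.
    echo unknown
  fi
}

echo '{"type": "vault", "archived_at": null}' | vault_state                    # active
echo '{"type": "vault", "archived_at": "2026-03-15T10:00:00Z"}' | vault_state  # archived
```

A JSON parser such as `jq` is the sturdier choice outside of quick scripts.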

## Example

```bash
# Rename the vault and upsert one metadata key; -d makes curl send a POST.
curl "https://api.anthropic.com/v1/vaults/$VAULT_ID" \
    -H 'Content-Type: application/json' \
    -H 'anthropic-version: 2026-10-21' \
    -H 'anthropic-beta: managed-agents-2026-04-01' \
    -H "Authorization: Bearer $ANTHROPIC_API_KEY" \
    -d '{
          "display_name": "Example vault",
          "metadata": {
            "environment": "production"
          }
        }'
```

### Response (200)

```json
{
  "id": "vlt_011CZkZDLs7fYzm1hXNPeRjv",
  "archived_at": null,
  "created_at": "2026-03-15T10:00:00Z",
  "display_name": "Example vault",
  "metadata": {
    "environment": "production"
  },
  "type": "vault",
  "updated_at": "2026-03-15T10:00:00Z"
}
```
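
To change metadata, a request can leave out the optional `display_name`. This sketch wraps the same call in a hypothetical `update_vault` function and sends a patch that upserts a hypothetical `owner` key and deletes `environment`.

```bash
# Hypothetical helper: POST a JSON body ($2) to the vault with the given ID ($1).
# --fail makes curl exit non-zero on HTTP responses of 400 and above.
update_vault() {
  curl --silent --show-error --fail "https://api.anthropic.com/v1/vaults/$1" \
      -H 'Content-Type: application/json' \
      -H 'anthropic-version: 2026-10-21' \
      -H 'anthropic-beta: managed-agents-2026-04-01' \
      -H "Authorization: Bearer $ANTHROPIC_API_KEY" \
      -d "$2"
}

# Upsert "owner" (hypothetical key) and delete "environment".
patch='{"metadata": {"owner": "platform", "environment": null}}'

# Send the request only when both variables are set.
if [ -n "${VAULT_ID:-}" ] && [ -n "${ANTHROPIC_API_KEY:-}" ]; then
  update_vault "$VAULT_ID" "$patch"
fi
```

The `null` must be an unquoted JSON null. The string `"null"` would be upserted as a value instead of deleting the key.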

## Example (Claude Platform on AWS)

```bash
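# Sign the request with AWS SigV4 (--aws-sigv4 requires curl 7.75.0 or later).
# x-amz-security-token carries the session token for temporary AWS credentials.
curl "https://aws-external-anthropic.$AWS_REGION.api.aws/v1/vaults/$VAULT_ID" \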
    -H 'Content-Type: application/json' \
    -H 'anthropic-version: 2026-10-21' \
    -H 'anthropic-beta: managed-agents-2026-04-01' \
    --aws-sigv4 "aws:amz:$AWS_REGION:aws-external-anthropic" \
    --user "$AWS_ACCESS_KEY_ID:$AWS_SECRET_ACCESS_KEY" \
    -H "x-amz-security-token: $AWS_SESSION_TOKEN" \
    -H "anthropic-workspace-id: $ANTHROPIC_AWS_WORKSPACE_ID" \
    -d '{
          "display_name": "Example vault",
          "metadata": {
            "environment": "production"
          }
        }'
```

## Example (Google Cloud, Anthropic managed)

```bash
# Authenticate with an access token from Application Default Credentials.
curl "https://claude.googleapis.com/v1/projects/$ANTHROPIC_GOOGLE_CLOUD_PROJECT/locations/global/workspaces/$ANTHROPIC_GOOGLE_CLOUD_WORKSPACE_ID/invoke/v1/vaults/$VAULT_ID" \
    -H 'Content-Type: application/json' \
    -H 'anthropic-version: 2026-10-21' \
    -H 'anthropic-beta: managed-agents-2026-04-01' \
    -H "Authorization: Bearer $(gcloud auth application-default print-access-token)" \
    -d '{
          "display_name": "Example vault",
          "metadata": {
            "environment": "production"
          }
        }'
```
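
All three platforms share the `/v1/vaults/{vault_id}` suffix and the request body; the base URL and authentication differ. A minimal sketch of selecting the URL follows. The helper name `vault_url` and the labels `anthropic`, `aws`, and `gcp` are hypothetical, while the base URLs and environment variables come from the examples on this page.

```bash
# Hypothetical helper: print the update URL for a platform label ($1) and vault ID ($2).
vault_url() {
  local base
  case "$1" in
    anthropic) base="https://api.anthropic.com" ;;
    aws)       base="https://aws-external-anthropic.$AWS_REGION.api.aws" ;;
    # On Google Cloud, the project and Workspace are part of the URL.
    gcp)       base="https://claude.googleapis.com/v1/projects/$ANTHROPIC_GOOGLE_CLOUD_PROJECT/locations/global/workspaces/$ANTHROPIC_GOOGLE_CLOUD_WORKSPACE_ID/invoke" ;;
    *)
      echo "unknown platform: $1" >&2
      return 1
      ;;
  esac
  printf '%s/v1/vaults/%s\n' "$base" "$2"
}

vault_url anthropic "vlt_011CZkZDLs7fYzm1hXNPeRjv"
# https://api.anthropic.com/v1/vaults/vlt_011CZkZDLs7fYzm1hXNPeRjv
```

Each platform still needs its own authentication options, which this helper does not handle.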