---
title: Update Agent (Amazon Bedrock)
url: https://platform.claude.com/docs/en/api/beta/bedrock/agents/update
---

# Update Agent (Amazon Bedrock)

**POST** `/anthropic/v1/agents/{agent_id}`

Updates the configuration of an existing agent.

## Path parameters

- `agent_id: string`

  Unique identifier of the agent to update.

## Headers

- `"anthropic-version": optional string`

  The version of the Claude API you want to use.

  Read more about [versioning and our version history](https://platform.claude.com/docs/en/api/versioning?sdk=http).

- `"anthropic-beta": optional array of AnthropicBeta`

  This endpoint is in beta: requests must send `managed-agents-2026-04-01` in this header.

  - `string`

  - `"computer-use-2024-10-22"`

  - `"computer-use-2025-01-24"`

  - `"output-128k-2025-02-19"`

  - `"mcp-client-2025-04-04"`

  - `"mcp-client-2025-11-20"`

  - `"dev-full-thinking-2025-05-14"`

  - `"interleaved-thinking-2025-05-14"`

  - `"code-execution-2025-05-22"`

  - `"context-1m-2025-08-07"`

  - `"context-management-2025-06-27"`

  - `"model-context-window-exceeded-2025-08-26"`

  - `"fast-mode-2026-02-01"`

  - `"output-300k-2026-03-24"`

  - `"user-profiles-2026-03-24"`

  - `"user-profiles-2026-08-18"`

  - `"user-profiles-2026-09-04"`

  - `"advisor-tool-2026-03-01"`

  - `"managed-agents-2026-04-01"`

  - `"dreaming-2026-04-21"`

  - `"thinking-token-count-2026-05-13"`

  - `"server-side-fallback-2026-06-01"`

  - `"server-side-fallback-2026-07-01"`

  - `"fallback-credit-2026-06-01"`

  - `"fallback-credit-2026-07-01"`

  - `"agent-memory-2026-07-22"`

  - `"mid-conversation-tool-changes-2026-07-01"`

  - `"compact-2026-01-12"`

  - `"computer-use-2025-11-24"`

  - `"mcp-tunnels-2026-06-22"`

  - `"structured-outputs-2025-11-13"`

  - `"task-budgets-2026-03-13"`

  - `"thinking-display-updates-2026-08-18"`

  - `"mid-conversation-output-config-2026-07-01"`

  - `"thinking-binding-controls-2026-08-01"`

  - `"mid-conversation-system-clear-at-2026-08-21"`

  - `"compact-2026-09-04"`

  - `"inline-tools-2026-09-15"`

  - `"mcp-client-2026-09-15"`

  - `"ce-plugins-2026-09-01"`

  - `"spend-limit-reads-2026-09-26"`

  - `"telemetry-destinations-2026-08-11"`

  - `"webhooks-2026-10-07"`

  - `"admin-user-sign-out-2026-10-08"`

  - `"message-threads-2026-08-12"`

  - `"analytics-usage-cost-2026-08-24"`

  - `"experimental-claude-tag-2026-10-21"`

  - `"admin-ip-allowlist-2026-10-22"`

  - `"ce-claude-code-managed-settings-2026-10-06"`

  - `"ce-connectors-2026-09-16"`

  - `"ce-project-tags-2026-10-09"`

  - `"efs-2026-10-01"`

  - `"google-managed-data-controls-2026-09-01"`

  - `"mcp-client-2026-11-21"`

  - `"platform-efs-attestation-2026-11-05"`

  - `"resumption-2026-10-08"`

  - `"thinking-display-titles-2026-12-01"`

  - `"user-profiles-billing-2026-10-01"`
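A minimal sketch of how the path and the required beta header fit together. The helper name, base URL, and agent ID are hypothetical, several betas are joined with commas in one header, and authentication is left out because this page does not describe it. The request is built but not sent.

```python
import json
import urllib.parse
import urllib.request

REQUIRED_BETA = "managed-agents-2026-04-01"


def build_update_request(base_url, agent_id, body, extra_betas=()):
    """Hypothetical helper: build (but do not send) an Update Agent request."""
    # Percent-encode the ID so it stays a single path segment.
    path = "/anthropic/v1/agents/" + urllib.parse.quote(agent_id, safe="")
    # The required beta always comes first and is never repeated.
    betas = [REQUIRED_BETA] + [b for b in extra_betas if b != REQUIRED_BETA]
    return urllib.request.Request(
        base_url.rstrip("/") + path,
        data=json.dumps(body).encode("utf-8"),
        headers={
            "content-type": "application/json",
            # Multiple betas are sent as a comma-separated list.
            "anthropic-beta": ",".join(betas),
        },
        method="POST",
    )


# Placeholder host and agent ID; add authentication before sending.
request = build_update_request(
    "https://bedrock.example.com", "agent_example", {"name": "Support triage"}
)
```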

## Body parameters

- `description: optional string or null`

  Description of the agent. Omit to preserve; send `null` to clear.

  maxLength: 2048

- `mcp_servers: optional array of BetaManagedAgentsGatewayMCPServerParams or null`

  MCP servers. Full replacement. Omit to preserve; send an empty array or `null` to clear. Names must be unique. Maximum 20. Every server must be referenced by an `mcp_toolset` in the agent's resulting `tools`; unreferenced servers are rejected.

  - `BetaManagedAgentsAWSAgentCoreGatewayMCPServerParams object`

    MCP server connection through an Amazon Bedrock AgentCore gateway.

    - `type: "aws_agentcore_gateway"`

    - `gateway_arn: string`

      ARN of the gateway. Each of an agent's servers must name a different gateway.

      minLength: 1, maxLength: 2048, pattern: `^arn:aws:bedrock-agentcore:[a-z]{2}(-[a-z]+)+-[0-9]:[0-9]{12}:gateway/([0-9a-z]-?){1,48}-[0-9a-z]{10}$`

    - `name: string`

      Unique name for this server, referenced by `mcp_toolset` configurations. 1-255 characters.

      minLength: 1, maxLength: 255

- `metadata: optional map[string] or null`

  Changes to the metadata. Set a key to a string to add or replace it, or to `null` to delete it. Omit this field to keep the metadata as it is. Do not set the whole field to `null`, because that does not clear the metadata: the service either ignores the `null` or fails the request with a 400 error and saves nothing. To clear the metadata, set each key to `null`. The stored metadata is limited to 16 keys (up to 64 characters each) with values up to 512 characters.

- `model: optional string or BetaManagedAgentsBedrockModelConfigParams`

  Model identifier. Amazon Bedrock takes an inference profile ID, such as `us.anthropic.claude-sonnet-5-5`. The prefix of the ID, such as `us.`, `eu.`, or `global.`, determines where the model runs. Amazon Bedrock rejects the following with a 400 error: a Claude model name (`claude-sonnet-5-5`), an ID with no geography prefix (`anthropic.claude-sonnet-5-5`), and an inference profile ARN. Send the inference profile ID as a string, or as `id` in an object. Full replacement. Omit to preserve. Cannot be cleared.

  - `string`

  - `BetaManagedAgentsBedrockModelConfigParams object`

    An object that names the model and adds configuration for how it is used, such as `effort`.

    - `id: string`

      The inference profile ID of the model, such as `us.anthropic.claude-sonnet-5-5`.

      minLength: 1, maxLength: 256

    - `effort: optional "low" or "medium" or "high" or 2 more or BetaManagedAgentsEffortLow or BetaManagedAgentsEffortMedium or 3 more or null`

      How hard Claude works on each inference call. Accepts a bare level string (`"high"`) or `{"type": "high"}`. When omitted, the model's default level applies, if the model has one. If an update omits `effort` and sends the model ID that is already stored, the stored level is kept, provided the model still accepts it.

      - `"low"`

        Low effort. Favors latency over reasoning depth.

      - `"medium"`

        Medium effort. Balances latency and reasoning depth.

      - `"high"`

        High effort. Favors reasoning depth.

      - `"xhigh"`

        Extra-high effort. Not all models accept this level.

      - `"max"`

        Maximum effort. Favors reasoning depth over latency.

      - `BetaManagedAgentsEffortLow object`

        Low effort. Favors latency over reasoning depth.

        - `type: "low"`

      - `BetaManagedAgentsEffortMedium object`

        Medium effort. Balances latency and reasoning depth.

        - `type: "medium"`

      - `BetaManagedAgentsEffortHigh object`

        High effort. Favors reasoning depth.

        - `type: "high"`

      - `BetaManagedAgentsEffortXHigh object`

        Extra-high effort. Not all models accept this level.

        - `type: "xhigh"`

      - `BetaManagedAgentsEffortMax object`

        Maximum effort. Favors reasoning depth over latency.

        - `type: "max"`

- `multiagent: optional BetaManagedAgentsBedrockMultiagentParams or null`

  Multiagent orchestration configuration. Amazon Bedrock supports only the `coordinator` type: a request with any other type fails with a 400 error. Full replacement. Omit to preserve; send `null` to clear.

  - `BetaManagedAgentsBedrockMultiagentCoordinatorParams object`

    A coordinator topology: the session's primary thread orchestrates work by spawning session threads, each running an agent drawn from the `agents` roster.

    - `type: "coordinator"`

    - `agents: array of BetaManagedAgentsBedrockMultiagentRosterEntryParams`

      Agents the coordinator may spawn as session threads. 1–20 entries. Each entry is an agent ID string, a versioned `{"type":"agent","id","version"}` reference, or `{"type":"self"}` to allow recursive self-invocation. Entries must reference distinct agents (after resolving `self` and string forms); at most one `self`. No two entries can name agents with the same name, in any letter case. Referenced agents must exist, must not be archived, and must not themselves have `multiagent` set (depth limit 1).

      - `string`

      - `BetaManagedAgentsAgentParams object`

        Specification for an agent. Provide a specific `version`, or use the short form `agent="agent_id"` for the most recent version.

        - `type: "agent"`

        - `id: string`

          The `agent` ID.

          minLength: 1, maxLength: 128

        - `version: optional number`

          The specific `agent` version to use. Omit to use the latest version. Must be at least 1 if specified.

          format: int32

      - `BetaManagedAgentsMultiagentSelfParams object`

        Sentinel roster entry meaning "the agent that owns this configuration". Resolved server-side to a concrete agent reference.

        - `type: "self"`

- `name: optional string`

  Human-readable name. Must be non-empty. Omit to preserve. Cannot be cleared.

  minLength: 1, maxLength: 256

- `skills: optional array of BetaManagedAgentsSandboxSkillParams or null`

  Folders of skills. Full replacement. Omit to preserve; send an empty array or `null` to clear. Maximum 20.

  - `BetaManagedAgentsSandboxPathSkillParams object`

    A folder in the session's sandbox that contains skills. The session's agent must have the `read` tool enabled.

    - `type: "sandbox_path"`

    - `path: string`

      Absolute path of the folder. Up to 1024 printable ASCII characters, with no `..` segment and no template variable. Must not be `/mnt/memory` or anything under it, because sessions write there.

      minLength: 1, maxLength: 1024, pattern: `^/[\x20-\x7E]*$`

  - `BetaManagedAgentsS3MountSkillParams object`

    An S3 folder that contains skills. It is mounted read-only at `mount_path` each time the session's sandbox starts. If S3 folders and files are not turned on for your account, any request that names this entry fails with a 400 error; in that case, ask your AWS contact.

    The session's `environment_id` must name an AgentCore Runtime on platform version V2, or an endpoint of one, and that runtime's image must be able to mount S3 folders (the Claude Managed Agents for Amazon Bedrock guide shows how to build one). Otherwise the create-session request fails with a 400 error, or every start of the sandbox fails with `s3_mount_error`.

    The session's agent must have the `read` tool enabled. The sandbox's execution role, which is not the role in `execution_identity`, must be able to list and read the folder.

    - `type: "s3_mount"`

    - `mount_path: string`

      Where the folder is mounted in the sandbox: a path under `/mnt/` made of letters, digits, `.`, `_`, `-`, and `/`, with no empty, `.`, or `..` segment and no trailing `/`. Up to 1024 characters, and up to 255 characters in each segment. A segment is the text between two `/` characters, or the text after the last `/`. Must not be `/mnt/workspace`, `/mnt/memory`, or anything under either.

      maxLength: 1024, pattern: `^/mnt(/[A-Za-z0-9._-]+)+$`

    - `region: string`

      AWS Region of the bucket, such as `us-east-1`.

      minLength: 1, maxLength: 32, pattern: `^[a-z]{2}(-[a-z]+)+-[0-9]+$`

    - `s3_uri: string`

      The S3 folder, as `s3://bucket/folder/` with one or more folder names. Up to 1024 characters, counted with any `{session_id}` filled in. The bucket must be a general purpose bucket. Use the bucket's name, not an access point alias. A folder name can be the template variable `{session_id}`. Send it literally: the service replaces it with each session's own ID when that session is created.

      maxLength: 1024, pattern: `^s3://[a-z0-9][a-z0-9.-]{1,61}[a-z0-9](/(\{session_id\}|[A-Za-z0-9][A-Za-z0-9._-]{0,254}))+/?$`

- `system: optional string or null`

  System prompt. Omit to preserve; send `null` to clear.

  maxLength: 100000

- `tools: optional array of BetaManagedAgentsBedrockAgentToolParams or null`

  Tool configurations available to the agent. Full replacement. Omit to preserve; send an empty array or `null` to clear. Maximum 256. `web_fetch` and `web_search` are not supported on Amazon Bedrock: a `configs` entry that names either fails with a 400 error.

  - `BetaManagedAgentsAgentToolset20260401Params object`

    Configuration for built-in agent tools. Use this to enable or disable groups of tools available to the agent.

    - `type: "agent_toolset_20260401"`

    - `configs: optional array of BetaManagedAgentsAgentToolConfigParams`

      Per-tool configuration overrides.

      - `BetaManagedAgentsBashToolConfigParams object`

        Configuration override for the bash tool.

        - `type: optional "bash"`

        - `name: "bash"`

          Must be "bash".

        - `enabled: optional boolean or null`

          Whether this tool is enabled and available to Claude. Overrides the `default_config` setting.

        - `permission_policy: optional BetaManagedAgentsAlwaysAllowPolicy or BetaManagedAgentsAlwaysAskPolicy or BetaManagedAgentsAutoPolicy or null`

          Permission policy for this tool. Controls whether tool calls are auto-approved or require confirmation.

          - `BetaManagedAgentsAlwaysAllowPolicy object`

            Tool calls are automatically approved without user confirmation.

            - `type: "always_allow"`

          - `BetaManagedAgentsAlwaysAskPolicy object`

            Tool calls require user confirmation before execution.

            - `type: "always_ask"`

          - `BetaManagedAgentsAutoPolicy object`

            The server decides each tool call individually, based on the tool, its input, and the session content so far. It allows calls it judges safe and denies calls it judges high-risk. If the server cannot reach a judgment, the call evaluates to ask or, for some causes, to deny (for example, when the organization is out of credits or has reached a spend limit).

            - `type: "auto"`

      - `BetaManagedAgentsEditToolConfigParams object`

        Configuration override for the edit tool.

        - `type: optional "edit"`

        - `name: "edit"`

          Must be "edit".

        - `enabled: optional boolean or null`

          Whether this tool is enabled and available to Claude. Overrides the `default_config` setting.

        - `permission_policy: optional BetaManagedAgentsAlwaysAllowPolicy or BetaManagedAgentsAlwaysAskPolicy or BetaManagedAgentsAutoPolicy or null`

          Permission policy for this tool. Controls whether tool calls are auto-approved or require confirmation.

          - `BetaManagedAgentsAlwaysAllowPolicy object`

            Tool calls are automatically approved without user confirmation.

          - `BetaManagedAgentsAlwaysAskPolicy object`

            Tool calls require user confirmation before execution.

          - `BetaManagedAgentsAutoPolicy object`

            The server decides each tool call individually, based on the tool, its input, and the session content so far. It allows calls it judges safe and denies calls it judges high-risk. If the server cannot reach a judgment, the call evaluates to ask or, for some causes, to deny (for example, when the organization is out of credits or has reached a spend limit).

      - `BetaManagedAgentsReadToolConfigParams object`

        Configuration override for the read tool.

        - `type: optional "read"`

        - `name: "read"`

          Must be "read".

        - `enabled: optional boolean or null`

          Whether this tool is enabled and available to Claude. Overrides the `default_config` setting.

        - `permission_policy: optional BetaManagedAgentsAlwaysAllowPolicy or BetaManagedAgentsAlwaysAskPolicy or BetaManagedAgentsAutoPolicy or null`

          Permission policy for this tool. Controls whether tool calls are auto-approved or require confirmation.

          - `BetaManagedAgentsAlwaysAllowPolicy object`

            Tool calls are automatically approved without user confirmation.

          - `BetaManagedAgentsAlwaysAskPolicy object`

            Tool calls require user confirmation before execution.

          - `BetaManagedAgentsAutoPolicy object`

            The server decides each tool call individually, based on the tool, its input, and the session content so far. It allows calls it judges safe and denies calls it judges high-risk. If the server cannot reach a judgment, the call evaluates to ask or, for some causes, to deny (for example, when the organization is out of credits or has reached a spend limit).

      - `BetaManagedAgentsWriteToolConfigParams object`

        Configuration override for the write tool.

        - `type: optional "write"`

        - `name: "write"`

          Must be "write".

        - `enabled: optional boolean or null`

          Whether this tool is enabled and available to Claude. Overrides the `default_config` setting.

        - `permission_policy: optional BetaManagedAgentsAlwaysAllowPolicy or BetaManagedAgentsAlwaysAskPolicy or BetaManagedAgentsAutoPolicy or null`

          Permission policy for this tool. Controls whether tool calls are auto-approved or require confirmation.

          - `BetaManagedAgentsAlwaysAllowPolicy object`

            Tool calls are automatically approved without user confirmation.

          - `BetaManagedAgentsAlwaysAskPolicy object`

            Tool calls require user confirmation before execution.

          - `BetaManagedAgentsAutoPolicy object`

            The server decides each tool call individually, based on the tool, its input, and the session content so far. It allows calls it judges safe and denies calls it judges high-risk. If the server cannot reach a judgment, the call evaluates to ask or, for some causes, to deny (for example, when the organization is out of credits or has reached a spend limit).

      - `BetaManagedAgentsGlobToolConfigParams object`

        Configuration override for the glob tool.

        - `type: optional "glob"`

        - `name: "glob"`

          Must be "glob".

        - `enabled: optional boolean or null`

          Whether this tool is enabled and available to Claude. Overrides the `default_config` setting.

        - `permission_policy: optional BetaManagedAgentsAlwaysAllowPolicy or BetaManagedAgentsAlwaysAskPolicy or BetaManagedAgentsAutoPolicy or null`

          Permission policy for this tool. Controls whether tool calls are auto-approved or require confirmation.

          - `BetaManagedAgentsAlwaysAllowPolicy object`

            Tool calls are automatically approved without user confirmation.

          - `BetaManagedAgentsAlwaysAskPolicy object`

            Tool calls require user confirmation before execution.

          - `BetaManagedAgentsAutoPolicy object`

            The server decides each tool call individually, based on the tool, its input, and the session content so far. It allows calls it judges safe and denies calls it judges high-risk. If the server cannot reach a judgment, the call evaluates to ask or, for some causes, to deny (for example, when the organization is out of credits or has reached a spend limit).

      - `BetaManagedAgentsGrepToolConfigParams object`

        Configuration override for the grep tool.

        - `type: optional "grep"`

        - `name: "grep"`

          Must be "grep".

        - `enabled: optional boolean or null`

          Whether this tool is enabled and available to Claude. Overrides the `default_config` setting.

        - `permission_policy: optional BetaManagedAgentsAlwaysAllowPolicy or BetaManagedAgentsAlwaysAskPolicy or BetaManagedAgentsAutoPolicy or null`

          Permission policy for this tool. Controls whether tool calls are auto-approved or require confirmation.

          - `BetaManagedAgentsAlwaysAllowPolicy object`

            Tool calls are automatically approved without user confirmation.

          - `BetaManagedAgentsAlwaysAskPolicy object`

            Tool calls require user confirmation before execution.

          - `BetaManagedAgentsAutoPolicy object`

            The server decides each tool call individually, based on the tool, its input, and the session content so far. It allows calls it judges safe and denies calls it judges high-risk. If the server cannot reach a judgment, the call evaluates to ask or, for some causes, to deny (for example, when the organization is out of credits or has reached a spend limit).

      - `BetaManagedAgentsWebFetchToolConfigParams object`

        Configuration override for the `web_fetch` tool. Not supported on Amazon Bedrock.

        - `type: optional "web_fetch"`

        - `name: "web_fetch"`

          Must be "web_fetch".

        - `allowed_domains: optional array of string`

          Only fetch URLs whose host is one of these domains or a subdomain of one. Each entry is a plain hostname like `docs.example.com` (no scheme, port, or path). At most 64 entries; an empty list is rejected (omit the field instead). Cannot be combined with `blocked_domains`.

        - `blocked_domains: optional array of string`

          Never fetch URLs whose host is one of these domains or a subdomain of one. Each entry is a plain hostname like `ads.example.com` (no scheme, port, or path). At most 64 entries; an empty list is rejected (omit the field instead). Cannot be combined with `allowed_domains`.

        - `enabled: optional boolean or null`

          Whether this tool is enabled and available to Claude. Overrides the `default_config` setting.

        - `max_content_tokens: optional number or null`

          Maximum number of tokens of fetched text content to include in context per call. Does not apply to binary content such as PDFs.

          format: int32

        - `permission_policy: optional BetaManagedAgentsAlwaysAllowPolicy or BetaManagedAgentsAlwaysAskPolicy or BetaManagedAgentsAutoPolicy or null`

          Permission policy for this tool. Controls whether tool calls are auto-approved or require confirmation.

          - `BetaManagedAgentsAlwaysAllowPolicy object`

            Tool calls are automatically approved without user confirmation.

          - `BetaManagedAgentsAlwaysAskPolicy object`

            Tool calls require user confirmation before execution.

          - `BetaManagedAgentsAutoPolicy object`

            The server decides each tool call individually, based on the tool, its input, and the session content so far. It allows calls it judges safe and denies calls it judges high-risk. If the server cannot reach a judgment, the call evaluates to ask or, for some causes, to deny (for example, when the organization is out of credits or has reached a spend limit).

        - `url_sources: optional BetaManagedAgentsWebFetchURLSourcesParams or null`

          Which sources contribute URLs the tool may fetch. Omit to allow every source.

          - `client_tool_results: optional BetaManagedAgentsWebFetchURLSourceToolFilterParams or null`

            Which custom tools' results contribute URLs that may be fetched: `"all"` (the default), `"none"`, or an `only` or `except` list. Each name in a list must be a custom tool in the same `tools` array.

            - `BetaManagedAgentsWebFetchURLSourceShorthand = "all" or "none"`

              String form of a `url_sources` value that has no field other than its type: `"all"` means `{"type": "all"}` and `"none"` means `{"type": "none"}`.

              - `"all"`

              - `"none"`

            - `BetaManagedAgentsWebFetchURLSourceToolFilter = BetaManagedAgentsWebFetchURLSourceAll or BetaManagedAgentsWebFetchURLSourceNone or BetaManagedAgentsWebFetchURLSourceOnly or BetaManagedAgentsWebFetchURLSourceExcept`

              Which tools' results contribute URLs that may be fetched.

              - `BetaManagedAgentsWebFetchURLSourceAll object`

                Every URL from this source may be fetched. This is the default.

                - `type: "all"`

              - `BetaManagedAgentsWebFetchURLSourceNone object`

                This source contributes no URLs that may be fetched.

                - `type: "none"`

              - `BetaManagedAgentsWebFetchURLSourceOnly object`

                Only the named tools' results contribute URLs that may be fetched.

                - `type: "only"`

                - `tools: array of BetaManagedAgentsWebFetchURLSourceToolReference`

                  The tools whose results contribute. Between 1 and 128 entries, each with a different name. An empty list is rejected; use `"none"` to exclude every tool's results.

                  - `type: "tool_reference"`

                    Must be "tool_reference".

                  - `name: string`

                    Name of the tool. Matched exactly, so the comparison is case-sensitive.

                    minLength: 1, maxLength: 128

              - `BetaManagedAgentsWebFetchURLSourceExcept object`

                Every tool's results contribute URLs that may be fetched, except the named tools' results.

                - `type: "except"`

                - `tools: array of BetaManagedAgentsWebFetchURLSourceToolReference`

                  The tools whose results do not contribute. Between 1 and 128 entries, each with a different name. An empty list is rejected; use `"all"` to include every tool's results.

                  - `type: "tool_reference"`

                    Must be "tool_reference".

                  - `name: string`

                    Name of the tool. Matched exactly, so the comparison is case-sensitive.

                    minLength: 1, maxLength: 128

          - `server_tool_results: optional BetaManagedAgentsWebFetchURLSourceToolFilterParams or null`

            Which of the `web_search` and `web_fetch` tools' results contribute URLs that may be fetched: `"all"` (the default), `"none"`, or an `only` or `except` list. Each name in a list must be `"web_search"` or `"web_fetch"`.

          - `user_input: optional BetaManagedAgentsWebFetchURLSourceUserInputParams or null`

            Whether URLs in the text of user messages may be fetched: "all" (the default) or "none".

            - `BetaManagedAgentsWebFetchURLSourceShorthand = "all" or "none"`

              String form of a `url_sources` value that has no field other than its type: `"all"` means `{"type": "all"}` and `"none"` means `{"type": "none"}`.

            - `BetaManagedAgentsWebFetchURLSourceUserInput = BetaManagedAgentsWebFetchURLSourceAll or BetaManagedAgentsWebFetchURLSourceNone`

              Whether URLs in the text of user messages may be fetched.

              - `BetaManagedAgentsWebFetchURLSourceAll object`

                Every URL from this source may be fetched. This is the default.

              - `BetaManagedAgentsWebFetchURLSourceNone object`

                This source contributes no URLs that may be fetched.

      - `BetaManagedAgentsWebSearchToolConfigParams object`

        Configuration override for the web_search tool.

        - `type: optional "web_search"`

        - `name: "web_search"`

          Must be "web_search".

        - `allowed_domains: optional array of string`

          Only return search results whose host is one of these domains or a subdomain of one. Each entry is a plain hostname like `docs.example.com` (no scheme or port; an optional path suffix is accepted). At most 64 entries; an empty list is rejected (omit the field instead). Cannot be combined with `blocked_domains`.

        - `blocked_domains: optional array of string`

          Never return search results whose host is one of these domains or a subdomain of one. Each entry is a plain hostname like `ads.example.com` (no scheme or port; an optional path suffix is accepted). At most 64 entries; an empty list is rejected (omit the field instead). Cannot be combined with `allowed_domains`.

        - `enabled: optional boolean or null`

          Whether this tool is enabled and available to Claude. Overrides the `default_config` setting.

        - `permission_policy: optional BetaManagedAgentsAlwaysAllowPolicy or BetaManagedAgentsAlwaysAskPolicy or BetaManagedAgentsAutoPolicy or null`

          Permission policy for this tool. Controls whether tool calls are auto-approved or require confirmation.

          - `BetaManagedAgentsAlwaysAllowPolicy object`

            Tool calls are automatically approved without user confirmation.

          - `BetaManagedAgentsAlwaysAskPolicy object`

            Tool calls require user confirmation before execution.

          - `BetaManagedAgentsAutoPolicy object`

            The server decides each tool call individually, based on the tool, its input, and the session content so far. It allows calls it judges safe and denies calls it judges high-risk. If the server cannot reach a judgment, the call evaluates to ask or, for some causes, to deny (for example, when the organization is out of credits or has reached a spend limit).

        - `user_location: optional BetaManagedAgentsUserLocation or null`

          Approximate user location for search result localization.

          - `type: "approximate"`

            Location precision. Only "approximate" is supported.

          - `city: optional string or null`

            City name.

            minLength: 1, maxLength: 255

          - `country: optional string or null`

            Two-letter ISO 3166-1 country code, uppercase.

            pattern: `^[A-Z]{2}$`

          - `region: optional string or null`

            Region or state name.

            minLength: 1, maxLength: 255

          - `timezone: optional string or null`

            IANA timezone identifier, e.g. "America/Los_Angeles".

            minLength: 1, maxLength: 255

    - `default_config: optional BetaManagedAgentsAgentToolsetDefaultConfigParams or null`

      Default configuration applied to all tools in this set.

      - `enabled: optional boolean or null`

        Whether tools are enabled and available to Claude by default. Defaults to true if not specified.

      - `permission_policy: optional BetaManagedAgentsAlwaysAllowPolicy or BetaManagedAgentsAlwaysAskPolicy or BetaManagedAgentsAutoPolicy or null`

        Default permission policy for tools. Controls whether tool calls are auto-approved or require confirmation.

        - `BetaManagedAgentsAlwaysAllowPolicy object`

          Tool calls are automatically approved without user confirmation.

        - `BetaManagedAgentsAlwaysAskPolicy object`

          Tool calls require user confirmation before execution.

        - `BetaManagedAgentsAutoPolicy object`

          The server decides each tool call individually, based on the tool, its input, and the session content so far. It allows calls it judges safe and denies calls it judges high-risk. If the server cannot reach a judgment, the call evaluates to ask or, for some causes, to deny (for example, when the organization is out of credits or has reached a spend limit).

  - `BetaManagedAgentsMCPToolsetParams object`

    Configuration for tools from an MCP server defined in `mcp_servers`.

    - `type: "mcp_toolset"`

    - `mcp_server_name: string`

      Name of the MCP server. Must match a server name from the `mcp_servers` array. 1-255 characters.

      minLength: 1, maxLength: 255

    - `configs: optional array of BetaManagedAgentsMCPToolConfigParams`

      Per-tool configuration overrides.

      - `name: string`

        Name of the MCP tool to configure. 1-128 characters.

        minLength: 1, maxLength: 128

      - `enabled: optional boolean or null`

        Whether this tool is enabled. Overrides the `default_config` setting.

      - `permission_policy: optional BetaManagedAgentsAlwaysAllowPolicy or BetaManagedAgentsAlwaysAskPolicy or BetaManagedAgentsAutoPolicy or null`

        Permission policy for this tool. Overrides the `default_config` setting.

        - `BetaManagedAgentsAlwaysAllowPolicy object`

          Tool calls are automatically approved without user confirmation.

        - `BetaManagedAgentsAlwaysAskPolicy object`

          Tool calls require user confirmation before execution.

        - `BetaManagedAgentsAutoPolicy object`

          The server decides each tool call individually. From the tool, its input, and the session content so far, it judges whether the call is safe to execute or high-risk, then evaluates a safe call to allow and a high-risk call to deny. A call the server cannot judge evaluates to ask or, for some causes, to deny (for example, when the organization is out of credits or has reached a spend limit).

    - `default_config: optional BetaManagedAgentsMCPToolsetDefaultConfigParams or null`

      Default configuration for all tools from this server.

      - `enabled: optional boolean or null`

        Whether tools are enabled by default. Defaults to `true` if not specified.

      - `permission_policy: optional BetaManagedAgentsAlwaysAllowPolicy or BetaManagedAgentsAlwaysAskPolicy or BetaManagedAgentsAutoPolicy or null`

        Default permission policy for tools from this server.

        - `BetaManagedAgentsAlwaysAllowPolicy object`

          Tool calls are automatically approved without user confirmation.

        - `BetaManagedAgentsAlwaysAskPolicy object`

          Tool calls require user confirmation before execution.

        - `BetaManagedAgentsAutoPolicy object`

          The server decides each tool call individually. From the tool, its input, and the session content so far, it judges whether the call is safe to execute or high-risk, then evaluates a safe call to allow and a high-risk call to deny. A call the server cannot judge evaluates to ask or, for some causes, to deny (for example, when the organization is out of credits or has reached a spend limit).

  - `BetaManagedAgentsCustomToolParams object`

    A custom tool that the API client, rather than the agent, runs. Calls reach the client as `agent.custom_tool_use` events, and each event says what the client does next. The tool's `permission_policy` sets how the server decides each call: it allows the call (`always_allow`), asks for a `user.tool_confirmation` first (`always_ask`), or judges the call and then allows it, asks, or denies it (`auto`).

    - `type: "custom"`

    - `description: string`

      Description of what the tool does, shown to the agent to help it decide when to use the tool.

      minLength: 1

    - `input_schema: BetaManagedAgentsCustomToolInputSchema`

      JSON Schema defining the expected input parameters for the tool.

      - `type: "object"`

      - `properties: optional map[unknown] or null`

      - `required: optional array of string or null`

    - `name: string`

      Unique name for the tool. 1-128 characters; letters, digits, underscores, and hyphens.

      minLength: 1, maxLength: 128, pattern: ^[a-zA-Z0-9_-]{1,128}$

    - `permission_policy: optional BetaManagedAgentsAlwaysAllowPolicy or BetaManagedAgentsAlwaysAskPolicy or BetaManagedAgentsAutoPolicy or null`

      Permission policy for this tool, evaluated by the server for each call. Defaults to `always_allow`. The decision is in `evaluated_permission` on the call's `agent.custom_tool_use` event.

      On allow, the client runs the tool and sends `user.custom_tool_result`. On ask, the client first answers with a `user.tool_confirmation` that names the event ID; if it allowed the call, it then runs the tool and sends `user.custom_tool_result` for the same ID. On deny, the client does not run the tool: the server closes the call with an error result itself, any result the client sends for that ID has no effect, and the agent continues.

      - `BetaManagedAgentsAlwaysAllowPolicy object`

        Tool calls are automatically approved without user confirmation.

      - `BetaManagedAgentsAlwaysAskPolicy object`

        Tool calls require user confirmation before execution.

      - `BetaManagedAgentsAutoPolicy object`

        The server decides each tool call individually. From the tool, its input, and the session content so far, it judges whether the call is safe to execute or high-risk, then evaluates a safe call to allow and a high-risk call to deny. A call the server cannot judge evaluates to ask or, for some causes, to deny (for example, when the organization is out of credits or has reached a spend limit).

  - `BetaManagedAgentsMemoryToolset20261030Params object`

    Gives an agent the memory tools, through which it reads and writes the memory stores attached to its session. An entry with `type` alone enables every memory tool with `always_allow`.

    A thread is offered a memory tool only if its own agent's entry enables the tool and the session has a `memory_store` resource. A tool that writes also needs a store attached as `read_write`.

    - `type: "memory_toolset_20261030"`

    - `configs: optional array of BetaManagedAgentsMemoryToolConfigParams or null`

      Per-tool configuration overrides. Null is treated as an empty array.

      - `type: optional BetaManagedAgentsMemoryToolName`

        Optional. Must equal `name`.

        - `"memory_list"`

        - `"memory_read"`

        - `"memory_search"`

        - `"memory_write"`

        - `"memory_str_replace"`

        - `"memory_append"`

        - `"memory_delete"`

      - `name: BetaManagedAgentsMemoryToolName`

        The memory tool this entry configures. At most one entry per tool.

      - `enabled: optional boolean or null`

        Whether this tool is enabled and available to Claude. Overrides the `default_config` setting.

      - `permission_policy: optional BetaManagedAgentsAlwaysAllowPolicy or BetaManagedAgentsAlwaysAskPolicy or BetaManagedAgentsAutoPolicy or null`

        Permission policy for this tool. Overrides the `default_config` setting.

        - `BetaManagedAgentsAlwaysAllowPolicy object`

          Tool calls are automatically approved without user confirmation.

        - `BetaManagedAgentsAlwaysAskPolicy object`

          Tool calls require user confirmation before execution.

        - `BetaManagedAgentsAutoPolicy object`

          The server decides each tool call individually. From the tool, its input, and the session content so far, it judges whether the call is safe to execute or high-risk, then evaluates a safe call to allow and a high-risk call to deny. A call the server cannot judge evaluates to ask or, for some causes, to deny (for example, when the organization is out of credits or has reached a spend limit).

    - `default_config: optional BetaManagedAgentsAgentToolsetDefaultConfigParams or null`

      Default configuration applied to all tools in this set. Defaults: `enabled` true, `permission_policy` `always_allow`.

- `version: optional number or null`

  The agent's current version, used to prevent concurrent overwrites. Obtain this value from a create or retrieve response. Must be at least 1 if specified. When supplied, the request fails if the value does not match the server's current version. Omit it or send null to apply the update unconditionally.

  format: int32
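
A minimal sketch of how an `mcp_toolset` entry's per-tool `configs` override its `default_config`. The server and tool names and the `effective_config` helper are hypothetical. Policy objects use the `{"type": ...}` shape shown in the schema above.

```python
# Hypothetical server and tool names, for illustration only.
toolset = {
    "type": "mcp_toolset",
    "mcp_server_name": "tickets",  # must match a name in mcp_servers
    "default_config": {"permission_policy": {"type": "auto"}},
    "configs": [
        {"name": "close_ticket", "permission_policy": {"type": "always_ask"}},
        {"name": "purge_queue", "enabled": False},
    ],
}


def effective_config(toolset, tool_name):
    """Hypothetical helper: merge a per-tool override onto the defaults."""
    default = toolset.get("default_config") or {}
    override = next(
        (c for c in toolset.get("configs") or [] if c["name"] == tool_name), {}
    )

    def pick(key, fallback):
        # The per-tool value wins.
        for layer in (override, default):
            if key in layer:
                return layer[key]
        return fallback

    return {
        "enabled": pick("enabled", True),  # documented default
        # None here means neither layer set a policy.
        "permission_policy": pick("permission_policy", None),
    }
```

Each field is resolved separately, so `purge_queue` is disabled while still inheriting the `auto` policy from `default_config`.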
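
The client-side flow for a `custom` tool can be sketched as follows. The tool definition, the `confirm`, `run_tool`, and `send` callbacks, and the event's `id` and `input` keys are assumptions, as are the exact strings `"allow"`, `"ask"`, and `"deny"` for `evaluated_permission`. The sketch shows only the order of steps, not the wire format of the reply events.

```python
import re

NAME_PATTERN = re.compile(r"[a-zA-Z0-9_-]{1,128}")  # documented name pattern

# Hypothetical custom tool definition.
lookup_order = {
    "type": "custom",
    "name": "lookup_order",
    "description": "Look up an order by its number.",
    "input_schema": {
        "type": "object",
        "properties": {"order_number": {"type": "string"}},
        "required": ["order_number"],
    },
    "permission_policy": {"type": "always_ask"},
}
if not NAME_PATTERN.fullmatch(lookup_order["name"]):
    raise ValueError("invalid tool name")


def handle_custom_tool_use(event, confirm, run_tool, send):
    """Hypothetical handler for an agent.custom_tool_use event."""
    permission = event["evaluated_permission"]  # assumed: allow, ask, or deny
    if permission == "deny":
        return  # the server closes the call itself; send nothing
    if permission == "ask":
        allowed = confirm(event)
        # The confirmation is sent before the tool runs.
        send("user.tool_confirmation", event["id"], allowed)
        if not allowed:
            return
    elif permission != "allow":
        raise ValueError(f"unexpected permission: {permission!r}")
    send("user.custom_tool_result", event["id"], run_tool(event["input"]))
```

Raising on an unrecognized value, instead of treating it as allow, keeps the client from running a tool the server did not approve.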
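
A minimal sketch of the conditions under which a thread is offered a memory tool. The `is_offered` helper is hypothetical, and it represents the session's `memory_store` resources as a plain list of access modes. A store's access mode is `read_write` or `read_only`.

```python
READ_TOOLS = {"memory_list", "memory_read", "memory_search"}
WRITE_TOOLS = {"memory_write", "memory_str_replace", "memory_append", "memory_delete"}


def is_offered(entry, tool, store_modes):
    """Hypothetical check for one memory_toolset_20261030 entry.

    store_modes: list with one access mode per attached store.
    """
    if tool not in READ_TOOLS | WRITE_TOOLS:
        raise ValueError(f"unknown memory tool: {tool}")
    if entry is None or not store_modes:
        return False  # needs the agent's own entry and a memory_store

    # enabled defaults to True, then default_config, then the per-tool entry.
    enabled = True
    layers = [entry.get("default_config") or {}]
    layers += [c for c in entry.get("configs") or [] if c["name"] == tool]
    for layer in layers:
        if layer.get("enabled") is not None:
            enabled = layer["enabled"]
    if not enabled:
        return False

    # A tool that writes also needs a store attached as read_write.
    return tool in READ_TOOLS or "read_write" in store_modes


entry = {
    "type": "memory_toolset_20261030",
    "configs": [{"name": "memory_delete", "enabled": False}],
}
print(is_offered(entry, "memory_read", ["read_only"]))     # True
print(is_offered(entry, "memory_write", ["read_only"]))    # False
print(is_offered(entry, "memory_delete", ["read_write"]))  # False
```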
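
A minimal sketch of a conditional update that uses `version`. The base URL, agent ID, version number, and `build_update_request` helper are placeholders, and `description` is assumed to be an updatable body field. The sketch builds the request without sending it and leaves out authentication.

```python
import json
import urllib.parse
import urllib.request


def build_update_request(base_url, agent_id, changes, version=None):
    """Hypothetical helper: build (but do not send) an update request."""
    body = dict(changes)
    if version is not None:
        if version < 1:
            raise ValueError("version must be at least 1")
        body["version"] = version  # request fails if this is not current
    # With version=None the field is omitted and the update is unconditional.
    quoted_id = urllib.parse.quote(agent_id, safe="")
    return urllib.request.Request(
        url=f"{base_url}/anthropic/v1/agents/{quoted_id}",
        data=json.dumps(body).encode("utf-8"),
        headers={
            "content-type": "application/json",
            "anthropic-beta": "managed-agents-2026-04-01",  # required beta
        },
        method="POST",
    )


# Placeholder host, ID, and version; authentication is omitted.
request = build_update_request(
    "https://example.invalid",
    "agent_placeholder",
    {"description": "Triages support tickets."},  # assumed updatable field
    version=3,
)
```

If the request fails because the version is stale, one option is to retrieve the agent again, reapply the change, and retry with the new version.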

## Returns
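
Several response fields are unions tagged by `type`. A minimal sketch of reading two of them, `created_by` and a `web_fetch` URL source filter such as `client_tool_results`, assuming the response is already parsed into dictionaries. Both helper names are hypothetical.

```python
def creator_key(created_by):
    """Hypothetical helper: pick an identifier for the agent's creator."""
    if created_by is None:
        return None  # no creator was recorded
    kind = created_by["type"]
    if kind == "person_actor":
        return (created_by["issuer"], created_by["subject"])
    if kind == "role_actor":
        return created_by["role_id"]
    if kind == "iam_user_actor":
        # Renaming an IAM user changes its ARN but not its ID.
        return created_by["iam_user_id"]
    if kind == "root_user_actor":
        return created_by["arn"]
    raise ValueError(f"unexpected actor type: {kind!r}")


def contributes_urls(source_filter, tool_name):
    """Hypothetical helper: may URLs from this tool's results be fetched?"""
    if source_filter is None or source_filter["type"] == "all":
        return True  # null allows every tool's results
    if source_filter["type"] == "none":
        return False
    names = {tool["name"] for tool in source_filter["tools"]}  # case-sensitive
    if source_filter["type"] == "only":
        return tool_name in names
    if source_filter["type"] == "except":
        return tool_name not in names
    raise ValueError(f"unexpected filter type: {source_filter['type']!r}")
```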

- `BetaManagedAgentsBedrockAgent object`

  A Managed Agents `agent` on Amazon Bedrock.

  - `type: "agent"`

  - `id: string`

    Unique identifier of the agent.

    pattern: ^agent_(local_)?01[1-9A-HJ-NP-Za-km-z]{22}$

  - `archived_at: string or null`

    When the agent was archived. Null if not archived.

    format: date-time

  - `created_at: string`

    When version 1 was created. The same on every version.

    format: date-time

  - `created_by: BetaManagedAgentsCallerIdentity or null`

    The caller that created the agent. The same on every version. Null when no creator was recorded.

    - `BetaManagedAgentsPersonActor object`

      A person who signed in through an identity provider.

      - `type: "person_actor"`

      - `issuer: string`

        The person's identity provider.

        maxLength: 512

      - `subject: string`

        The person's subject at that identity provider.

        maxLength: 1024

    - `BetaManagedAgentsRoleActor object`

      An IAM role.

      - `type: "role_actor"`

      - `arn: string`

        The IAM role's ARN.

        maxLength: 768

      - `role_id: string`

        The IAM role's unique ID.

        maxLength: 128

    - `BetaManagedAgentsIAMUserActor object`

      An IAM user.

      - `type: "iam_user_actor"`

      - `arn: string`

        The IAM user's ARN at the time of the request. Renaming the user changes its ARN but not its ID.

        maxLength: 768

      - `iam_user_id: string`

        The IAM user's unique ID.

        maxLength: 128

    - `BetaManagedAgentsRootUserActor object`

      The root user of an AWS account.

      - `type: "root_user_actor"`

      - `arn: string`

        The root user's ARN.

        maxLength: 768

  - `description: string or null`

    Description of what the agent does. Null until set.

  - `mcp_servers: array of BetaManagedAgentsGatewayMCPServer`

    MCP servers the agent connects to.

    - `BetaManagedAgentsAWSAgentCoreGatewayMCPServer object`

      MCP server connection through an Amazon Bedrock AgentCore gateway, as returned in API responses.

      - `type: "aws_agentcore_gateway"`

      - `gateway_arn: string`

        ARN of the gateway.

      - `name: string`

        Unique name of this server, referenced by `mcp_toolset` configurations.

  - `metadata: map[string]`

    Arbitrary key-value metadata.

  - `model: BetaManagedAgentsModelConfig`

    Model the agent uses.

    - `id: BetaManagedAgentsModel`

      The model that will power your agent.

      See [models](https://docs.anthropic.com/en/docs/models-overview) for additional details and options.

      - `"claude-opus-5-6"`

        Powerful intelligence for coding, knowledge work, and long-running agents

      - `"claude-sonnet-5-6"`

        Efficient model for coding and agents

      - `"claude-fable-5-2"`

        Built for the most ambitious work in coding, enterprise workflows, and the sciences

      - `"claude-haiku-5-5"`

        Fastest model for high-volume, real-time tasks

      - `"claude-sonnet-5-5"`

        Efficient model for coding and agents

      - `"claude-opus-5-5"`

        Powerful intelligence for coding, knowledge work, and long-running agents

      - `"claude-fable-5-1"`

        Frontier intelligence for ambitious tasks across coding, scientific discovery, and enterprise workflows

      - `"claude-sonnet-5"`

        Efficient model for coding and agents

      - `"claude-fable-5"`

        Next generation of intelligence for the hardest knowledge work and coding problems

      - `"claude-opus-5"`

        Powerful intelligence for long-running agents and coding

      - `"claude-opus-4-8"`

        Powerful intelligence for long-running agents and coding

      - `"claude-opus-4-7"`

        Powerful intelligence for long-running agents and coding

      - `"claude-opus-4-6"`

        Powerful intelligence for long-running agents and coding

      - `"claude-sonnet-4-6"`

        Best combination of speed and intelligence

      - `"claude-haiku-4-5"`

      - `"claude-haiku-4-5-20251001"`

      - `"claude-opus-4-5"`

        **Deprecated**: Will reach end-of-life on January 22, 2027. Please migrate to `claude-opus-5-5`. Visit https://docs.anthropic.com/en/docs/resources/model-deprecations for more information.

        Powerful intelligence for long-running agents and coding

      - `"claude-opus-4-5-20251101"`

        **Deprecated**: Will reach end-of-life on January 22, 2027. Please migrate to `claude-opus-5-5`. Visit https://docs.anthropic.com/en/docs/resources/model-deprecations for more information.

        Powerful intelligence for long-running agents and coding

      - `string`

    - `effort: optional BetaManagedAgentsEffortLow or BetaManagedAgentsEffortMedium or BetaManagedAgentsEffortHigh or 2 more`

      How hard Claude works on each inference call. One of `low`, `medium`, `high`, `xhigh`, `max`. Always present; resolved to the per-model default at save time when not supplied.

      - `BetaManagedAgentsEffortLow object`

        Low effort. Favors latency over reasoning depth.

        - `type: "low"`

      - `BetaManagedAgentsEffortMedium object`

        Medium effort. Balances latency and reasoning depth.

        - `type: "medium"`

      - `BetaManagedAgentsEffortHigh object`

        High effort. Favors reasoning depth.

        - `type: "high"`

      - `BetaManagedAgentsEffortXHigh object`

        Extra-high effort. Not all models accept this level.

        - `type: "xhigh"`

      - `BetaManagedAgentsEffortMax object`

        Maximum effort. Favors reasoning depth over latency.

        - `type: "max"`

    - `inference_geo: optional string`

      Geographic region for model inference. When unset, requests fall through to the workspace's `default_inference_geo`.

    - `speed: optional "standard" or "fast"`

      Inference speed mode. `fast` provides significantly faster output token generation at premium pricing. Defaults to `standard`. Not all models support `fast`; invalid combinations are rejected at create time.

      - `"standard"`

      - `"fast"`

  - `multiagent: BetaManagedAgentsBedrockMultiagent or null`

    Multiagent orchestration configuration. Null when the agent is single-threaded.

    - `BetaManagedAgentsBedrockMultiagentCoordinator object`

      Resolved coordinator topology with a concrete agent roster.

      - `type: "coordinator"`

      - `agents: array of BetaManagedAgentsBedrockMultiagentRosterEntry`

        Agents the coordinator may spawn as session threads, each resolved to a specific version.

        - `BetaManagedAgentsAgentReference object`

          A resolved agent reference with a concrete version.

          - `type: "agent"`

          - `id: string`

          - `version: number`

            format: int32

  - `name: string`

    Human-readable name of the agent.

  - `resource_arn: string or null`

    ARN of the agent itself, not of an IAM role. It never changes. Null for an agent that was created without one.

    maxLength: 512

  - `skills: array of BetaManagedAgentsSandboxSkill`

    Folders of skills available to the agent.

    - `BetaManagedAgentsSandboxPathSkill object`

      A folder in the session's sandbox that contains skills, as returned in API responses.

      - `type: "sandbox_path"`

      - `path: string`

        Absolute path of the folder.

    - `BetaManagedAgentsS3MountSkill object`

      An S3 folder that contains skills, as returned in API responses.

      - `type: "s3_mount"`

      - `mount_path: string`

        Where the folder is mounted in the sandbox.

      - `region: string`

        AWS Region of the bucket.

      - `s3_uri: string`

        The S3 folder, with exactly one trailing `/`. `{session_id}` is returned as written.

  - `system: string or null`

    System prompt. Null until set.

  - `tools: array of BetaManagedAgentsBedrockAgentTool`

    Tool configurations available to the agent, with every default filled in.

    - `BetaManagedAgentsAgentToolset20260401 object`

      - `type: "agent_toolset_20260401"`

      - `configs: array of BetaManagedAgentsAgentToolConfig`

        - `BetaManagedAgentsBashToolConfig object`

          Configuration for the bash tool.

          - `type: "bash"`

          - `enabled: boolean`

          - `name: "bash"`

          - `permission_policy: BetaManagedAgentsAlwaysAllowPolicy or BetaManagedAgentsAlwaysAskPolicy or BetaManagedAgentsAutoPolicy`

            Permission policy for tool execution.

            - `BetaManagedAgentsAlwaysAllowPolicy object`

              Tool calls are automatically approved without user confirmation.

              - `type: "always_allow"`

            - `BetaManagedAgentsAlwaysAskPolicy object`

              Tool calls require user confirmation before execution.

              - `type: "always_ask"`

            - `BetaManagedAgentsAutoPolicy object`

              The server decides each tool call individually. From the tool, its input, and the session content so far, it judges whether the call is safe to execute or high-risk, then evaluates a safe call to allow and a high-risk call to deny. A call the server cannot judge evaluates to ask or, for some causes, to deny (for example, when the organization is out of credits or has reached a spend limit).

              - `type: "auto"`

        - `BetaManagedAgentsEditToolConfig object`

          Configuration for the edit tool.

          - `type: "edit"`

          - `enabled: boolean`

          - `name: "edit"`

          - `permission_policy: BetaManagedAgentsAlwaysAllowPolicy or BetaManagedAgentsAlwaysAskPolicy or BetaManagedAgentsAutoPolicy`

            Permission policy for tool execution.

            - `BetaManagedAgentsAlwaysAllowPolicy object`

              Tool calls are automatically approved without user confirmation.

            - `BetaManagedAgentsAlwaysAskPolicy object`

              Tool calls require user confirmation before execution.

            - `BetaManagedAgentsAutoPolicy object`

              The server decides each tool call individually. From the tool, its input, and the session content so far, it judges whether the call is safe to execute or high-risk, then evaluates a safe call to allow and a high-risk call to deny. A call the server cannot judge evaluates to ask or, for some causes, to deny (for example, when the organization is out of credits or has reached a spend limit).

        - `BetaManagedAgentsReadToolConfig object`

          Configuration for the read tool.

          - `type: "read"`

          - `enabled: boolean`

          - `name: "read"`

          - `permission_policy: BetaManagedAgentsAlwaysAllowPolicy or BetaManagedAgentsAlwaysAskPolicy or BetaManagedAgentsAutoPolicy`

            Permission policy for tool execution.

            - `BetaManagedAgentsAlwaysAllowPolicy object`

              Tool calls are automatically approved without user confirmation.

            - `BetaManagedAgentsAlwaysAskPolicy object`

              Tool calls require user confirmation before execution.

            - `BetaManagedAgentsAutoPolicy object`

              The server decides each tool call individually. From the tool, its input, and the session content so far, it judges whether the call is safe to execute or high-risk, then evaluates a safe call to allow and a high-risk call to deny. A call the server cannot judge evaluates to ask or, for some causes, to deny (for example, when the organization is out of credits or has reached a spend limit).

        - `BetaManagedAgentsWriteToolConfig object`

          Configuration for the write tool.

          - `type: "write"`

          - `enabled: boolean`

          - `name: "write"`

          - `permission_policy: BetaManagedAgentsAlwaysAllowPolicy or BetaManagedAgentsAlwaysAskPolicy or BetaManagedAgentsAutoPolicy`

            Permission policy for tool execution.

            - `BetaManagedAgentsAlwaysAllowPolicy object`

              Tool calls are automatically approved without user confirmation.

            - `BetaManagedAgentsAlwaysAskPolicy object`

              Tool calls require user confirmation before execution.

            - `BetaManagedAgentsAutoPolicy object`

              The server decides each tool call individually. From the tool, its input, and the session content so far, it judges whether the call is safe to execute or high-risk, then evaluates a safe call to allow and a high-risk call to deny. A call the server cannot judge evaluates to ask or, for some causes, to deny (for example, when the organization is out of credits or has reached a spend limit).

        - `BetaManagedAgentsGlobToolConfig object`

          Configuration for the glob tool.

          - `type: "glob"`

          - `enabled: boolean`

          - `name: "glob"`

          - `permission_policy: BetaManagedAgentsAlwaysAllowPolicy or BetaManagedAgentsAlwaysAskPolicy or BetaManagedAgentsAutoPolicy`

            Permission policy for tool execution.

            - `BetaManagedAgentsAlwaysAllowPolicy object`

              Tool calls are automatically approved without user confirmation.

            - `BetaManagedAgentsAlwaysAskPolicy object`

              Tool calls require user confirmation before execution.

            - `BetaManagedAgentsAutoPolicy object`

              The server decides each tool call individually. From the tool, its input, and the session content so far, it judges whether the call is safe to execute or high-risk, then evaluates a safe call to allow and a high-risk call to deny. A call the server cannot judge evaluates to ask or, for some causes, to deny (for example, when the organization is out of credits or has reached a spend limit).

        - `BetaManagedAgentsGrepToolConfig object`

          Configuration for the grep tool.

          - `type: "grep"`

          - `enabled: boolean`

          - `name: "grep"`

          - `permission_policy: BetaManagedAgentsAlwaysAllowPolicy or BetaManagedAgentsAlwaysAskPolicy or BetaManagedAgentsAutoPolicy`

            Permission policy for tool execution.

            - `BetaManagedAgentsAlwaysAllowPolicy object`

              Tool calls are automatically approved without user confirmation.

            - `BetaManagedAgentsAlwaysAskPolicy object`

              Tool calls require user confirmation before execution.

            - `BetaManagedAgentsAutoPolicy object`

              The server decides each tool call individually. From the tool, its input, and the session content so far, it judges whether the call is safe to execute or high-risk, then evaluates a safe call to allow and a high-risk call to deny. A call the server cannot judge evaluates to ask or, for some causes, to deny (for example, when the organization is out of credits or has reached a spend limit).

        - `BetaManagedAgentsWebFetchToolConfig object`

          Configuration for the `web_fetch` tool.

          - `type: "web_fetch"`

          - `enabled: boolean`

          - `name: "web_fetch"`

          - `permission_policy: BetaManagedAgentsAlwaysAllowPolicy or BetaManagedAgentsAlwaysAskPolicy or BetaManagedAgentsAutoPolicy`

            Permission policy for tool execution.

            - `BetaManagedAgentsAlwaysAllowPolicy object`

              Tool calls are automatically approved without user confirmation.

            - `BetaManagedAgentsAlwaysAskPolicy object`

              Tool calls require user confirmation before execution.

            - `BetaManagedAgentsAutoPolicy object`

              The server decides each tool call individually. From the tool, its input, and the session content so far, it judges whether the call is safe to execute or high-risk, then evaluates a safe call to allow and a high-risk call to deny. A call the server cannot judge evaluates to ask or, for some causes, to deny (for example, when the organization is out of credits or has reached a spend limit).

          - `url_sources: BetaManagedAgentsWebFetchURLSources or null`

            Which sources contribute URLs the tool may fetch, always in the object form. Null when not set, which allows every source.

            - `client_tool_results: BetaManagedAgentsWebFetchURLSourceToolFilter or null`

              Which custom tools' results contribute URLs that may be fetched. Null when not set, which allows every custom tool's results.

              - `BetaManagedAgentsWebFetchURLSourceAll object`

                Every URL from this source may be fetched. This is the default.

                - `type: "all"`

              - `BetaManagedAgentsWebFetchURLSourceNone object`

                This source contributes no URLs that may be fetched.

                - `type: "none"`

              - `BetaManagedAgentsWebFetchURLSourceOnly object`

                Only the named tools' results contribute URLs that may be fetched.

                - `type: "only"`

                - `tools: array of BetaManagedAgentsWebFetchURLSourceToolReference`

                  The tools whose results contribute. Between 1 and 128 entries, each with a unique name. An empty list is rejected; use `none` to exclude every tool's results.

                  - `type: "tool_reference"`

                    Must be "tool_reference".

                  - `name: string`

                    Name of the tool. Matched exactly and case-sensitively.

                    minLength: 1, maxLength: 128

              - `BetaManagedAgentsWebFetchURLSourceExcept object`

                Every tool's results contribute URLs that may be fetched, except the named tools' results.

                - `type: "except"`

                - `tools: array of BetaManagedAgentsWebFetchURLSourceToolReference`

                  The tools whose results do not contribute. Between 1 and 128 entries, each with a unique name. An empty list is rejected; use `all` to include every tool's results.

                  - `type: "tool_reference"`

                    Must be "tool_reference".

                  - `name: string`

                    Name of the tool. Matched exactly and case-sensitively.

                    minLength: 1, maxLength: 128

            - `server_tool_results: BetaManagedAgentsWebFetchURLSourceToolFilter or null`

              Which of the `web_search` and `web_fetch` tools' results contribute URLs that may be fetched. Null when not set, which allows both.

            - `user_input: BetaManagedAgentsWebFetchURLSourceUserInput or null`

              Whether URLs in the text of user messages may be fetched. Null when not set, which allows them.

              - `BetaManagedAgentsWebFetchURLSourceAll object`

                Every URL from this source may be fetched. This is the default.

              - `BetaManagedAgentsWebFetchURLSourceNone object`

                This source contributes no URLs that may be fetched.

          - `allowed_domains: optional array of string`

          - `blocked_domains: optional array of string`

          - `max_content_tokens: optional number or null`

            format: int32

        - `BetaManagedAgentsWebSearchToolConfig object`

          Configuration for the `web_search` tool.

          - `type: "web_search"`

          - `enabled: boolean`

          - `name: "web_search"`

          - `permission_policy: BetaManagedAgentsAlwaysAllowPolicy or BetaManagedAgentsAlwaysAskPolicy or BetaManagedAgentsAutoPolicy`

            Permission policy for tool execution.

            - `BetaManagedAgentsAlwaysAllowPolicy object`

              Tool calls are automatically approved without user confirmation.

            - `BetaManagedAgentsAlwaysAskPolicy object`

              Tool calls require user confirmation before execution.

            - `BetaManagedAgentsAutoPolicy object`

              The server decides each tool call individually. From the tool, its input, and the session content so far, it judges whether the call is safe to execute or high-risk, then evaluates a safe call to allow and a high-risk call to deny. A call the server cannot judge evaluates to ask or, for some causes, to deny (for example, when the organization is out of credits or has reached a spend limit).

          - `allowed_domains: optional array of string`

          - `blocked_domains: optional array of string`

          - `user_location: optional BetaManagedAgentsUserLocation or null`

            Approximate user location for search result localization.

            - `type: "approximate"`

              Location precision. Only "approximate" is supported.

            - `city: optional string or null`

              City name.

              minLength: 1, maxLength: 255

            - `country: optional string or null`

              Two-letter ISO 3166-1 country code, uppercase.

              pattern: ^[A-Z]{2}$

            - `region: optional string or null`

              Region or state name.

              minLength: 1, maxLength: 255

            - `timezone: optional string or null`

              IANA timezone identifier, e.g. "America/Los_Angeles".

              minLength: 1, maxLength: 255

      - `default_config: BetaManagedAgentsAgentToolsetDefaultConfig`

        Resolved default configuration for agent tools.

        - `enabled: boolean`

        - `permission_policy: BetaManagedAgentsAlwaysAllowPolicy or BetaManagedAgentsAlwaysAskPolicy or BetaManagedAgentsAutoPolicy`

          Permission policy for tool execution.

          - `BetaManagedAgentsAlwaysAllowPolicy object`

            Tool calls are automatically approved without user confirmation.

          - `BetaManagedAgentsAlwaysAskPolicy object`

            Tool calls require user confirmation before execution.

          - `BetaManagedAgentsAutoPolicy object`

            The server decides each tool call individually. From the tool, its input, and the session content so far, it judges whether the call is safe to execute or high-risk, then evaluates a safe call to allow and a high-risk call to deny. A call the server cannot judge evaluates to ask or, for some causes, to deny (for example, when the organization is out of credits or has reached a spend limit).

    - `BetaManagedAgentsMCPToolset object`

      - `type: "mcp_toolset"`

      - `configs: array of BetaManagedAgentsMCPToolConfig`

        - `enabled: boolean`

        - `name: string`

        - `permission_policy: BetaManagedAgentsAlwaysAllowPolicy or BetaManagedAgentsAlwaysAskPolicy or BetaManagedAgentsAutoPolicy`

          Permission policy for tool execution.

          - `BetaManagedAgentsAlwaysAllowPolicy object`

            Tool calls are automatically approved without user confirmation.

          - `BetaManagedAgentsAlwaysAskPolicy object`

            Tool calls require user confirmation before execution.

          - `BetaManagedAgentsAutoPolicy object`

            The server decides each tool call individually. From the tool, its input, and the session content so far, it judges whether the call is safe to execute or high-risk, then evaluates a safe call to allow and a high-risk call to deny. A call the server cannot judge evaluates to ask or, for some causes, to deny (for example, when the organization is out of credits or has reached a spend limit).

      - `default_config: BetaManagedAgentsMCPToolsetDefaultConfig`

        Resolved default configuration for all tools from an MCP server.

        - `enabled: boolean`

        - `permission_policy: BetaManagedAgentsAlwaysAllowPolicy or BetaManagedAgentsAlwaysAskPolicy or BetaManagedAgentsAutoPolicy`

          Permission policy for tool execution.

          - `BetaManagedAgentsAlwaysAllowPolicy object`

            Tool calls are automatically approved without user confirmation.

          - `BetaManagedAgentsAlwaysAskPolicy object`

            Tool calls require user confirmation before execution.

          - `BetaManagedAgentsAutoPolicy object`

            The server decides each tool call individually. From the tool, its input, and the session content so far, it judges whether the call is safe to execute or high-risk, then evaluates a safe call to allow and a high-risk call to deny. A call the server cannot judge evaluates to ask or, for some causes, to deny (for example, when the organization is out of credits or has reached a spend limit).

      - `mcp_server_name: string`

    - `BetaManagedAgentsCustomTool object`

      A custom tool as returned in API responses.

      - `type: "custom"`

      - `description: string`

      - `input_schema: BetaManagedAgentsCustomToolInputSchema`

        JSON Schema for custom tool input parameters.

        - `type: "object"`

        - `properties: optional map[unknown] or null`

        - `required: optional array of string or null`

      - `name: string`

      - `permission_policy: optional BetaManagedAgentsAlwaysAllowPolicy or BetaManagedAgentsAlwaysAskPolicy or BetaManagedAgentsAutoPolicy`

        Permission policy for this tool. Can be absent when none was set, which is equivalent to `always_allow`.

        - `BetaManagedAgentsAlwaysAllowPolicy object`

          Tool calls are automatically approved without user confirmation.

        - `BetaManagedAgentsAlwaysAskPolicy object`

          Tool calls require user confirmation before execution.

        - `BetaManagedAgentsAutoPolicy object`

          The server decides each tool call individually. Based on the tool, its input, and the session content so far, it judges whether the call is safe to execute or high-risk: a safe call evaluates to allow, and a high-risk call evaluates to deny. A call the server cannot judge evaluates to ask or, for some causes, to deny (for example, when the organization is out of credits or has reached a spend limit).

    - `BetaManagedAgentsMemoryToolset20261030 object`

      The memory toolset of an agent, with every default filled in.

      - `type: "memory_toolset_20261030"`

      - `configs: array of BetaManagedAgentsMemoryToolConfig`

        The per-tool entries the request sent, in the same order. Empty if the request sent none.

        - `type: BetaManagedAgentsMemoryToolName`

          The same value as `name`.

          - `"memory_list"`

          - `"memory_read"`

          - `"memory_search"`

          - `"memory_write"`

          - `"memory_str_replace"`

          - `"memory_append"`

          - `"memory_delete"`

        - `enabled: boolean`

        - `name: BetaManagedAgentsMemoryToolName`

          Memory tool identifier. `memory_list`, `memory_read`, and `memory_search` are read operations. `memory_write`, `memory_str_replace`, `memory_append`, and `memory_delete` are write operations.

        - `permission_policy: BetaManagedAgentsAlwaysAllowPolicy or BetaManagedAgentsAlwaysAskPolicy or BetaManagedAgentsAutoPolicy`

          Permission policy for tool execution.

          - `BetaManagedAgentsAlwaysAllowPolicy object`

            Tool calls are automatically approved without user confirmation.

          - `BetaManagedAgentsAlwaysAskPolicy object`

            Tool calls require user confirmation before execution.

          - `BetaManagedAgentsAutoPolicy object`

            The server decides each tool call individually. Based on the tool, its input, and the session content so far, it judges whether the call is safe to execute or high-risk: a safe call evaluates to allow, and a high-risk call evaluates to deny. A call the server cannot judge evaluates to ask or, for some causes, to deny (for example, when the organization is out of credits or has reached a spend limit).

      - `default_config: BetaManagedAgentsAgentToolsetDefaultConfig`

        Resolved default configuration for agent tools.

  - `updated_at: string`

    When this version was written.

    format: date-time

  - `version: number`

    The agent's current version. Starts at 1 and increments when an update changes the agent.

    format: int32

  - `execution_identity: optional BetaManagedAgentsBedrockExecutionIdentity or null`

    The IAM role that a session of this agent can take when its create-session request names no role (see the description of `execution_identity` on create session). Returned as an object: `{"type": "aws_role", "role_arn": "<role ARN>"}`. This field does not limit the roles of the agent's sessions, because a create-session request can name another role. It is also not the execution role of the session's sandbox. This field is null only for an agent that was stored with no role, which no request can create.

    - `BetaManagedAgentsAWSRoleExecutionIdentity object`

      An AWS IAM role principal as returned in API responses.

      - `type: "aws_role"`

      - `role_arn: string`

        The IAM role's ARN.
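
The three permission policies can be summarized as a small decision table. The following is a minimal sketch of the documented outcomes, not the server's logic. The function name `resolve_outcome` and the judgment labels (`safe`, `high_risk`, `out_of_credits`, `spend_limit`) are names used here for illustration.

```bash
# Hypothetical helper: prints allow, ask, or deny for one tool call.
# $1: policy type. Empty falls back to always_allow, as documented for custom tools.
# $2: hypothetical label for the server's judgment (used only by the auto policy).
resolve_outcome() {
  local policy="${1:-always_allow}"
  local judgment="${2:-}"
  case "$policy" in
    always_allow) echo allow ;;
    always_ask) echo ask ;;
    auto) # "auto" is the type string of BetaManagedAgentsAutoPolicy.
      case "$judgment" in
        safe) echo allow ;;
        high_risk) echo deny ;;
        # Two documented causes where no judgment is reached and the call is denied.
        out_of_credits|spend_limit) echo deny ;;
        # Simplification: any other case without a judgment is treated as ask.
        *) echo ask ;;
      esac
      ;;
    *)
      echo "unknown policy: $policy" >&2
      return 1
      ;;
  esac
}
```

For example, `resolve_outcome auto high_risk` prints `deny`. The two deny causes in the sketch are only the examples given above; the server may deny for other causes as well.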

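The read/write split of the memory tools maps naturally onto permission policies. This sketch prints one entry in the `BetaManagedAgentsMemoryToolConfig` response shape. The function name `memory_config_entry` is hypothetical, and allowing reads while asking before writes is an illustrative choice, not a documented default.

```bash
# Hypothetical helper: prints one memory tool config entry as JSON.
memory_config_entry() {
  local name="$1"
  local policy
  case "$name" in
    # Assumption for illustration: read operations run without confirmation.
    memory_list|memory_read|memory_search) policy=always_allow ;;
    # Assumption for illustration: write operations require confirmation.
    memory_write|memory_str_replace|memory_append|memory_delete) policy=always_ask ;;
    *)
      echo "unknown memory tool: $name" >&2
      return 1
      ;;
  esac
  # "type" carries the same value as "name".
  printf '{"type": "%s", "name": "%s", "enabled": true, "permission_policy": {"type": "%s"}}\n' \
    "$name" "$name" "$policy"
}
```

For example, `memory_config_entry memory_delete` prints an enabled entry whose policy type is `always_ask`.
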
## Example

```bash
curl "https://bedrock.$AWS_REGION.amazonaws.com/anthropic/v1/agents/$AGENT_ID" \
    -H 'Content-Type: application/json' \
    -H 'anthropic-version: 2026-10-21' \
    -H 'anthropic-beta: managed-agents-2026-04-01' \
    --aws-sigv4 "aws:amz:$AWS_REGION:bedrock" \
    --user "$AWS_ACCESS_KEY_ID:$AWS_SECRET_ACCESS_KEY" \
    -H "x-amz-security-token: $AWS_SESSION_TOKEN" \
    -d '{
          "system": "You are a general-purpose agent that can research, write code, run commands, and use connected tools to complete the user'\''s task end to end.",
          "version": 1
        }'
```
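
The `x-amz-security-token` header applies to temporary AWS credentials; long-term access keys have no session token. A minimal sketch that wraps the same request and sends the header only when a token is set follows. The function name `update_agent` is hypothetical, and it assumes the same environment variables as the example above.

```bash
# Hypothetical wrapper around the request above.
# $1: agent ID. $2: JSON request body.
# Assumes AWS_REGION, AWS_ACCESS_KEY_ID, and AWS_SECRET_ACCESS_KEY are set.
update_agent() {
  local agent_id="$1"
  local body="$2"

  # Reuse the positional parameters as the list of header and signing options.
  set -- \
    -H 'Content-Type: application/json' \
    -H 'anthropic-version: 2026-10-21' \
    -H 'anthropic-beta: managed-agents-2026-04-01' \
    --aws-sigv4 "aws:amz:$AWS_REGION:bedrock" \
    --user "$AWS_ACCESS_KEY_ID:$AWS_SECRET_ACCESS_KEY"

  # Add the session token header only when a token is present.
  if [ -n "${AWS_SESSION_TOKEN:-}" ]; then
    set -- "$@" -H "x-amz-security-token: $AWS_SESSION_TOKEN"
  fi

  # -d makes curl send a POST request.
  curl -sS "https://bedrock.$AWS_REGION.amazonaws.com/anthropic/v1/agents/$agent_id" \
    "$@" -d "$body"
}
```

A call might look like `update_agent "$AGENT_ID" '{"system": "You are a helpful agent.", "version": 1}'`.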

### Response (200)

```json
{
  "id": "agent_011CZkYpogX7uDKUyvBTophP",
  "archived_at": null,
  "created_at": "2026-03-15T10:00:00Z",
  "created_by": {
    "arn": "arn:aws:iam::111122223333:role/ExampleRole",
    "role_id": "AROAEXAMPLEID",
    "type": "role_actor"
  },
  "description": "A general-purpose starter agent.",
  "mcp_servers": [
    {
      "gateway_arn": "arn:aws:bedrock-agentcore:us-east-1:111122223333:gateway/example-gateway-a1b2c3d4e5",
      "name": "example-mcp",
      "type": "aws_agentcore_gateway"
    }
  ],
  "metadata": {
    "foo": "bar"
  },
  "model": {
    "id": "us.anthropic.claude-sonnet-5-5",
    "effort": {
      "type": "low"
    },
    "inference_geo": "inference_geo",
    "speed": "standard"
  },
  "multiagent": null,
  "name": "My First Agent",
  "resource_arn": null,
  "skills": [
    {
      "path": "/workspace/skills",
      "type": "sandbox_path"
    }
  ],
  "system": "You are a general-purpose agent that can research, write code, run commands, and use connected tools to complete the user's task end to end.",
  "tools": [
    {
      "configs": [],
      "default_config": {
        "enabled": true,
        "permission_policy": {
          "type": "always_ask"
        }
      },
      "type": "agent_toolset_20260401"
    },
    {
      "configs": [],
      "default_config": {
        "enabled": true,
        "permission_policy": {
          "type": "always_ask"
        }
      },
      "mcp_server_name": "example-mcp",
      "type": "mcp_toolset"
    }
  ],
  "type": "agent",
  "updated_at": "2026-03-15T10:00:00Z",
  "version": 1,
  "execution_identity": {
    "role_arn": "arn:aws:iam::111122223333:role/ExampleAgentRole",
    "type": "aws_role"
  }
}
```
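
Because `version` increments only when an update changes the agent, comparing it before and after a request suggests whether the update had an effect. A minimal sketch follows, assuming no other client updates the agent in between. The function name `describe_update` is hypothetical.

```bash
# Hypothetical helper: compares the agent's version before and after an update.
# $1: version before the request. $2: version in the response.
# Assumption: no other client changed the agent between the two readings.
describe_update() {
  local before="$1"
  local after="$2"
  if [ "$after" -gt "$before" ]; then
    echo "changed: version $before -> $after"
  else
    echo "unchanged: version $after"
  fi
}
```

With the response saved to a file (here a hypothetical `response.json`) and `jq` available, `describe_update 1 "$(jq -r '.version' response.json)"` reads the top-level field. For the sample response above, it prints `unchanged: version 1`.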