---
title: Update Agent
url: https://platform.claude.com/docs/en/api/beta/agents/update
---

# Update Agent

See the [Amazon Bedrock version](/docs/en/api/http/beta/bedrock/agents/update.md) of this page.

**POST** `/v1/agents/{agent_id}`

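Updates an existing agent. Each body parameter notes whether omitting it preserves the stored value and whether it can be cleared.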

## Path parameters

- `agent_id: string`

  Unique identifier of the agent to update.

## Headers

- `"anthropic-version": optional string`

  The version of the Claude API you want to use.

  Read more about [versioning and our version history](https://platform.claude.com/docs/en/api/versioning?sdk=http).

- `"anthropic-beta": optional array of AnthropicBeta`

  This endpoint is in beta: requests must send `managed-agents-2026-04-01` in this header.

  - `string`

  - `"computer-use-2024-10-22"`

  - `"computer-use-2025-01-24"`

  - `"output-128k-2025-02-19"`

  - `"mcp-client-2025-04-04"`

  - `"mcp-client-2025-11-20"`

  - `"dev-full-thinking-2025-05-14"`

  - `"interleaved-thinking-2025-05-14"`

  - `"code-execution-2025-05-22"`

  - `"context-1m-2025-08-07"`

  - `"context-management-2025-06-27"`

  - `"model-context-window-exceeded-2025-08-26"`

  - `"fast-mode-2026-02-01"`

  - `"output-300k-2026-03-24"`

  - `"user-profiles-2026-03-24"`

  - `"user-profiles-2026-08-18"`

  - `"user-profiles-2026-09-04"`

  - `"advisor-tool-2026-03-01"`

  - `"managed-agents-2026-04-01"`

  - `"dreaming-2026-04-21"`

  - `"thinking-token-count-2026-05-13"`

  - `"server-side-fallback-2026-06-01"`

  - `"server-side-fallback-2026-07-01"`

  - `"fallback-credit-2026-06-01"`

  - `"fallback-credit-2026-07-01"`

  - `"agent-memory-2026-07-22"`

  - `"mid-conversation-tool-changes-2026-07-01"`

  - `"compact-2026-01-12"`

  - `"computer-use-2025-11-24"`

  - `"mcp-tunnels-2026-06-22"`

  - `"structured-outputs-2025-11-13"`

  - `"task-budgets-2026-03-13"`

  - `"thinking-display-updates-2026-08-18"`

  - `"mid-conversation-output-config-2026-07-01"`

  - `"thinking-binding-controls-2026-08-01"`

  - `"mid-conversation-system-clear-at-2026-08-21"`

  - `"compact-2026-09-04"`

  - `"inline-tools-2026-09-15"`

  - `"mcp-client-2026-09-15"`

  - `"ce-plugins-2026-09-01"`

  - `"spend-limit-reads-2026-09-26"`

  - `"telemetry-destinations-2026-08-11"`

  - `"webhooks-2026-10-07"`

  - `"admin-user-sign-out-2026-10-08"`

  - `"message-threads-2026-08-12"`

  - `"analytics-usage-cost-2026-08-24"`

  - `"experimental-claude-tag-2026-10-21"`

  - `"admin-ip-allowlist-2026-10-22"`

  - `"ce-claude-code-managed-settings-2026-10-06"`

  - `"ce-connectors-2026-09-16"`

  - `"ce-project-tags-2026-10-09"`

  - `"efs-2026-10-01"`

  - `"google-managed-data-controls-2026-09-01"`

  - `"mcp-client-2026-11-21"`

  - `"platform-efs-attestation-2026-11-05"`

  - `"resumption-2026-10-08"`

  - `"thinking-display-titles-2026-12-01"`

  - `"user-profiles-billing-2026-10-01"`

- `"anthropic-workspace-id": optional string`

  Optional header to select the Workspace for this request. The value is a Workspace ID (for example, `wrkspc_011CZkZaBF1tNoB5wlCeusgy`).

  Only needed for credentials that can act on more than one Workspace. A credential that belongs to a specific Workspace may omit it; if sent, it must match that Workspace.
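
The path parameter and headers above can be assembled as in this minimal sketch, which builds the request without sending it. It uses the base URL `https://api.anthropic.com`, the `x-api-key` authentication header, the version value `2026-10-21`, and the `ANTHROPIC_API_KEY` environment variable. The helper `build_update_request` and the agent ID are hypothetical.

```python
import json
import os
import urllib.parse
import urllib.request

BASE_URL = "https://api.anthropic.com"


def build_update_request(agent_id, body, workspace_id=None):
    """Hypothetical helper: build (but do not send) POST /v1/agents/{agent_id}."""
    headers = {
        "content-type": "application/json",
        # API key authentication through this header.
        "x-api-key": os.environ.get("ANTHROPIC_API_KEY", ""),
        "anthropic-version": "2026-10-21",
        # Required while the endpoint is in beta.
        "anthropic-beta": "managed-agents-2026-04-01",
    }
    if workspace_id is not None:
        # Only needed for credentials that can act on several Workspaces.
        headers["anthropic-workspace-id"] = workspace_id

    # Percent-encode the ID so it stays a single path segment.
    path = "/v1/agents/" + urllib.parse.quote(agent_id, safe="")
    return urllib.request.Request(
        BASE_URL + path,
        data=json.dumps(body).encode("utf-8"),
        headers=headers,
        method="POST",
    )


# "agent_example" is a hypothetical agent ID.
req = build_update_request("agent_example", {"name": "Support triage"})
print(req.get_method(), req.full_url)
```

Passing `req` to `urllib.request.urlopen` would send the update.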

## Body parameters
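
Several parameters treat an omitted key (preserve) differently from an explicit `null` (clear), so a client needs a way to represent both. This is a minimal sketch of one approach, using a sentinel value; the names `OMIT` and `update_body` are hypothetical, and only a few parameters are covered.

```python
import json

OMIT = object()  # hypothetical sentinel meaning "leave this key out of the body"


def update_body(*, name=OMIT, description=OMIT, system=OMIT, skills=OMIT):
    """Hypothetical helper: keep None (JSON null) distinct from omission."""
    if name is None or name == "":
        # name must be non-empty and cannot be cleared.
        raise ValueError("name cannot be cleared")
    fields = {
        "name": name,
        "description": description,
        "system": system,
        "skills": skills,
    }
    # Drop only the sentinel; None survives and serializes to null.
    return {key: value for key, value in fields.items() if value is not OMIT}


# Rename the agent, clear its system prompt, preserve description and skills.
body = update_body(name="Release notes bot", system=None)
print(json.dumps(body))  # {"name": "Release notes bot", "system": null}
```

A sentinel avoids the common mistake of using `None` as the default argument, which would send `null` and clear fields the caller meant to leave alone.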

- `description: optional string or null`

  Description of the agent. Omit to preserve; send an empty string or `null` to clear.

  maxLength: 2048

- `execution_identity: optional BetaManagedAgentsExecutionIdentityParams or null`

  Execution principal for runs of this agent. Full replacement. Omit to preserve; send `null` or `{"type": "service_account"}` to restore the default.

  - `BetaManagedAgentsAWSRoleExecutionIdentityParams object`

    An AWS IAM role principal.

    - `type: "aws_role"`

    - `role_arn: string`

      The IAM role's ARN, e.g. `arn:aws:iam::123456789012:role/my-agent-runner`. Maximum 2048 characters.

      maxLength: 2048, pattern: `^arn:aws(-[a-z]+)*:iam::[0-9]{12}:role/[\w+=,.@/-]+$`

  - `BetaManagedAgentsServiceAccountExecutionIdentityParams object`

    The Anthropic-managed service account, which is the default execution principal. Carries no identifier.

    - `type: "service_account"`
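
The `role_arn` constraints above can be checked on the client before sending an `execution_identity` update. This is a minimal sketch; the helper `aws_role_identity` is hypothetical.

```python
import re

# Pattern from the role_arn schema.
ROLE_ARN = re.compile(
    r"^arn:aws(-[a-z]+)*:iam::[0-9]{12}:role/[\w+=,.@/-]+$"
)


def aws_role_identity(role_arn):
    """Hypothetical helper: build an aws_role execution identity."""
    if len(role_arn) > 2048 or not ROLE_ARN.fullmatch(role_arn):
        raise ValueError(f"not a valid IAM role ARN: {role_arn!r}")
    return {"type": "aws_role", "role_arn": role_arn}


# Run the agent as an IAM role.
use_role = {
    "execution_identity": aws_role_identity(
        "arn:aws:iam::123456789012:role/my-agent-runner"
    )
}

# Restore the default principal (sending None, i.e. null, is equivalent).
use_default = {"execution_identity": {"type": "service_account"}}
```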

- `mcp_servers: optional array of BetaManagedAgentsURLMCPServerParams or null`

  MCP servers. Full replacement. Omit to preserve; send an empty array or `null` to clear. Maximum 20 servers, and names must be unique. Every server must be referenced by an `mcp_toolset` in the agent's resulting `tools`; unreferenced servers are rejected. See the [MCP connector guide](https://platform.claude.com/docs/en/managed-agents/mcp-connector?sdk=http).

  - `type: "url"`

  - `name: string`

    Unique name for this server, referenced by `mcp_toolset` configurations. 1–255 characters.

    minLength: 1, maxLength: 255

  - `url: string`

    Endpoint URL for the MCP server.

    maxLength: 2048
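
Because every server must be referenced by an `mcp_toolset`, `mcp_servers` and `tools` usually change together. This minimal sketch checks the three rules above against the resulting `tools` list. The `mcp_server_name` field on the toolset is an assumption, and the helper `check_mcp_servers`, the server name, and the URL are hypothetical.

```python
def check_mcp_servers(servers, tools):
    """Hypothetical pre-flight check for the mcp_servers constraints."""
    names = [server["name"] for server in servers]
    if len(names) > 20:
        raise ValueError("at most 20 MCP servers are allowed")
    if len(set(names)) != len(names):
        raise ValueError("MCP server names must be unique")
    # Assumption: a toolset names its server through "mcp_server_name".
    referenced = {
        tool.get("mcp_server_name")
        for tool in tools
        if tool["type"] == "mcp_toolset"
    }
    unreferenced = sorted(set(names) - referenced)
    if unreferenced:
        raise ValueError(f"unreferenced MCP servers: {unreferenced}")


body = {
    # Hypothetical server name and URL.
    "mcp_servers": [
        {"type": "url", "name": "tickets", "url": "https://mcp.example.com/mcp"}
    ],
    "tools": [{"type": "mcp_toolset", "mcp_server_name": "tickets"}],
}
check_mcp_servers(body["mcp_servers"], body["tools"])
```

When the update omits `tools`, the check would need the agent's stored `tools` list instead, since that is the list that remains in effect.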

- `metadata: optional map[string] or null`

  Metadata patch. Set a key to a string to upsert it, or to `null` to delete it. Omit the field to preserve the stored metadata. Stored metadata is limited to 16 keys of up to 64 characters each, with values of up to 512 characters.
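
Unlike the full-replacement fields, `metadata` is applied as a patch. This minimal sketch models that behavior locally to preview the result; it is an illustration of the rules above, not the server's code. The helper `apply_metadata_patch` and the sample keys are hypothetical, and leaving unmentioned keys unchanged is an assumption based on the patch semantics.

```python
def apply_metadata_patch(stored, patch):
    """Hypothetical local model of the metadata patch rules."""
    result = dict(stored)  # assumption: keys absent from the patch are kept
    for key, value in patch.items():
        if value is None:
            result.pop(key, None)  # null deletes the key
        else:
            result[key] = value  # a string inserts or overwrites the key
    # The limits apply to the stored result, not to the patch itself.
    if len(result) > 16:
        raise ValueError("at most 16 keys")
    if any(len(k) > 64 or len(v) > 512 for k, v in result.items()):
        raise ValueError("key or value too long")
    return result


stored = {"team": "support", "env": "staging", "owner": "alice"}  # hypothetical
patch = {"env": "prod", "owner": None}
print(apply_metadata_patch(stored, patch))  # {'team': 'support', 'env': 'prod'}
```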

- `model: optional BetaManagedAgentsModel or BetaManagedAgentsModelConfigParams`

  Model identifier. Accepts the [model string](https://platform.claude.com/docs/en/about-claude/models/overview?sdk=http#latest-models-comparison), e.g. `claude-opus-5-5`, or a `model_config` object for additional configuration control. Omit to preserve. Cannot be cleared.

  - `BetaManagedAgentsModel = "claude-opus-5-6" or "claude-sonnet-5-6" or "claude-fable-5-2" or 15 more or string`

    The model that will power your agent.

    See [models](https://docs.anthropic.com/en/docs/models-overview) for additional details and options.

    - `"claude-opus-5-6"`

      Powerful intelligence for coding, knowledge work, and long-running agents

    - `"claude-sonnet-5-6"`

      Efficient model for coding and agents

    - `"claude-fable-5-2"`

      Built for the most ambitious work in coding, enterprise workflows, and the sciences

    - `"claude-haiku-5-5"`

      Fastest model for high-volume, real-time tasks

    - `"claude-sonnet-5-5"`

      Efficient model for coding and agents

    - `"claude-opus-5-5"`

      Powerful intelligence for coding, knowledge work, and long-running agents

    - `"claude-fable-5-1"`

      Frontier intelligence for ambitious tasks across coding, scientific discovery, and enterprise workflows

    - `"claude-sonnet-5"`

      Efficient model for coding and agents

    - `"claude-fable-5"`

      Next generation of intelligence for the hardest knowledge work and coding problems

    - `"claude-opus-5"`

      Powerful intelligence for long-running agents and coding

    - `"claude-opus-4-8"`

      Powerful intelligence for long-running agents and coding

    - `"claude-opus-4-7"`

      Powerful intelligence for long-running agents and coding

    - `"claude-opus-4-6"`

      Powerful intelligence for long-running agents and coding

    - `"claude-sonnet-4-6"`

      Best combination of speed and intelligence

    - `"claude-haiku-4-5"`

    - `"claude-haiku-4-5-20251001"`

    - `"claude-opus-4-5"`

      **Deprecated**: Will reach end-of-life on January 22, 2027. Please migrate to claude-opus-5-5. Visit https://docs.anthropic.com/en/docs/resources/model-deprecations for more information.

      Powerful intelligence for long-running agents and coding

    - `"claude-opus-4-5-20251101"`

      **Deprecated**: Will reach end-of-life on January 22, 2027. Please migrate to claude-opus-5-5. Visit https://docs.anthropic.com/en/docs/resources/model-deprecations for more information.

      Powerful intelligence for long-running agents and coding

    - `string`

  - `BetaManagedAgentsModelConfigParams object`

    An object that provides additional configuration control over model use.

    - `id: BetaManagedAgentsModel`

      The model that will power your agent.

      See [models](https://docs.anthropic.com/en/docs/models-overview) for additional details and options.

    - `effort: optional "low" or "medium" or "high" or 2 more or BetaManagedAgentsEffortLow or BetaManagedAgentsEffortMedium or 3 more or null`

      How hard Claude works on each inference call. Accepts a bare level string (`"high"`) or `{"type": "high"}`. On create, omitting it resolves the per-model default; on update, omitting it leaves the stored value unchanged.

      - `"low"`

        Low effort. Favors latency over reasoning depth.

      - `"medium"`

        Medium effort. Balances latency and reasoning depth.

      - `"high"`

        High effort. Favors reasoning depth.

      - `"xhigh"`

        Extra-high effort. Not all models accept this level.

      - `"max"`

        Maximum effort. Favors reasoning depth over latency.

      - `BetaManagedAgentsEffortLow object`

        Low effort. Favors latency over reasoning depth.

        - `type: "low"`

      - `BetaManagedAgentsEffortMedium object`

        Medium effort. Balances latency and reasoning depth.

        - `type: "medium"`

      - `BetaManagedAgentsEffortHigh object`

        High effort. Favors reasoning depth.

        - `type: "high"`

      - `BetaManagedAgentsEffortXHigh object`

        Extra-high effort. Not all models accept this level.

        - `type: "xhigh"`

      - `BetaManagedAgentsEffortMax object`

        Maximum effort. Favors reasoning depth over latency.

        - `type: "max"`

    - `inference_geo: optional string or null`

      Geographic region for model inference. When unset, requests fall back to the workspace's `default_inference_geo`. On update, `model` is replaced as a whole object, so omitting `inference_geo` clears it.

    - `speed: optional "standard" or "fast" or null`

      Inference speed mode. `fast` provides significantly faster output token generation at premium pricing. Defaults to `standard`. Not all models support `fast`; invalid combinations are rejected at create time.

      - `"standard"`

      - `"fast"`
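
Since omitting `inference_geo` from a `model` object clears it, one cautious pattern is to start from the current configuration and resend it with only the intended change. This is a minimal sketch; the helper `model_update`, the `current` values, and the region value `"us"` are hypothetical, and it assumes the current configuration has already been retrieved.

```python
def model_update(current, **changes):
    """Hypothetical helper: resend the full model object with changes applied."""
    model = dict(current)  # carry forward id, inference_geo, speed, and effort
    model.update(changes)
    return {"model": model}


# Hypothetical current configuration; "us" is an illustrative region value.
current = {"id": "claude-opus-5-5", "inference_geo": "us", "speed": "standard"}

# This body omits inference_geo, so the stored region would be cleared.
partial = {"model": {"id": "claude-opus-5-5", "effort": "high"}}

# This body raises the effort level and keeps the region.
complete = model_update(current, effort="high")
```

Resending every field also avoids relying on per-field omission rules, which differ: an omitted `effort` is left unchanged while an omitted `inference_geo` is cleared.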

- `multiagent: optional BetaManagedAgentsMultiagentParams or null`

  Multiagent orchestration configuration. Full replacement. Omit to preserve; send `null` to clear.

  - `BetaManagedAgentsMultiagentCoordinatorParams object`

    A coordinator topology: the session's primary thread orchestrates work by spawning session threads, each running an agent drawn from the `agents` roster. We recommend using `multiagent_20261001` instead of `coordinator`.

    - `type: "coordinator"`

    - `agents: array of BetaManagedAgentsMultiagentRosterEntryParams`

      Agents the coordinator may spawn as session threads. 1–20 entries. Each entry is an agent ID string, a versioned reference (an object with `type: "agent"`, `id`, and an optional `version`), `{"type":"self"}` to allow recursive self-invocation, or an `advisor` entry. Entries must reference distinct agents (after resolving `self` and string forms), and at most one entry may be `self`. Referenced agents must exist, must not be archived, and must not themselves have `multiagent` set (depth limit 1).

      - `string`

      - `BetaManagedAgentsAgentParams object`

        Specification for an agent. Provide a specific `version`, or use the short form `agent="agent_id"` for the most recent version.

        - `type: "agent"`

        - `id: string`

          The `agent` ID.

          minLength: 1, maxLength: 128

        - `version: optional number`

          The specific `agent` version to use. Omit to use the latest version. Must be at least 1 if specified.

          format: int32

      - `BetaManagedAgentsMultiagentSelfParams object`

        Sentinel roster entry meaning "the agent that owns this configuration". Resolved server-side to a concrete agent reference.

        - `type: "self"`

      - `BetaManagedAgentsAdvisorParams object`

        Platform advisor roster entry: a model the session's primary thread may consult mid-turn. At most one per roster; the entry occupies the roster name `anthropic.advisor`.

        - `type: "advisor"`

        - `model: string`

          A Claude model ID. The model must be permitted as an advisor for this agent's model.

          minLength: 1, maxLength: 256

  - `BetaManagedAgentsMultiagent20261001Params object`

    Multiagent configuration with three members (`advisor`, `subagents`, and `workflows`), each enabled or disabled independently.

    On update, if the agent's stored `multiagent` also has type `multiagent_20261001`, this configuration is merged into the stored one level by level instead of replacing it. A key that the update omits keeps its stored value. A key sent as `null` takes its default (this also applies on create), so `"workflows": null` enables workflows. An object sent with a `type` other than the stored one replaces the stored object, and the keys it omits take their defaults. A `predefined_agents` list that is sent replaces the stored list.

    Every object that is sent needs its `type`, and an enabled `advisor` needs its `model`. All other validation applies to the merged result.

    - `type: "multiagent_20261001"`

    - `advisor: optional BetaManagedAgentsMultiagentAdvisorParams or null`

      Whether the session's primary thread can consult an advisor model. Defaults to disabled.

      - `BetaManagedAgentsMultiagentAdvisorEnabledParams object`

        The session's primary thread can consult `model` mid-turn.

        - `type: "enabled"`

        - `model: string`

          A Claude model ID. The model must be permitted as an advisor for this agent's model.

          minLength: 1, maxLength: 256

      - `BetaManagedAgentsMultiagentAdvisorDisabledParams object`

        The agent has no advisor.

        - `type: "disabled"`

    - `subagents: optional BetaManagedAgentsMultiagentSubagentsParams or null`

      Whether the agent can spawn session threads. Defaults to enabled.

      - `BetaManagedAgentsMultiagentSubagentsEnabledParams object`

        The agent can spawn session threads. Each thread runs either a predefined agent (a saved agent listed in `predefined_agents`) or an inline agent (an unsaved agent defined when the thread is spawned). If `inline_agents` is disabled, `predefined_agents` must name at least one agent.

        - `type: "enabled"`

        - `inline_agents: optional BetaManagedAgentsMultiagentInlineAgentsParams or null`

          Whether the agent can define inline agents when it spawns session threads. Defaults to enabled.

          - `BetaManagedAgentsMultiagentInlineAgentsEnabledParams object`

            The agent can define inline agents.

            - `type: "enabled"`

          - `BetaManagedAgentsMultiagentInlineAgentsDisabledParams object`

            The agent cannot define inline agents.

            - `type: "disabled"`

        - `predefined_agents: optional array of BetaManagedAgentsMultiagentPredefinedAgentParams or null`

          Predefined agents that this agent can spawn as session threads. At most 20. Defaults to null. Null and an empty list both mean no predefined agents. This list is separate from `workflows.predefined_agents`, and an agent in one list is not added to the other.

          - `string`

          - `BetaManagedAgentsAgentParams object`

            Specification for an agent. Provide a specific `version`, or use the short form `agent="agent_id"` for the most recent version.

          - `BetaManagedAgentsMultiagentSelfParams object`

            Sentinel roster entry meaning "the agent that owns this configuration". Resolved server-side to a concrete agent reference.

      - `BetaManagedAgentsMultiagentSubagentsDisabledParams object`

        The agent cannot spawn session threads.

        - `type: "disabled"`

    - `workflows: optional BetaManagedAgentsMultiagentWorkflowsParams or null`

      Whether the agent can start workflow runs. Defaults to enabled.

      - `BetaManagedAgentsMultiagentWorkflowsEnabledParams object`

        The agent can start workflow runs. Each run follows a plan, which is a program that the agent writes. A plan can use predefined agents (the saved agents in `predefined_agents`) and inline agents (unsaved agents that the plan defines itself). If `inline_agents` is disabled, `predefined_agents` must name at least one agent.

        - `type: "enabled"`

        - `inline_agents: optional BetaManagedAgentsMultiagentInlineAgentsParams or null`

          Whether a run's plan can define inline agents. Defaults to enabled.

        - `predefined_agents: optional array of BetaManagedAgentsMultiagentPredefinedAgentParams or null`

          Predefined agents that a run's plan can use. At most 20. Defaults to null. Null and an empty list both mean no predefined agents. This list is separate from `subagents.predefined_agents`, and an agent in one list is not added to the other.

          - `string`

          - `BetaManagedAgentsAgentParams object`

            Specification for an agent. Provide a specific `version`, or use the short form `agent="agent_id"` for the most recent version.

          - `BetaManagedAgentsMultiagentSelfParams object`

            Sentinel roster entry meaning "the agent that owns this configuration". Resolved server-side to a concrete agent reference.

      - `BetaManagedAgentsMultiagentWorkflowsDisabledParams object`

        The agent cannot start workflow runs.

        - `type: "disabled"`
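
The merge rules for `multiagent_20261001` can be sketched as a recursive merge, which helps predict the result of an update. This is a local model of the documented rules, not the server's implementation. The function `merge`, the `DEFAULTS` table, and the agent IDs are hypothetical, and representing "default" as an absent key is an assumption made for brevity.

```python
import copy

# Defaults as documented for each nullable key.
DEFAULTS = {
    "advisor": {"type": "disabled"},
    "subagents": {"type": "enabled"},
    "workflows": {"type": "enabled"},
    "inline_agents": {"type": "enabled"},
    "predefined_agents": None,
}


def merge(stored, update):
    """Hypothetical model of the level-by-level merge."""
    if stored.get("type") != update["type"]:
        # A different type replaces the stored object. Assumption: keys left
        # absent here stand for their defaults.
        stored = {}
    result = copy.deepcopy(stored)  # omitted keys keep their stored values
    for key, value in update.items():
        if value is None:
            result[key] = copy.deepcopy(DEFAULTS[key])  # null takes the default
        elif isinstance(value, dict):
            result[key] = merge(result.get(key) or {}, value)  # next level down
        else:
            result[key] = copy.deepcopy(value)  # strings and lists replace
    return result


stored = {
    "type": "multiagent_20261001",
    "advisor": {"type": "enabled", "model": "claude-opus-5-5"},
    "subagents": {
        "type": "enabled",
        "inline_agents": {"type": "disabled"},
        "predefined_agents": ["agent_a"],  # hypothetical agent ID
    },
    "workflows": {"type": "disabled"},
}
update = {
    "type": "multiagent_20261001",
    "subagents": {"type": "enabled", "predefined_agents": ["agent_b"]},
    "workflows": None,
}
merged = merge(stored, update)
```

Under this model the advisor is untouched, `subagents.inline_agents` stays disabled, the predefined list becomes `["agent_b"]`, and workflows become enabled.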

- `name: optional string`

  Human-readable name. Must be non-empty. Omit to preserve. Cannot be cleared.

  maxLength: 256

- `skills: optional array of BetaManagedAgentsSkillParams or null`

  Skills available to the agent. Full replacement. Omit to preserve; send an empty array or `null` to clear.

  - `BetaManagedAgentsAnthropicSkillParams object`

    An Anthropic-managed skill.

    - `type: "anthropic"`

    - `skill_id: string`

      Identifier of the Anthropic skill (e.g., "xlsx").

      minLength: 1, maxLength: 64

    - `version: optional string or null`

      Version to pin. Defaults to latest if omitted.

      minLength: 1, maxLength: 64

  - `BetaManagedAgentsCustomSkillParams object`

    A user-created custom skill.

    - `type: "custom"`

    - `skill_id: string`

      Tagged ID of the custom skill (e.g., "skill_01XJ5...").

      minLength: 1, maxLength: 64

    - `version: optional string or null`

      Version to pin. Defaults to latest if omitted.

      minLength: 1, maxLength: 64
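
Because `skills` is a full replacement, adding or pinning one skill means resending the whole list. This minimal sketch assumes the current list has already been retrieved; the helper `with_skill`, the custom skill ID, and the version string are hypothetical.

```python
def with_skill(current, skill):
    """Hypothetical helper: add a skill, or swap in a new entry for it."""
    key = (skill["type"], skill["skill_id"])
    # Keep every other skill, since anything left out would be removed.
    kept = [s for s in current if (s["type"], s["skill_id"]) != key]
    return {"skills": kept + [skill]}


# No version, so this entry defaults to the latest version.
current = [{"type": "anthropic", "skill_id": "xlsx"}]

# Hypothetical custom skill ID and version value.
new_skill = {"type": "custom", "skill_id": "skill_example", "version": "1"}
body = with_skill(current, new_skill)
```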

- `system: optional string or null`

  System prompt. Up to 400,000 bytes of UTF-8 text. Omit to preserve; send an empty string or `null` to clear.
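
The `system` limit is measured in UTF-8 bytes rather than characters, so non-ASCII text reaches it sooner. A minimal sketch of a client-side check, with the hypothetical helper `fits_system_limit`:

```python
MAX_SYSTEM_BYTES = 400_000


def fits_system_limit(prompt):
    """Hypothetical helper: compare the encoded size with the byte limit."""
    return len(prompt.encode("utf-8")) <= MAX_SYSTEM_BYTES


# Both prompts have 300,000 characters, but "é" takes two bytes in UTF-8.
print(fits_system_limit("e" * 300_000))  # True
print(fits_system_limit("é" * 300_000))  # False
```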

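The `tools` schema nests several levels deep, so a concrete value may help when reading it. This minimal sketch requires confirmation for `bash`, restricts `web_fetch` to one domain, and models the "domain or subdomain" rule locally. The domain choice and the helper `host_allowed` are hypothetical, and the matcher is an approximation rather than the server's logic.

```python
from urllib.parse import urlsplit

allowed = ["docs.example.com"]  # hypothetical allowlist of plain hostnames

body = {
    "tools": [
        {
            "type": "agent_toolset_20260401",
            "configs": [
                # Ask for confirmation before each bash call.
                {"name": "bash", "permission_policy": {"type": "always_ask"}},
                {
                    "name": "web_fetch",
                    "allowed_domains": allowed,
                    "url_sources": {
                        # Shorthand for {"type": "none"}.
                        "user_input": "none",
                        # Among server tools, only web_search contributes URLs.
                        "server_tool_results": {
                            "type": "only",
                            "tools": [
                                {"type": "tool_reference", "name": "web_search"}
                            ],
                        },
                    },
                },
            ],
        }
    ]
}


def host_allowed(url, domains):
    """Hypothetical matcher: the host equals a domain or is a subdomain of it."""
    host = urlsplit(url).hostname or ""
    return any(host == d or host.endswith("." + d) for d in domains)


print(host_allowed("https://v2.docs.example.com/a", allowed))  # True
print(host_allowed("https://evildocs.example.com/a", allowed))  # False
```

Matching on `"." + d` keeps a lookalike host such as `evildocs.example.com` from passing a plain suffix check.
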
- `tools: optional array of BetaManagedAgentsAgentToolset20260401Params or BetaManagedAgentsMCPToolsetParams or BetaManagedAgentsCustomToolParams or null`

  Tool configurations available to the agent. Full replacement. Omit to preserve; send an empty array or `null` to clear. Maximum 256 tools across all toolsets.

  - `BetaManagedAgentsAgentToolset20260401Params object`

    Configuration for built-in agent tools. Use this to enable or disable groups of tools available to the agent.

    - `type: "agent_toolset_20260401"`

    - `configs: optional array of BetaManagedAgentsAgentToolConfigParams`

      Per-tool configuration overrides.

      - `BetaManagedAgentsBashToolConfigParams object`

        Configuration override for the bash tool.

        - `type: optional "bash"`

        - `name: "bash"`

          Must be "bash".

        - `enabled: optional boolean or null`

          Whether this tool is enabled and available to Claude. Overrides the `default_config` setting.

        - `permission_policy: optional BetaManagedAgentsAlwaysAllowPolicy or BetaManagedAgentsAlwaysAskPolicy or BetaManagedAgentsAutoPolicy or null`

          Permission policy for this tool. Controls whether tool calls are auto-approved or require confirmation.

          - `BetaManagedAgentsAlwaysAllowPolicy object`

            Tool calls are automatically approved without user confirmation.

            - `type: "always_allow"`

          - `BetaManagedAgentsAlwaysAskPolicy object`

            Tool calls require user confirmation before execution.

            - `type: "always_ask"`

          - `BetaManagedAgentsAutoPolicy object`

            The server decides each tool call individually. Based on the tool, its input, and the session content so far, it allows calls it judges safe and denies calls it judges high-risk. When the server cannot reach a judgment, the call evaluates to ask, or to deny for some causes, such as the organization being out of credits or having reached a spend limit.

            - `type: "auto"`

      - `BetaManagedAgentsEditToolConfigParams object`

        Configuration override for the edit tool.

        - `type: optional "edit"`

        - `name: "edit"`

          Must be "edit".

        - `enabled: optional boolean or null`

          Whether this tool is enabled and available to Claude. Overrides the `default_config` setting.

        - `permission_policy: optional BetaManagedAgentsAlwaysAllowPolicy or BetaManagedAgentsAlwaysAskPolicy or BetaManagedAgentsAutoPolicy or null`

          Permission policy for this tool. Controls whether tool calls are auto-approved or require confirmation.

          - `BetaManagedAgentsAlwaysAllowPolicy object`

            Tool calls are automatically approved without user confirmation.

          - `BetaManagedAgentsAlwaysAskPolicy object`

            Tool calls require user confirmation before execution.

          - `BetaManagedAgentsAutoPolicy object`

            The server decides each tool call individually. Based on the tool, its input, and the session content so far, it allows calls it judges safe and denies calls it judges high-risk. When the server cannot reach a judgment, the call evaluates to ask, or to deny for some causes, such as the organization being out of credits or having reached a spend limit.

      - `BetaManagedAgentsReadToolConfigParams object`

        Configuration override for the read tool.

        - `type: optional "read"`

        - `name: "read"`

          Must be "read".

        - `enabled: optional boolean or null`

          Whether this tool is enabled and available to Claude. Overrides the `default_config` setting.

        - `permission_policy: optional BetaManagedAgentsAlwaysAllowPolicy or BetaManagedAgentsAlwaysAskPolicy or BetaManagedAgentsAutoPolicy or null`

          Permission policy for this tool. Controls whether tool calls are auto-approved or require confirmation.

          - `BetaManagedAgentsAlwaysAllowPolicy object`

            Tool calls are automatically approved without user confirmation.

          - `BetaManagedAgentsAlwaysAskPolicy object`

            Tool calls require user confirmation before execution.

          - `BetaManagedAgentsAutoPolicy object`

            The server decides each tool call individually. Based on the tool, its input, and the session content so far, it allows calls it judges safe and denies calls it judges high-risk. When the server cannot reach a judgment, the call evaluates to ask, or to deny for some causes, such as the organization being out of credits or having reached a spend limit.

      - `BetaManagedAgentsWriteToolConfigParams object`

        Configuration override for the write tool.

        - `type: optional "write"`

        - `name: "write"`

          Must be "write".

        - `enabled: optional boolean or null`

          Whether this tool is enabled and available to Claude. Overrides the `default_config` setting.

        - `permission_policy: optional BetaManagedAgentsAlwaysAllowPolicy or BetaManagedAgentsAlwaysAskPolicy or BetaManagedAgentsAutoPolicy or null`

          Permission policy for this tool. Controls whether tool calls are auto-approved or require confirmation.

          - `BetaManagedAgentsAlwaysAllowPolicy object`

            Tool calls are automatically approved without user confirmation.

          - `BetaManagedAgentsAlwaysAskPolicy object`

            Tool calls require user confirmation before execution.

          - `BetaManagedAgentsAutoPolicy object`

            The server decides each tool call individually. Based on the tool, its input, and the session content so far, it allows calls it judges safe and denies calls it judges high-risk. When the server cannot reach a judgment, the call evaluates to ask, or to deny for some causes, such as the organization being out of credits or having reached a spend limit.

      - `BetaManagedAgentsGlobToolConfigParams object`

        Configuration override for the glob tool.

        - `type: optional "glob"`

        - `name: "glob"`

          Must be "glob".

        - `enabled: optional boolean or null`

          Whether this tool is enabled and available to Claude. Overrides the `default_config` setting.

        - `permission_policy: optional BetaManagedAgentsAlwaysAllowPolicy or BetaManagedAgentsAlwaysAskPolicy or BetaManagedAgentsAutoPolicy or null`

          Permission policy for this tool. Controls whether tool calls are auto-approved or require confirmation.

          - `BetaManagedAgentsAlwaysAllowPolicy object`

            Tool calls are automatically approved without user confirmation.

          - `BetaManagedAgentsAlwaysAskPolicy object`

            Tool calls require user confirmation before execution.

          - `BetaManagedAgentsAutoPolicy object`

            The server decides each tool call individually. Based on the tool, its input, and the session content so far, it allows calls it judges safe and denies calls it judges high-risk. When the server cannot reach a judgment, the call evaluates to ask, or to deny for some causes, such as the organization being out of credits or having reached a spend limit.

      - `BetaManagedAgentsGrepToolConfigParams object`

        Configuration override for the grep tool.

        - `type: optional "grep"`

        - `name: "grep"`

          Must be "grep".

        - `enabled: optional boolean or null`

          Whether this tool is enabled and available to Claude. Overrides the `default_config` setting.

        - `permission_policy: optional BetaManagedAgentsAlwaysAllowPolicy or BetaManagedAgentsAlwaysAskPolicy or BetaManagedAgentsAutoPolicy or null`

          Permission policy for this tool. Controls whether tool calls are auto-approved or require confirmation.

          - `BetaManagedAgentsAlwaysAllowPolicy object`

            Tool calls are automatically approved without user confirmation.

          - `BetaManagedAgentsAlwaysAskPolicy object`

            Tool calls require user confirmation before execution.

          - `BetaManagedAgentsAutoPolicy object`

            The server decides each tool call individually. Based on the tool, its input, and the session content so far, it allows calls it judges safe and denies calls it judges high-risk. When the server cannot reach a judgment, the call evaluates to ask, or to deny for some causes, such as the organization being out of credits or having reached a spend limit.

      - `BetaManagedAgentsWebFetchToolConfigParams object`

        Configuration override for the web_fetch tool.

        - `type: optional "web_fetch"`

        - `name: "web_fetch"`

          Must be "web_fetch".

        - `allowed_domains: optional array of string`

          Only fetch URLs whose host is one of these domains or a subdomain of one. Each entry is a plain hostname like "docs.example.com" (no scheme, port, or path). At most 64 entries; an empty list is rejected (omit the field instead). Cannot be combined with `blocked_domains`.

        - `blocked_domains: optional array of string`

          Never fetch URLs whose host is one of these domains or a subdomain of one. Each entry is a plain hostname like "ads.example.com" (no scheme, port, or path). At most 64 entries; an empty list is rejected (omit the field instead). Cannot be combined with `allowed_domains`.

        - `enabled: optional boolean or null`

          Whether this tool is enabled and available to Claude. Overrides the `default_config` setting.

        - `max_content_tokens: optional number or null`

          Maximum number of tokens of fetched text content to include in context per call. Does not apply to binary content such as PDFs.

          format: int32

        - `permission_policy: optional BetaManagedAgentsAlwaysAllowPolicy or BetaManagedAgentsAlwaysAskPolicy or BetaManagedAgentsAutoPolicy or null`

          Permission policy for this tool. Controls whether tool calls are auto-approved or require confirmation.

          - `BetaManagedAgentsAlwaysAllowPolicy object`

            Tool calls are automatically approved without user confirmation.

          - `BetaManagedAgentsAlwaysAskPolicy object`

            Tool calls require user confirmation before execution.

          - `BetaManagedAgentsAutoPolicy object`

            The server decides each tool call individually. Based on the tool, its input, and the session content so far, it allows calls it judges safe and denies calls it judges high-risk. When the server cannot reach a judgment, the call evaluates to ask, or to deny for some causes, such as the organization being out of credits or having reached a spend limit.

        - `url_sources: optional BetaManagedAgentsWebFetchURLSourcesParams or null`

          Which sources contribute URLs the tool may fetch. Omit to allow every source.

          - `client_tool_results: optional BetaManagedAgentsWebFetchURLSourceToolFilterParams or null`

            Which custom tools' results contribute URLs that may be fetched: `"all"` (the default), `"none"`, or an `only` or `except` list. Each name in a list must be a custom tool in the same `tools` array.

            - `BetaManagedAgentsWebFetchURLSourceShorthand = "all" or "none"`

              String form of a `url_sources` value that has no field other than its type: `"all"` means `{"type": "all"}` and `"none"` means `{"type": "none"}`.

              - `"all"`

              - `"none"`

            - `BetaManagedAgentsWebFetchURLSourceToolFilter = BetaManagedAgentsWebFetchURLSourceAll or BetaManagedAgentsWebFetchURLSourceNone or BetaManagedAgentsWebFetchURLSourceOnly or BetaManagedAgentsWebFetchURLSourceExcept`

              Which tools' results contribute URLs that may be fetched.

              - `BetaManagedAgentsWebFetchURLSourceAll object`

                Every URL from this source may be fetched. This is the default.

                - `type: "all"`

              - `BetaManagedAgentsWebFetchURLSourceNone object`

                This source contributes no URLs that may be fetched.

                - `type: "none"`

              - `BetaManagedAgentsWebFetchURLSourceOnly object`

                Only the named tools' results contribute URLs that may be fetched.

                - `type: "only"`

                - `tools: array of BetaManagedAgentsWebFetchURLSourceToolReference`

                  The tools whose results contribute. Between 1 and 128 entries, each with a unique name. An empty list is rejected; use `"none"` to exclude every tool's results.

                  - `type: "tool_reference"`

                    Must be "tool_reference".

                  - `name: string`

                    Name of the tool. Matched exactly and case-sensitively.

                    minLength: 1, maxLength: 128

              - `BetaManagedAgentsWebFetchURLSourceExcept object`

                Every tool's results contribute URLs that may be fetched, except the named tools' results.

                - `type: "except"`

                - `tools: array of BetaManagedAgentsWebFetchURLSourceToolReference`

                  The tools whose results do not contribute. Between 1 and 128 entries, each with a unique name. An empty list is rejected; use `"all"` to include every tool's results.

                  - `type: "tool_reference"`

                    Must be "tool_reference".

                  - `name: string`

                    Name of the tool. Matched exactly, so the comparison is case-sensitive.

                    minLength: 1, maxLength: 128

          - `server_tool_results: optional BetaManagedAgentsWebFetchURLSourceToolFilterParams or null`

            Which of the `web_search` and `web_fetch` tools' results contribute URLs that may be fetched: `"all"` (the default), `"none"`, or an `only` or `except` list. Each name in a list must be `"web_search"` or `"web_fetch"`.

          - `user_input: optional BetaManagedAgentsWebFetchURLSourceUserInputParams or null`

            Whether URLs in the text of user messages may be fetched: "all" (the default) or "none".

            - `BetaManagedAgentsWebFetchURLSourceShorthand = "all" or "none"`

              String form of a `url_sources` value whose only field is its type: `"all"` means `{"type": "all"}` and `"none"` means `{"type": "none"}`.

            - `BetaManagedAgentsWebFetchURLSourceUserInput = BetaManagedAgentsWebFetchURLSourceAll or BetaManagedAgentsWebFetchURLSourceNone`

              Whether URLs in the text of user messages may be fetched.

              - `BetaManagedAgentsWebFetchURLSourceAll object`

                Every URL from this source may be fetched. This is the default.

              - `BetaManagedAgentsWebFetchURLSourceNone object`

                This source contributes no URLs that may be fetched.

      - `BetaManagedAgentsWebSearchToolConfigParams object`

        Configuration override for the web_search tool.

        - `type: optional "web_search"`

        - `name: "web_search"`

          Must be "web_search".

        - `allowed_domains: optional array of string`

          Only return search results whose host is one of these domains or a subdomain of one. Each entry is a plain hostname like `docs.example.com` (no scheme or port; an optional path suffix is accepted). At most 64 entries; an empty list is rejected (omit the field instead). Cannot be combined with `blocked_domains`.

        - `blocked_domains: optional array of string`

          Never return search results whose host is one of these domains or a subdomain of one. Each entry is a plain hostname like `ads.example.com` (no scheme or port; an optional path suffix is accepted). At most 64 entries; an empty list is rejected (omit the field instead). Cannot be combined with `allowed_domains`.

        - `enabled: optional boolean or null`

          Whether this tool is enabled and available to Claude. Overrides the `default_config` setting.

        - `permission_policy: optional BetaManagedAgentsAlwaysAllowPolicy or BetaManagedAgentsAlwaysAskPolicy or BetaManagedAgentsAutoPolicy or null`

          Permission policy for this tool. Controls whether tool calls are auto-approved or require confirmation.

          - `BetaManagedAgentsAlwaysAllowPolicy object`

            Tool calls are automatically approved without user confirmation.

          - `BetaManagedAgentsAlwaysAskPolicy object`

            Tool calls require user confirmation before execution.

          - `BetaManagedAgentsAutoPolicy object`

            The server decides each tool call individually. Based on the tool, its input, and the session content so far, it judges whether the call is safe to execute or high-risk: a safe call evaluates to allow and a high-risk call evaluates to deny. A call the server cannot reach a judgment on evaluates to ask or, for some causes, to deny (for example, when the organization is out of credits or has reached a spend limit).

        - `user_location: optional BetaManagedAgentsUserLocation or null`

          Approximate user location for search result localization.

          - `type: "approximate"`

            Location precision. Only "approximate" is supported.

          - `city: optional string or null`

            City name.

            minLength: 1, maxLength: 255

          - `country: optional string or null`

            Two-letter ISO 3166-1 country code, uppercase.

            pattern: ^[A-Z]{2}$

          - `region: optional string or null`

            Region or state name.

            minLength: 1, maxLength: 255

          - `timezone: optional string or null`

            IANA timezone identifier, e.g. "America/Los_Angeles".

            minLength: 1, maxLength: 255

    - `default_config: optional BetaManagedAgentsAgentToolsetDefaultConfigParams or null`

      Default configuration applied to all tools in this set.

      - `enabled: optional boolean or null`

        Whether tools are enabled and available to Claude by default. Defaults to true if not specified.

      - `permission_policy: optional BetaManagedAgentsAlwaysAllowPolicy or BetaManagedAgentsAlwaysAskPolicy or BetaManagedAgentsAutoPolicy or null`

        Default permission policy for tools. Controls whether tool calls are auto-approved or require confirmation.

        - `BetaManagedAgentsAlwaysAllowPolicy object`

          Tool calls are automatically approved without user confirmation.

        - `BetaManagedAgentsAlwaysAskPolicy object`

          Tool calls require user confirmation before execution.

        - `BetaManagedAgentsAutoPolicy object`

          The server decides each tool call individually. Based on the tool, its input, and the session content so far, it judges whether the call is safe to execute or high-risk: a safe call evaluates to allow and a high-risk call evaluates to deny. A call the server cannot reach a judgment on evaluates to ask or, for some causes, to deny (for example, when the organization is out of credits or has reached a spend limit).

  - `BetaManagedAgentsMCPToolsetParams object`

    Configuration for tools from an MCP server defined in `mcp_servers`.

    - `type: "mcp_toolset"`

    - `mcp_server_name: string`

      Name of the MCP server. Must match a server name from the `mcp_servers` array. 1-255 characters.

      minLength: 1, maxLength: 255

    - `configs: optional array of BetaManagedAgentsMCPToolConfigParams`

      Per-tool configuration overrides.

      - `name: string`

        Name of the MCP tool to configure. 1-128 characters.

        minLength: 1, maxLength: 128

      - `enabled: optional boolean or null`

        Whether this tool is enabled. Overrides the `default_config` setting.

      - `permission_policy: optional BetaManagedAgentsAlwaysAllowPolicy or BetaManagedAgentsAlwaysAskPolicy or BetaManagedAgentsAutoPolicy or null`

        Permission policy for this tool. Overrides the `default_config` setting.

        - `BetaManagedAgentsAlwaysAllowPolicy object`

          Tool calls are automatically approved without user confirmation.

        - `BetaManagedAgentsAlwaysAskPolicy object`

          Tool calls require user confirmation before execution.

        - `BetaManagedAgentsAutoPolicy object`

          The server decides each tool call individually. Based on the tool, its input, and the session content so far, it judges whether the call is safe to execute or high-risk: a safe call evaluates to allow and a high-risk call evaluates to deny. A call the server cannot reach a judgment on evaluates to ask or, for some causes, to deny (for example, when the organization is out of credits or has reached a spend limit).

    - `default_config: optional BetaManagedAgentsMCPToolsetDefaultConfigParams or null`

      Default configuration for all tools from this server.

      - `enabled: optional boolean or null`

        Whether tools are enabled by default. Defaults to true if not specified.

      - `permission_policy: optional BetaManagedAgentsAlwaysAllowPolicy or BetaManagedAgentsAlwaysAskPolicy or BetaManagedAgentsAutoPolicy or null`

        Default permission policy for tools from this server.

        - `BetaManagedAgentsAlwaysAllowPolicy object`

          Tool calls are automatically approved without user confirmation.

        - `BetaManagedAgentsAlwaysAskPolicy object`

          Tool calls require user confirmation before execution.

        - `BetaManagedAgentsAutoPolicy object`

          The server decides each tool call individually. Based on the tool, its input, and the session content so far, it judges whether the call is safe to execute or high-risk: a safe call evaluates to allow and a high-risk call evaluates to deny. A call the server cannot reach a judgment on evaluates to ask or, for some causes, to deny (for example, when the organization is out of credits or has reached a spend limit).

  - `BetaManagedAgentsCustomToolParams object`

    A custom tool run by the API client rather than by the agent. Calls reach the client as `agent.custom_tool_use` events, and each event tells the client what to do next. The tool's `permission_policy` sets how the server decides each call: it allows the call (`always_allow`), asks for a `user.tool_confirmation` first (`always_ask`), or judges each call and allows it, asks, or denies it (`auto`).

    - `type: "custom"`

    - `description: string`

      Description of what the tool does, shown to the agent to help it decide when to use the tool.

      minLength: 1

    - `input_schema: BetaManagedAgentsCustomToolInputSchema`

      JSON Schema defining the expected input parameters for the tool.

      - `type: "object"`

      - `properties: optional map[unknown] or null`

      - `required: optional array of string or null`

    - `name: string`

      Unique name for the tool. 1-128 characters; letters, digits, underscores, and hyphens.

      minLength: 1, maxLength: 128, pattern: ^[a-zA-Z0-9_-]{1,128}$

    - `permission_policy: optional BetaManagedAgentsAlwaysAllowPolicy or BetaManagedAgentsAlwaysAskPolicy or BetaManagedAgentsAutoPolicy or null`

      Permission policy for this tool, evaluated by the server for each call. The decision is in `evaluated_permission` on the call's `agent.custom_tool_use` event. Defaults to `always_allow`.

      On allow, the client runs the tool and sends `user.custom_tool_result`. On ask, the client first answers with `user.tool_confirmation` naming the event ID and, if it allowed the call, runs the tool and sends `user.custom_tool_result` for the same ID. On deny, the client does not run the tool: the server itself closes the call with an error result, any result the client sends for that ID has no effect, and the agent continues.

      - `BetaManagedAgentsAlwaysAllowPolicy object`

        Tool calls are automatically approved without user confirmation.

      - `BetaManagedAgentsAlwaysAskPolicy object`

        Tool calls require user confirmation before execution.

      - `BetaManagedAgentsAutoPolicy object`

        The server decides each tool call individually. Based on the tool, its input, and the session content so far, it judges whether the call is safe to execute or high-risk: a safe call evaluates to allow and a high-risk call evaluates to deny. A call the server cannot reach a judgment on evaluates to ask or, for some causes, to deny (for example, when the organization is out of credits or has reached a spend limit).

- `version: optional number`

  The agent's current version, used to prevent concurrent overwrites. Obtain this value from a create or retrieve response. Must be at least 1 if specified. When supplied, the request fails if it does not match the server's current version; omit to apply the update unconditionally.

  format: int32
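
The `url_sources` filters accept four shapes, and the two list shapes carry their own limits. A minimal sketch of building them, assuming the request uses the same `client_tool_results` key as the response; the `tool_filter` helper and the `lookup_ticket` tool name are hypothetical.

```python
def tool_filter(kind: str, *names: str) -> dict:
    """Hypothetical helper: build the object form of a tool filter."""
    if kind in ("all", "none"):
        # These shapes have no field other than their type.
        return {"type": kind}
    if kind not in ("only", "except"):
        raise ValueError(f"unknown filter type: {kind}")
    # Lists need 1 to 128 entries with unique, case-sensitive names.
    if not 1 <= len(names) <= 128:
        raise ValueError("expected between 1 and 128 tool names")
    if len(set(names)) != len(names):
        raise ValueError("tool names must be unique")
    if any(not 1 <= len(name) <= 128 for name in names):
        raise ValueError("each tool name must be 1-128 characters")
    return {
        "type": kind,
        "tools": [{"type": "tool_reference", "name": name} for name in names],
    }


url_sources = {
    # Assumption: same key as in the response; "lookup_ticket" is hypothetical.
    "client_tool_results": tool_filter("only", "lookup_ticket"),
    # Names here must be "web_search" or "web_fetch".
    "server_tool_results": tool_filter("except", "web_fetch"),
    # Shorthand string, equivalent to {"type": "none"}.
    "user_input": "none",
}
```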
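
A `web_search` override takes either `allowed_domains` or `blocked_domains`, never both, and an empty list must be omitted rather than sent. One way to enforce that on the client is sketched here; the `web_search_config` helper and all values are hypothetical, and the toolset's `type` string is assumed to match the one in the response.

```python
import re


def web_search_config(allowed=(), blocked=(), country=None) -> dict:
    """Hypothetical helper: build a web_search configuration override."""
    if allowed and blocked:
        raise ValueError("allowed_domains and blocked_domains cannot be combined")
    config = {"name": "web_search", "enabled": True}
    for key, domains in (("allowed_domains", allowed), ("blocked_domains", blocked)):
        if len(domains) > 64:
            raise ValueError(f"{key} accepts at most 64 entries")
        if domains:  # An empty list is rejected, so leave the field out.
            config[key] = list(domains)
    if country is not None:
        # Two uppercase letters, per the documented pattern.
        if not re.fullmatch(r"[A-Z]{2}", country):
            raise ValueError("country must be a two-letter uppercase code")
        config["user_location"] = {"type": "approximate", "country": country}
    return config


toolset = {
    "type": "agent_toolset_20260401",  # Assumption: same string as the response.
    "default_config": {"permission_policy": {"type": "always_ask"}},
    "configs": [web_search_config(allowed=["docs.example.com"], country="US")],
}
```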
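
In an MCP toolset, entries in `configs` override `default_config`, and `enabled` defaults to true. A rough model of that precedence; the server and tool names and the `is_enabled` helper are hypothetical.

```python
mcp_toolset = {
    "type": "mcp_toolset",
    "mcp_server_name": "tracker",  # Hypothetical; must match an mcp_servers entry.
    "default_config": {"enabled": False},
    "configs": [
        # Hypothetical tool names.
        {"name": "list_issues", "enabled": True},
        {"name": "close_issue", "permission_policy": {"type": "always_ask"}},
    ],
}


def is_enabled(toolset: dict, tool_name: str) -> bool:
    """Hypothetical helper: per-tool value, then the default, then True."""
    for config in toolset.get("configs", []):
        if config["name"] == tool_name and "enabled" in config:
            return config["enabled"]
    return toolset.get("default_config", {}).get("enabled", True)
```

Disabling tools by default and enabling them one by one, as this fragment does, makes `configs` act as an allowlist.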
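
For a custom tool, the client's next action depends on `evaluated_permission`. This sketch pairs a tool definition with the order of client steps for each decision, assuming the field holds the strings `"allow"`, `"ask"`, and `"deny"`; the tool, the `client_steps` helper, and the `run_tool` label are hypothetical, and event payloads are not modeled.

```python
custom_tool = {
    "type": "custom",
    "name": "lookup_ticket",  # Hypothetical tool.
    "description": "Look up a support ticket by its identifier.",
    "input_schema": {
        "type": "object",
        "properties": {"ticket_id": {"type": "string"}},
        "required": ["ticket_id"],
    },
    "permission_policy": {"type": "auto"},
}


def client_steps(evaluated_permission: str, user_allows: bool = False) -> list:
    """Hypothetical helper: ordered steps for one agent.custom_tool_use event."""
    run = ["run_tool", "user.custom_tool_result"]
    # Assumption: the decision is one of these three strings.
    if evaluated_permission == "allow":
        return run
    if evaluated_permission == "ask":
        # Confirm first; run the tool only if the call was allowed.
        return ["user.tool_confirmation"] + (run if user_allows else [])
    if evaluated_permission == "deny":
        # The server closes the call itself, so the client does nothing.
        return []
    raise ValueError(f"unexpected decision: {evaluated_permission}")
```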
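
Sending `version` makes the update conditional on no one else having changed the agent. A minimal sketch of building such a request with the standard library, using the `https://api.anthropic.com` base URL, `x-api-key` authentication, and the `system` body field; the helper name, agent ID, and key are hypothetical placeholders.

```python
import json
import urllib.parse
import urllib.request

BASE_URL = "https://api.anthropic.com"


def build_update(agent_id, changes, api_key, version=None):
    """Hypothetical helper: build (but do not send) an update request."""
    body = dict(changes)
    if version is not None:
        if version < 1:
            raise ValueError("version must be at least 1")
        # The server fails the request if this is not the current version.
        body["version"] = version
    return urllib.request.Request(
        f"{BASE_URL}/v1/agents/{urllib.parse.quote(agent_id, safe='')}",
        data=json.dumps(body).encode("utf-8"),
        headers={
            "content-type": "application/json",
            "x-api-key": api_key,  # API key authentication.
            "anthropic-version": "2026-10-21",
            "anthropic-beta": "managed-agents-2026-04-01",
        },
        method="POST",
    )


# Placeholder values.
request = build_update("agent_example", {"system": "Be concise."}, "my-key", version=3)
```

Pass `request` to `urllib.request.urlopen` to send it. If it fails on a version mismatch, a reasonable recovery is to retrieve the agent again, reapply the change, and retry with the new version.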

## Returns
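
The returned `multiagent` field is null or one of two shapes, and each lists spawnable saved agents in a different place. A sketch of reading either shape from a parsed response; the `spawnable_agents` helper and the sample IDs are hypothetical.

```python
def spawnable_agents(agent: dict) -> list:
    """Hypothetical helper: (id, version) of saved agents usable as session threads."""
    multiagent = agent["multiagent"]
    if multiagent is None:
        return []  # Single-threaded agent.
    if multiagent["type"] == "coordinator":
        # The roster can also hold advisor entries, which have no id or version.
        refs = [entry for entry in multiagent["agents"] if entry["type"] == "agent"]
    elif multiagent["type"] == "multiagent_20261001":
        subagents = multiagent["subagents"]
        enabled = subagents["type"] == "enabled"
        refs = subagents["predefined_agents"] if enabled else []
    else:
        raise ValueError(f"unexpected multiagent type: {multiagent['type']}")
    return [(ref["id"], ref["version"]) for ref in refs]


# Hypothetical partial response.
sample = {
    "multiagent": {
        "type": "coordinator",
        "agents": [
            {"type": "agent", "id": "agent_example", "version": 2},
            {"type": "advisor", "model": "claude-opus-5-5"},
        ],
    }
}
```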
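
In the response, the `web_fetch` tool's `url_sources` always uses the object form, and null at either level allows the source. A client-side sketch of interpreting a returned tool filter; the `contributes_urls` helper is hypothetical and is not the server's implementation.

```python
def contributes_urls(url_sources, source: str, tool_name: str) -> bool:
    """Hypothetical helper: may URLs from tool_name's results be fetched?

    source is "client_tool_results" or "server_tool_results".
    """
    if url_sources is None or url_sources[source] is None:
        return True  # Not set, so the source is allowed.
    tool_filter = url_sources[source]
    if tool_filter["type"] in ("all", "none"):
        return tool_filter["type"] == "all"
    # Names are compared exactly, so the check is case-sensitive.
    listed = any(tool["name"] == tool_name for tool in tool_filter["tools"])
    return listed if tool_filter["type"] == "only" else not listed
```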

- `BetaManagedAgentsAgent object`

  A Managed Agents `agent`.

  - `type: "agent"`

  - `id: string`

  - `archived_at: string or null`

    When the agent was archived. Null if not archived.

    format: date-time

  - `created_at: string`

    A timestamp in RFC 3339 format.

    format: date-time

  - `description: string or null`

  - `execution_identity: BetaManagedAgentsExecutionIdentity`

    Execution principal for runs of this agent. Always present; `{"type": "service_account"}` when runs carry no customer-named principal.

    - `BetaManagedAgentsAWSRoleExecutionIdentity object`

      An AWS IAM role principal as returned in API responses.

      - `type: "aws_role"`

      - `role_arn: string`

        The IAM role's ARN.

    - `BetaManagedAgentsServiceAccountExecutionIdentity object`

      The Anthropic-managed service account as returned in API responses.

      - `type: "service_account"`

  - `mcp_servers: array of BetaManagedAgentsMCPServerURLDefinition`

    - `type: "url"`

    - `name: string`

    - `url: string`

  - `metadata: map[string]`

  - `model: BetaManagedAgentsModelConfig`

    Model identifier and configuration.

    - `id: BetaManagedAgentsModel`

      The model that will power your agent.

      See [models](https://docs.anthropic.com/en/docs/models-overview) for additional details and options.

      - `"claude-opus-5-6"`

        Powerful intelligence for coding, knowledge work, and long-running agents

      - `"claude-sonnet-5-6"`

        Efficient model for coding and agents

      - `"claude-fable-5-2"`

        Built for the most ambitious work in coding, enterprise workflows, and the sciences

      - `"claude-haiku-5-5"`

        Fastest model for high-volume, real-time tasks

      - `"claude-sonnet-5-5"`

        Efficient model for coding and agents

      - `"claude-opus-5-5"`

        Powerful intelligence for coding, knowledge work, and long-running agents

      - `"claude-fable-5-1"`

        Frontier intelligence for ambitious tasks across coding, scientific discovery, and enterprise workflows

      - `"claude-sonnet-5"`

        Efficient model for coding and agents

      - `"claude-fable-5"`

        Next generation of intelligence for the hardest knowledge work and coding problems

      - `"claude-opus-5"`

        Powerful intelligence for long-running agents and coding

      - `"claude-opus-4-8"`

        Powerful intelligence for long-running agents and coding

      - `"claude-opus-4-7"`

        Powerful intelligence for long-running agents and coding

      - `"claude-opus-4-6"`

        Powerful intelligence for long-running agents and coding

      - `"claude-sonnet-4-6"`

        Best combination of speed and intelligence

      - `"claude-haiku-4-5"`

      - `"claude-haiku-4-5-20251001"`

      - `"claude-opus-4-5"`

        **Deprecated**: Will reach end-of-life on January 22, 2027. Please migrate to claude-opus-5-5. Visit https://docs.anthropic.com/en/docs/resources/model-deprecations for more information.

        Powerful intelligence for long-running agents and coding

      - `"claude-opus-4-5-20251101"`

        **Deprecated**: Will reach end-of-life on January 22, 2027. Please migrate to claude-opus-5-5. Visit https://docs.anthropic.com/en/docs/resources/model-deprecations for more information.

        Powerful intelligence for long-running agents and coding

      - `string`

    - `effort: optional BetaManagedAgentsEffortLow or BetaManagedAgentsEffortMedium or BetaManagedAgentsEffortHigh or 2 more`

      How hard Claude works on each inference call. One of `low`, `medium`, `high`, `xhigh`, `max`. Always present; resolved to the per-model default at save time when not supplied.

      - `BetaManagedAgentsEffortLow object`

        Low effort. Favors latency over reasoning depth.

        - `type: "low"`

      - `BetaManagedAgentsEffortMedium object`

        Medium effort. Balances latency and reasoning depth.

        - `type: "medium"`

      - `BetaManagedAgentsEffortHigh object`

        High effort. Favors reasoning depth.

        - `type: "high"`

      - `BetaManagedAgentsEffortXHigh object`

        Extra-high effort. Not all models accept this level.

        - `type: "xhigh"`

      - `BetaManagedAgentsEffortMax object`

        Maximum effort. Favors reasoning depth over latency.

        - `type: "max"`

    - `inference_geo: optional string`

      Geographic region for model inference. When unset, requests fall back to the workspace's `default_inference_geo`.

    - `speed: optional "standard" or "fast"`

      Inference speed mode. `fast` provides significantly faster output token generation at premium pricing. Defaults to `standard`. Not all models support `fast`; invalid combinations are rejected at create time.

      - `"standard"`

      - `"fast"`

  - `multiagent: BetaManagedAgentsMultiagent or null`

    Multiagent orchestration configuration. Null when the agent is single-threaded.

    - `BetaManagedAgentsMultiagentCoordinator object`

      Resolved coordinator topology with a concrete agent roster.

      - `type: "coordinator"`

      - `agents: array of BetaManagedAgentsAgentReference or BetaManagedAgentsAdvisor`

        Agents the coordinator may spawn as session threads, each resolved to a specific version.

        - `BetaManagedAgentsAgentReference object`

          A resolved agent reference with a concrete version.

          - `type: "agent"`

          - `id: string`

          - `version: number`

            format: int32

        - `BetaManagedAgentsAdvisor object`

          Platform advisor roster entry: a model the session's primary thread may consult mid-turn.

          - `type: "advisor"`

          - `model: string`

            The advisor model ID.

    - `BetaManagedAgentsMultiagent20261001 object`

      Resolved multiagent configuration with three members (`advisor`, `subagents`, and `workflows`), each enabled or disabled independently.

      - `type: "multiagent_20261001"`

      - `advisor: BetaManagedAgentsMultiagentAdvisor`

        Whether the session's primary thread can consult an advisor model.

        - `BetaManagedAgentsMultiagentAdvisorEnabled object`

          The session's primary thread can consult `model` mid-turn.

          - `type: "enabled"`

          - `model: string`

            The advisor model ID.

        - `BetaManagedAgentsMultiagentAdvisorDisabled object`

          The agent has no advisor.

          - `type: "disabled"`

      - `subagents: BetaManagedAgentsMultiagentSubagents`

        Whether the agent can spawn session threads.

        - `BetaManagedAgentsMultiagentSubagentsEnabled object`

          The agent can spawn session threads.

          - `type: "enabled"`

          - `inline_agents: BetaManagedAgentsMultiagentInlineAgents`

            Whether the agent can define inline agents, which are not saved, when it spawns session threads.

            - `BetaManagedAgentsMultiagentInlineAgentsEnabled object`

              The agent can define inline agents.

              - `type: "enabled"`

            - `BetaManagedAgentsMultiagentInlineAgentsDisabled object`

              The agent cannot define inline agents.

              - `type: "disabled"`

          - `predefined_agents: array of BetaManagedAgentsAgentReference`

            Saved agents that this agent can spawn as session threads, each resolved to a specific version.

            - `type: "agent"`

            - `id: string`

            - `version: number`

              format: int32

        - `BetaManagedAgentsMultiagentSubagentsDisabled object`

          The agent cannot spawn session threads.

          - `type: "disabled"`

      - `workflows: BetaManagedAgentsMultiagentWorkflows`

        Whether the agent can start workflow runs.

        - `BetaManagedAgentsMultiagentWorkflowsEnabled object`

          The agent can start workflow runs.

          - `type: "enabled"`

          - `inline_agents: BetaManagedAgentsMultiagentInlineAgents`

            Whether a run's plan can define inline agents, which are not saved.

          - `predefined_agents: array of BetaManagedAgentsAgentReference`

            Saved agents that a run's plan can use, each resolved to a specific version.

            - `type: "agent"`

            - `id: string`

            - `version: number`

              format: int32

        - `BetaManagedAgentsMultiagentWorkflowsDisabled object`

          The agent cannot start workflow runs.

          - `type: "disabled"`

  - `name: string`

  - `skills: array of BetaManagedAgentsAnthropicSkill or BetaManagedAgentsCustomSkill`

    - `BetaManagedAgentsAnthropicSkill object`

      A resolved Anthropic-managed skill.

      - `type: "anthropic"`

      - `skill_id: string`

      - `version: string`

    - `BetaManagedAgentsCustomSkill object`

      A resolved user-created custom skill.

      - `type: "custom"`

      - `skill_id: string`

      - `version: string`

  - `system: string or null`

  - `tools: array of BetaManagedAgentsAgentToolset20260401 or BetaManagedAgentsMCPToolset or BetaManagedAgentsCustomTool`

    - `BetaManagedAgentsAgentToolset20260401 object`

      - `type: "agent_toolset_20260401"`

      - `configs: array of BetaManagedAgentsAgentToolConfig`

        - `BetaManagedAgentsBashToolConfig object`

          Configuration for the bash tool.

          - `type: "bash"`

          - `enabled: boolean`

          - `name: "bash"`

          - `permission_policy: BetaManagedAgentsAlwaysAllowPolicy or BetaManagedAgentsAlwaysAskPolicy or BetaManagedAgentsAutoPolicy`

            Permission policy for tool execution.

            - `BetaManagedAgentsAlwaysAllowPolicy object`

              Tool calls are automatically approved without user confirmation.

              - `type: "always_allow"`

            - `BetaManagedAgentsAlwaysAskPolicy object`

              Tool calls require user confirmation before execution.

              - `type: "always_ask"`

            - `BetaManagedAgentsAutoPolicy object`

              The server decides each tool call individually. Based on the tool, its input, and the session content so far, it judges whether the call is safe to execute or high-risk: a safe call evaluates to allow and a high-risk call evaluates to deny. A call the server cannot reach a judgment on evaluates to ask or, for some causes, to deny (for example, when the organization is out of credits or has reached a spend limit).

              - `type: "auto"`

        - `BetaManagedAgentsEditToolConfig object`

          Configuration for the edit tool.

          - `type: "edit"`

          - `enabled: boolean`

          - `name: "edit"`

          - `permission_policy: BetaManagedAgentsAlwaysAllowPolicy or BetaManagedAgentsAlwaysAskPolicy or BetaManagedAgentsAutoPolicy`

            Permission policy for tool execution.

            - `BetaManagedAgentsAlwaysAllowPolicy object`

              Tool calls are automatically approved without user confirmation.

            - `BetaManagedAgentsAlwaysAskPolicy object`

              Tool calls require user confirmation before execution.

            - `BetaManagedAgentsAutoPolicy object`

              The server decides each tool call individually. Based on the tool, its input, and the session content so far, it judges whether the call is safe to execute or high-risk: a safe call evaluates to allow and a high-risk call evaluates to deny. A call the server cannot reach a judgment on evaluates to ask or, for some causes, to deny (for example, when the organization is out of credits or has reached a spend limit).

        - `BetaManagedAgentsReadToolConfig object`

          Configuration for the read tool.

          - `type: "read"`

          - `enabled: boolean`

          - `name: "read"`

          - `permission_policy: BetaManagedAgentsAlwaysAllowPolicy or BetaManagedAgentsAlwaysAskPolicy or BetaManagedAgentsAutoPolicy`

            Permission policy for tool execution.

            - `BetaManagedAgentsAlwaysAllowPolicy object`

              Tool calls are automatically approved without user confirmation.

            - `BetaManagedAgentsAlwaysAskPolicy object`

              Tool calls require user confirmation before execution.

            - `BetaManagedAgentsAutoPolicy object`

              The server decides each tool call individually. Based on the tool, its input, and the session content so far, it judges whether the call is safe to execute or high-risk: a safe call evaluates to allow and a high-risk call evaluates to deny. A call the server cannot reach a judgment on evaluates to ask or, for some causes, to deny (for example, when the organization is out of credits or has reached a spend limit).

        - `BetaManagedAgentsWriteToolConfig object`

          Configuration for the write tool.

          - `type: "write"`

          - `enabled: boolean`

          - `name: "write"`

          - `permission_policy: BetaManagedAgentsAlwaysAllowPolicy or BetaManagedAgentsAlwaysAskPolicy or BetaManagedAgentsAutoPolicy`

            Permission policy for tool execution.

            - `BetaManagedAgentsAlwaysAllowPolicy object`

              Tool calls are automatically approved without user confirmation.

            - `BetaManagedAgentsAlwaysAskPolicy object`

              Tool calls require user confirmation before execution.

            - `BetaManagedAgentsAutoPolicy object`

              The server decides each tool call individually. Based on the tool, its input, and the session content so far, it judges whether the call is safe to execute or high-risk: a safe call evaluates to allow and a high-risk call evaluates to deny. A call the server cannot reach a judgment on evaluates to ask or, for some causes, to deny (for example, when the organization is out of credits or has reached a spend limit).

        - `BetaManagedAgentsGlobToolConfig object`

          Configuration for the glob tool.

          - `type: "glob"`

          - `enabled: boolean`

          - `name: "glob"`

          - `permission_policy: BetaManagedAgentsAlwaysAllowPolicy or BetaManagedAgentsAlwaysAskPolicy or BetaManagedAgentsAutoPolicy`

            Permission policy for tool execution.

            - `BetaManagedAgentsAlwaysAllowPolicy object`

              Tool calls are automatically approved without user confirmation.

            - `BetaManagedAgentsAlwaysAskPolicy object`

              Tool calls require user confirmation before execution.

            - `BetaManagedAgentsAutoPolicy object`

              The server decides each tool call individually. Based on the tool, its input, and the session content so far, it judges whether the call is safe to execute or high-risk: a safe call evaluates to allow and a high-risk call evaluates to deny. A call the server cannot reach a judgment on evaluates to ask or, for some causes, to deny (for example, when the organization is out of credits or has reached a spend limit).

        - `BetaManagedAgentsGrepToolConfig object`

          Configuration for the grep tool.

          - `type: "grep"`

          - `enabled: boolean`

          - `name: "grep"`

          - `permission_policy: BetaManagedAgentsAlwaysAllowPolicy or BetaManagedAgentsAlwaysAskPolicy or BetaManagedAgentsAutoPolicy`

            Permission policy for tool execution.

            - `BetaManagedAgentsAlwaysAllowPolicy object`

              Tool calls are automatically approved without user confirmation.

            - `BetaManagedAgentsAlwaysAskPolicy object`

              Tool calls require user confirmation before execution.

            - `BetaManagedAgentsAutoPolicy object`

              The server decides each tool call individually. Based on the tool, its input, and the session content so far, it judges whether the call is safe to execute or high-risk: a safe call evaluates to allow and a high-risk call evaluates to deny. A call the server cannot reach a judgment on evaluates to ask or, for some causes, to deny (for example, when the organization is out of credits or has reached a spend limit).

        - `BetaManagedAgentsWebFetchToolConfig object`

          Configuration for the web_fetch tool.

          - `type: "web_fetch"`

          - `enabled: boolean`

          - `name: "web_fetch"`

          - `permission_policy: BetaManagedAgentsAlwaysAllowPolicy or BetaManagedAgentsAlwaysAskPolicy or BetaManagedAgentsAutoPolicy`

            Permission policy for tool execution.

            - `BetaManagedAgentsAlwaysAllowPolicy object`

              Tool calls are automatically approved without user confirmation.

            - `BetaManagedAgentsAlwaysAskPolicy object`

              Tool calls require user confirmation before execution.

            - `BetaManagedAgentsAutoPolicy object`

              The server decides each tool call individually. Based on the tool, its input, and the session content so far, it judges whether the call is safe to execute or high-risk: a safe call evaluates to allow and a high-risk call evaluates to deny. A call the server cannot reach a judgment on evaluates to ask or, for some causes, to deny (for example, when the organization is out of credits or has reached a spend limit).

          - `url_sources: BetaManagedAgentsWebFetchURLSources or null`

            Which sources contribute URLs the tool may fetch, always in the object form. Null when not set, which allows every source.

            - `client_tool_results: BetaManagedAgentsWebFetchURLSourceToolFilter or null`

              Which custom tools' results contribute URLs that may be fetched. Null when not set, which allows every custom tool's results.

              - `BetaManagedAgentsWebFetchURLSourceAll object`

                Every URL from this source may be fetched. This is the default.

                - `type: "all"`

              - `BetaManagedAgentsWebFetchURLSourceNone object`

                This source contributes no URLs that may be fetched.

                - `type: "none"`

              - `BetaManagedAgentsWebFetchURLSourceOnly object`

                Only the named tools' results contribute URLs that may be fetched.

                - `type: "only"`

                - `tools: array of BetaManagedAgentsWebFetchURLSourceToolReference`

                  The tools whose results contribute. Between 1 and 128 entries, each with a unique name. An empty list is rejected; use `"none"` to exclude every tool's results.

                  - `type: "tool_reference"`

                    Must be "tool_reference".

                  - `name: string`

                    Name of the tool. Matched exactly, so the comparison is case-sensitive.

                    minLength: 1, maxLength: 128

              - `BetaManagedAgentsWebFetchURLSourceExcept object`

                Every tool's results contribute URLs that may be fetched, except the named tools' results.

                - `type: "except"`

                - `tools: array of BetaManagedAgentsWebFetchURLSourceToolReference`

                  The tools whose results do not contribute. Between 1 and 128 entries, each with a unique name. An empty list is rejected; use `"all"` to include every tool's results.

                  - `type: "tool_reference"`

                    Must be "tool_reference".

                  - `name: string`

                    Name of the tool. Matched exactly, so the comparison is case-sensitive.

                    minLength: 1, maxLength: 128

            - `server_tool_results: BetaManagedAgentsWebFetchURLSourceToolFilter or null`

              Which of the `web_search` and `web_fetch` tools' results contribute URLs that may be fetched. Null when not set, which allows both.

            - `user_input: BetaManagedAgentsWebFetchURLSourceUserInput or null`

              Whether URLs in the text of user messages may be fetched. Null when not set, which allows them.

              - `BetaManagedAgentsWebFetchURLSourceAll object`

                Every URL from this source may be fetched. This is the default.

              - `BetaManagedAgentsWebFetchURLSourceNone object`

                This source contributes no URLs that may be fetched.

          - `allowed_domains: optional array of string`

          - `blocked_domains: optional array of string`

          - `max_content_tokens: optional number or null`

            format: int32

        - `BetaManagedAgentsWebSearchToolConfig object`

          Configuration for the web_search tool.

          - `type: "web_search"`

          - `enabled: boolean`

          - `name: "web_search"`

          - `permission_policy: BetaManagedAgentsAlwaysAllowPolicy or BetaManagedAgentsAlwaysAskPolicy or BetaManagedAgentsAutoPolicy`

            Permission policy for tool execution.

            - `BetaManagedAgentsAlwaysAllowPolicy object`

              Tool calls are automatically approved without user confirmation.

            - `BetaManagedAgentsAlwaysAskPolicy object`

              Tool calls require user confirmation before execution.

            - `BetaManagedAgentsAutoPolicy object`

              The server decides each tool call individually. Based on the tool, its input, and the session content so far, it allows calls it judges safe to execute and denies calls it judges high-risk. When the server cannot reach a judgment, the call evaluates to ask or, for some causes, to deny (for example, when the organization is out of credits or has reached a spend limit).

          - `allowed_domains: optional array of string`

          - `blocked_domains: optional array of string`

          - `user_location: optional BetaManagedAgentsUserLocation or null`

            Approximate user location for search result localization.

            - `type: "approximate"`

              Location precision. Only "approximate" is supported.

            - `city: optional string or null`

              City name.

              minLength: 1, maxLength: 255

            - `country: optional string or null`

              Two-letter ISO 3166-1 country code, uppercase.

              pattern: ^[A-Z]{2}$

            - `region: optional string or null`

              Region or state name.

              minLength: 1, maxLength: 255

            - `timezone: optional string or null`

              IANA timezone identifier, e.g. "America/Los_Angeles".

              minLength: 1, maxLength: 255

      - `default_config: BetaManagedAgentsAgentToolsetDefaultConfig`

        Resolved default configuration for agent tools.

        - `enabled: boolean`

        - `permission_policy: BetaManagedAgentsAlwaysAllowPolicy or BetaManagedAgentsAlwaysAskPolicy or BetaManagedAgentsAutoPolicy`

          Permission policy for tool execution.

          - `BetaManagedAgentsAlwaysAllowPolicy object`

            Tool calls are automatically approved without user confirmation.

          - `BetaManagedAgentsAlwaysAskPolicy object`

            Tool calls require user confirmation before execution.

          - `BetaManagedAgentsAutoPolicy object`

            The server decides each tool call individually. Based on the tool, its input, and the session content so far, it allows calls it judges safe to execute and denies calls it judges high-risk. When the server cannot reach a judgment, the call evaluates to ask or, for some causes, to deny (for example, when the organization is out of credits or has reached a spend limit).

    - `BetaManagedAgentsMCPToolset object`

      - `type: "mcp_toolset"`

      - `configs: array of BetaManagedAgentsMCPToolConfig`

        - `enabled: boolean`

        - `name: string`

        - `permission_policy: BetaManagedAgentsAlwaysAllowPolicy or BetaManagedAgentsAlwaysAskPolicy or BetaManagedAgentsAutoPolicy`

          Permission policy for tool execution.

          - `BetaManagedAgentsAlwaysAllowPolicy object`

            Tool calls are automatically approved without user confirmation.

          - `BetaManagedAgentsAlwaysAskPolicy object`

            Tool calls require user confirmation before execution.

          - `BetaManagedAgentsAutoPolicy object`

            The server decides each tool call individually. Based on the tool, its input, and the session content so far, it allows calls it judges safe to execute and denies calls it judges high-risk. When the server cannot reach a judgment, the call evaluates to ask or, for some causes, to deny (for example, when the organization is out of credits or has reached a spend limit).

      - `default_config: BetaManagedAgentsMCPToolsetDefaultConfig`

        Resolved default configuration for all tools from an MCP server.

        - `enabled: boolean`

        - `permission_policy: BetaManagedAgentsAlwaysAllowPolicy or BetaManagedAgentsAlwaysAskPolicy or BetaManagedAgentsAutoPolicy`

          Permission policy for tool execution.

          - `BetaManagedAgentsAlwaysAllowPolicy object`

            Tool calls are automatically approved without user confirmation.

          - `BetaManagedAgentsAlwaysAskPolicy object`

            Tool calls require user confirmation before execution.

          - `BetaManagedAgentsAutoPolicy object`

            The server decides each tool call individually. Based on the tool, its input, and the session content so far, it allows calls it judges safe to execute and denies calls it judges high-risk. When the server cannot reach a judgment, the call evaluates to ask or, for some causes, to deny (for example, when the organization is out of credits or has reached a spend limit).

      - `mcp_server_name: string`

    - `BetaManagedAgentsCustomTool object`

      A custom tool as returned in API responses.

      - `type: "custom"`

      - `description: string`

      - `input_schema: BetaManagedAgentsCustomToolInputSchema`

        JSON Schema for custom tool input parameters.

        - `type: "object"`

        - `properties: optional map[unknown] or null`

        - `required: optional array of string or null`

      - `name: string`

      - `permission_policy: optional BetaManagedAgentsAlwaysAllowPolicy or BetaManagedAgentsAlwaysAskPolicy or BetaManagedAgentsAutoPolicy`

        Permission policy for this tool. May be absent when none was set, in which case the tool is treated as always_allow.

        - `BetaManagedAgentsAlwaysAllowPolicy object`

          Tool calls are automatically approved without user confirmation.

        - `BetaManagedAgentsAlwaysAskPolicy object`

          Tool calls require user confirmation before execution.

        - `BetaManagedAgentsAutoPolicy object`

          The server decides each tool call individually. Based on the tool, its input, and the session content so far, it allows calls it judges safe to execute and denies calls it judges high-risk. When the server cannot reach a judgment, the call evaluates to ask or, for some causes, to deny (for example, when the organization is out of credits or has reached a spend limit).

  - `updated_at: string`

    A timestamp in RFC 3339 format.

    format: date-time

  - `version: number`

    The agent's current version. Starts at 1 and increments when the agent is modified.

    format: int32
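
The schema above places limits on the `except` URL source filter (1 to 128 unique, case-sensitive tool names) and on `user_location` (a two-letter uppercase country code). The following is a minimal sketch of checking those limits locally while building each object. The helpers `build_except_filter` and `build_user_location` are hypothetical, not part of any SDK, and the restriction of tool names to letters, digits, `_`, and `-` is an assumption made only to avoid JSON escaping.

```bash
# Hypothetical helper: prints an "except" filter for the given tool names.
build_except_filter() {
  local name seen=" " entries=""

  # The list must hold between 1 and 128 entries.
  if [ "$#" -lt 1 ] || [ "$#" -gt 128 ]; then
    echo "expected 1 to 128 tool names, got $#" >&2
    return 1
  fi

  for name in "$@"; do
    # Length 1 to 128 comes from the schema. The character set is an
    # assumption that lets this sketch skip JSON escaping.
    if ! printf '%s\n' "$name" | LC_ALL=C grep -Eq '^[A-Za-z0-9_-]{1,128}$'; then
      echo "invalid tool name: $name" >&2
      return 1
    fi

    # Reject duplicates. The comparison is case-sensitive.
    case "$seen" in
      *" $name "*)
        echo "duplicate tool name: $name" >&2
        return 1
        ;;
    esac
    seen="$seen$name "

    entries="$entries${entries:+,}{\"type\":\"tool_reference\",\"name\":\"$name\"}"
  done

  printf '{"type":"except","tools":[%s]}\n' "$entries"
}

# Hypothetical helper: prints a user_location with a country and timezone.
build_user_location() {
  local country="$1" timezone="$2"

  # Same pattern as the schema: ^[A-Z]{2}$
  if ! printf '%s\n' "$country" | LC_ALL=C grep -Eq '^[A-Z]{2}$'; then
    echo "country must be two uppercase letters: $country" >&2
    return 1
  fi

  # Length 1 to 255. Assumes the identifier needs no JSON escaping.
  if [ "${#timezone}" -lt 1 ] || [ "${#timezone}" -gt 255 ]; then
    echo "timezone must be 1 to 255 characters" >&2
    return 1
  fi

  printf '{"type":"approximate","country":"%s","timezone":"%s"}\n' "$country" "$timezone"
}

build_except_filter web_search
# {"type":"except","tools":[{"type":"tool_reference","name":"web_search"}]}

build_user_location US America/Los_Angeles
# {"type":"approximate","country":"US","timezone":"America/Los_Angeles"}
```

These checks cover only the limits listed on this page; the server may apply further validation.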

## Example

```bash
# The -d option makes curl send this request as a POST.
curl "https://api.anthropic.com/v1/agents/$AGENT_ID" \
    -H 'Content-Type: application/json' \
    -H 'anthropic-version: 2026-10-21' \
    -H 'anthropic-beta: managed-agents-2026-04-01' \
    -H "Authorization: Bearer $ANTHROPIC_API_KEY" \
    -d '{
          "description": "updated",
          "system": "You are a general-purpose agent that can research, write code, run commands, and use connected tools to complete the user'\''s task end to end.",
          "version": 1
        }'
```

### Response (200)

```json
{
  "id": "agent_011CZkYpogX7uDKUyvBTophP",
  "archived_at": null,
  "created_at": "2026-03-15T10:00:00Z",
  "description": "A general-purpose starter agent.",
  "execution_identity": {
    "type": "service_account"
  },
  "mcp_servers": [
    {
      "name": "example-mcp",
      "type": "url",
      "url": "https://example-server.modelcontextprotocol.io/sse"
    }
  ],
  "metadata": {
    "foo": "bar"
  },
  "model": {
    "id": "claude-opus-5-5",
    "effort": {
      "type": "low"
    },
    "inference_geo": "inference_geo",
    "speed": "standard"
  },
  "multiagent": null,
  "name": "My First Agent",
  "skills": [
    {
      "skill_id": "xlsx",
      "type": "anthropic",
      "version": "1"
    },
    {
      "skill_id": "skill_011CZkZFNu9hAbo3jZPRgTmx",
      "type": "custom",
      "version": "2"
    }
  ],
  "system": "You are a general-purpose agent that can research, write code, run commands, and use connected tools to complete the user's task end to end.",
  "tools": [
    {
      "configs": [],
      "default_config": {
        "enabled": true,
        "permission_policy": {
          "type": "always_ask"
        }
      },
      "type": "agent_toolset_20260401"
    }
  ],
  "type": "agent",
  "updated_at": "2026-03-15T10:00:00Z",
  "version": 1
}
```
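
Because `version` increments when the agent is modified, a script that makes several updates in a row can read it from each response and send it with the next request. The following is a minimal sketch, assuming the request's `version` field should carry the agent's current version and that a body containing only `description` and `version` is accepted. The helpers `agent_version`, `update_description`, and `update_twice` are hypothetical.

```bash
# Hypothetical helper: prints the first numeric "version" value in JSON on stdin.
# Skill versions are strings (for example "1"), so the pattern skips them.
# Assumes no other numeric "version" key appears earlier in the response.
agent_version() {
  grep -o '"version": *[0-9][0-9]*' | head -n 1 | grep -o '[0-9][0-9]*$'
}

# Hypothetical helper: sends an update and prints the response body.
# Assumes the description needs no JSON escaping.
# --fail-with-body (curl 7.76.0 or later) exits non-zero on HTTP 400 and above.
update_description() {
  local description="$1" version="$2"
  curl --silent --show-error --fail-with-body \
      "https://api.anthropic.com/v1/agents/$AGENT_ID" \
      -H 'Content-Type: application/json' \
      -H 'anthropic-version: 2026-10-21' \
      -H 'anthropic-beta: managed-agents-2026-04-01' \
      -H "Authorization: Bearer $ANTHROPIC_API_KEY" \
      -d "{\"description\": \"$description\", \"version\": $version}"
}

# Hypothetical helper: applies two updates, passing the version returned by
# the first response into the second request.
update_twice() {
  local response next_version
  response=$(update_description "first edit" "$1") || return 1
  next_version=$(printf '%s' "$response" | agent_version) || return 1
  update_description "second edit" "$next_version"
}

# Offline check of the parser against a trimmed, made-up response.
printf '%s' '{"skills":[{"version":"2"}],"version":3}' | agent_version
# 3
```

Where `jq` is available, `jq '.version'` reads the top-level field directly and is more robust than pattern matching.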

## Example (Claude Platform on AWS)

```bash
# Signs the request with AWS Signature Version 4 (--aws-sigv4 requires curl 7.75.0 or later).
curl "https://aws-external-anthropic.$AWS_REGION.api.aws/v1/agents/$AGENT_ID" \
    -H 'Content-Type: application/json' \
    -H 'anthropic-version: 2026-10-21' \
    -H 'anthropic-beta: managed-agents-2026-04-01' \
    --aws-sigv4 "aws:amz:$AWS_REGION:aws-external-anthropic" \
    --user "$AWS_ACCESS_KEY_ID:$AWS_SECRET_ACCESS_KEY" \
    -H "x-amz-security-token: $AWS_SESSION_TOKEN" \
    -H "anthropic-workspace-id: $ANTHROPIC_AWS_WORKSPACE_ID" \
    -d '{
          "description": "updated",
          "system": "You are a general-purpose agent that can research, write code, run commands, and use connected tools to complete the user'\''s task end to end.",
          "version": 1
        }'
```
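
AWS issues a session token only with temporary credentials, so `AWS_SESSION_TOKEN` may be unset. The following is a minimal sketch that sends the `x-amz-security-token` header only when a token is present, assuming the endpoint also accepts requests signed with long-term credentials. The helper `update_agent_aws` is hypothetical.

```bash
# Hypothetical helper: sends the JSON body in $1 to the AWS endpoint.
update_agent_aws() {
  local body="$1"
  local -a token_header=()

  # Add the header only for temporary credentials. Omitting it for
  # long-term credentials is an assumption about this endpoint.
  if [ -n "${AWS_SESSION_TOKEN:-}" ]; then
    token_header=(-H "x-amz-security-token: $AWS_SESSION_TOKEN")
  fi

  curl "https://aws-external-anthropic.$AWS_REGION.api.aws/v1/agents/$AGENT_ID" \
      -H 'Content-Type: application/json' \
      -H 'anthropic-version: 2026-10-21' \
      -H 'anthropic-beta: managed-agents-2026-04-01' \
      --aws-sigv4 "aws:amz:$AWS_REGION:aws-external-anthropic" \
      --user "$AWS_ACCESS_KEY_ID:$AWS_SECRET_ACCESS_KEY" \
      "${token_header[@]}" \
      -H "anthropic-workspace-id: $ANTHROPIC_AWS_WORKSPACE_ID" \
      -d "$body"
}
```

For example, `update_agent_aws '{"description": "updated", "version": 1}'` works the same way under either kind of credentials, given the assumption above.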

## Example (Google Cloud, Anthropic managed)

```bash
# Authenticates with an access token from Application Default Credentials.
curl "https://claude.googleapis.com/v1/projects/$ANTHROPIC_GOOGLE_CLOUD_PROJECT/locations/global/workspaces/$ANTHROPIC_GOOGLE_CLOUD_WORKSPACE_ID/invoke/v1/agents/$AGENT_ID" \
    -H 'Content-Type: application/json' \
    -H 'anthropic-version: 2026-10-21' \
    -H 'anthropic-beta: managed-agents-2026-04-01' \
    -H "Authorization: Bearer $(gcloud auth application-default print-access-token)" \
    -d '{
          "description": "updated",
          "system": "You are a general-purpose agent that can research, write code, run commands, and use connected tools to complete the user'\''s task end to end.",
          "version": 1
        }'
```
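
All three examples end in the same `/v1/agents/{agent_id}` path and differ in base URL and authentication. The following is a minimal sketch of selecting the URL in a script that targets more than one platform. The helper `agent_update_url` and the platform labels `anthropic`, `aws`, and `gcp` are hypothetical; the base URLs are copied from the examples above.

```bash
# Hypothetical helper: prints the update URL for a platform label and agent ID.
# The labels "anthropic", "aws", and "gcp" are illustrative, not API values.
agent_update_url() {
  local platform="$1" agent_id="$2" base

  case "$platform" in
    anthropic)
      base="https://api.anthropic.com"
      ;;
    aws)
      base="https://aws-external-anthropic.$AWS_REGION.api.aws"
      ;;
    gcp)
      base="https://claude.googleapis.com/v1/projects/$ANTHROPIC_GOOGLE_CLOUD_PROJECT/locations/global/workspaces/$ANTHROPIC_GOOGLE_CLOUD_WORKSPACE_ID/invoke"
      ;;
    *)
      echo "unknown platform: $platform" >&2
      return 1
      ;;
  esac

  printf '%s/v1/agents/%s\n' "$base" "$agent_id"
}

agent_update_url anthropic agent_011CZkYpogX7uDKUyvBTophP
# https://api.anthropic.com/v1/agents/agent_011CZkYpogX7uDKUyvBTophP
```

The authentication options still need to match the chosen platform.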