---
title: Update API Key
url: https://platform.claude.com/docs/en/api/beta/organization/api_keys/update
---

# Update API Key

**POST** `/v1/organizations/api_keys/{api_key_id}`

Update the name or status of an API key.

## Path parameters

- `api_key_id: string`

  ID of the API key.

## Headers

- `"anthropic-version": optional string`

  The version of the Claude API you want to use.

  Read more about [versioning and our version history](https://platform.claude.com/docs/en/api/versioning?sdk=http).

## Body parameters

- `name: optional string or null`

  New name for the API key.

  minLength: 1, maxLength: 500

- `status: optional "active" or "archived" or "inactive" or null`

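  New status for the API key. The `"expired"` status can appear in responses but is not one of the values listed for this parameter.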

  - `"active"`

  - `"archived"`

  - `"inactive"`
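
The constraints on these parameters can be checked locally before sending a request. The following is a minimal sketch using a hypothetical `build_update_body` helper. It assumes that an empty argument means "leave this field out of the body", and it rejects control characters in the name instead of escaping them, which is a simplification of this sketch and not a documented rule.

```bash
# Hypothetical helper: prints a JSON body for the update request.
# Usage: build_update_body NAME STATUS (pass '' to omit a field).
build_update_body() {
  local name=${1-} new_status=${2-}
  local fields=()

  if [[ -n $name ]]; then
    # A non-empty name already meets minLength 1; check maxLength 500.
    if (( ${#name} > 500 )); then
      echo 'name must be at most 500 characters' >&2
      return 1
    fi
    # Simplification (assumption): reject control characters, do not escape them.
    if [[ $name == *[[:cntrl:]]* ]]; then
      echo 'name contains a control character' >&2
      return 1
    fi
    # Escape backslashes first, then double quotes, so the JSON stays valid.
    name=${name//\\/\\\\}
    name=${name//\"/\\\"}
    fields+=("\"name\":\"$name\"")
  fi

  case $new_status in
    '') ;;  # Status omitted.
    active|archived|inactive) fields+=("\"status\":\"$new_status\"") ;;
    *)
      echo "unsupported status: $new_status" >&2
      return 1
      ;;
  esac

  # Join the collected fields with commas.
  local IFS=,
  printf '{%s}\n' "${fields[*]-}"
}

build_update_body 'Developer Key' inactive
# prints {"name":"Developer Key","status":"inactive"}
```

The output can be passed to curl as `-d "$(build_update_body 'Developer Key' inactive)"`.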

## Returns

- `BetaAPIKey object`

  - `type: "api_key"`

    Object type.

    For API keys, this is always `"api_key"`.

    default: api_key

  - `id: string`

    ID of the API key.

  - `created_at: string`

    RFC 3339 datetime string indicating when the API key was created.

    format: date-time

  - `created_by: BetaAPIKeyCreatedBy or null`

    The ID and type of the actor that created the API key, or `null` when the
    creator is not recorded (legacy, workload-identity-federated, or
    system-created keys).

    - `type: "service_account" or "user"`

      Type of the actor that created the object.

      - `"service_account"`

      - `"user"`

    - `id: string`

      ID of the actor that created the object.

  - `expires_at: string or null`

    RFC 3339 datetime string indicating when the API key expires, or `null` if it never expires.

    format: date-time

  - `key_type: BetaAPIKeyType`

    Type of the API key.

    - `"user"` or `"service_account"`: acts as the user or service account in `principal`.
    - `"legacy_workspace"`: has a Workspace and no `principal`.
    - `"legacy_admin"`: an Admin API key, which has no Workspace and no `principal`.

    No key type will ever need additional data, because `principal` and `scope` already hold the identity and location details.

    - `"legacy_admin"`

    - `"legacy_workspace"`

    - `"service_account"`

    - `"user"`

  - `name: string`

    Name of the API key.

  - `partial_key_hint: string or null`

    Partially redacted hint for the API key.

  - `principal: BetaAPIKeyUserActor or BetaAPIKeyServiceAccountActor or null`

    The principal the API key acts as (a User or a Service Account), or `null` if the API key is not bound to a principal.

    - `BetaAPIKeyUserActor object`

      - `type: "user_actor"`

        Principal type. Always `"user_actor"` for a User.

        default: user_actor

      - `user_id: string`

        ID of the User the API key acts as.

    - `BetaAPIKeyServiceAccountActor object`

      - `type: "service_account_actor"`

        Principal type. Always `"service_account_actor"` for a Service Account.

        default: service_account_actor

      - `service_account_id: string`

        ID of the Service Account the API key acts as.

  - `scope: BetaAPIKeyOrganizationScope or BetaAPIKeyWorkspaceScope`

    Where the API key belongs:

    - Its Workspace (`{"type": "workspace", "workspace_id": "wrkspc_..."}`), with the Workspace's real ID even when it is the organization's default Workspace.
    - The organization (`{"type": "organization"}`), for an Admin API key or a principal-bound API key that has no Workspace.

    - `BetaAPIKeyOrganizationScope object`

      - `type: "organization"`

        Scope type. Always `"organization"`: the API key has no Workspace. Only a principal-bound API key or an Admin API key can have this scope.

        default: organization

    - `BetaAPIKeyWorkspaceScope object`

      - `type: "workspace"`

        Scope type. Always `"workspace"`: the API key belongs to one Workspace.

        default: workspace

      - `workspace_id: string`

        ID of the Workspace the API key belongs to, including when it is the organization's default Workspace.

  - `status: "active" or "archived" or "expired" or "inactive"`

    Status of the API key.

    - `"active"`

    - `"archived"`

    - `"expired"`

    - `"inactive"`
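
Both `principal` and `scope` are unions distinguished by their `type` field, so a client would typically branch on `type` before reading the ID. A minimal sketch follows, assuming `jq` is installed. The `describe_api_key` name and its one-line output format are hypothetical.

```bash
# Hypothetical helper: reads a BetaAPIKey object on stdin and prints a summary.
# Assumes jq is installed.
describe_api_key() {
  jq -r '
    # principal is null, a user actor, or a service account actor.
    (if .principal == null then "none"
     elif .principal.type == "user_actor" then "user " + .principal.user_id
     else "service account " + .principal.service_account_id
     end) as $principal
    # Only the workspace scope carries an ID.
    | (if .scope.type == "workspace" then "workspace " + .scope.workspace_id
       else "organization"
       end) as $scope
    # A null expires_at means the key never expires.
    | "\(.id) [\(.status)] principal: \($principal); scope: \($scope); expires: \(.expires_at // "never")"
  '
}
```

With a response body saved to a hypothetical `response.json`, run `describe_api_key < response.json`.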

## Errors

Each code below is the value of `error.details.error_code` in the response body. Like any method, this one can also return the general [HTTP errors](https://platform.claude.com/docs/en/api/errors?sdk=http).

- `org_api_key_limit_exceeded` (HTTP status 400)

  The organization has reached its limit of active API keys.

- `workspace_api_key_limit_exceeded` (HTTP status 400)

  The workspace has reached its limit of active API keys.

- `api_key_requester_unconfirmed` (HTTP status 403)

  The API could not confirm that this request came from your organization, so it refused a change to an API key.

  - If you were updating an API key, the key did not change.
  - If you were archiving a service account, it is archived, but some of its API keys are not.
  - If you were removing a user, they are still a member, but they may be signed out and some of their API keys may be turned off.

  It is safe to send the same request again. If the error continues, contact Anthropic support and give them the `request_id` from this response.

- `sandbox_egress_restricted` (HTTP status 403)

  The request came from a Claude sandbox with restricted network access, and such sandboxes are not allowed to make it. Send it from outside the sandbox, or from a sandbox with unrestricted network access.
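
Of these codes, only `api_key_requester_unconfirmed` is described as safe to resend unchanged. One way to act on that is sketched here, assuming `jq` is installed and `ANTHROPIC_API_KEY` is set. The function name, the limit of three attempts, and the exponential backoff are illustrative choices, not documented requirements.

```bash
# Hypothetical helper: sends the update and retries only on
# api_key_requester_unconfirmed. Assumes jq is installed.
update_api_key_with_retry() {
  local key_id=$1 body=$2
  local max_attempts=3  # Illustrative limit (assumption).
  local attempt response http_status payload error_code

  for (( attempt = 1; attempt <= max_attempts; attempt++ )); do
    # -w appends the HTTP status code on its own line after the body.
    response=$(curl -sS -w '\n%{http_code}' \
      "https://api.anthropic.com/v1/organizations/api_keys/$key_id" \
      -H 'Content-Type: application/json' \
      -H 'anthropic-version: 2026-10-21' \
      -H "Authorization: Bearer $ANTHROPIC_API_KEY" \
      -d "$body") || return 1
    http_status=${response##*$'\n'}
    payload=${response%$'\n'*}

    if [[ $http_status == 200 ]]; then
      printf '%s\n' "$payload"
      return 0
    fi

    # Empty when the body is not JSON or carries no error code.
    error_code=$(jq -r '.error.details.error_code // empty' <<<"$payload" 2>/dev/null) || error_code=''
    if [[ $error_code != api_key_requester_unconfirmed ]]; then
      break  # Any other error is reported without a retry.
    fi
    if (( attempt < max_attempts )); then
      sleep $(( 2 ** attempt ))  # Illustrative backoff: 2s, then 4s.
    fi
  done

  # Print the last error body in full so it is available for support.
  printf 'HTTP %s: %s\n' "$http_status" "$payload" >&2
  return 1
}
```

The sketch does not retry the two limit errors or `sandbox_egress_restricted`, since resending the same request from the same place would not free up an active key slot or change the sandbox's network access.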

## Example

```bash
# -d makes curl send a POST; the empty body sets neither name nor status.
curl "https://api.anthropic.com/v1/organizations/api_keys/$API_KEY_ID" \
    -H 'Content-Type: application/json' \
    -H 'anthropic-version: 2026-10-21' \
    -H "Authorization: Bearer $ANTHROPIC_API_KEY" \
    -d '{}'
```

### Response (200)

```json
{
  "id": "apikey_01BcDeFgHjKmNpQrStUvWxYz",
  "created_at": "2024-10-30T23:58:27.427722Z",
  "created_by": {
    "id": "user_01WxYzAbCdEfGhJkMnPqRsTu",
    "type": "user"
  },
  "expires_at": "2024-10-30T23:58:27.427722Z",
  "key_type": "user",
  "name": "Developer Key",
  "partial_key_hint": "sk-ant-api03-R2D...igAA",
  "principal": {
    "type": "user_actor",
    "user_id": "user_01WxYzAbCdEfGhJkMnPqRsTu"
  },
  "scope": {
    "type": "workspace",
    "workspace_id": "wrkspc_01AbCdEfGhJkLmNpQrStUvWx"
  },
  "status": "active",
  "type": "api_key"
}
```
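
The example request sends an empty body. To show a request that changes something, here is a minimal sketch that sets a key to `"inactive"` and checks the returned `status`. The `deactivate_api_key` name is hypothetical, and the sketch assumes that `jq` is installed.

```bash
# Hypothetical helper: sets the key to inactive and checks the returned status.
# Assumes jq is installed and ANTHROPIC_API_KEY is set.
deactivate_api_key() {
  local key_id=$1 response

  # --fail makes curl exit non-zero on HTTP status 400 or above.
  response=$(curl -sS --fail \
    "https://api.anthropic.com/v1/organizations/api_keys/$key_id" \
    -H 'Content-Type: application/json' \
    -H 'anthropic-version: 2026-10-21' \
    -H "Authorization: Bearer $ANTHROPIC_API_KEY" \
    -d '{"status": "inactive"}') || return 1

  [[ $(jq -r '.status' <<<"$response") == inactive ]]
}
```

Calling `deactivate_api_key "$API_KEY_ID"` returns exit status 0 only when the request succeeds and the returned `status` is `"inactive"`.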