---
title: Update Bundle
url: https://platform.claude.com/docs/en/api/beta/organization/claude_tag/bundles/update
---

# Update Bundle

**POST** `/v1/organizations/claude_tag/bundles/{bundle_id}`

Change a Bundle's name, description, or instructions. The update is partial: any field you leave out is unchanged. To clear `description` or `instructions`, send null or an empty string. If you send two updates, the later one wins.

Sessions that start after the change use the new instructions; sessions already running keep the instructions they started with. Some Bundles are managed in claude.ai, and updating one of them returns HTTP status 400.
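
A minimal sketch of partial updates, assuming `ANTHROPIC_API_KEY` holds a key with the `write:claude_tag` scope. The `update_bundle` helper, the two variable names, and the name `Support tools` are hypothetical; the URL and headers are the ones documented on this page.

```bash
# Hypothetical helper: POST a JSON body ($2) to the Bundle with ID $1.
# Assumption: ANTHROPIC_API_KEY holds a key with the write:claude_tag scope.
update_bundle() {
    curl -sS "https://api.anthropic.com/v1/organizations/claude_tag/bundles/$1" \
        -H 'Content-Type: application/json' \
        -H 'anthropic-version: 2026-10-21' \
        -H 'anthropic-beta: experimental-claude-tag-2026-10-21' \
        -H "Authorization: Bearer $ANTHROPIC_API_KEY" \
        -d "$2"
}

# Rename only (hypothetical name): description and instructions are left out, so they stay unchanged.
RENAME_BODY='{"display_name": "Support tools"}'

# Clear both optional fields: null and an empty string each clear a field.
CLEAR_BODY='{"description": null, "instructions": ""}'
```

To send one of these bodies, run for example `update_bundle "$BUNDLE_ID" "$RENAME_BODY"`. Leaving a key out and sending it as null are different requests: the first keeps the value and the second clears it.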

## Path parameters

- `bundle_id: string`

  The Bundle's identifier, starting with `capp_`.
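
One way to catch a wrong identifier before sending a request is to check the prefix while building the URL. In this sketch, `bundle_url` is a hypothetical helper and `capp_example` is a placeholder ID. It checks only the `capp_` prefix, because this page does not describe the rest of the format.

```bash
# Hypothetical helper: print the endpoint URL for a Bundle ID, or fail on a bad prefix.
bundle_url() {
    case "$1" in
        capp_?*) printf 'https://api.anthropic.com/v1/organizations/claude_tag/bundles/%s\n' "$1" ;;
        *) echo "not a Bundle ID: $1" >&2; return 1 ;;
    esac
}

# capp_example is a placeholder, not a real Bundle ID.
bundle_url capp_example
```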

## Headers

- `"anthropic-version": optional string`

  The version of the Claude API you want to use.

  For details on versioning and the version history, see [API versioning](https://platform.claude.com/docs/en/api/versioning?sdk=http).

- `"anthropic-beta": optional array of AnthropicBeta`

  Although this header is listed as optional, this endpoint is in beta, so every request must include `experimental-claude-tag-2026-10-21` in it.

  - `string`

  - `"computer-use-2024-10-22"`

  - `"computer-use-2025-01-24"`

  - `"output-128k-2025-02-19"`

  - `"mcp-client-2025-04-04"`

  - `"mcp-client-2025-11-20"`

  - `"dev-full-thinking-2025-05-14"`

  - `"interleaved-thinking-2025-05-14"`

  - `"code-execution-2025-05-22"`

  - `"context-1m-2025-08-07"`

  - `"context-management-2025-06-27"`

  - `"model-context-window-exceeded-2025-08-26"`

  - `"fast-mode-2026-02-01"`

  - `"output-300k-2026-03-24"`

  - `"user-profiles-2026-03-24"`

  - `"user-profiles-2026-08-18"`

  - `"user-profiles-2026-09-04"`

  - `"advisor-tool-2026-03-01"`

  - `"managed-agents-2026-04-01"`

  - `"dreaming-2026-04-21"`

  - `"thinking-token-count-2026-05-13"`

  - `"server-side-fallback-2026-06-01"`

  - `"server-side-fallback-2026-07-01"`

  - `"fallback-credit-2026-06-01"`

  - `"fallback-credit-2026-07-01"`

  - `"agent-memory-2026-07-22"`

  - `"mid-conversation-tool-changes-2026-07-01"`

  - `"compact-2026-01-12"`

  - `"computer-use-2025-11-24"`

  - `"mcp-tunnels-2026-06-22"`

  - `"structured-outputs-2025-11-13"`

  - `"task-budgets-2026-03-13"`

  - `"thinking-display-updates-2026-08-18"`

  - `"mid-conversation-output-config-2026-07-01"`

  - `"thinking-binding-controls-2026-08-01"`

  - `"mid-conversation-system-clear-at-2026-08-21"`

  - `"compact-2026-09-04"`

  - `"inline-tools-2026-09-15"`

  - `"mcp-client-2026-09-15"`

  - `"ce-plugins-2026-09-01"`

  - `"spend-limit-reads-2026-09-26"`

  - `"telemetry-destinations-2026-08-11"`

  - `"webhooks-2026-10-07"`

  - `"admin-user-sign-out-2026-10-08"`

  - `"message-threads-2026-08-12"`

  - `"analytics-usage-cost-2026-08-24"`

  - `"experimental-claude-tag-2026-10-21"`

  - `"admin-ip-allowlist-2026-10-22"`

  - `"ce-claude-code-managed-settings-2026-10-06"`

  - `"ce-connectors-2026-09-16"`

  - `"ce-project-tags-2026-10-09"`

  - `"efs-2026-10-01"`

  - `"google-managed-data-controls-2026-09-01"`

  - `"mcp-client-2026-11-21"`

  - `"platform-efs-attestation-2026-11-05"`

  - `"resumption-2026-10-08"`

  - `"thinking-display-titles-2026-12-01"`

  - `"user-profiles-billing-2026-10-01"`

## Body parameters

- `description: optional string or null`

  What the Bundle is for, up to 2,000 bytes (UTF-8). Leading and trailing white space is removed. Null or a blank string clears it.

- `display_name: optional string`

  The Bundle's name: a single, non-blank line of up to 200 bytes (UTF-8). Names do not have to be unique, so another Bundle can have the same name.

- `instructions: optional string or null`

  Instructions for Claude, up to 10,000 bytes (UTF-8), added to the instructions of every session that can use the Bundle. Null or an empty string clears them.
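
These limits count UTF-8 bytes, not characters, so a non-ASCII character uses more than one byte of the limit. A minimal client-side check might look like the following. The helper names are hypothetical, the values are assumed to be UTF-8 already, and `description` is measured before trimming as a conservative assumption, since this page does not say whether the limit applies before or after white space is removed.

```bash
# Hypothetical helper: length of $1 in bytes (assumes the value is already UTF-8).
byte_len() {
    printf '%s' "$1" | wc -c | tr -d ' '
}

# display_name: not blank, no newline, at most 200 bytes.
check_display_name() {
    printf '%s' "$1" | grep -q '[^[:space:]]' || return 1
    [ "$(printf '%s' "$1" | wc -l | tr -d ' ')" -eq 0 ] || return 1
    [ "$(byte_len "$1")" -le 200 ]
}

# description: at most 2,000 bytes (assumption: measured before trimming).
check_description() {
    [ "$(byte_len "$1")" -le 2000 ]
}

# instructions: at most 10,000 bytes.
check_instructions() {
    [ "$(byte_len "$1")" -le 10000 ]
}

# Four characters, five bytes: the accented e is the two bytes \303\251.
byte_len "$(printf 'caf\303\251')"
# prints: 5
```

A local check like this only catches obvious mistakes early; the API's own validation decides what is accepted.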

## Returns

- `BetaClaudeTagBundle object`

  A named set of resources that Claude can access in a Slack channel or workspace: connectors, Plugins, repositories, credentials, and domains. You can create and edit a Bundle in claude.ai or through this API, but you can change its connectors or delete it only in claude.ai.

  - `type: "bundle"`

  - `id: string`

    The Bundle's identifier. Starts with `capp_`.

  - `created_at: string`

    Time the Bundle was created.

    format: date-time

  - `description: string or null`

    What the Bundle is for. Null when it has none.

  - `display_name: string`

    The Bundle's name. Always set.

  - `instructions: string or null`

    Instructions for Claude, added to the instructions of every session that can use the Bundle. Null when it has none.

  - `updated_at: string`

    Time of the last change to the Bundle.

    format: date-time
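
Since `description` and `instructions` are null when the Bundle has none, the returned object can confirm that a field was cleared. In this sketch, `field_is_null` is a hypothetical helper and the response is an abbreviated placeholder. It uses a `grep` pattern instead of a JSON parser, assuming the key and its value are on the same line.

```bash
# Hypothetical helper: succeed if key $1 is null in the JSON read from stdin.
# Assumption: the key and its value appear on the same line.
field_is_null() {
    grep -Eq "\"$1\"[[:space:]]*:[[:space:]]*null"
}

# Abbreviated placeholder response, not real API output.
response='{"type": "bundle", "description": null, "instructions": "instructions"}'

if printf '%s\n' "$response" | field_is_null description; then
    echo 'description is cleared'
fi
# prints: description is cleared
```

For anything beyond a quick check, a real JSON parser is the safer choice.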

## Errors

Each code below is the value of `error.details.error_code` in the response body. Like any method, this one can also return the general [HTTP errors](https://platform.claude.com/docs/en/api/errors?sdk=http).

- `bundle_attachment_not_supported` (HTTP status 400)

  The Bundle has an attachment this API does not support editing, so the Bundle can be changed only in claude.ai.

- `bundle_on_call` (HTTP status 400)

  This Bundle is managed in claude.ai and can't be changed through the API.

- `cmek_not_ruled_out` (HTTP status 400)

  The request is not supported for an organization that may use customer-managed encryption keys.

- `cmek_operation_unsupported` (HTTP status 400)

  The request is not supported for an organization that uses customer-managed encryption keys.

- `api_key_scope_missing` (HTTP status 403)

  The API key lacks the scope the request needs: `read:claude_tag` for a read, `write:claude_tag` for a change.

- `claude_tag_writes_not_enabled` (HTTP status 403)

  Changes through the Claude Tag API are not enabled for the organization.

- `compliance_configuration_restricted` (HTTP status 403)

  The organization's compliance configuration does not let Claude Tag store anything new.

- `organization_level_scoped_api_key_required` (HTTP status 403)

  The credential is not a scoped API key bound at the organization level.

- `remote_sessions_not_enabled` (HTTP status 403)

  Remote sessions are not enabled for the organization.

- `slack_channel_set_up_settings_conflict` (HTTP status 409)

  The request set up the channel, but something else then changed or removed the channel. No part of `settings` was stored.
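
The codes above can be grouped by where to look next. In this sketch, `error_code` and `next_step` are hypothetical helpers, the grouping and messages are suggestions rather than part of the API, and the sample body is a placeholder that shows only the `error.details.error_code` path.

```bash
# Hypothetical helper: print the error_code value from the JSON read from stdin.
# Assumption: the key and its value appear on the same line.
error_code() {
    sed -n 's/.*"error_code"[[:space:]]*:[[:space:]]*"\([a-z_]*\)".*/\1/p'
}

# Hypothetical helper: map a code to a suggested next step (the grouping is an assumption).
next_step() {
    case "$1" in
        bundle_attachment_not_supported|bundle_on_call)
            echo 'change the Bundle in claude.ai' ;;
        api_key_scope_missing|organization_level_scoped_api_key_required)
            echo 'check the API key' ;;
        cmek_not_ruled_out|cmek_operation_unsupported|claude_tag_writes_not_enabled|compliance_configuration_restricted|remote_sessions_not_enabled)
            echo 'check the organization settings' ;;
        slack_channel_set_up_settings_conflict)
            echo 'check the current state of the channel' ;;
        *)
            echo 'see the general HTTP errors' ;;
    esac
}

# Placeholder body, not real API output.
body='{"error": {"details": {"error_code": "bundle_on_call"}}}'
next_step "$(printf '%s\n' "$body" | error_code)"
# prints: change the Bundle in claude.ai
```

Branching on the code rather than the HTTP status matters here because several causes share the same 400 or 403 status.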

## Example

```bash
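# Set BUNDLE_ID and ANTHROPIC_API_KEY first. The -d flag makes curl send a POST.
# The empty body leaves out every field; add the fields you want to change.
curl "https://api.anthropic.com/v1/organizations/claude_tag/bundles/$BUNDLE_ID" \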
    -H 'Content-Type: application/json' \
    -H 'anthropic-version: 2026-10-21' \
    -H 'anthropic-beta: experimental-claude-tag-2026-10-21' \
    -H "Authorization: Bearer $ANTHROPIC_API_KEY" \
    -d '{}'
```

### Response (200)

```json
{
  "id": "id",
  "created_at": "2019-12-27T18:11:19.117Z",
  "description": "description",
  "display_name": "display_name",
  "instructions": "instructions",
  "type": "bundle",
  "updated_at": "2019-12-27T18:11:19.117Z"
}
```