---
title: Update Bundle Credential
url: https://platform.claude.com/docs/en/api/beta/organization/claude_tag/bundles/credentials/update
---

# Update Bundle Credential

**POST** `/v1/organizations/claude_tag/bundles/{bundle_id}/credentials/{credential_id}`

Update a credential that belongs to a Bundle. The credential keeps its identifier. The update is all-or-nothing: if any field is refused, no field is stored. A field you leave out is unchanged. You must include the secret if the update lets the credential match requests that it did not match before, or if it changes a setting in `auth`. A credential whose `read_only` is true can be changed only in claude.ai.
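
The rule about the secret can be sketched with two request bodies. This is a minimal illustration, assuming a `bearer` credential that is currently limited to the path prefix `/api/v1/`. The prefix `/api/v1/invoices/` and the variable `SERVICE_TOKEN` are hypothetical.

```bash
# Hypothetical variable that holds the outside service's secret.
# Assumption: the token has no characters that need JSON escaping.
SERVICE_TOKEN="${SERVICE_TOKEN:-sk_placeholder}"

# Narrowing: every path under /api/v1/invoices/ (hypothetical) already
# matched /api/v1/, so no new request matches and `auth` is left out.
narrow_body='{"path_prefixes":["/api/v1/invoices/"]}'

# Widening: null allows every path, so new requests match and the body
# carries the secret again in a complete `bearer` object.
widen_body=$(printf '{"path_prefixes":null,"auth":{"type":"bearer","headers":[{"name":"Authorization","value":"Bearer %s"}]}}' "$SERVICE_TOKEN")
```

Sending `{"path_prefixes":null}` alone for such a credential should fail with `credential_auth_required`.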

## Path parameters

- `bundle_id: string`

  The Bundle's identifier, starting with `capp_`.

- `credential_id: string`

  The credential's identifier, starting with `apc_`.

## Headers

- `"anthropic-version": optional string`

  The version of the Claude API you want to use.

  Read more about [versioning and the version history](https://platform.claude.com/docs/en/api/versioning?sdk=http).

- `"anthropic-beta": optional array of AnthropicBeta`

  This endpoint is in beta: requests must send `experimental-claude-tag-2026-10-21` in this header.

  - `string`

  - `"computer-use-2024-10-22"`

  - `"computer-use-2025-01-24"`

  - `"output-128k-2025-02-19"`

  - `"mcp-client-2025-04-04"`

  - `"mcp-client-2025-11-20"`

  - `"dev-full-thinking-2025-05-14"`

  - `"interleaved-thinking-2025-05-14"`

  - `"code-execution-2025-05-22"`

  - `"context-1m-2025-08-07"`

  - `"context-management-2025-06-27"`

  - `"model-context-window-exceeded-2025-08-26"`

  - `"fast-mode-2026-02-01"`

  - `"output-300k-2026-03-24"`

  - `"user-profiles-2026-03-24"`

  - `"user-profiles-2026-08-18"`

  - `"user-profiles-2026-09-04"`

  - `"advisor-tool-2026-03-01"`

  - `"managed-agents-2026-04-01"`

  - `"dreaming-2026-04-21"`

  - `"thinking-token-count-2026-05-13"`

  - `"server-side-fallback-2026-06-01"`

  - `"server-side-fallback-2026-07-01"`

  - `"fallback-credit-2026-06-01"`

  - `"fallback-credit-2026-07-01"`

  - `"agent-memory-2026-07-22"`

  - `"mid-conversation-tool-changes-2026-07-01"`

  - `"compact-2026-01-12"`

  - `"computer-use-2025-11-24"`

  - `"mcp-tunnels-2026-06-22"`

  - `"structured-outputs-2025-11-13"`

  - `"task-budgets-2026-03-13"`

  - `"thinking-display-updates-2026-08-18"`

  - `"mid-conversation-output-config-2026-07-01"`

  - `"thinking-binding-controls-2026-08-01"`

  - `"mid-conversation-system-clear-at-2026-08-21"`

  - `"compact-2026-09-04"`

  - `"inline-tools-2026-09-15"`

  - `"mcp-client-2026-09-15"`

  - `"ce-plugins-2026-09-01"`

  - `"spend-limit-reads-2026-09-26"`

  - `"telemetry-destinations-2026-08-11"`

  - `"webhooks-2026-10-07"`

  - `"admin-user-sign-out-2026-10-08"`

  - `"message-threads-2026-08-12"`

  - `"analytics-usage-cost-2026-08-24"`

  - `"experimental-claude-tag-2026-10-21"`

  - `"admin-ip-allowlist-2026-10-22"`

  - `"ce-claude-code-managed-settings-2026-10-06"`

  - `"ce-connectors-2026-09-16"`

  - `"ce-project-tags-2026-10-09"`

  - `"efs-2026-10-01"`

  - `"google-managed-data-controls-2026-09-01"`

  - `"mcp-client-2026-11-21"`

  - `"platform-efs-attestation-2026-11-05"`

  - `"resumption-2026-10-08"`

  - `"thinking-display-titles-2026-12-01"`

  - `"user-profiles-billing-2026-10-01"`
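
The path parameters and headers can be wrapped in a small helper so that every call sends the required beta value. This is a sketch: the function names `credential_url` and `update_credential` are hypothetical, and the base URL and header values are copied from this page's example request.

```bash
# Hypothetical helper: build the endpoint URL, checking the ID prefixes first.
credential_url() {
  local bundle_id=$1 credential_id=$2
  if [[ $bundle_id != capp_* || $credential_id != apc_* ]]; then
    echo "expected a capp_ Bundle ID and an apc_ credential ID" >&2
    return 1
  fi
  printf 'https://api.anthropic.com/v1/organizations/claude_tag/bundles/%s/credentials/%s' \
    "$bundle_id" "$credential_id"
}

# Hypothetical helper: POST the JSON body read from standard input.
update_credential() {
  local url
  url=$(credential_url "$1" "$2") || return 1
  curl -sS "$url" \
    -H 'Content-Type: application/json' \
    -H 'anthropic-version: 2026-10-21' \
    -H 'anthropic-beta: experimental-claude-tag-2026-10-21' \
    -H "Authorization: Bearer $ANTHROPIC_API_KEY" \
    --data-binary @-
}
```

For example: `echo '{"display_name":"Internal billing API"}' | update_credential "$BUNDLE_ID" "$CREDENTIAL_ID"`. Reading the body from standard input keeps any secret in it out of curl's command-line arguments.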

## Body parameters

- `allowed_hosts: optional array of string`

  The hosts to send the credential to. The value replaces the whole list and has 1 to 100 entries. An entry is a hostname, or `*.` followed by a domain.

- `auth: optional BetaClaudeTagBundleCredentialAuthUpdate`

  How the credential authenticates. Its `type` must match the credential's current type. For `bearer` and `basic`, the value replaces the whole object. For `gcp_service_account_key` and `oauth2_jwt_bearer`, a field left out is unchanged.

  - `BetaClaudeTagBundleCredentialBearerAuthParam object`

    Send fixed headers. Each one replaces any header of the same name that the session sent.

    - `type: "bearer"`

    - `headers: array of BetaClaudeTagBundleCredentialHeaderParam`

      The headers to send, 1 to 16.

      - `name: string`

        An HTTP header name, up to 128 bytes.

      - `value: string`

        The header's full value, including any scheme, as in `Bearer sk_...`. Up to 8,192 bytes. Never returned.

  - `BetaClaudeTagBundleCredentialBasicAuthParam object`

    Send a username and password by HTTP Basic authentication.

    - `type: "basic"`

    - `password: string`

      The password, up to 8,192 bytes. It can be empty. Never returned.

    - `username: string`

      The username, 1 to 512 bytes. Never returned.

  - `BetaClaudeTagBundleCredentialGCPServiceAccountKeyAuthUpdate object`

    Send an access token that Claude Tag gets with a Google Cloud service-account key. A field left out is unchanged.

    - `type: "gcp_service_account_key"`

    - `key: optional string`

      The contents of a Google Cloud service account's JSON key file. Required when the update changes another field of `auth` or lets the credential match requests that it did not match before. Never returned.

    - `scope: optional string`

      One or more OAuth scopes, separated by spaces.

    - `subject: optional string or null`

      The email address of the Google Workspace user to act as. Null makes the credential act as the service account itself.

  - `BetaClaudeTagBundleCredentialOAuth2JWTBearerAuthUpdate object`

    Send an access token that Claude Tag gets with a signed JWT (RFC 7523). A field left out is unchanged.

    - `type: "oauth2_jwt_bearer"`

    - `audience: optional string`

      The JWT's `aud` claim.

    - `issuer: optional string`

      The JWT's `iss` claim.

    - `jwt_lifetime_seconds: optional number or null`

      How many seconds each JWT is valid, 1 to 3,600. Null resets it to 300.

      format: int32

    - `private_key: optional string`

      An unencrypted RSA private key in PEM format. Required when the update changes another field of `auth` or lets the credential match requests that it did not match before. A new key sent alone keeps the current `token_endpoint`, so check that URL first. Never returned.

    - `scope: optional string or null`

      The JWT's `scope` claim. Null omits the claim.

    - `subject: optional string or null`

      The JWT's `sub` claim. Null omits the claim.

    - `token_endpoint: optional string`

      The HTTPS URL that exchanges the JWT for an access token.

- `display_name: optional string`

  A single-line name, up to 255 characters.

- `path_prefixes: optional array of string or null`

  The path prefixes to send the credential to. The value replaces the whole list and has up to 8 entries of up to 128 bytes, each starting with `/`. Null or an empty list allows every path.
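
The four `auth` shapes above can be sketched as body builders. The block shows full replacement for `bearer` and `basic`, and a partial change plus the secret for the other two types. All function names are hypothetical, as is the choice of which settings to change. The escaper is a minimal one that assumes the input has no control characters other than newline, carriage return, and tab.

```bash
# Hypothetical helper: print the argument as a JSON string literal.
# Assumption: no control characters other than \n, \r, and \t.
json_string() {
  local s=$1
  s=${s//\\/\\\\}
  s=${s//\"/\\\"}
  s=${s//$'\n'/\\n}
  s=${s//$'\r'/\\r}
  s=${s//$'\t'/\\t}
  printf '"%s"' "$s"
}

# bearer: replaces the whole object, so list every header to keep.
bearer_body() {
  printf '{"auth":{"type":"bearer","headers":[{"name":"Authorization","value":%s}]}}' \
    "$(json_string "Bearer $1")"
}

# basic: replaces the whole object. The password can be empty.
basic_body() {
  printf '{"auth":{"type":"basic","username":%s,"password":%s}}' \
    "$(json_string "$1")" "$(json_string "$2")"
}

# gcp_service_account_key: sets `subject` to null and leaves `scope` unchanged.
# The key file is sent as one string because another field changes.
gcp_body() {
  printf '{"auth":{"type":"gcp_service_account_key","subject":null,"key":%s}}' \
    "$(json_string "$(cat "$1")")"
}

# oauth2_jwt_bearer: changes the JWT lifetime, so the PEM key is sent too.
jwt_body() {
  printf '{"auth":{"type":"oauth2_jwt_bearer","jwt_lifetime_seconds":%d,"private_key":%s}}' \
    "$2" "$(json_string "$(cat "$1")")"
}
```

For example, `jwt_body key.pem 600` (with a hypothetical file name) prints a body that sets the lifetime to 600 seconds. Key files span several lines and can contain quotes, which is why they need escaping before they go into the body.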

## Returns

- `BetaClaudeTagBundleCredential object`

  A secret that a Bundle holds for an outside service. Claude Tag adds it to the requests that a session sends to that service and never gives it to the session.

  - `type: "bundle_credential"`

  - `id: string`

    The credential's identifier. Starts with `apc_`.

  - `allowed_hosts: array of string`

    The hosts the credential is sent to. An entry is a hostname, or `*.` followed by a domain, which covers the hosts under that domain but not the domain itself. Never empty.

  - `auth: BetaClaudeTagBundleCredentialAuth`

    How the credential authenticates.

    - `BetaClaudeTagBundleCredentialBearerAuth object`

      The credential sends fixed headers.

      - `type: "bearer"`

      - `headers: array of BetaClaudeTagBundleCredentialHeader`

        The headers it sends. Their values are never returned.

        - `name: string`

          The header's name.

    - `BetaClaudeTagBundleCredentialBasicAuth object`

      The credential sends a username and password by HTTP Basic authentication. Neither is returned.

      - `type: "basic"`

    - `BetaClaudeTagBundleCredentialAnthropicOIDCAuth object`

      A credential of the type `anthropic_oidc`, which is managed in claude.ai.

      - `type: "anthropic_oidc"`

    - `BetaClaudeTagBundleCredentialAWSSigV4Auth object`

      A credential of the type `aws_sigv4`, which is managed in claude.ai.

      - `type: "aws_sigv4"`

    - `BetaClaudeTagBundleCredentialBodyParamAuth object`

      A credential of the type `body_param`, which is managed in claude.ai.

      - `type: "body_param"`

    - `BetaClaudeTagBundleCredentialGCPServiceAccountKeyAuth object`

      An access token that Claude Tag gets with a Google Cloud service-account key.

      - `type: "gcp_service_account_key"`

      - `scope: string`

        The scope of its access tokens.

      - `subject: string or null`

        The email address of the Google Workspace user it acts as. Null when it acts as the service account.

    - `BetaClaudeTagBundleCredentialMCPOAuthAuth object`

      A credential of the type `mcp_oauth`, which is managed in claude.ai.

      - `type: "mcp_oauth"`

    - `BetaClaudeTagBundleCredentialOAuth2AuthorizationCodeAuth object`

      A credential of the type `oauth2_authorization_code`, which is managed in claude.ai.

      - `type: "oauth2_authorization_code"`

    - `BetaClaudeTagBundleCredentialOAuth2ClientCredentialsAuth object`

      A credential of the type `oauth2_client_credentials`, which is managed in claude.ai.

      - `type: "oauth2_client_credentials"`

    - `BetaClaudeTagBundleCredentialOAuth2JWTBearerAuth object`

      An access token that Claude Tag gets with a signed JWT (RFC 7523).

      - `type: "oauth2_jwt_bearer"`

      - `audience: string`

        The JWT's `aud` claim.

      - `issuer: string`

        The JWT's `iss` claim.

      - `jwt_lifetime_seconds: number`

        How many seconds each JWT is valid.

        format: int32

      - `scope: string or null`

        The JWT's `scope` claim. Null when it has none.

      - `subject: string or null`

        The JWT's `sub` claim. Null when it has none.

      - `token_endpoint: string`

        The URL that exchanges the JWT for an access token.

    - `BetaClaudeTagBundleCredentialGCPIAPAuth object`

      A credential of the type `gcp_iap`, which is managed in claude.ai.

      - `type: "gcp_iap"`

  - `bundle_id: string`

    The Bundle's identifier. Starts with `capp_`.

  - `created_at: string`

    Time the credential was created.

    format: date-time

  - `display_name: string`

    The credential's name. Always set.

  - `last_used_at: string or null`

    Time the credential was last sent. Null when it has never been sent. The value can lag behind the most recent use.

    format: date-time

  - `path_prefixes: array of string or null`

    The path prefixes the credential is sent to. Empty when every path is allowed. Null when `read_only` is true.

  - `read_only: boolean`

    True when this API cannot update or delete the credential. Such a credential is changed in claude.ai instead.

  - `updated_at: string`

    Time of the last change to the credential.

    format: date-time
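
The descriptions of `allowed_hosts` and `path_prefixes` can be read as a matching rule, which helps when deciding whether an update matches new requests. This is one possible reading, not the service's implementation. The function names are hypothetical. It uses plain string prefixes and a `*.` entry that covers subdomains at any depth.

```bash
# Hypothetical helper: does a host match one `allowed_hosts` entry?
host_matches() {
  local host=$1 entry=$2
  if [[ $entry == '*.'* ]]; then
    # Needs at least one character and a dot before the domain, so the
    # bare domain is excluded. Any subdomain depth matches.
    [[ $host == ?*."${entry:2}" ]]
  else
    [[ $host == "$entry" ]]
  fi
}

# Hypothetical helper: does a path match the list of `path_prefixes`?
path_matches() {
  local path=$1 prefix
  shift
  # An empty list allows every path.
  if [[ $# -eq 0 ]]; then
    return 0
  fi
  for prefix in "$@"; do
    # A plain string prefix test.
    if [[ $path == "$prefix"* ]]; then
      return 0
    fi
  done
  return 1
}
```

Under this reading, `host_matches api.example.com '*.example.com'` succeeds and `host_matches example.com '*.example.com'` fails. For a read-only credential, the response's `path_prefixes` is null.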

## Errors

Any method can also return the general [HTTP errors](https://platform.claude.com/docs/en/api/errors?sdk=http).

Each code below is the value of `error.details.error_code` in the response body.

- `bundle_attachment_not_supported` (HTTP status 400)

  The Bundle has an attachment this API does not support editing, so the Bundle can be changed only in claude.ai.

- `bundle_on_call` (HTTP status 400)

  This Bundle is managed in claude.ai and can't be changed through the API.

- `cmek_not_ruled_out` (HTTP status 400)

  The request is not supported for an organization that may use customer-managed encryption keys.

- `cmek_operation_unsupported` (HTTP status 400)

  The request is not supported for an organization that uses customer-managed encryption keys.

- `credential_auth_required` (HTTP status 400)

  The update leaves out the secret, but it lets the credential match a request that it did not match before or changes a setting in `auth`.

- `credential_host_not_allowed` (HTTP status 400)

  The request includes a host that no credential may reach.

- `credential_host_restricted` (HTTP status 400)

  The organization has a network rule that blocks, or requires approval for, requests to a host named in the request.

- `credential_limit_exceeded` (HTTP status 400)

  The Bundle already holds the maximum number of credentials. Only a create request returns this code.

- `credential_read_only` (HTTP status 400)

  The credential is read-only and can be changed only in claude.ai.

- `api_key_scope_missing` (HTTP status 403)

  The API key lacks the scope the request needs: `read:claude_tag` for a read, `write:claude_tag` for a change.

- `claude_tag_writes_not_enabled` (HTTP status 403)

  Changes through the Claude Tag API are not enabled for the organization.

- `compliance_configuration_restricted` (HTTP status 403)

  The organization's compliance configuration does not let Claude Tag store anything new.

- `organization_level_scoped_api_key_required` (HTTP status 403)

  The request was not authenticated with a scoped API key that is bound at the organization level.

- `remote_sessions_not_enabled` (HTTP status 403)

  Remote sessions are not enabled for the organization.

- `credential_already_exists` (HTTP status 409)

  Another credential of the Bundle has the same `allowed_hosts` and `path_prefixes`.

- `credential_host_in_use` (HTTP status 409)

  `allowed_hosts` covers a host that a read-only credential of the Bundle also covers.

- `slack_channel_set_up_settings_conflict` (HTTP status 409)

  The request set up the channel, and something else then changed or removed it. Nothing in `settings` was stored.
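
A client can branch on `error.details.error_code` to decide what to do next. This sketch covers a few of the codes above. The function names, the messages, and the sample body are hypothetical: a real error response is likely to carry more fields.

```bash
# Hypothetical helper: print the first `error_code` value found on standard
# input. This is a text match, not a full JSON parse.
error_code() {
  sed -n 's/.*"error_code"[[:space:]]*:[[:space:]]*"\([^"]*\)".*/\1/p' | head -n 1
}

# Hypothetical helper: map a code to a suggested next step.
next_step() {
  case $1 in
    credential_auth_required)
      echo "resend with the secret in auth" ;;
    credential_read_only | bundle_on_call | bundle_attachment_not_supported)
      echo "make the change in claude.ai" ;;
    api_key_scope_missing)
      echo "use a key with write:claude_tag" ;;
    credential_already_exists | credential_host_in_use)
      echo "resolve the overlap with another credential" ;;
    *)
      echo "unhandled code: $1" ;;
  esac
}

# Hypothetical sample body, reduced to the field this page documents.
sample='{"error": {"details": {"error_code": "credential_auth_required"}}}'
next_step "$(printf '%s\n' "$sample" | error_code)"
# prints: resend with the secret in auth
```

The text match avoids extra dependencies. Where `jq` is available, `jq -r '.error.details.error_code'` is the more robust way to read the field.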

## Example

```bash
curl https://api.anthropic.com/v1/organizations/claude_tag/bundles/$BUNDLE_ID/credentials/$CREDENTIAL_ID \
    -H 'Content-Type: application/json' \
    -H 'anthropic-version: 2026-10-21' \
    -H 'anthropic-beta: experimental-claude-tag-2026-10-21' \
    -H "Authorization: Bearer $ANTHROPIC_API_KEY" \
    -d '{
          "display_name": "Internal billing API"
        }'
```

### Response (200)

```json
{
  "id": "apc_01SvpyRQK3nN6eH9uhRA7n1q",
  "allowed_hosts": [
    "api.example.com"
  ],
  "auth": {
    "headers": [
      {
        "name": "Authorization"
      }
    ],
    "type": "bearer"
  },
  "bundle_id": "capp_011CZkZjLP1cWxj5EtMmdgbq",
  "created_at": "2026-12-09T18:00:00Z",
  "display_name": "Internal billing API",
  "last_used_at": null,
  "path_prefixes": [
    "/api/v1/"
  ],
  "read_only": false,
  "type": "bundle_credential",
  "updated_at": "2026-12-09T18:00:00Z"
}
```