---
title: Update Bundle Domain
url: https://platform.claude.com/docs/en/api/beta/organization/claude_tag/bundles/domains/update
---

# Update Bundle Domain

**POST** `/v1/organizations/claude_tag/bundles/{bundle_id}/domains/{domain_id}`

Update a Bundle Domain. The Bundle Domain keeps its identifier. Any field you omit stays unchanged, including fields inside `match`. A request that changes `action` must also send `ports`, `methods`, and `path_patterns` in `match`.
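
As a minimal sketch of an `action` change, the body below switches a rule to a block. The `block_body` helper and the chosen methods are hypothetical, for illustration only.

```bash
# Hypothetical helper: print a body that switches the rule to block.
# ports, methods, and path_patterns are sent because action changes.
# hosts is omitted, so the current hosts stay as they are.
block_body() {
  cat <<'JSON'
{
  "action": { "type": "block" },
  "match": {
    "ports": null,
    "methods": ["POST", "PUT", "PATCH", "DELETE"],
    "path_patterns": null
  }
}
JSON
}

block_body
```

A block cannot use `*`, so a rule whose hosts are `["*"]` would presumably need a new `hosts` list in the same request.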

## Path parameters

- `bundle_id: string`

  The Bundle's identifier, starting with `capp_`.

- `domain_id: string`

  The Bundle Domain's identifier, starting with `apr_`.
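
The two prefixes make swapped identifiers easy to catch before a request is sent. A minimal sketch, using a hypothetical `domain_url` helper that checks only the prefixes:

```bash
# Hypothetical helper: print the endpoint URL, or fail on an unexpected prefix.
domain_url() {
  case "$1" in
    capp_*) ;;
    *) echo "bundle_id must start with capp_" >&2; return 1 ;;
  esac
  case "$2" in
    apr_*) ;;
    *) echo "domain_id must start with apr_" >&2; return 1 ;;
  esac
  printf 'https://api.anthropic.com/v1/organizations/claude_tag/bundles/%s/domains/%s\n' "$1" "$2"
}

domain_url capp_011CZkZjLP1cWxj5EtMmdgbq apr_01SvpyRQK3nN6eH9uhRA7n1q
```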

## Headers

- `"anthropic-version": optional string`

  The version of the Claude API you want to use.

  Read more about [versioning and our version history](https://platform.claude.com/docs/en/api/versioning?sdk=http).

- `"anthropic-beta": optional array of AnthropicBeta`

  This endpoint is in beta: requests must send `experimental-claude-tag-2026-10-21` in this header.

  - `string`

  - `"computer-use-2024-10-22"`

  - `"computer-use-2025-01-24"`

  - `"output-128k-2025-02-19"`

  - `"mcp-client-2025-04-04"`

  - `"mcp-client-2025-11-20"`

  - `"dev-full-thinking-2025-05-14"`

  - `"interleaved-thinking-2025-05-14"`

  - `"code-execution-2025-05-22"`

  - `"context-1m-2025-08-07"`

  - `"context-management-2025-06-27"`

  - `"model-context-window-exceeded-2025-08-26"`

  - `"fast-mode-2026-02-01"`

  - `"output-300k-2026-03-24"`

  - `"user-profiles-2026-03-24"`

  - `"user-profiles-2026-08-18"`

  - `"user-profiles-2026-09-04"`

  - `"advisor-tool-2026-03-01"`

  - `"managed-agents-2026-04-01"`

  - `"dreaming-2026-04-21"`

  - `"thinking-token-count-2026-05-13"`

  - `"server-side-fallback-2026-06-01"`

  - `"server-side-fallback-2026-07-01"`

  - `"fallback-credit-2026-06-01"`

  - `"fallback-credit-2026-07-01"`

  - `"agent-memory-2026-07-22"`

  - `"mid-conversation-tool-changes-2026-07-01"`

  - `"compact-2026-01-12"`

  - `"computer-use-2025-11-24"`

  - `"mcp-tunnels-2026-06-22"`

  - `"structured-outputs-2025-11-13"`

  - `"task-budgets-2026-03-13"`

  - `"thinking-display-updates-2026-08-18"`

  - `"mid-conversation-output-config-2026-07-01"`

  - `"thinking-binding-controls-2026-08-01"`

  - `"mid-conversation-system-clear-at-2026-08-21"`

  - `"compact-2026-09-04"`

  - `"inline-tools-2026-09-15"`

  - `"mcp-client-2026-09-15"`

  - `"ce-plugins-2026-09-01"`

  - `"spend-limit-reads-2026-09-26"`

  - `"telemetry-destinations-2026-08-11"`

  - `"webhooks-2026-10-07"`

  - `"admin-user-sign-out-2026-10-08"`

  - `"message-threads-2026-08-12"`

  - `"analytics-usage-cost-2026-08-24"`

  - `"experimental-claude-tag-2026-10-21"`

  - `"admin-ip-allowlist-2026-10-22"`

  - `"ce-claude-code-managed-settings-2026-10-06"`

  - `"ce-connectors-2026-09-16"`

  - `"ce-project-tags-2026-10-09"`

  - `"efs-2026-10-01"`

  - `"google-managed-data-controls-2026-09-01"`

  - `"mcp-client-2026-11-21"`

  - `"platform-efs-attestation-2026-11-05"`

  - `"resumption-2026-10-08"`

  - `"thinking-display-titles-2026-12-01"`

  - `"user-profiles-billing-2026-10-01"`

## Body parameters

- `action: optional BetaClaudeTagBundleDomainAction`

  What happens to the requests that `match` covers.

  - `BetaClaudeTagBundleDomainAllow object`

    Let the requests through.

    - `type: "allow"`

  - `BetaClaudeTagBundleDomainBlock object`

    Refuse the requests.

    - `type: "block"`

- `match: optional BetaClaudeTagBundleDomainMatchUpdate`

  The requests to cover.

  - `hosts: optional array of string`

    The hosts. The list you send replaces the whole current list. An entry is a hostname, or `*.` followed by a domain. `*.example.com` does not cover `example.com` itself. To allow every host, send `["*"]`. You cannot use `*` in a block or together with other hosts.

  - `methods: optional array of BetaClaudeTagBundleDomainMethod or null`

    The HTTP methods. The list you send replaces the whole current list. Null covers every method, including `POST` and `DELETE`.

    - `"GET"`

    - `"HEAD"`

    - `"POST"`

    - `"PUT"`

    - `"PATCH"`

    - `"DELETE"`

    - `"OPTIONS"`

  - `path_patterns: optional array of string or null`

    RE2 regular expressions for the paths. The list you send replaces the whole current list. A pattern can match anywhere in the path. Null covers every path.

  - `ports: optional array of number or null`

    The port numbers. The list you send replaces the whole current list. Null covers every port, and is not accepted when the action is `allow`.
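
The `hosts` and `ports` constraints above depend on the action, so a client can check them before sending. A minimal sketch, using a hypothetical `check_rule` helper; it covers only these two constraints, and the server may enforce more.

```bash
# Hypothetical helper. Usage: check_rule ACTION PORTS HOST...
# PORTS is the JSON value to send, such as null or [443].
check_rule() {
  action=$1
  ports=$2
  shift 2  # the remaining arguments are the hosts

  # An allow needs an explicit port list.
  if [ "$action" = allow ] && [ "$ports" = null ]; then
    echo "ports cannot be null for an allow" >&2
    return 1
  fi

  # A bare * is rejected in a block, or when it is not the only host.
  for host in "$@"; do
    if [ "$host" = '*' ] && { [ "$action" = block ] || [ "$#" -gt 1 ]; }; then
      echo "* must be the only host, and only in an allow" >&2
      return 1
    fi
  done
  return 0
}

check_rule allow '[443]' example.com '*.example.com' && echo accepted
check_rule block null '*' || echo rejected
```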

## Returns

- `BetaClaudeTagBundleDomain object`

  A network rule of a Bundle. It allows or blocks requests in the sessions that can use the Bundle.

  - `type: "bundle_domain"`

  - `id: string`

    The Bundle Domain's identifier. Starts with `apr_`.

  - `action: BetaClaudeTagBundleDomainAction`

    What happens to the requests that `match` covers.

    - `BetaClaudeTagBundleDomainAllow object`

      Let the requests through.

      - `type: "allow"`

    - `BetaClaudeTagBundleDomainBlock object`

      Refuse the requests.

      - `type: "block"`

  - `bundle_id: string`

    The Bundle's identifier. Starts with `capp_`.

  - `created_at: string`

    Time the Bundle Domain was created.

    format: date-time

  - `match: BetaClaudeTagBundleDomainMatch`

    The requests the Bundle Domain covers.

    - `condition: string or null`

      A CEL expression that the requests must also satisfy. Null when there is none. This API cannot set it.

    - `hosts: array of string`

      The hosts. An entry is a hostname, or `*.` followed by a domain, which covers the hosts under that domain but not the domain itself. `["*"]` covers every host. Never empty.

    - `methods: array of BetaClaudeTagBundleDomainMethod or null`

      The HTTP methods. Null for every method.

      - `"GET"`

      - `"HEAD"`

      - `"POST"`

      - `"PUT"`

      - `"PATCH"`

      - `"DELETE"`

      - `"OPTIONS"`

    - `path_patterns: array of string or null`

      RE2 regular expressions for the paths. Null for every path.

    - `ports: array of number or null`

      The ports. Null for every port.

  - `read_only: boolean`

    True when this API cannot update or delete the Bundle Domain.

  - `updated_at: string`

    Time of the last change to the Bundle Domain.

    format: date-time
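
To get a feel for what a `hosts` entry or a `path_patterns` entry covers, the matching rules can be approximated locally. In this sketch, `host_covers` and `path_covers` are hypothetical helpers. It uses `grep -E` (POSIX ERE) as a stand-in for RE2, so results can differ for more advanced patterns.

```bash
# Hypothetical helper: succeed if host entry $1 covers hostname $2.
host_covers() {
  case "$1" in
    '*') return 0 ;;  # covers every host
    '*.'*)
      suffix=${1#?}   # drop the *, keeping ".example.com"
      # Hosts under the domain match. The bare domain does not.
      case "$2" in
        ?*"$suffix") return 0 ;;
        *) return 1 ;;
      esac
      ;;
    *) [ "$1" = "$2" ] ;;  # the entry is a hostname
  esac
}

# Hypothetical helper: succeed if pattern $1 matches anywhere in path $2.
# grep -E stands in for RE2 here, for simple patterns only.
path_covers() {
  printf '%s\n' "$2" | grep -Eq -e "$1"
}

host_covers '*.example.com' example.com || echo "bare domain not covered"
path_covers '/docs' /api/docs-old && echo "unanchored pattern matches"
path_covers '^/docs(/|$)' /api/docs-old || echo "anchored pattern does not"
```

Because a pattern can match anywhere in the path, anchoring it, as in `^/docs(/|$)`, limits it to `/docs` and the paths under `/docs/`.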

## Errors

Any method can also return the general [HTTP errors](https://platform.claude.com/docs/en/api/errors?sdk=http).

Each code below is the value of `error.details.error_code` in the response body.

- `bundle_attachment_not_supported` (HTTP status 400)

  The Bundle has an attachment this API does not support editing, so the Bundle can be changed only in claude.ai.

- `bundle_on_call` (HTTP status 400)

  This Bundle is managed in claude.ai and can't be changed through the API.

- `cmek_not_ruled_out` (HTTP status 400)

  The request is not supported for an organization that may use customer-managed encryption keys.

- `cmek_operation_unsupported` (HTTP status 400)

  The request is not supported for an organization that uses customer-managed encryption keys.

- `credential_host_restricted` (HTTP status 400)

  The organization has a network rule that blocks, or requires approval for, requests to a host named in the request.

- `domain_limit_exceeded` (HTTP status 400)

  The Bundle already holds the maximum number of Bundle Domains. Only a create request returns this code.

- `domain_read_only` (HTTP status 400)

  The Bundle Domain is read-only.

- `api_key_scope_missing` (HTTP status 403)

  The API key lacks the scope the request needs: `read:claude_tag` for a read, `write:claude_tag` for a change.

- `claude_tag_writes_not_enabled` (HTTP status 403)

  Changes through the Claude Tag API are not enabled for the organization.

- `compliance_configuration_restricted` (HTTP status 403)

  The organization's compliance configuration does not let Claude Tag store anything new.

- `organization_level_scoped_api_key_required` (HTTP status 403)

  The credential is not a scoped API key that is bound at the organization level.

- `remote_sessions_not_enabled` (HTTP status 403)

  Remote sessions are not enabled for the organization.

- `domain_already_exists` (HTTP status 409)

  Another Bundle Domain in the same Bundle has the same `match` and `action`.

- `slack_channel_set_up_settings_conflict` (HTTP status 409)

  The request set up the channel, and then something else changed or removed it. No part of `settings` was stored.
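
Several codes share an HTTP status, so a client would likely branch on `error.details.error_code` instead. A minimal sketch, using a hypothetical `error_hint` helper; the grouping and the hint text are assumptions drawn from the descriptions above.

```bash
# Hypothetical helper: map an error_code to a suggested next step.
# The grouping is an assumption, not something the API defines.
error_hint() {
  case "$1" in
    bundle_attachment_not_supported|bundle_on_call)
      echo "change the Bundle in claude.ai" ;;
    domain_read_only)
      echo "this API cannot change the Bundle Domain" ;;
    api_key_scope_missing|organization_level_scoped_api_key_required)
      echo "use an organization-level scoped key with write:claude_tag" ;;
    domain_already_exists)
      echo "change match or action so the rule is not a duplicate" ;;
    *)
      echo "see the description of $1" ;;
  esac
}

error_hint domain_already_exists
```

If `jq` is available, `jq -r '.error.details.error_code'` reads the code from the response body.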

## Example

```bash
curl "https://api.anthropic.com/v1/organizations/claude_tag/bundles/$BUNDLE_ID/domains/$DOMAIN_ID" \
    -H 'Content-Type: application/json' \
    -H 'anthropic-version: 2026-10-21' \
    -H 'anthropic-beta: experimental-claude-tag-2026-10-21' \
    -H "Authorization: Bearer $ANTHROPIC_API_KEY" \
    -d '{
          "match": {
            "hosts": [
              "example.com",
              "*.example.com"
            ]
          }
        }'
```

### Response (200)

```json
{
  "id": "apr_01SvpyRQK3nN6eH9uhRA7n1q",
  "action": {
    "type": "allow"
  },
  "bundle_id": "capp_011CZkZjLP1cWxj5EtMmdgbq",
  "created_at": "2026-12-01T17:00:00Z",
  "match": {
    "condition": null,
    "hosts": [
      "example.com"
    ],
    "methods": [
      "GET",
      "HEAD",
      "OPTIONS"
    ],
    "path_patterns": [
      "^/docs(/|$)"
    ],
    "ports": [
      443
    ]
  },
  "read_only": false,
  "type": "bundle_domain",
  "updated_at": "2026-12-01T17:00:00Z"
}
```
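
Each list in `match` is sent whole, so adding a port means resending the existing ones too. A minimal sketch, assuming the rule above with port `443`; the `update_domain` helper and port `8443` are hypothetical.

```bash
# Hypothetical helper: send the JSON body in $1 to the update endpoint.
# Expects BUNDLE_ID, DOMAIN_ID, and ANTHROPIC_API_KEY to be set.
# curl sends a POST because -d is present.
update_domain() {
  curl "https://api.anthropic.com/v1/organizations/claude_tag/bundles/$BUNDLE_ID/domains/$DOMAIN_ID" \
    -H 'Content-Type: application/json' \
    -H 'anthropic-version: 2026-10-21' \
    -H 'anthropic-beta: experimental-claude-tag-2026-10-21' \
    -H "Authorization: Bearer $ANTHROPIC_API_KEY" \
    -d "$1"
}

# Keep 443 and add the hypothetical port 8443. Sending [8443] alone would drop 443.
# hosts, methods, and path_patterns are omitted, so they stay unchanged.
body='{"match": {"ports": [443, 8443]}}'
```

Run `update_domain "$body"` to send the change.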