---
title: Update Bundle Plugins
url: https://platform.claude.com/docs/en/api/beta/organization/claude_tag/bundles/plugins/update
---

# Update Bundle Plugins

**POST** `/v1/organizations/claude_tag/bundles/{bundle_id}/plugins`

Replace the list of Plugins a Bundle holds. Sending `plugin_ids` replaces the whole list, sending null or an empty list clears it, and omitting the field changes nothing. Each Plugin the update adds must be available to the organization; a Plugin the Bundle already holds can always be kept. Updates are not merged: of two updates, the later one wins. Some Bundles are managed in claude.ai, and updating one of those returns HTTP status 400.
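
The replace, clear, and no-change cases differ only in the request body. The following is a minimal sketch of the three bodies. The helper `bundle_plugins_body` and its mode names are hypothetical, and it assumes identifiers contain no characters that need JSON escaping.

```bash
# Hypothetical helper: prints the JSON request body for each kind of update.
bundle_plugins_body() {
  mode=$1
  shift
  case "$mode" in
    replace)
      # Join the remaining arguments into a comma-separated list of JSON strings.
      # Assumption: identifiers need no JSON escaping.
      ids=""
      for id in "$@"; do
        ids="${ids}${ids:+,}\"${id}\""
      done
      printf '{"plugin_ids":[%s]}\n' "$ids"
      ;;
    clear) printf '{"plugin_ids":null}\n' ;; # an empty list also clears
    keep) printf '{}\n' ;;                   # field omitted, nothing changes
  esac
}

bundle_plugins_body replace plugin_01JyHfbRkZvD1gW7oTqXc3Ne
# {"plugin_ids":["plugin_01JyHfbRkZvD1gW7oTqXc3Ne"]}
```

Because the list is replaced rather than appended to, adding one Plugin means sending every entry to keep along with the new one.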

## Path parameters

- `bundle_id: string`

  The Bundle's identifier, starting with `capp_`.

## Headers

- `"anthropic-version": optional string`

  The version of the Claude API you want to use.

  Read more about [versioning and the version history](https://platform.claude.com/docs/en/api/versioning?sdk=http).

- `"anthropic-beta": optional array of AnthropicBeta`

  This endpoint is in beta, so requests must send `experimental-claude-tag-2026-10-21` in this header even though its type is marked optional.

  - `string`

  - `"computer-use-2024-10-22"`

  - `"computer-use-2025-01-24"`

  - `"output-128k-2025-02-19"`

  - `"mcp-client-2025-04-04"`

  - `"mcp-client-2025-11-20"`

  - `"dev-full-thinking-2025-05-14"`

  - `"interleaved-thinking-2025-05-14"`

  - `"code-execution-2025-05-22"`

  - `"context-1m-2025-08-07"`

  - `"context-management-2025-06-27"`

  - `"model-context-window-exceeded-2025-08-26"`

  - `"fast-mode-2026-02-01"`

  - `"output-300k-2026-03-24"`

  - `"user-profiles-2026-03-24"`

  - `"user-profiles-2026-08-18"`

  - `"user-profiles-2026-09-04"`

  - `"advisor-tool-2026-03-01"`

  - `"managed-agents-2026-04-01"`

  - `"dreaming-2026-04-21"`

  - `"thinking-token-count-2026-05-13"`

  - `"server-side-fallback-2026-06-01"`

  - `"server-side-fallback-2026-07-01"`

  - `"fallback-credit-2026-06-01"`

  - `"fallback-credit-2026-07-01"`

  - `"agent-memory-2026-07-22"`

  - `"mid-conversation-tool-changes-2026-07-01"`

  - `"compact-2026-01-12"`

  - `"computer-use-2025-11-24"`

  - `"mcp-tunnels-2026-06-22"`

  - `"structured-outputs-2025-11-13"`

  - `"task-budgets-2026-03-13"`

  - `"thinking-display-updates-2026-08-18"`

  - `"mid-conversation-output-config-2026-07-01"`

  - `"thinking-binding-controls-2026-08-01"`

  - `"mid-conversation-system-clear-at-2026-08-21"`

  - `"compact-2026-09-04"`

  - `"inline-tools-2026-09-15"`

  - `"mcp-client-2026-09-15"`

  - `"ce-plugins-2026-09-01"`

  - `"spend-limit-reads-2026-09-26"`

  - `"telemetry-destinations-2026-08-11"`

  - `"webhooks-2026-10-07"`

  - `"admin-user-sign-out-2026-10-08"`

  - `"message-threads-2026-08-12"`

  - `"analytics-usage-cost-2026-08-24"`

  - `"experimental-claude-tag-2026-10-21"`

  - `"admin-ip-allowlist-2026-10-22"`

  - `"ce-claude-code-managed-settings-2026-10-06"`

  - `"ce-connectors-2026-09-16"`

  - `"ce-project-tags-2026-10-09"`

  - `"efs-2026-10-01"`

  - `"google-managed-data-controls-2026-09-01"`

  - `"mcp-client-2026-11-21"`

  - `"platform-efs-attestation-2026-11-05"`

  - `"resumption-2026-10-08"`

  - `"thinking-display-titles-2026-12-01"`

  - `"user-profiles-billing-2026-10-01"`

## Body parameters

- `plugin_ids: optional array of string or null`

  The Plugins the Bundle should hold; this list replaces the existing one. Each entry the update adds must be an identifier starting with `plugin_`, and entries the Bundle already holds can be sent back unchanged. If the update adds an entry, the list can hold at most 200 distinct entries. Null or an empty list clears the list.
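
The prefix and size rules apply only when the update adds an entry, so a client-side check needs both the current list and the desired one. A minimal sketch follows; the helper `check_plugin_update`, its messages, and the entry `legacy-entry` are hypothetical, and it assumes identifiers contain no whitespace or glob characters.

```bash
# Hypothetical helper. $1 is the current list, $2 the desired list.
# Assumption: both are space-separated, with no whitespace or globs inside an ID.
check_plugin_update() {
  current=$1
  desired=$2
  added=0
  for id in $desired; do
    # Entries the Bundle already holds are accepted in any form.
    case " $current " in *" $id "*) continue ;; esac
    added=1
    # Added entries must start with plugin_.
    case "$id" in
      plugin_*) ;;
      *) echo "not a Plugin identifier: $id"; return 1 ;;
    esac
  done
  # The limit counts distinct entries and applies only when something is added.
  distinct=$(( $(printf '%s\n' $desired | sort -u | wc -l) ))
  if [ "$added" -eq 1 ] && [ "$distinct" -gt 200 ]; then
    echo "too many entries: $distinct"
    return 1
  fi
  echo "ok"
}

check_plugin_update "legacy-entry" "legacy-entry plugin_01JyHfbRkZvD1gW7oTqXc3Ne"
# ok
```

A local check like this cannot tell whether a Plugin is available to the organization; the API reports that with `plugin_not_available`.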

## Returns

- `BetaClaudeTagBundlePlugins object`

  The Plugins a Bundle holds, which load in the sessions that can use the Bundle.

  - `type: "bundle_plugins"`

  - `bundle_id: string`

    The Bundle's identifier, starting with `capp_`.

  - `plugin_ids: array of string`

    The Plugins' identifiers, in the order the Bundle holds them. Each starts with `plugin_`, except for entries added in claude.ai, which can take another form. Empty when the Bundle holds no Plugins.
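
Since entries added in claude.ai may not start with `plugin_`, code that reads the response should not filter on that prefix. This minimal sketch prints every entry in order. The helper `response_plugin_ids` and the entry `legacy-entry` are hypothetical, and it assumes identifiers contain no whitespace, commas, quotes, or brackets.

```bash
# Hypothetical helper: reads a response body on stdin and prints one ID per line.
# Assumption: IDs contain no whitespace, commas, quotes, or brackets.
response_plugin_ids() {
  # Remove whitespace, then capture the contents of the plugin_ids array.
  ids=$(tr -d ' \t\r\n' | sed -n 's/.*"plugin_ids":\[\([^]]*\)\].*/\1/p')
  # Print nothing for an empty list.
  [ -n "$ids" ] || return 0
  printf '%s\n' "$ids" | tr ',' '\n' | tr -d '"'
}

printf '%s\n' '{"plugin_ids": ["plugin_01JyHfbRkZvD1gW7oTqXc3Ne", "legacy-entry"]}' |
  response_plugin_ids
# plugin_01JyHfbRkZvD1gW7oTqXc3Ne
# legacy-entry
```

Where jq is installed, `jq -r '.plugin_ids[]'` does the same job with a real JSON parser.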

## Errors

Any method can also return the general [HTTP errors](https://platform.claude.com/docs/en/api/errors?sdk=http).

Each code below is the value of `error.details.error_code` in the response body.

- `bundle_attachment_not_supported` (HTTP status 400)

  The Bundle has an attachment this API does not support editing, so the Bundle can be changed only in claude.ai.

- `bundle_on_call` (HTTP status 400)

  The Bundle is managed in claude.ai and cannot be changed through the API.

- `cmek_not_ruled_out` (HTTP status 400)

  The request is not supported for an organization that may use customer-managed encryption keys.

- `cmek_operation_unsupported` (HTTP status 400)

  The request is not supported for an organization that uses customer-managed encryption keys.

- `plugin_limit_exceeded` (HTTP status 400)

  The update adds an entry, and the resulting list would hold more than the limit of 200 distinct entries.

- `plugin_not_available` (HTTP status 400)

  The update adds a Plugin that is not available to the organization.

- `api_key_scope_missing` (HTTP status 403)

  The API key lacks the scope the request needs: `read:claude_tag` for a read, `write:claude_tag` for a change.

- `claude_tag_writes_not_enabled` (HTTP status 403)

  Changes through the Claude Tag API are not enabled for the organization.

- `compliance_configuration_restricted` (HTTP status 403)

  The organization's compliance configuration does not let Claude Tag store anything new.

- `organization_level_scoped_api_key_required` (HTTP status 403)

  The credential is not a scoped API key that is bound at the organization level.

- `remote_sessions_not_enabled` (HTTP status 403)

  Remote sessions are not enabled for the organization.

- `slack_channel_set_up_settings_conflict` (HTTP status 409)

  The request set up the channel, and something else then changed or removed the channel. Nothing in `settings` was stored.
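
Several codes share a status, so a client may prefer to branch on `error.details.error_code`. The sketch below groups the codes by a likely next step. The helper `bundle_error_hint`, the grouping, the messages, and the trimmed sample body are assumptions, and it assumes `error_code` appears at most once in the body.

```bash
# Hypothetical helper: reads an error body on stdin and prints a suggested next step.
# Assumption: the grouping and messages are illustrative, not defined by the API.
bundle_error_hint() {
  # Remove whitespace, then capture the error_code value (empty if absent).
  code=$(tr -d ' \t\r\n' | sed -n 's/.*"error_code":"\([^"]*\)".*/\1/p')
  case "$code" in
    bundle_attachment_not_supported | bundle_on_call)
      echo "change the Bundle in claude.ai" ;;
    plugin_limit_exceeded | plugin_not_available)
      echo "fix plugin_ids and resend" ;;
    api_key_scope_missing | organization_level_scoped_api_key_required)
      echo "use a different API key" ;;
    cmek_* | claude_tag_writes_not_enabled | compliance_configuration_restricted | remote_sessions_not_enabled)
      echo "check the organization's configuration" ;;
    "")
      echo "no error_code; treat as a general HTTP error" ;;
    *)
      echo "unhandled code: $code" ;;
  esac
}

# Hypothetical body, trimmed to the documented path.
printf '%s\n' '{"error": {"details": {"error_code": "plugin_not_available"}}}' |
  bundle_error_hint
# fix plugin_ids and resend
```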

## Example

```bash
# Requires BUNDLE_ID and ANTHROPIC_API_KEY to be set. The -d flag makes curl send a POST.
curl "https://api.anthropic.com/v1/organizations/claude_tag/bundles/$BUNDLE_ID/plugins" \
    -H 'Content-Type: application/json' \
    -H 'anthropic-version: 2026-10-21' \
    -H 'anthropic-beta: experimental-claude-tag-2026-10-21' \
    -H "Authorization: Bearer $ANTHROPIC_API_KEY" \
    -d '{
          "plugin_ids": [
            "plugin_01JyHfbRkZvD1gW7oTqXc3Ne"
          ]
        }'
```

### Response (200)

```json
{
  "bundle_id": "capp_011CZkZjLP1cWxj5EtMmdgbq",
  "plugin_ids": [
    "plugin_01JyHfbRkZvD1gW7oTqXc3Ne"
  ],
  "type": "bundle_plugins"
}
```
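
Clearing a Bundle uses the same request with an empty list. This minimal sketch reuses the URL and headers from the example request; the function name `clear_bundle_plugins` is hypothetical, and it assumes `ANTHROPIC_API_KEY` holds an organization-level key with the `write:claude_tag` scope.

```bash
# Hypothetical helper: removes every Plugin from the Bundle given as $1.
# Assumption: ANTHROPIC_API_KEY is set and has the write:claude_tag scope.
clear_bundle_plugins() {
  curl "https://api.anthropic.com/v1/organizations/claude_tag/bundles/$1/plugins" \
      -H 'Content-Type: application/json' \
      -H 'anthropic-version: 2026-10-21' \
      -H 'anthropic-beta: experimental-claude-tag-2026-10-21' \
      -H "Authorization: Bearer $ANTHROPIC_API_KEY" \
      -d '{"plugin_ids": []}'
}

# Usage: clear_bundle_plugins "$BUNDLE_ID"
```

On success, `plugin_ids` in the response should be an empty array.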