---
title: Update Bundle Repositories
url: https://platform.claude.com/docs/en/api/beta/organization/claude_tag/bundles/repositories/update
---

# Update Bundle Repositories

**POST** `/v1/organizations/claude_tag/bundles/{bundle_id}/repositories`

Replace the GitHub repositories a Bundle grants Claude write access or read-only access to.

A list left out of the request is unchanged, and null or an empty list clears it. To move a repository from one list to the other, send both lists. Each entry that the list does not already hold must be available to the organization.

Access that a read does not return is left as it is, with one exception: adding `owner/*` removes access to any repository that Claude's GitHub App no longer reaches in that GitHub organization. Of two updates, the later one wins. Some Bundles are managed in claude.ai, and updating one of them returns 400.
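
A minimal sketch of the difference between leaving a list out and clearing it. The URL and headers are copied from the Example section; the function names and the `acme/api` entry are hypothetical, and `BUNDLE_ID` and `ANTHROPIC_API_KEY` are assumed to be set.

```bash
# Hypothetical helper: POST the JSON body given as $1 to the endpoint.
# Assumes BUNDLE_ID and ANTHROPIC_API_KEY are set in the environment.
update_repositories() {
  curl "https://api.anthropic.com/v1/organizations/claude_tag/bundles/$BUNDLE_ID/repositories" \
    -H 'Content-Type: application/json' \
    -H 'anthropic-version: 2026-10-21' \
    -H 'anthropic-beta: experimental-claude-tag-2026-10-21' \
    -H "Authorization: Bearer $ANTHROPIC_API_KEY" \
    -d "$1"
}

# Clears the read-only list. `repositories` is left out, so it is unchanged.
clear_read_only() {
  update_repositories '{"read_only_repositories": []}'
}

# Replaces the write list with one hypothetical entry.
# `read_only_repositories` is left out, so it is unchanged.
set_write_list() {
  update_repositories '{"repositories": ["acme/api"]}'
}
```

A list in the body replaces the whole list, so `set_write_list` drops every other entry that `repositories` held.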

## Path parameters

- `bundle_id: string`

  The Bundle's identifier, starting with `capp_`.

## Headers

- `"anthropic-version": optional string`

  The version of the Claude API you want to use.

  Read more in [versioning and version history](https://platform.claude.com/docs/en/api/versioning?sdk=http).

- `"anthropic-beta": optional array of AnthropicBeta`

  This endpoint is in beta: requests must send `experimental-claude-tag-2026-10-21` in this header.

  - `string`

  - `"computer-use-2024-10-22"`

  - `"computer-use-2025-01-24"`

  - `"output-128k-2025-02-19"`

  - `"mcp-client-2025-04-04"`

  - `"mcp-client-2025-11-20"`

  - `"dev-full-thinking-2025-05-14"`

  - `"interleaved-thinking-2025-05-14"`

  - `"code-execution-2025-05-22"`

  - `"context-1m-2025-08-07"`

  - `"context-management-2025-06-27"`

  - `"model-context-window-exceeded-2025-08-26"`

  - `"fast-mode-2026-02-01"`

  - `"output-300k-2026-03-24"`

  - `"user-profiles-2026-03-24"`

  - `"user-profiles-2026-08-18"`

  - `"user-profiles-2026-09-04"`

  - `"advisor-tool-2026-03-01"`

  - `"managed-agents-2026-04-01"`

  - `"dreaming-2026-04-21"`

  - `"thinking-token-count-2026-05-13"`

  - `"server-side-fallback-2026-06-01"`

  - `"server-side-fallback-2026-07-01"`

  - `"fallback-credit-2026-06-01"`

  - `"fallback-credit-2026-07-01"`

  - `"agent-memory-2026-07-22"`

  - `"mid-conversation-tool-changes-2026-07-01"`

  - `"compact-2026-01-12"`

  - `"computer-use-2025-11-24"`

  - `"mcp-tunnels-2026-06-22"`

  - `"structured-outputs-2025-11-13"`

  - `"task-budgets-2026-03-13"`

  - `"thinking-display-updates-2026-08-18"`

  - `"mid-conversation-output-config-2026-07-01"`

  - `"thinking-binding-controls-2026-08-01"`

  - `"mid-conversation-system-clear-at-2026-08-21"`

  - `"compact-2026-09-04"`

  - `"inline-tools-2026-09-15"`

  - `"mcp-client-2026-09-15"`

  - `"ce-plugins-2026-09-01"`

  - `"spend-limit-reads-2026-09-26"`

  - `"telemetry-destinations-2026-08-11"`

  - `"webhooks-2026-10-07"`

  - `"admin-user-sign-out-2026-10-08"`

  - `"message-threads-2026-08-12"`

  - `"analytics-usage-cost-2026-08-24"`

  - `"experimental-claude-tag-2026-10-21"`

  - `"admin-ip-allowlist-2026-10-22"`

  - `"ce-claude-code-managed-settings-2026-10-06"`

  - `"ce-connectors-2026-09-16"`

  - `"ce-project-tags-2026-10-09"`

  - `"efs-2026-10-01"`

  - `"google-managed-data-controls-2026-09-01"`

  - `"mcp-client-2026-11-21"`

  - `"platform-efs-attestation-2026-11-05"`

  - `"resumption-2026-10-08"`

  - `"thinking-display-titles-2026-12-01"`

  - `"user-profiles-billing-2026-10-01"`

## Body parameters

- `read_only_repositories: optional array of string or null`

  The whole list of repositories with read-only access. Each entry the update adds has the form `owner/repo`. Order and letter case are ignored. A limit of 1,000 distinct entries applies when the update adds an entry. Null or an empty list clears the list.

- `repositories: optional array of string or null`

  The whole list of repositories with write access, in the forms a read returns. Order and letter case are ignored. A limit of 1,000 distinct entries applies when the update adds an entry. Null or an empty list clears the list.
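
Because order and letter case are ignored, a client can work out which entries an update adds before sending it. A minimal sketch, assuming each list is kept in a file with one ASCII entry per line; the function names and the `acme/...` entries are hypothetical.

```bash
# Hypothetical helper: print entries of file $2 (desired) that file $1 (current)
# does not hold, ignoring order, letter case, blank lines, and duplicates.
added_entries() {
  awk 'NF == 0 { next }
       FILENAME == ARGV[1] { have[tolower($0)] = 1; next }
       !(tolower($0) in have) && !seen[tolower($0)]++' "$1" "$2"
}

# Hypothetical helper: fail only when the update adds an entry and the
# desired list holds more than 1,000 distinct entries.
within_limit() {
  if [ -z "$(added_entries "$1" "$2")" ]; then
    return 0
  fi
  count=$(awk 'NF && !seen[tolower($0)]++ { n++ } END { print n + 0 }' "$2")
  [ "$count" -le 1000 ]
}

current=$(mktemp)
desired=$(mktemp)
printf '%s\n' acme/api acme/web > "$current"
printf '%s\n' ACME/Web acme/api acme/cli > "$desired"
added_entries "$current" "$desired"  # prints acme/cli
rm -f "$current" "$desired"
```

This check looks at one list only. The server can still return `repository_limit_exceeded`, which also covers what the Bundle would hold.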

## Returns

- `BetaClaudeTagBundleRepositories object`

  The GitHub repositories a Bundle grants Claude write access or read-only access to.

  - `type: "bundle_repositories"`

  - `bundle_id: string`

    The Bundle's identifier, starting with `capp_`.

  - `read_only_repositories: array of string`

    The repositories with read-only access, spelled and sorted like `repositories`. A repository with write access appears only in `repositories`.

  - `repositories: array of string`

    The repositories with write access. Each entry has the form `owner/repo`, or `owner/*` for every repository Claude's GitHub App reaches in that GitHub organization, prefixed with `host/` on a GitHub Enterprise host. Entries use GitHub's current spelling, and the list is sorted by code point after lowercasing.
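
To compare a local list with a response line by line, it helps to sort it the same way. A minimal sketch, assuming ASCII entries so that byte order matches code point order; the function name and the sample entries are hypothetical.

```bash
# Hypothetical helper: sort stdin by code point after lowercasing,
# keeping each entry's original spelling. Assumes ASCII entries.
sort_like_response() {
  tab=$(printf '\t')
  # Prefix a lowercased key, sort on it in byte order, then drop the key.
  awk '{ print tolower($0) "\t" $0 }' | LC_ALL=C sort -t "$tab" -k1,1 | cut -f2
}

printf '%s\n' 'acme/api' 'Acme-Labs/*' 'acme/Docs' | sort_like_response
# Acme-Labs/*
# acme/api
# acme/Docs
```

`-` (U+002D) sorts before `/` (U+002F), which puts `Acme-Labs/*` first. The sketch avoids `sort -f` because it folds to uppercase, which places `_` after letters instead of before them.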

## Errors

Any method can also return the general [HTTP errors](https://platform.claude.com/docs/en/api/errors?sdk=http).

Each code below is the value of `error.details.error_code` in the response body.

- `bundle_attachment_not_supported` (HTTP status 400)

  The Bundle has an attachment this API does not support editing, so the Bundle can be changed only in claude.ai.

- `bundle_on_call` (HTTP status 400)

  This Bundle is managed in claude.ai and can't be changed through the API.

- `cmek_not_ruled_out` (HTTP status 400)

  The request is not supported for an organization that may use customer-managed encryption keys.

- `cmek_operation_unsupported` (HTTP status 400)

  The request is not supported for an organization that uses customer-managed encryption keys.

- `repository_limit_exceeded` (HTTP status 400)

  The update adds an entry, and the request or the Bundle would hold more entries than the limit allows.

- `repository_not_available` (HTTP status 400)

  An added entry does not name anything available to the organization.

- `repository_read_only` (HTTP status 400)

  An added entry of `repositories` would raise read-only access that the Bundle grants to write access, and the request leaves `read_only_repositories` out.

- `repository_renamed` (HTTP status 400)

  An added entry is a former name of a repository that is available to the organization.

- `repository_writable` (HTTP status 400)

  An added entry of `read_only_repositories` names a repository that the Bundle grants write access to, and the request leaves `repositories` out.

- `api_key_scope_missing` (HTTP status 403)

  The API key lacks the scope the request needs: `read:claude_tag` for a read, `write:claude_tag` for a change.

- `claude_tag_writes_not_enabled` (HTTP status 403)

  Changes through the Claude Tag API are not enabled for the organization.

- `compliance_configuration_restricted` (HTTP status 403)

  The organization's compliance configuration does not let Claude Tag store anything new.

- `organization_level_scoped_api_key_required` (HTTP status 403)

  The credential is not a scoped API key that is bound at the organization level.

- `remote_sessions_not_enabled` (HTTP status 403)

  Remote sessions are not enabled for the organization.

- `slack_channel_set_up_settings_conflict` (HTTP status 409)

  The request set up the channel, and something else then changed or removed it. No part of `settings` was stored.
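
Several codes share an HTTP status, so a client may want to branch on `error.details.error_code` instead. A minimal sketch covering some of the codes above; the function names and hint wording are hypothetical, and the sample body is an assumption trimmed to the one documented field.

```bash
# Hypothetical helper: print the first "error_code" string found on stdin.
# A plain text match, not a JSON parser.
error_code() {
  sed -n 's/.*"error_code"[[:space:]]*:[[:space:]]*"\([^"]*\)".*/\1/p' | head -n 1
}

# Hypothetical helper: map an error code to a suggested next step.
next_step() {
  case "$1" in
    repository_read_only|repository_writable)
      echo 'send both lists' ;;
    repository_renamed)
      echo 'use the current name of the repository' ;;
    bundle_on_call|bundle_attachment_not_supported)
      echo 'change the Bundle in claude.ai' ;;
    api_key_scope_missing)
      echo 'use a key with write:claude_tag' ;;
    *)
      echo "no hint for: $1" ;;
  esac
}

# Assumed sample body, reduced to the documented field.
body='{"error": {"details": {"error_code": "repository_read_only"}}}'
next_step "$(printf '%s\n' "$body" | error_code)"  # prints: send both lists
```

The text match keeps the sketch free of dependencies; a JSON parser is sturdier for real responses.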

## Example

```bash
curl https://api.anthropic.com/v1/organizations/claude_tag/bundles/$BUNDLE_ID/repositories \
    -H 'Content-Type: application/json' \
    -H 'anthropic-version: 2026-10-21' \
    -H 'anthropic-beta: experimental-claude-tag-2026-10-21' \
    -H "Authorization: Bearer $ANTHROPIC_API_KEY" \
    -d '{
          "read_only_repositories": [
            "acme/docs"
          ],
          "repositories": [
            "acme/api",
            "acme-labs/*"
          ]
        }'
```

### Response (200)

```json
{
  "bundle_id": "capp_011CZkZjLP1cWxj5EtMmdgbq",
  "read_only_repositories": [
    "acme/docs"
  ],
  "repositories": [
    "acme/api",
    "acme-labs/*"
  ],
  "type": "bundle_repositories"
}
```
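
Moving a repository between lists needs both lists in one request. A minimal sketch that starts from the response above and gives `acme/docs` write access; the function name is hypothetical, and `BUNDLE_ID` and `ANTHROPIC_API_KEY` are assumed to be set.

```bash
# Hypothetical helper: move acme/docs from the read-only list to the write list.
# Assumes BUNDLE_ID and ANTHROPIC_API_KEY are set in the environment.
# acme/docs was the only read-only entry, so that list becomes empty.
# The write list repeats its existing entries because it is replaced whole.
move_docs_to_write() {
  curl "https://api.anthropic.com/v1/organizations/claude_tag/bundles/$BUNDLE_ID/repositories" \
    -H 'Content-Type: application/json' \
    -H 'anthropic-version: 2026-10-21' \
    -H 'anthropic-beta: experimental-claude-tag-2026-10-21' \
    -H "Authorization: Bearer $ANTHROPIC_API_KEY" \
    -d '{
          "read_only_repositories": [],
          "repositories": ["acme-labs/*", "acme/api", "acme/docs"]
        }'
}
```

Leaving `read_only_repositories` out of this body would return `repository_read_only`. Because the later update wins, a body built from an old read can overwrite a change made in between.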