---
title: Update Claude Code Managed Settings Configuration
url: https://platform.claude.com/docs/en/api/beta/organization/claude_code/managed_settings/configuration/update
---

# Update Claude Code Managed Settings Configuration

**POST** `/v1/organizations/claude_code/managed_settings/configuration`

Change the organization's Claude Code managed settings mode, the RBAC Group order, or both, in one atomic write.

To change the order, send `rbac_group_order` with the `rbac_group_order_version` from the read the change is based on. If the order has changed since that read, the request returns `409`; read the current order and version again, then retry. To switch modes only if the order has not changed, send the current `rbac_group_order` and `rbac_group_order_version` along with the new `mode`.
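
A minimal sketch of a version-guarded reorder, assuming the version and group IDs come from an earlier read and contain no characters that need JSON escaping. The function name `reorder_groups`, its messages, and its exit codes are hypothetical; the URL, headers, and body fields are the ones on this page.

```bash
URL='https://api.anthropic.com/v1/organizations/claude_code/managed_settings/configuration'

# Hypothetical helper. Usage: reorder_groups VERSION GROUP_ID...
# Pass the group IDs highest precedence first.
reorder_groups() {
  local version="$1" ids='' id code
  shift
  # Assumption: IDs and the version need no JSON escaping.
  for id in "$@"; do ids="${ids:+$ids, }\"$id\""; done

  # Discard the response body and keep only the HTTP status code.
  code=$(curl -sS -o /dev/null -w '%{http_code}' "$URL" \
      -H 'Content-Type: application/json' \
      -H 'anthropic-version: 2026-10-21' \
      -H 'anthropic-beta: ce-claude-code-managed-settings-2026-10-06' \
      -H "Authorization: Bearer $ANTHROPIC_API_KEY" \
      -d "{\"rbac_group_order\": [$ids], \"rbac_group_order_version\": \"$version\"}")

  case "$code" in
    200) echo 'updated' ;;
    409) echo 'stale version: read again'; return 2 ;;  # order changed since the read
    *)   echo "failed: HTTP $code"; return 1 ;;
  esac
}
```

The sketch reports a `409` instead of resending the same order with a fresh version, because doing that blindly could overwrite the change that caused the conflict.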

Switching to `rbac_groups` mode when there are no RBAC Group settings and no default settings copies the organization settings into a new default, in the same write, so members keep the settings they had. The copy does not follow later changes to the organization settings. If the organization settings cannot be copied, the request returns `400` and changes nothing. If they cannot be read, are over 1 MiB, or are not valid, set the default settings first: with a default in place, the switch does not attempt the copy.
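
The copy rule can be modeled roughly as follows. This is an illustrative sketch of the documented outcomes, not the server's implementation; `switch_outcome`, its yes/no arguments, and its output strings are hypothetical, and other failure causes (such as limits or authentication) are left out.

```bash
# Hypothetical model of a switch to rbac_groups mode.
# Usage: switch_outcome HAS_GROUP_SETTINGS HAS_DEFAULT ORG_SETTINGS_COPYABLE (each yes/no)
switch_outcome() {
  if [ "$1" = no ] && [ "$2" = no ]; then
    # Nothing is configured for rbac_groups mode yet, so a copy is required.
    if [ "$3" = yes ]; then
      echo 'switched, organization settings copied to new default'
    else
      echo '400, nothing changed'
    fi
  else
    # Existing group settings or an existing default mean no copy is attempted.
    echo 'switched, no copy'
  fi
}

switch_outcome no no yes   # prints: switched, organization settings copied to new default
switch_outcome no no no    # prints: 400, nothing changed
switch_outcome no yes no   # prints: switched, no copy
```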

After a switch to `rbac_groups` mode, a member who belongs to no listed RBAC Group does not fall back to the organization settings. That member receives the default settings, or no settings if no default is set.

**Accepted credentials:** an organization-level Admin API key with the `write:claude_code_managed_settings` scope.

Every request must include the beta header `anthropic-beta: ce-claude-code-managed-settings-2026-10-06`. A request without it, or from an organization not enabled for this beta, returns `404`. The Claude Code Managed Settings API is in beta and is available to Claude Enterprise organizations only.

A write that returns `503` may still have been applied. Retrying it is safe.
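
One way to retry on `503` is sketched here. The function name `update_with_retry`, the limit of three attempts, and the doubling delay are assumptions chosen for illustration, not values this API prescribes.

```bash
URL='https://api.anthropic.com/v1/organizations/claude_code/managed_settings/configuration'

# Hypothetical helper. Usage: update_with_retry JSON_BODY
# Prints the HTTP status code of the last attempt.
update_with_retry() {
  local body="$1" attempt=1 delay=1 code
  while :; do
    code=$(curl -sS -o /dev/null -w '%{http_code}' "$URL" \
        -H 'Content-Type: application/json' \
        -H 'anthropic-version: 2026-10-21' \
        -H 'anthropic-beta: ce-claude-code-managed-settings-2026-10-06' \
        -H "Authorization: Bearer $ANTHROPIC_API_KEY" \
        -d "$body")
    # Stop on any status other than 503, or after three attempts (assumed limit).
    if [ "$code" != 503 ] || [ "$attempt" -ge 3 ]; then
      echo "$code"
      return 0
    fi
    sleep "$delay"
    delay=$((delay * 2))      # assumed backoff: double the wait each time
    attempt=$((attempt + 1))
  done
}
```

For example, `update_with_retry '{"mode": {"type": "rbac_groups"}}'` resends the same body until the status is no longer `503` or the attempts run out. If the body changes the order and an earlier attempt was applied, a retry might come back `409`, so reading the configuration afterward is a reasonable way to confirm the final state.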

## Headers

- `"anthropic-version": optional string`

  The version of the Claude API you want to use.

  Read more about [versioning and our version history](https://platform.claude.com/docs/en/api/versioning?sdk=http).

- `"anthropic-beta": array of AnthropicBeta`

  This endpoint is in beta: requests must send `ce-claude-code-managed-settings-2026-10-06` in this header.

  - `string`

  - `"computer-use-2024-10-22"`

  - `"computer-use-2025-01-24"`

  - `"output-128k-2025-02-19"`

  - `"mcp-client-2025-04-04"`

  - `"mcp-client-2025-11-20"`

  - `"dev-full-thinking-2025-05-14"`

  - `"interleaved-thinking-2025-05-14"`

  - `"code-execution-2025-05-22"`

  - `"context-1m-2025-08-07"`

  - `"context-management-2025-06-27"`

  - `"model-context-window-exceeded-2025-08-26"`

  - `"fast-mode-2026-02-01"`

  - `"output-300k-2026-03-24"`

  - `"user-profiles-2026-03-24"`

  - `"user-profiles-2026-08-18"`

  - `"user-profiles-2026-09-04"`

  - `"advisor-tool-2026-03-01"`

  - `"managed-agents-2026-04-01"`

  - `"dreaming-2026-04-21"`

  - `"thinking-token-count-2026-05-13"`

  - `"server-side-fallback-2026-06-01"`

  - `"server-side-fallback-2026-07-01"`

  - `"fallback-credit-2026-06-01"`

  - `"fallback-credit-2026-07-01"`

  - `"agent-memory-2026-07-22"`

  - `"mid-conversation-tool-changes-2026-07-01"`

  - `"compact-2026-01-12"`

  - `"computer-use-2025-11-24"`

  - `"mcp-tunnels-2026-06-22"`

  - `"structured-outputs-2025-11-13"`

  - `"task-budgets-2026-03-13"`

  - `"thinking-display-updates-2026-08-18"`

  - `"mid-conversation-output-config-2026-07-01"`

  - `"thinking-binding-controls-2026-08-01"`

  - `"mid-conversation-system-clear-at-2026-08-21"`

  - `"compact-2026-09-04"`

  - `"inline-tools-2026-09-15"`

  - `"mcp-client-2026-09-15"`

  - `"ce-plugins-2026-09-01"`

  - `"spend-limit-reads-2026-09-26"`

  - `"telemetry-destinations-2026-08-11"`

  - `"webhooks-2026-10-07"`

  - `"admin-user-sign-out-2026-10-08"`

  - `"message-threads-2026-08-12"`

  - `"analytics-usage-cost-2026-08-24"`

  - `"experimental-claude-tag-2026-10-21"`

  - `"admin-ip-allowlist-2026-10-22"`

  - `"ce-claude-code-managed-settings-2026-10-06"`

  - `"ce-connectors-2026-09-16"`

  - `"ce-project-tags-2026-10-09"`

  - `"efs-2026-10-01"`

  - `"google-managed-data-controls-2026-09-01"`

  - `"mcp-client-2026-11-21"`

  - `"platform-efs-attestation-2026-11-05"`

  - `"resumption-2026-10-08"`

  - `"thinking-display-titles-2026-12-01"`

  - `"user-profiles-billing-2026-10-01"`

## Body parameters

- `mode: optional BetaClaudeCodeManagedSettingsModeParam`

  The new mode, as an object such as `{"type": "rbac_groups"}`.

  - `BetaClaudeCodeManagedSettingsOrganizationModeParam object`

    - `type: "organization"`

  - `BetaClaudeCodeManagedSettingsRBACGroupsModeParam object`

    - `type: "rbac_groups"`

- `rbac_group_order: optional array of string`

  Every RBAC Group that has settings, each listed once, in the new order, highest precedence first. Requires `rbac_group_order_version`.

- `rbac_group_order_version: optional string`

  The `rbac_group_order_version` from the read this change is based on. Requires `rbac_group_order`.
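
These parameters can be combined into a request body along the following lines. The sketch checks two of the rules locally (the order needs its version, and each group appears once). `build_body`, the version `v1`, and the IDs `group_a` and `group_b` are hypothetical placeholders, and values are assumed to need no JSON escaping.

```bash
# Hypothetical helper. Usage: build_body MODE VERSION [GROUP_ID...]
# Pass '' for MODE to leave the mode alone, '' for VERSION to leave the order alone.
build_body() {
  local mode="$1" version="$2" fields='' ids='' id
  shift 2

  if [ -z "$version" ] && [ "$#" -gt 0 ]; then
    echo 'rbac_group_order requires rbac_group_order_version' >&2
    return 1
  fi
  # uniq -d prints any ID that appears more than once.
  if [ -n "$(printf '%s\n' "$@" | sort | uniq -d)" ]; then
    echo 'each RBAC Group must be listed once' >&2
    return 1
  fi

  if [ -n "$mode" ]; then
    fields="\"mode\": {\"type\": \"$mode\"}"
  fi
  if [ -n "$version" ]; then
    # Assumption: IDs and the version need no JSON escaping.
    for id in "$@"; do ids="${ids:+$ids, }\"$id\""; done
    fields="${fields:+$fields, }\"rbac_group_order\": [$ids], \"rbac_group_order_version\": \"$version\""
  fi
  printf '{%s}\n' "$fields"
}

build_body organization ''
# prints: {"mode": {"type": "organization"}}
build_body rbac_groups v1 group_a group_b
# prints: {"mode": {"type": "rbac_groups"}, "rbac_group_order": ["group_a", "group_b"], "rbac_group_order_version": "v1"}
```

The sketch cannot tell whether the list covers every RBAC Group that has settings; that depends on the order returned by the earlier read.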

## Returns

- `BetaClaudeCodeManagedSettingsConfiguration object`

  - `type: "claude_code_managed_settings_configuration"`

    Always `claude_code_managed_settings_configuration`.

    default: claude_code_managed_settings_configuration

  - `mode: BetaClaudeCodeManagedSettingsMode`

    How the organization serves managed settings. In `organization` mode every member receives the organization settings, which are set in claude.ai. In `rbac_groups` mode each member receives the settings of the first RBAC Group in `rbac_group_order` that they belong to. A member in none of them receives the default settings, or no settings if no default is set.

    - `BetaClaudeCodeManagedSettingsOrganizationMode object`

      - `type: "organization"`

        Always `organization`.

        default: organization

    - `BetaClaudeCodeManagedSettingsRBACGroupsMode object`

      - `type: "rbac_groups"`

        Always `rbac_groups`.

        default: rbac_groups

  - `mode_updated_at: string or null`

    When the mode last changed, in RFC 3339 format, or `null` if it never has.

    format: date-time

  - `rbac_group_order: array of string`

    The ID of every RBAC Group with settings, deleted groups included, highest precedence first.

  - `rbac_group_order_version: string`

    An opaque version of `rbac_group_order`, which changes whenever the order does. Send it back with a new order.
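
The way `mode` and `rbac_group_order` together decide which settings a member receives can be sketched as follows. This models the rule described for `mode` and is not the server's code; `settings_source`, its arguments, and the IDs `group_a`, `group_b`, and `group_c` are hypothetical, and group IDs are assumed to contain no whitespace or glob characters.

```bash
# Hypothetical model of which settings a member receives.
# Usage: settings_source MODE 'ORDERED IDS' 'MEMBER GROUP IDS' HAS_DEFAULT(yes/no)
settings_source() {
  local mode="$1" order="$2" member_groups="$3" has_default="$4" id

  if [ "$mode" = organization ]; then
    echo organization
    return 0
  fi

  # Walk the order from highest precedence; the first group the member is in wins.
  # $order is left unquoted so it splits into IDs (assumed free of spaces and globs).
  for id in $order; do
    case " $member_groups " in
      *" $id "*) echo "$id"; return 0 ;;
    esac
  done

  # No listed group matched: use the default if set, otherwise no settings.
  if [ "$has_default" = yes ]; then echo default; else echo none; fi
}

settings_source rbac_groups 'group_a group_b' 'group_b group_a' yes   # prints: group_a
settings_source rbac_groups 'group_a group_b' 'group_c' no            # prints: none
settings_source organization 'group_a group_b' 'group_a' yes          # prints: organization
```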

## Errors

Any method can also return the general [HTTP errors](https://platform.claude.com/docs/en/api/errors?sdk=http).

Each code below is the value of `error.details.error_code` in the response body.

- `cmek_key_disabled` (HTTP status 400)

  The workspace's customer-managed encryption key is disabled or revoked. Re-enable the key, then retry.

- `request_body_timeout` (HTTP status 400)

  The request body did not finish arriving in time, so nothing was done. Send a smaller body, or send it over a faster connection.

- `settings_document_limit_exceeded` (HTTP status 400)

  The organization has reached its limit of settings documents, counting unused ones. An owner can remove unused documents in claude.ai. Deleting a group's settings or clearing the default settings also frees a document, if nothing else uses it. None of these options works once the organization has also reached its settings history limit.

- `settings_history_limit_exceeded` (HTTP status 400)

  The organization has reached its settings history limit, a cap on stored versions of its settings documents. Nothing in the API or claude.ai lowers the count, so contact support. Creating or deleting group settings, creating or clearing the default settings, and reordering are refused. Changing the mode still works, unless it would copy the organization settings into a new default.

- `sandbox_egress_restricted` (HTTP status 403)

  The request came from a Claude sandbox with restricted network access, and such a sandbox is not allowed to make this request. Send it from outside the sandbox, or from a sandbox with unrestricted network access.
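
Because four of these errors share HTTP status 400, a client would likely branch on `error.details.error_code` rather than on the status alone. A minimal sketch, where `next_step` and its messages are hypothetical summaries of the entries above:

```bash
# Hypothetical helper: map an error_code value to a suggested next step.
next_step() {
  case "$1" in
    cmek_key_disabled)                echo 're-enable the encryption key, then retry' ;;
    request_body_timeout)             echo 'send a smaller body or use a faster connection' ;;
    settings_document_limit_exceeded) echo 'free a settings document, then retry' ;;
    settings_history_limit_exceeded)  echo 'contact support' ;;
    sandbox_egress_restricted)        echo 'send from outside the restricted sandbox' ;;
    # Missing or unlisted code: fall back to the general HTTP errors.
    *)                                echo 'see the general HTTP errors' ;;
  esac
}

next_step settings_history_limit_exceeded   # prints: contact support
```

Assuming `jq` is installed and the response body was saved to a hypothetical `response.json`, the code can be extracted with `jq -r '.error.details.error_code // empty' response.json` and passed to `next_step`.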

## Example

```bash
curl https://api.anthropic.com/v1/organizations/claude_code/managed_settings/configuration \
    -H 'Content-Type: application/json' \
    -H 'anthropic-version: 2026-10-21' \
    -H 'anthropic-beta: ce-claude-code-managed-settings-2026-10-06' \
    -H "Authorization: Bearer $ANTHROPIC_API_KEY" \
    -d '{}'
```

### Response (200)

```json
{
  "mode": {
    "type": "organization"
  },
  "mode_updated_at": "2019-12-27T18:11:19.117Z",
  "rbac_group_order": [
    "rbac_group_012rppKaSVsmTo6NqRDXQXNF"
  ],
  "rbac_group_order_version": "rbac_group_order_version",
  "type": "claude_code_managed_settings_configuration"
}
```