---
title: Update Compliance Settings
url: https://platform.claude.com/docs/en/api/beta/organization/compliance_settings/update
---

# Update Compliance Settings

**POST** `/v1/organizations/compliance_settings`

Update your organization's Compliance Settings.

`state` reflects whether the Compliance API is enabled. Setting it to
`enabled` turns on the Compliance API and begins capturing organization
activity events. Setting it to `disabled` turns both off. Access
Transparency events are an exception: they are still captured while the
Compliance API is disabled, and the Compliance API activity feed returns
them once the API is enabled again.

A request that sets `state` to its current value succeeds and leaves the
resource unchanged. Automated provisioning never disables compliance
settings.
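
Because repeating the current value is harmless, a script can send the desired state without reading it first and can retry after a transient failure. A minimal sketch, in which the helper name `set_compliance_state` and the retry count of 3 are illustrative assumptions:

```bash
# Hypothetical helper: sets `state` to "enabled" or "disabled" and prints
# the response body.
set_compliance_state() {
  # Reject anything other than the two documented values before sending.
  case "$1" in
    enabled|disabled) ;;
    *) echo "state must be enabled or disabled" >&2; return 2 ;;
  esac

  # --retry (count is an assumption) repeats the call on transient failures.
  # That is safe here because resending the same state changes nothing.
  curl --silent --show-error --fail --retry 3 \
      https://api.anthropic.com/v1/organizations/compliance_settings \
      -H 'Content-Type: application/json' \
      -H 'anthropic-version: 2026-10-21' \
      -H "Authorization: Bearer $ANTHROPIC_API_KEY" \
      -d "{\"state\": {\"type\": \"$1\"}}"
}
```

Running `set_compliance_state enabled` twice should leave the settings the same as running it once.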

A `disabled` request that would turn the Compliance API off can be refused
with a 400 error (`error_code` `compliance_api_in_use`) if the organization
has a feature that requires it. The error message says which feature.
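
A caller may want to tell this refusal apart from other failures and surface the message that names the feature. One possible sketch, where the helper name `disable_compliance_api` and its exit code 3 are assumptions chosen for illustration:

```bash
# Hypothetical helper: returns 0 on success, 3 on a refusal, 1 otherwise.
disable_compliance_api() {
  local response http_status body

  # Append the HTTP status on its own final line so it can be split off.
  response=$(curl --silent --show-error --write-out '\n%{http_code}' \
      https://api.anthropic.com/v1/organizations/compliance_settings \
      -H 'Content-Type: application/json' \
      -H 'anthropic-version: 2026-10-21' \
      -H "Authorization: Bearer $ANTHROPIC_API_KEY" \
      -d '{"state": {"type": "disabled"}}') || return 1
  http_status=$(printf '%s\n' "$response" | tail -n 1)
  body=$(printf '%s\n' "$response" | sed '$d')

  if [ "$http_status" = 200 ]; then
    echo "Compliance API disabled"
  elif [ "$http_status" = 400 ] &&
      printf '%s\n' "$body" | grep -q 'compliance_api_in_use'; then
    # The body holds the message that names the blocking feature.
    printf 'refused: %s\n' "$body" >&2
    return 3  # assumed exit code for "refused"
  else
    printf 'HTTP %s: %s\n' "$http_status" "$body" >&2
    return 1
  fi
}
```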

## Headers

- `"anthropic-version": optional string`

  The version of the Claude API you want to use.

  Read more about [versioning and our version history](https://platform.claude.com/docs/en/api/versioning?sdk=http).

- `"anthropic-beta": optional array of AnthropicBeta`

  Send `efs-2026-10-01` in this header to use this endpoint's beta features: additional parameters, accepted values, and response fields.

  - `string`

  - `"computer-use-2024-10-22"`

  - `"computer-use-2025-01-24"`

  - `"output-128k-2025-02-19"`

  - `"mcp-client-2025-04-04"`

  - `"mcp-client-2025-11-20"`

  - `"dev-full-thinking-2025-05-14"`

  - `"interleaved-thinking-2025-05-14"`

  - `"code-execution-2025-05-22"`

  - `"context-1m-2025-08-07"`

  - `"context-management-2025-06-27"`

  - `"model-context-window-exceeded-2025-08-26"`

  - `"fast-mode-2026-02-01"`

  - `"output-300k-2026-03-24"`

  - `"user-profiles-2026-03-24"`

  - `"user-profiles-2026-08-18"`

  - `"user-profiles-2026-09-04"`

  - `"advisor-tool-2026-03-01"`

  - `"managed-agents-2026-04-01"`

  - `"dreaming-2026-04-21"`

  - `"thinking-token-count-2026-05-13"`

  - `"server-side-fallback-2026-06-01"`

  - `"server-side-fallback-2026-07-01"`

  - `"fallback-credit-2026-06-01"`

  - `"fallback-credit-2026-07-01"`

  - `"agent-memory-2026-07-22"`

  - `"mid-conversation-tool-changes-2026-07-01"`

  - `"compact-2026-01-12"`

  - `"computer-use-2025-11-24"`

  - `"mcp-tunnels-2026-06-22"`

  - `"structured-outputs-2025-11-13"`

  - `"task-budgets-2026-03-13"`

  - `"thinking-display-updates-2026-08-18"`

  - `"mid-conversation-output-config-2026-07-01"`

  - `"thinking-binding-controls-2026-08-01"`

  - `"mid-conversation-system-clear-at-2026-08-21"`

  - `"compact-2026-09-04"`

  - `"inline-tools-2026-09-15"`

  - `"mcp-client-2026-09-15"`

  - `"ce-plugins-2026-09-01"`

  - `"spend-limit-reads-2026-09-26"`

  - `"telemetry-destinations-2026-08-11"`

  - `"webhooks-2026-10-07"`

  - `"admin-user-sign-out-2026-10-08"`

  - `"message-threads-2026-08-12"`

  - `"analytics-usage-cost-2026-08-24"`

  - `"experimental-claude-tag-2026-10-21"`

  - `"admin-ip-allowlist-2026-10-22"`

  - `"ce-claude-code-managed-settings-2026-10-06"`

  - `"ce-connectors-2026-09-16"`

  - `"ce-project-tags-2026-10-09"`

  - `"efs-2026-10-01"`

  - `"google-managed-data-controls-2026-09-01"`

  - `"mcp-client-2026-11-21"`

  - `"platform-efs-attestation-2026-11-05"`

  - `"resumption-2026-10-08"`

  - `"thinking-display-titles-2026-12-01"`

  - `"user-profiles-billing-2026-10-01"`
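
The header is typed as an array and can travel as a single HTTP header value, with multiple beta names joined with commas. A small sketch of building it; the helper name `beta_header` is hypothetical, and the second beta name is included only to show the joining:

```bash
# Hypothetical helper: joins its arguments into one anthropic-beta header.
# Multiple values are sent comma-separated.
beta_header() {
  local IFS=,
  printf 'anthropic-beta: %s\n' "$*"
}

beta_header efs-2026-10-01
# prints: anthropic-beta: efs-2026-10-01

beta_header efs-2026-10-01 spend-limit-reads-2026-09-26
# prints: anthropic-beta: efs-2026-10-01,spend-limit-reads-2026-09-26
```

Pass the result to curl with `-H "$(beta_header efs-2026-10-01)"`.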

## Body parameters

- `state: BetaComplianceSettingsStateParam`

  Desired state. Accepts the string shorthand `"enabled"` or `"disabled"` in place of the object form; the response always returns the canonical object form.

  - `BetaComplianceSettingsStateEnabledParam object`

    - `type: "enabled"`

  - `BetaComplianceSettingsStateDisabledParam object`

    - `type: "disabled"`
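
The two accepted forms can be compared side by side. A minimal sketch that builds both request bodies for the same desired state; the variable names are illustrative:

```bash
# Illustrative variables: both bodies request the same state.
state=disabled

# Object form, which matches the shape of `state` in the response.
object_body=$(printf '{"state": {"type": "%s"}}' "$state")

# String shorthand, accepted in requests only.
shorthand_body=$(printf '{"state": "%s"}' "$state")

printf '%s\n' "$object_body"     # prints: {"state": {"type": "disabled"}}
printf '%s\n' "$shorthand_body"  # prints: {"state": "disabled"}
```

Whichever form you send, read the result from `state.type` in the response.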

## Returns

- `BetaComplianceSettings object`

  - `type: "compliance_settings"`

    default: compliance_settings

  - `state: BetaComplianceSettingsState`

    Whether the Compliance API is enabled for this organization.

    - `BetaComplianceSettingsStateEnabled object`

      - `type: "enabled"`

        default: enabled

    - `BetaComplianceSettingsStateDisabled object`

      - `type: "disabled"`

        default: disabled

  - `access_transparency: optional BetaAccessTransparency`

    Read-only. Whether Access Transparency is on for the organization. Returned only when the request sends the `anthropic-beta: efs-2026-10-01` header and Access Transparency is available to the organization; otherwise omitted. If the status can't be read, getting Compliance Settings returns an error. An update still saves in that case, but its response reports `disabled` regardless of the real status, so get the settings again to confirm it.

    - `type: "disabled" or "enabled"`

      - `"disabled"`

      - `"enabled"`
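
Since an update response can report `disabled` when the status could not be read, a separate read gives a more reliable answer. A sketch under two assumptions: the settings can be read with a `GET` on the same path, and `type` is the first key inside `access_transparency`. The helper name `access_transparency_status` and the `omitted` label are hypothetical.

```bash
# Hypothetical helper: prints "enabled", "disabled", or "omitted".
access_transparency_status() {
  local json value

  # Assumption: GET on the same path returns the current settings.
  # --fail turns an error response (status unreadable) into a nonzero exit.
  json=$(curl --silent --show-error --fail \
      https://api.anthropic.com/v1/organizations/compliance_settings \
      -H 'anthropic-version: 2026-10-21' \
      -H 'anthropic-beta: efs-2026-10-01' \
      -H "Authorization: Bearer $ANTHROPIC_API_KEY") || return 1

  # Flatten the JSON and extract access_transparency.type.
  # Assumption: "type" is the first key in that object.
  value=$(printf '%s\n' "$json" | tr '\n' ' ' | sed -n \
      's/.*"access_transparency"[[:space:]]*:[[:space:]]*{[[:space:]]*"type"[[:space:]]*:[[:space:]]*"\([a-z]*\)".*/\1/p')

  # An empty match means the field was not in the response.
  echo "${value:-omitted}"
}
```

The `sed` pattern avoids extra dependencies; a JSON parser such as `jq` is sturdier for production scripts.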

## Errors

Any method can also return the general [HTTP errors](https://platform.claude.com/docs/en/api/errors?sdk=http).

Each code below is the value of `error.details.error_code` in the response body.

- `compliance_api_in_use` (HTTP status 400)

  The Compliance API can't be disabled because the organization has a feature that requires it. The error message says which feature. For help, contact Anthropic support.

- `sandbox_egress_restricted` (HTTP status 403)

  The request came from a Claude sandbox with restricted network access, and such sandboxes can't call this endpoint. Send it from outside the sandbox, or from a sandbox with unrestricted network access.
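
Branching on `error.details.error_code` is more precise than branching on the HTTP status, which other errors can share. A minimal sketch, where the helper name `explain_error` and its messages are hypothetical and the sample body is hand-written with only the documented path, not a captured response:

```bash
# Hypothetical helper: reads an error body on stdin and prints a next step.
explain_error() {
  local code

  # Flatten the JSON and extract the error_code string, if present.
  code=$(tr '\n' ' ' | sed -n \
      's/.*"error_code"[[:space:]]*:[[:space:]]*"\([^"]*\)".*/\1/p')

  case "$code" in
    compliance_api_in_use)
      echo "A feature requires the Compliance API; see the error message." ;;
    sandbox_egress_restricted)
      echo "Resend from outside the restricted sandbox." ;;
    *)
      echo "Handle as a general HTTP error." ;;
  esac
}

# Hand-written sample containing only error.details.error_code.
printf '%s\n' '{"error": {"details": {"error_code": "sandbox_egress_restricted"}}}' |
    explain_error
# prints: Resend from outside the restricted sandbox.
```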

## Example

```bash
curl https://api.anthropic.com/v1/organizations/compliance_settings \
    -H 'Content-Type: application/json' \
    -H 'anthropic-version: 2026-10-21' \
    -H 'anthropic-beta: efs-2026-10-01' \
    -H "Authorization: Bearer $ANTHROPIC_API_KEY" \
    -d '{
          "state": {
            "type": "enabled"
          }
        }'
```

### Response (200)

```json
{
  "state": {
    "type": "enabled"
  },
  "type": "compliance_settings",
  "access_transparency": {
    "type": "disabled"
  }
}
```

## Example (Claude Platform on AWS)

```bash
curl "https://aws-external-anthropic.$AWS_REGION.api.aws/v1/organizations/compliance_settings" \
    -H 'Content-Type: application/json' \
    -H 'anthropic-version: 2026-10-21' \
    --aws-sigv4 "aws:amz:$AWS_REGION:aws-external-anthropic" \
    --user "$AWS_ACCESS_KEY_ID:$AWS_SECRET_ACCESS_KEY" \
    -H "x-amz-security-token: $AWS_SESSION_TOKEN" \
    -H "anthropic-workspace-id: $ANTHROPIC_AWS_WORKSPACE_ID" \
    -d '{
          "state": {
            "type": "enabled"
          }
        }'
```