---
title: Update Deployment
url: https://platform.claude.com/docs/en/api/beta/deployments/update
---

# Update Deployment

**POST** `/v1/deployments/{deployment_id}`

Updates an existing deployment. Body fields that you omit keep their current values.

## Path parameters

- `deployment_id: string`

  Unique identifier of the deployment to update.

## Headers

- `"anthropic-version": optional string`

  The version of the Claude API you want to use.

  Read more about [versioning and our version history](https://platform.claude.com/docs/en/api/versioning?sdk=http).

- `"anthropic-beta": optional array of AnthropicBeta`

  This endpoint is in beta: requests must send `managed-agents-2026-04-01` in this header.

  - `string`

  - `"computer-use-2024-10-22"`

  - `"computer-use-2025-01-24"`

  - `"output-128k-2025-02-19"`

  - `"mcp-client-2025-04-04"`

  - `"mcp-client-2025-11-20"`

  - `"dev-full-thinking-2025-05-14"`

  - `"interleaved-thinking-2025-05-14"`

  - `"code-execution-2025-05-22"`

  - `"context-1m-2025-08-07"`

  - `"context-management-2025-06-27"`

  - `"model-context-window-exceeded-2025-08-26"`

  - `"fast-mode-2026-02-01"`

  - `"output-300k-2026-03-24"`

  - `"user-profiles-2026-03-24"`

  - `"user-profiles-2026-08-18"`

  - `"user-profiles-2026-09-04"`

  - `"advisor-tool-2026-03-01"`

  - `"managed-agents-2026-04-01"`

  - `"dreaming-2026-04-21"`

  - `"thinking-token-count-2026-05-13"`

  - `"server-side-fallback-2026-06-01"`

  - `"server-side-fallback-2026-07-01"`

  - `"fallback-credit-2026-06-01"`

  - `"fallback-credit-2026-07-01"`

  - `"agent-memory-2026-07-22"`

  - `"mid-conversation-tool-changes-2026-07-01"`

  - `"compact-2026-01-12"`

  - `"computer-use-2025-11-24"`

  - `"mcp-tunnels-2026-06-22"`

  - `"structured-outputs-2025-11-13"`

  - `"task-budgets-2026-03-13"`

  - `"thinking-display-updates-2026-08-18"`

  - `"mid-conversation-output-config-2026-07-01"`

  - `"thinking-binding-controls-2026-08-01"`

  - `"mid-conversation-system-clear-at-2026-08-21"`

  - `"compact-2026-09-04"`

  - `"inline-tools-2026-09-15"`

  - `"mcp-client-2026-09-15"`

  - `"ce-plugins-2026-09-01"`

  - `"spend-limit-reads-2026-09-26"`

  - `"telemetry-destinations-2026-08-11"`

  - `"webhooks-2026-10-07"`

  - `"admin-user-sign-out-2026-10-08"`

  - `"message-threads-2026-08-12"`

  - `"analytics-usage-cost-2026-08-24"`

  - `"experimental-claude-tag-2026-10-21"`

  - `"admin-ip-allowlist-2026-10-22"`

  - `"ce-claude-code-managed-settings-2026-10-06"`

  - `"ce-connectors-2026-09-16"`

  - `"ce-project-tags-2026-10-09"`

  - `"efs-2026-10-01"`

  - `"google-managed-data-controls-2026-09-01"`

  - `"mcp-client-2026-11-21"`

  - `"platform-efs-attestation-2026-11-05"`

  - `"resumption-2026-10-08"`

  - `"thinking-display-titles-2026-12-01"`

  - `"user-profiles-billing-2026-10-01"`

- `"anthropic-workspace-id": optional string`

  Optional header to select the Workspace for this request. The value is a Workspace ID (for example, `wrkspc_011CZkZaBF1tNoB5wlCeusgy`).

  Only needed for credentials that can act on more than one Workspace. A credential that belongs to a specific Workspace may omit it; if sent, it must match that Workspace.
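
The sketch below shows one way to assemble these headers: the required beta is always present, and `anthropic-workspace-id` is sent only when a Workspace ID is supplied. The `build_headers` helper is hypothetical, and several beta names are joined with commas in one header value. The version string is the one used in this page's examples.

```bash
# Hypothetical helper: print request headers, one per line.
# $1 = Workspace ID (may be empty); remaining arguments = extra beta names.
build_headers() {
  workspace_id=$1
  shift

  # This beta is required while the endpoint is in beta.
  betas="managed-agents-2026-04-01"
  for beta in "$@"; do
    # Multiple beta names are comma-separated in a single header.
    betas="$betas,$beta"
  done

  printf 'anthropic-version: %s\n' "2026-10-21"
  printf 'anthropic-beta: %s\n' "$betas"

  # Only multi-Workspace credentials need to select a Workspace.
  if [ -n "$workspace_id" ]; then
    printf 'anthropic-workspace-id: %s\n' "$workspace_id"
  fi
}

build_headers "wrkspc_011CZkZaBF1tNoB5wlCeusgy"
```

With curl 7.55.0 or later, you can write this output to a file and pass it with `-H @filename`.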

## Body parameters

- `agent: optional string or BetaManagedAgentsAgentParams`

  Agent to deploy. Accepts the `agent` ID string, which re-pins to the latest version, or an `agent` object with both id and version specified. Omit to preserve. Cannot be cleared.

  - `string`

  - `BetaManagedAgentsAgentParams object`

    Specification for an agent. Provide a specific `version`, or use the short form `agent="agent_id"` for the most recent version.

    - `type: "agent"`

    - `id: string`

      The `agent` ID.

      minLength: 1, maxLength: 128

    - `version: optional number`

      The specific `agent` version to use. Omit to use the latest version. Must be at least 1 if specified.

      format: int32

- `async_tools: optional BetaManagedAgentsSessionAsyncToolsParams`

  Whether the agent in future sessions can keep working and respond to messages while its tool calls run. With `enabled`, the request fails with a 400 error if any model the agent can use does not support async tools. Omit to preserve; cannot be null. Applies from the next run.

  - `BetaManagedAgentsSessionAsyncToolsEnabledParams object`

    The agent can keep working while its tool calls run.

    - `type: "enabled"`

  - `BetaManagedAgentsSessionAsyncToolsDisabledParams object`

    The agent waits for the results of its tool calls before resuming work.

    - `type: "disabled"`

- `budget: optional BetaManagedAgentsBudgetLimit or null`

  Spend ceiling for future sessions. Full replacement. Omit to preserve; send null to clear (sessions created afterwards are uncapped). The model used by the deployment's agent must have a public list price, or the request is rejected. A multiagent roster is re-validated in full each time a fire copies the cap, and that check fails closed in the same way.

  - `type: "limit"`

  - `max_list_cost: BetaMonetaryAmount`

    Maximum list cost the session may accrue. List price is used regardless of any negotiated discount, so the cap triggers no later than the point at which the actual charge reaches this amount.

    - `amount: string`

      Amount in minor units of the currency, as an integer decimal string with no leading zeros: "2500" is $25.00 and "50" is fifty cents. The value is a string rather than a number so that no floating-point rounding is ever applied.

      maxLength: 19, pattern: ^(0|[1-9]\d*)$

    - `currency: BetaCurrency`

      Uppercase ISO-4217 currency code. `USD` is the only currency currently supported; the accepted set is closed and grows only when a new currency is priced.

- `description: optional string or null`

  Description. Omit to preserve; send an empty string or null to clear.

  maxLength: 2048

- `environment_id: optional string`

  ID of the `environment` where sessions run. Omit to preserve. Cannot be cleared.

  maxLength: 128

- `initial_events: optional array of BetaManagedAgentsDeploymentInitialEventParams`

  Initial events. Full replacement. Omit to preserve. Cannot be cleared. Must contain between 1 and 50 events.

  - `BetaManagedAgentsUserMessageEventParams object`

    Parameters for sending a user message to the session.

    - `type: "user.message"`

    - `content: array of BetaManagedAgentsTextBlock or BetaManagedAgentsImageBlock or BetaManagedAgentsDocumentBlock or BetaManagedAgentsRedactedBlock`

      Array of content blocks for the user message.

      - `BetaManagedAgentsTextBlock object`

        Regular text content.

        - `type: "text"`

        - `text: string`

          The text content.

          minLength: 1

      - `BetaManagedAgentsImageBlock object`

        Image content, specified directly as base64 data or as a reference via a URL or file ID.

        - `type: "image"`

        - `source: BetaManagedAgentsBase64ImageSource or BetaManagedAgentsURLImageSource or BetaManagedAgentsFileImageSource`

          The source of the image data.

          - `BetaManagedAgentsBase64ImageSource object`

            Base64-encoded image data.

            - `type: "base64"`

            - `data: string`

              Base64-encoded image data.

              minLength: 1

            - `media_type: string`

              MIME type of the image (e.g., "image/png", "image/jpeg", "image/gif", "image/webp").

              minLength: 1

          - `BetaManagedAgentsURLImageSource object`

            Image referenced by URL.

            - `type: "url"`

            - `url: string`

              URL of the image to fetch.

              minLength: 1

          - `BetaManagedAgentsFileImageSource object`

            Image referenced by file ID.

            - `type: "file"`

            - `file_id: string`

              ID of a previously uploaded file.

              minLength: 1

      - `BetaManagedAgentsDocumentBlock object`

        Document content, specified directly as base64 data or plain text, or as a reference via a URL or file ID.

        - `type: "document"`

        - `source: BetaManagedAgentsBase64DocumentSource or BetaManagedAgentsPlainTextDocumentSource or BetaManagedAgentsURLDocumentSource or BetaManagedAgentsFileDocumentSource`

          The source of the document data.

          - `BetaManagedAgentsBase64DocumentSource object`

            Base64-encoded document data.

            - `type: "base64"`

            - `data: string`

              Base64-encoded document data.

              minLength: 1

            - `media_type: string`

              MIME type of the document (e.g., "application/pdf").

              minLength: 1

          - `BetaManagedAgentsPlainTextDocumentSource object`

            Plain text document content.

            - `type: "text"`

            - `data: string`

              The plain text content.

              minLength: 1

            - `media_type: "text/plain"`

              MIME type of the text content. Must be "text/plain".

          - `BetaManagedAgentsURLDocumentSource object`

            Document referenced by URL.

            - `type: "url"`

            - `url: string`

              URL of the document to fetch.

              minLength: 1

          - `BetaManagedAgentsFileDocumentSource object`

            Document referenced by file ID.

            - `type: "file"`

            - `file_id: string`

              ID of a previously uploaded file.

              minLength: 1

        - `context: optional string or null`

          Additional context about the document for the model.

        - `title: optional string or null`

          The title of the document.

      - `BetaManagedAgentsRedactedBlock object`

        Placeholder for content withheld by Anthropic model policy.

        - `type: "redacted"`

  - `BetaManagedAgentsUserDefineOutcomeEventParams object`

    Parameters for defining an outcome the agent should work toward. The agent begins work on receipt.

    - `type: "user.define_outcome"`

    - `description: string`

      What the agent should produce. This is the task specification.

    - `rubric: BetaManagedAgentsFileRubricParams or BetaManagedAgentsTextRubricParams`

      How to grade the outcome. Text or file reference.

      - `BetaManagedAgentsFileRubricParams object`

        Rubric referenced by a file uploaded via the Files API.

        - `type: "file"`

        - `file_id: string`

          ID of the rubric file.

      - `BetaManagedAgentsTextRubricParams object`

        Rubric content provided inline as text.

        - `type: "text"`

        - `content: string`

          Rubric content. Plain text or Markdown; the grader treats it as freeform text. Maximum 262144 characters.

          maxLength: 262144

    - `max_iterations: optional number or null`

      Maximum number of evaluation and revision cycles before giving up. Default 3, maximum 20.

      format: int32

  - `BetaManagedAgentsSystemMessageEventParams object`

    Privileged context for the accompanying turn and all subsequent turns, appended to the session's system context as a `role: "system"` turn rather than replacing the top-level system prompt. At most one per request: it must be the final event and immediately follow the `user.message`, `user.tool_result`, or `user.custom_tool_result` it accompanies. Only supported on models that accept mid-conversation system messages.

    - `type: "system.message"`

    - `content: array of BetaManagedAgentsSystemContentBlock`

      System content blocks to append. Text-only.

      - `type: "text"`

      - `text: string`

        The text content.

        minLength: 1

- `metadata: optional map[string] or null`

  Metadata patch. Set a key to a string to upsert it, or to null to delete it. Omit the field to preserve. The stored metadata is limited to 16 keys (up to 64 characters each) with values up to 512 characters.

- `name: optional string`

  Human-readable name. Must be non-empty. Omit to preserve. Cannot be cleared.

  maxLength: 256

- `resources: optional array of BetaManagedAgentsGitHubRepositoryResourceParams or BetaManagedAgentsFileResourceParams or BetaManagedAgentsMemoryStoreResourceParam or null`

  Session resources. Full replacement. Omit to preserve; send an empty array or null to clear. Maximum 500.

  - `BetaManagedAgentsGitHubRepositoryResourceParams object`

    Mount a GitHub repository into the session's container.

    - `type: "github_repository"`

    - `url: string`

      GitHub URL of the repository.

      minLength: 1, maxLength: 2048

    - `authorization_token: optional string`

      GitHub authorization token used to clone the repository. Required for private repositories; optional for public ones.

      minLength: 1, maxLength: 4096

    - `checkout: optional BetaManagedAgentsBranchCheckout or BetaManagedAgentsCommitCheckout or null`

      Branch or commit to check out. Defaults to the repository's default branch.

      - `BetaManagedAgentsBranchCheckout object`

        - `type: "branch"`

        - `name: string`

          Branch name to check out.

          minLength: 1, maxLength: 255

      - `BetaManagedAgentsCommitCheckout object`

        - `type: "commit"`

        - `sha: string`

          Full commit SHA to check out.

          minLength: 7, maxLength: 64, pattern: ^[0-9a-fA-F]+$

    - `mount_path: optional string or null`

      Mount path in the container. Defaults to `/workspace/<repo-name>`.

      minLength: 1, maxLength: 4096

  - `BetaManagedAgentsFileResourceParams object`

    Mount a file uploaded via the Files API into the session.

    - `type: "file"`

    - `file_id: string`

      ID of a previously uploaded file.

      minLength: 1, maxLength: 128

    - `mount_path: optional string or null`

      Mount path in the container. Defaults to `/mnt/session/uploads/<file_id>`.

      minLength: 1, maxLength: 4096

  - `BetaManagedAgentsMemoryStoreResourceParam object`

    Parameters for attaching a memory store to an agent session.

    - `type: "memory_store"`

    - `memory_store_id: string`

      The memory store ID (`memstore_...`). Must belong to the caller's organization and workspace.

      pattern: ^memstore_[a-zA-Z0-9_]+$

    - `access: optional "read_write" or "read_only" or null`

      Access mode for the mounted store. Defaults to `read_write`. `read_only` mounts the store as a read-only filesystem.

      - `"read_write"`

      - `"read_only"`

    - `instructions: optional string or null`

      Per-attachment guidance for the agent on how to use this store. Rendered into the memory section of the system prompt. Maximum 4096 characters.

      maxLength: 4096

- `schedule: optional BetaManagedAgentsScheduleParams or null`

  Cron schedule. Full replacement. Omit to preserve; send null to clear (revert to manual-only).

  - `type: "cron"`

  - `expression: string`

    5-field POSIX cron expression: minute hour day-of-month month day-of-week (e.g., `0 9 * * 1-5` for weekdays at 9am). Day-of-week is 0-7, where 0 and 7 both mean Sunday. Extended cron syntax (seconds or year fields, and the special characters `L`, `W`, `#`, and `?`) is not supported, nor are predefined shortcuts such as `@daily`.

    minLength: 1, maxLength: 256

  - `timezone: string`

    Required. IANA timezone identifier (e.g., "America/Los_Angeles", "UTC"). Validated against the IANA timezone database.

    minLength: 1

- `vault_ids: optional array of string or null`

  Vault IDs. Full replacement. Omit to preserve; send an empty array or null to clear. Maximum 50.
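
The update rules above can be combined in one request body. This minimal sketch replaces `budget`, clears `schedule` and `vault_ids`, patches `metadata`, and preserves everything else by omitting it. The `to_minor_units` helper and the metadata keys `owner` and `legacy_tag` are hypothetical, and the helper assumes a non-negative dollar amount with at most two decimal places.

```bash
# Hypothetical helper: convert a dollar string such as "25.00" to cents.
# Uses string operations only, so no floating-point rounding occurs.
# Assumption: non-negative input with at most two decimal places.
to_minor_units() {
  whole=${1%%.*}
  case $1 in
    *.*) frac=${1#*.} ;;
    *)   frac="" ;;
  esac
  # Right-pad the fraction with zeros and keep exactly two digits.
  frac=$(printf '%s00' "$frac" | cut -c1-2)
  # Strip leading zeros but keep a single "0" for a zero amount.
  printf '%s%s\n' "$whole" "$frac" | sed 's/^0*\([0-9]\)/\1/'
}

amount=$(to_minor_units "25.00")   # 2500

# budget: full replacement; schedule: null reverts to manual-only;
# vault_ids: empty array clears; metadata (hypothetical keys): upsert one, delete one.
body=$(cat <<EOF
{
  "budget": {
    "type": "limit",
    "max_list_cost": {"amount": "$amount", "currency": "USD"}
  },
  "schedule": null,
  "vault_ids": [],
  "metadata": {"owner": "reporting", "legacy_tag": null}
}
EOF
)

printf '%s\n' "$body"
```

Because `name`, `agent`, and `initial_events` do not appear in the body, they keep their current values.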

## Returns

- `BetaManagedAgentsDeployment object`

  A deployment is a configured instance of an agent. It binds the agent to everything needed to run it autonomously: an environment, credentials, initial events, and an optional schedule.

  - `type: "deployment"`

  - `id: string`

    Unique identifier for this deployment.

  - `agent: BetaManagedAgentsAgentReference`

    Reference to the agent this deployment runs, resolved to a concrete version.

    - `type: "agent"`

    - `id: string`

    - `version: number`

      format: int32

  - `archived_at: string or null`

    Time the deployment was archived. Null if not archived.

    format: date-time

  - `async_tools: BetaManagedAgentsSessionAsyncTools`

    Whether the agent can keep working and respond to messages while its tool calls run. Applies to each session created from this deployment.

    - `BetaManagedAgentsSessionAsyncToolsEnabled object`

      The agent can keep working while its tool calls run.

      - `type: "enabled"`

    - `BetaManagedAgentsSessionAsyncToolsDisabled object`

      The agent waits for the results of its tool calls before resuming work.

      - `type: "disabled"`

  - `created_at: string`

    Time the deployment was created.

    format: date-time

  - `description: string or null`

    Description of what the deployment does.

  - `environment_id: string`

    ID of the `environment` where sessions run.

  - `initial_events: array of BetaManagedAgentsDeploymentInitialEvent`

    Events sent to each session immediately after creation.

    - `BetaManagedAgentsDeploymentUserMessageEvent object`

      A user message sent to the session.

      - `type: "user.message"`

      - `content: array of BetaManagedAgentsTextBlock or BetaManagedAgentsImageBlock or BetaManagedAgentsDocumentBlock or BetaManagedAgentsRedactedBlock`

        Array of content blocks for the user message.

        - `BetaManagedAgentsTextBlock object`

          Regular text content.

          - `type: "text"`

          - `text: string`

            The text content.

            minLength: 1

        - `BetaManagedAgentsImageBlock object`

          Image content, specified directly as base64 data or as a reference via a URL or file ID.

          - `type: "image"`

          - `source: BetaManagedAgentsBase64ImageSource or BetaManagedAgentsURLImageSource or BetaManagedAgentsFileImageSource`

            The source of the image data.

            - `BetaManagedAgentsBase64ImageSource object`

              Base64-encoded image data.

              - `type: "base64"`

              - `data: string`

                Base64-encoded image data.

                minLength: 1

              - `media_type: string`

                MIME type of the image (e.g., "image/png", "image/jpeg", "image/gif", "image/webp").

                minLength: 1

            - `BetaManagedAgentsURLImageSource object`

              Image referenced by URL.

              - `type: "url"`

              - `url: string`

                URL of the image to fetch.

                minLength: 1

            - `BetaManagedAgentsFileImageSource object`

              Image referenced by file ID.

              - `type: "file"`

              - `file_id: string`

                ID of a previously uploaded file.

                minLength: 1

        - `BetaManagedAgentsDocumentBlock object`

          Document content, specified directly as base64 data or plain text, or as a reference via a URL or file ID.

          - `type: "document"`

          - `source: BetaManagedAgentsBase64DocumentSource or BetaManagedAgentsPlainTextDocumentSource or BetaManagedAgentsURLDocumentSource or BetaManagedAgentsFileDocumentSource`

            The source of the document data.

            - `BetaManagedAgentsBase64DocumentSource object`

              Base64-encoded document data.

              - `type: "base64"`

              - `data: string`

                Base64-encoded document data.

                minLength: 1

              - `media_type: string`

                MIME type of the document (e.g., "application/pdf").

                minLength: 1

            - `BetaManagedAgentsPlainTextDocumentSource object`

              Plain text document content.

              - `type: "text"`

              - `data: string`

                The plain text content.

                minLength: 1

              - `media_type: "text/plain"`

                MIME type of the text content. Must be "text/plain".

            - `BetaManagedAgentsURLDocumentSource object`

              Document referenced by URL.

              - `type: "url"`

              - `url: string`

                URL of the document to fetch.

                minLength: 1

            - `BetaManagedAgentsFileDocumentSource object`

              Document referenced by file ID.

              - `type: "file"`

              - `file_id: string`

                ID of a previously uploaded file.

                minLength: 1

          - `context: optional string or null`

            Additional context about the document for the model.

          - `title: optional string or null`

            The title of the document.

        - `BetaManagedAgentsRedactedBlock object`

          Placeholder for content withheld by Anthropic model policy.

          - `type: "redacted"`

    - `BetaManagedAgentsDeploymentUserDefineOutcomeEvent object`

      An outcome the agent should work toward. The agent begins work on receipt.

      - `type: "user.define_outcome"`

      - `description: string`

        What the agent should produce. This is the task specification.

      - `rubric: BetaManagedAgentsFileRubric or BetaManagedAgentsTextRubric`

        How to grade the outcome. Text or file reference.

        - `BetaManagedAgentsFileRubric object`

          Rubric referenced by a file uploaded via the Files API.

          - `type: "file"`

          - `file_id: string`

            ID of the rubric file.

        - `BetaManagedAgentsTextRubric object`

          Rubric content provided inline as text.

          - `type: "text"`

          - `content: string`

            Rubric content. Plain text or Markdown; the grader treats it as freeform text.

      - `max_iterations: optional number or null`

        Maximum number of evaluation and revision cycles before giving up. Default 3, maximum 20.

        format: int32

    - `BetaManagedAgentsDeploymentSystemMessageEvent object`

      Privileged context for the accompanying turn and all subsequent turns, appended to the session's system context as a `role: "system"` turn rather than replacing the top-level system prompt.

      - `type: "system.message"`

      - `content: array of BetaManagedAgentsSystemContentBlock`

        System content blocks to append. Text-only.

        - `type: "text"`

        - `text: string`

          The text content.

          minLength: 1

  - `metadata: map[string]`

    Arbitrary key-value metadata. Maximum 16 pairs.

  - `name: string`

    Human-readable name.

  - `paused_reason: BetaManagedAgentsDeploymentPausedReason or null`

    Why the deployment is `paused`. Non-null exactly when `status` is `paused`; null otherwise.

    - `BetaManagedAgentsManualDeploymentPausedReason object`

      The caller invoked the pause endpoint on the deployment.

      - `type: "manual"`

    - `BetaManagedAgentsErrorDeploymentPausedReason object`

      A scheduled fire recorded a failed run whose error automatically paused the deployment.

      - `type: "error"`

      - `error: BetaManagedAgentsDeploymentPausedReasonErrorObject`

        The failed run's error.

        - `BetaManagedAgentsEnvironmentArchivedDeploymentPausedReasonErrorObject object`

          The deployment's environment was archived.

          - `type: "environment_archived_error"`

        - `BetaManagedAgentsAgentArchivedDeploymentPausedReasonErrorObject object`

          The deployment's agent was archived.

          - `type: "agent_archived_error"`

        - `BetaManagedAgentsEnvironmentNotFoundDeploymentPausedReasonErrorObject object`

          The deployment's environment no longer exists.

          - `type: "environment_not_found_error"`

        - `BetaManagedAgentsVaultNotFoundDeploymentPausedReasonErrorObject object`

          A vault referenced by the deployment no longer exists.

          - `type: "vault_not_found_error"`

        - `BetaManagedAgentsFileNotFoundDeploymentPausedReasonErrorObject object`

          A file resource referenced by the deployment no longer exists.

          - `type: "file_not_found_error"`

        - `BetaManagedAgentsSessionResourceNotFoundDeploymentPausedReasonErrorObject object`

          A referenced resource no longer exists and its kind was not reported.

          - `type: "session_resource_not_found_error"`

        - `BetaManagedAgentsWorkspaceArchivedDeploymentPausedReasonErrorObject object`

          The deployment's workspace was archived.

          - `type: "workspace_archived_error"`

        - `BetaManagedAgentsOrganizationDisabledDeploymentPausedReasonErrorObject object`

          The deployment's organization is disabled.

          - `type: "organization_disabled_error"`

        - `BetaManagedAgentsMemoryStoreArchivedDeploymentPausedReasonErrorObject object`

          A memory store referenced by the deployment is archived.

          - `type: "memory_store_archived_error"`

        - `BetaManagedAgentsSkillNotFoundDeploymentPausedReasonErrorObject object`

          A skill referenced by the deployment's agent no longer exists.

          - `type: "skill_not_found_error"`

        - `BetaManagedAgentsVaultArchivedDeploymentPausedReasonErrorObject object`

          A vault referenced by the deployment is archived.

          - `type: "vault_archived_error"`

        - `BetaManagedAgentsUnknownDeploymentPausedReasonErrorObject object`

          An unrecognized error auto-paused the deployment. A fallback variant; matches a run whose `error.type` is `unknown_error`.

          - `type: "unknown_error"`

        - `BetaManagedAgentsSelfHostedResourcesUnsupportedDeploymentPausedReasonErrorObject object`

          The deployment configures resources, but its environment is self-hosted and cannot mount them.

          - `type: "self_hosted_resources_unsupported_error"`

        - `BetaManagedAgentsMCPEgressBlockedDeploymentPausedReasonErrorObject object`

          An MCP server host used by the deployment's agent is blocked by the environment's network policy.

          - `type: "mcp_egress_blocked_error"`

  - `resources: array of BetaManagedAgentsSessionResourceConfig`

    Resources attached to sessions created from this deployment. Echoes the input minus write-only credentials.

    - `BetaManagedAgentsGitHubRepositoryResourceConfig object`

      A GitHub repository mounted into each session's container. The authorization token is write-only and never returned.

      - `type: "github_repository"`

      - `url: string`

        GitHub URL of the repository.

      - `checkout: optional BetaManagedAgentsBranchCheckout or BetaManagedAgentsCommitCheckout or null`

        Branch or commit to check out. Defaults to the repository's default branch.

        - `BetaManagedAgentsBranchCheckout object`

          - `type: "branch"`

          - `name: string`

            Branch name to check out.

            minLength: 1, maxLength: 255

        - `BetaManagedAgentsCommitCheckout object`

          - `type: "commit"`

          - `sha: string`

            Full commit SHA to check out.

            minLength: 7, maxLength: 64, pattern: ^[0-9a-fA-F]+$

      - `mount_path: optional string or null`

        Mount path in the container. Defaults to `/workspace/<repo-name>`.

    - `BetaManagedAgentsFileResourceConfig object`

      A file mounted into each session's container.

      - `type: "file"`

      - `file_id: string`

        ID of a previously uploaded file.

      - `mount_path: optional string or null`

        Mount path in the container. Defaults to `/mnt/session/uploads/<file_id>`.

    - `BetaManagedAgentsMemoryStoreResourceConfig object`

      A memory store attached to each session created from this deployment.

      - `type: "memory_store"`

      - `memory_store_id: string`

        The memory store ID (`memstore_...`). Must belong to the caller's organization and workspace.

      - `access: optional "read_write" or "read_only" or null`

        Access mode for the mounted store. Defaults to `read_write`. `read_only` mounts the store as a read-only filesystem.

        - `"read_write"`

        - `"read_only"`

      - `instructions: optional string or null`

        Per-attachment guidance for the agent on how to use this store. Rendered into the memory section of the system prompt. Maximum 4096 characters.

  - `schedule: BetaManagedAgentsSchedule or null`

    Recurring cron schedule. Presence enables scheduled execution; null means manual-only. Includes computed timestamps (next fire times, last run) on the cron variant.

    - `type: "cron"`

    - `expression: string`

      5-field POSIX cron expression: minute hour day-of-month month day-of-week (e.g., `0 9 * * 1-5` for weekdays at 9am). Day-of-week is 0-7, where 0 and 7 both mean Sunday. Extended cron syntax (seconds or year fields, and the special characters `L`, `W`, `#`, and `?`) is not supported, nor are predefined shortcuts such as `@daily`.

      minLength: 1, maxLength: 256

    - `timezone: string`

      IANA timezone identifier (e.g., "America/Los_Angeles", "UTC").

      minLength: 1

    - `last_run_at: optional string or null`

      Time the most recent scheduled run actually started. Null until one completes; preserved after the deployment is archived. Manual runs do not update this.

      format: date-time

    - `upcoming_runs_at: optional array of string`

      Up to 5 timestamps of upcoming cron occurrences. Non-empty for active and paused deployments (reflects what the schedule would do if unpaused); empty once the deployment is archived (`archived_at` set). Each fire is offset by a small per-schedule jitter, so a run will actually start at or shortly after its listed time.

  - `status: BetaManagedAgentsDeploymentStatus`

    Computed status of the deployment: `active` or `paused`. Archived deployments report `active` with `archived_at` set.

    - `"active"`

      The deployment is active and can run sessions. Archived deployments also report this status; check `archived_at` to distinguish them.

    - `"paused"`

      The deployment is paused. Autonomous triggers are suppressed; manual runs are still permitted.

  - `updated_at: string`

    Time the deployment was last updated.

    format: date-time

  - `vault_ids: array of string`

    Vault IDs supplying stored credentials for sessions created from this deployment.

  - `budget: optional BetaManagedAgentsBudgetLimit or null`

    Spend ceiling stamped onto each session created from this deployment. Absent when no budget is set.

    - `type: "limit"`

    - `max_list_cost: BetaMonetaryAmount`

      Maximum list cost the session may accrue. List price is used regardless of any negotiated discount, so the cap triggers no later than the point at which the actual charge reaches this amount.

      - `amount: string`

        Amount in minor units of the currency, as an integer decimal string with no leading zeros: "2500" is $25.00 and "50" is fifty cents. The value is a string rather than a number so that no floating-point rounding is ever applied.

        maxLength: 19, pattern: ^(0|[1-9]\d*)$

      - `currency: BetaCurrency`

        Uppercase ISO-4217 currency code. `USD` is the only currency currently supported; the accepted set is closed and grows only when a new currency is priced.
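
Because archived deployments also report `active`, `status` alone does not tell you whether a deployment is live. The sketch below combines `status`, `archived_at`, and `paused_reason.type` into a single label. The `deployment_state` helper is hypothetical, and it assumes the three values were already extracted from the response, with JSON null passed as the literal string `null`.

```bash
# Hypothetical helper: derive one label from three response fields.
# $1 = status, $2 = archived_at, $3 = paused_reason.type
# Assumption: JSON null arrives as the literal string "null".
deployment_state() {
  dep_status=$1
  archived_at=$2
  paused_type=$3

  if [ "$archived_at" != "null" ]; then
    # Check archival first: archived deployments still report "active".
    echo "archived"
  elif [ "$dep_status" = "paused" ]; then
    # paused_reason is non-null exactly when status is "paused".
    echo "paused ($paused_type)"
  else
    echo "active"
  fi
}

deployment_state "active" "null" "null"                  # active
deployment_state "paused" "null" "manual"                # paused (manual)
deployment_state "active" "2026-03-20T10:00:00Z" "null"  # archived
```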

## Example

```bash
curl https://api.anthropic.com/v1/deployments/$DEPLOYMENT_ID \
    -H 'Content-Type: application/json' \
    -H 'anthropic-version: 2026-10-21' \
    -H 'anthropic-beta: managed-agents-2026-04-01' \
    -H "Authorization: Bearer $ANTHROPIC_API_KEY" \
    -d '{
          "schedule": {
            "expression": "0 9 * * 1-5",
            "timezone": "America/Los_Angeles",
            "type": "cron"
          }
        }'
```

### Response (200)

```json
{
  "id": "depl_011CZkZcDH3vPqd7xnEfwTai",
  "agent": {
    "id": "agent_011CZkYpogX7uDKUyvBTophP",
    "type": "agent",
    "version": 1
  },
  "archived_at": null,
  "async_tools": {
    "type": "disabled"
  },
  "created_at": "2026-03-15T10:00:00Z",
  "description": "Compiles yesterday's orders into a report every weekday morning.",
  "environment_id": "env_011CZkZ9X2dpNyB7HsEFoRfW",
  "initial_events": [
    {
      "content": [
        {
          "text": "Compile yesterday's orders into report.md.",
          "type": "text"
        }
      ],
      "type": "user.message"
    }
  ],
  "metadata": {},
  "name": "Daily order report",
  "paused_reason": null,
  "resources": [],
  "schedule": {
    "expression": "0 9 * * 1-5",
    "timezone": "America/Los_Angeles",
    "type": "cron",
    "last_run_at": "2026-03-16T16:00:09Z",
    "upcoming_runs_at": [
      "2026-03-17T16:00:00Z",
      "2026-03-18T16:00:00Z"
    ]
  },
  "status": "active",
  "type": "deployment",
  "updated_at": "2026-03-15T10:00:00Z",
  "vault_ids": [
    "vlt_011CZkZDLs7fYzm1hXNPeRjv"
  ],
  "budget": {
    "max_list_cost": {
      "amount": "2500",
      "currency": "USD"
    },
    "type": "limit"
  }
}
```
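
Before sending a schedule like the one in this example, a client can catch the unsupported cron forms locally. The sketch below is a rough pre-check, not the server's validator. The `check_cron` helper is hypothetical: it assumes numeric fields only, lets `/` through, and does not check value ranges.

```bash
# Hypothetical pre-check for a 5-field cron expression.
check_cron() {
  # Assumption: numeric fields only. This rejects L, W, #, ?, and @ shortcuts.
  printf '%s\n' "$1" | grep -Eq '^[0-9*,/ -]+$' || return 1
  # Exactly five fields: no seconds or year field.
  [ "$(printf '%s\n' "$1" | wc -w)" -eq 5 ]
}

for expr in "0 9 * * 1-5" "@daily" "0 0 9 * * 1-5" "0 9 L * *"; do
  if check_cron "$expr"; then
    printf 'ok: %s\n' "$expr"
  else
    printf 'rejected: %s\n' "$expr"
  fi
done
```

Only `0 9 * * 1-5` passes. The response timestamps are in UTC: on these dates `America/Los_Angeles` is on daylight saving time (UTC-7), so 09:00 local time appears as `16:00:00Z`.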

## Example (Claude Platform on AWS)

```bash
curl https://aws-external-anthropic.$AWS_REGION.api.aws/v1/deployments/$DEPLOYMENT_ID \
    -H 'Content-Type: application/json' \
    -H 'anthropic-version: 2026-10-21' \
    -H 'anthropic-beta: managed-agents-2026-04-01' \
    --aws-sigv4 "aws:amz:$AWS_REGION:aws-external-anthropic" \
    --user "$AWS_ACCESS_KEY_ID:$AWS_SECRET_ACCESS_KEY" \
    -H "x-amz-security-token: $AWS_SESSION_TOKEN" \
    -H "anthropic-workspace-id: $ANTHROPIC_AWS_WORKSPACE_ID" \
    -d '{
          "schedule": {
            "expression": "0 9 * * 1-5",
            "timezone": "America/Los_Angeles",
            "type": "cron"
          }
        }'
```

## Example (Google Cloud, Anthropic managed)

```bash
curl https://claude.googleapis.com/v1/projects/$ANTHROPIC_GOOGLE_CLOUD_PROJECT/locations/global/workspaces/$ANTHROPIC_GOOGLE_CLOUD_WORKSPACE_ID/invoke/v1/deployments/$DEPLOYMENT_ID \
    -H 'Content-Type: application/json' \
    -H 'anthropic-version: 2026-10-21' \
    -H 'anthropic-beta: managed-agents-2026-04-01' \
    -H "Authorization: Bearer $(gcloud auth application-default print-access-token)" \
    -d '{
          "schedule": {
            "expression": "0 9 * * 1-5",
            "timezone": "America/Los_Angeles",
            "type": "cron"
          }
        }'
```
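
## Example (replace initial events)

`initial_events` is a full replacement, and a `system.message` must be the final event and immediately follow the `user.message` it accompanies. This sketch shows a body that respects that ordering. The `update_deployment` wrapper and both message texts are hypothetical, the URL and headers are copied from the first example on this page, and the agent's model is assumed to accept mid-conversation system messages.

```bash
# Hypothetical message texts; the system.message comes last,
# directly after the user.message it accompanies.
events_body='{
  "initial_events": [
    {
      "type": "user.message",
      "content": [{"type": "text", "text": "Compile the latest orders into report.md."}]
    },
    {
      "type": "system.message",
      "content": [{"type": "text", "text": "Round all totals to two decimal places."}]
    }
  ]
}'

# Hypothetical wrapper: $1 = deployment ID, $2 = JSON body.
# Passing -d makes curl send a POST request.
update_deployment() {
  curl "https://api.anthropic.com/v1/deployments/$1" \
      -H 'Content-Type: application/json' \
      -H 'anthropic-version: 2026-10-21' \
      -H 'anthropic-beta: managed-agents-2026-04-01' \
      -H "Authorization: Bearer $ANTHROPIC_API_KEY" \
      -d "$2"
}
```

Call it as `update_deployment "$DEPLOYMENT_ID" "$events_body"`. Any previously configured initial events that are not in the array are dropped.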