---
title: Update Environment
url: https://platform.claude.com/docs/en/api/beta/environments/update
---

# Update Environment

**POST** `/v1/environments/{environment_id}`

Update an existing environment's configuration.

## Path parameters

- `environment_id: string`

  The ID of the environment to update (for example, `env_011CZkZ9X2dpNyB7HsEFoRfW`).

## Headers

- `"anthropic-version": optional string`

  The version of the Claude API you want to use.

  Read more about [versioning and our version history](https://platform.claude.com/docs/en/api/versioning?sdk=http).

- `"anthropic-beta": optional array of AnthropicBeta`

  Optional header to specify the beta version(s) you want to use.

  - `string`

  - `"computer-use-2024-10-22"`

  - `"computer-use-2025-01-24"`

  - `"output-128k-2025-02-19"`

  - `"mcp-client-2025-04-04"`

  - `"mcp-client-2025-11-20"`

  - `"dev-full-thinking-2025-05-14"`

  - `"interleaved-thinking-2025-05-14"`

  - `"code-execution-2025-05-22"`

  - `"context-1m-2025-08-07"`

  - `"context-management-2025-06-27"`

  - `"model-context-window-exceeded-2025-08-26"`

  - `"fast-mode-2026-02-01"`

  - `"output-300k-2026-03-24"`

  - `"user-profiles-2026-03-24"`

  - `"user-profiles-2026-08-18"`

  - `"user-profiles-2026-09-04"`

  - `"advisor-tool-2026-03-01"`

  - `"managed-agents-2026-04-01"`

  - `"dreaming-2026-04-21"`

  - `"thinking-token-count-2026-05-13"`

  - `"server-side-fallback-2026-06-01"`

  - `"server-side-fallback-2026-07-01"`

  - `"fallback-credit-2026-06-01"`

  - `"fallback-credit-2026-07-01"`

  - `"agent-memory-2026-07-22"`

  - `"mid-conversation-tool-changes-2026-07-01"`

  - `"compact-2026-01-12"`

  - `"computer-use-2025-11-24"`

  - `"mcp-tunnels-2026-06-22"`

  - `"structured-outputs-2025-11-13"`

  - `"task-budgets-2026-03-13"`

  - `"thinking-display-updates-2026-08-18"`

  - `"mid-conversation-output-config-2026-07-01"`

  - `"thinking-binding-controls-2026-08-01"`

  - `"mid-conversation-system-clear-at-2026-08-21"`

  - `"compact-2026-09-04"`

  - `"inline-tools-2026-09-15"`

  - `"mcp-client-2026-09-15"`

  - `"ce-plugins-2026-09-01"`

  - `"spend-limit-reads-2026-09-26"`

  - `"telemetry-destinations-2026-08-11"`

  - `"webhooks-2026-10-07"`

  - `"admin-user-sign-out-2026-10-08"`

  - `"message-threads-2026-08-12"`

  - `"analytics-usage-cost-2026-08-24"`

  - `"experimental-claude-tag-2026-10-21"`

  - `"admin-ip-allowlist-2026-10-22"`

  - `"ce-claude-code-managed-settings-2026-10-06"`

  - `"ce-connectors-2026-09-16"`

  - `"ce-project-tags-2026-10-09"`

  - `"efs-2026-10-01"`

  - `"google-managed-data-controls-2026-09-01"`

  - `"mcp-client-2026-11-21"`

  - `"platform-efs-attestation-2026-11-05"`

  - `"resumption-2026-10-08"`

  - `"thinking-display-titles-2026-12-01"`

  - `"user-profiles-billing-2026-10-01"`

- `"anthropic-workspace-id": optional string`

  Optional header to select the Workspace for this request. The value is a Workspace ID (for example, `wrkspc_011CZkZaBF1tNoB5wlCeusgy`).

  Only needed for credentials that can act on more than one Workspace. A credential that belongs to a specific Workspace may omit it; if sent, it must match that Workspace.
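
The headers above can be assembled with a small helper that sends `anthropic-workspace-id` only when a Workspace ID is supplied. This is a minimal sketch: `build_headers` is a hypothetical name, the version and beta values are copied from this page, and joining several beta values with commas in one header is an assumption.

```bash
# Hypothetical helper: prints one request header per line.
# Usage: build_headers WORKSPACE_ID BETA [BETA...]
# The parentheses run the body in a subshell, so the IFS change stays local.
build_headers() (
  workspace_id=$1
  shift
  # Assumption: multiple beta values share one comma-separated header.
  IFS=,
  echo 'Content-Type: application/json'
  echo 'anthropic-version: 2026-10-21'
  echo "anthropic-beta: $*"
  # Skip the Workspace header when no Workspace ID was given.
  if [ -n "$workspace_id" ]; then
    echo "anthropic-workspace-id: $workspace_id"
  fi
)

# Credential bound to one Workspace: the Workspace header may be omitted.
build_headers '' managed-agents-2026-04-01

# Credential that can act on several Workspaces: name the target Workspace.
build_headers wrkspc_011CZkZaBF1tNoB5wlCeusgy managed-agents-2026-04-01
```

Redirect the output to a file and pass it to curl 7.55.0 or later with `-H @headers.txt` (a hypothetical file name), alongside your authentication header.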

## Body parameters

- `config: optional BetaCloudConfigParams or BetaSelfHostedConfigParams or null`

  Updated environment configuration. `config.type` must match the environment's stored type, which cannot change after creation.

  - `BetaCloudConfigParams object`

    Request params for `cloud` environment configuration.

    Fields default to `null`; on update, omitted fields keep their existing values.

    - `type: "cloud"`

      Environment type

    - `networking: optional BetaUnrestrictedNetwork or BetaLimitedNetworkParams or null`

      Network configuration policy. Omit on update to preserve the existing value.

      - `BetaUnrestrictedNetwork object`

        Unrestricted network access.

        - `type: "unrestricted"`

          Network policy type

      - `BetaLimitedNetworkParams object`

        Limited network request params.

        Fields default to `null`; on update, omitted fields keep their existing values.

        - `type: "limited"`

          Network policy type

        - `allow_mcp_servers: optional boolean or null`

          Permits outbound access to MCP server endpoints configured on the agent, beyond those listed in the `allowed_hosts` array. Defaults to `false`.

        - `allow_package_managers: optional boolean or null`

          Permits outbound access to public package registries (PyPI, npm, etc.) beyond those listed in the `allowed_hosts` array. Defaults to `false` on creation. Must be `true` when `packages` are specified.

        - `allowed_hosts: optional array of string or null`

          Specifies domains the container can reach.

    - `packages: optional BetaPackagesParams or null`

      Package manager configuration. Under `limited` networking, requires `networking.allow_package_managers` to be `true`. Omit on update to preserve the existing value.

      - `type: optional "packages"`

        Package configuration type

        default: packages

      - `apt: optional array of string or null`

        Ubuntu/Debian packages to install

      - `cargo: optional array of string or null`

        Rust packages to install

      - `gem: optional array of string or null`

        Ruby packages to install

      - `go: optional array of string or null`

        Go packages to install

      - `npm: optional array of string or null`

        Node.js packages to install

      - `pip: optional array of string or null`

        Python packages to install

  - `BetaSelfHostedConfigParams object`

    Request params for `self_hosted` environment configuration.

    - `type: "self_hosted"`

      Environment type

- `description: optional string or null`

  Updated description of the environment. Omit it to preserve the existing value; send `null` to clear it to `null`; an empty string is stored as an empty string.

  maxLength: 1024

- `metadata: optional map[string]`

  User-provided metadata key-value pairs. Set a value to `null` or an empty string to delete the key.

- `name: optional string or null`

  Updated name for the environment

  minLength: 1, maxLength: 256

- `scope: optional "organization" or "account" or null`

  The visibility scope for this environment. `organization` makes the environment visible to all accounts. `account` restricts visibility to the owning account only.

  - `"organization"`

  - `"account"`
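
An empty string means different things for `description` and `metadata`, so the request bodies below sketch each case side by side. The shell variable names and the metadata keys (`team`, `owner`, `ticket`) are hypothetical.

```bash
# description omitted: the stored description is preserved.
RENAME_ONLY='{"name": "python-data-analysis"}'

# description null: the stored description is cleared to null.
CLEAR_DESCRIPTION='{"description": null}'

# description empty: an empty string is stored, not null.
EMPTY_DESCRIPTION='{"description": ""}'

# metadata (hypothetical keys): sets "team" and deletes "owner" and "ticket",
# because both null and an empty string delete a key.
EDIT_METADATA='{"metadata": {"team": "analytics", "owner": null, "ticket": ""}}'

# scope: restrict visibility to the owning account.
RESTRICT_SCOPE='{"scope": "account"}'

# Print each body; any one of them can be passed to curl with -d.
printf '%s\n' "$RENAME_ONLY" "$CLEAR_DESCRIPTION" "$EMPTY_DESCRIPTION" \
  "$EDIT_METADATA" "$RESTRICT_SCOPE"
```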

## Returns

- `BetaEnvironment object`

  Unified Environment resource for both cloud and self-hosted environments.

  - `type: "environment"`

    The type of object (always `environment`)

    default: environment

  - `id: string`

    Environment identifier (e.g., `env_...`)

  - `archived_at: string or null`

    RFC 3339 timestamp of when the environment was archived, or `null` if it is not archived

  - `config: BetaCloudConfig or BetaSelfHostedConfig`

    Environment configuration (either Anthropic Cloud or self-hosted)

    - `BetaCloudConfig object`

      `cloud` environment configuration.

      - `type: "cloud"`

        Environment type

      - `networking: BetaUnrestrictedNetwork or BetaLimitedNetwork`

        Network configuration policy.

        - `BetaUnrestrictedNetwork object`

          Unrestricted network access.

          - `type: "unrestricted"`

            Network policy type

        - `BetaLimitedNetwork object`

          Limited network access.

          - `type: "limited"`

            Network policy type

          - `allow_mcp_servers: boolean`

            Permits outbound access to MCP server endpoints configured on the agent, beyond those listed in the `allowed_hosts` array.

          - `allow_package_managers: boolean`

            Permits outbound access to public package registries (PyPI, npm, etc.) beyond those listed in the `allowed_hosts` array.

          - `allowed_hosts: array of string`

            Specifies domains the container can reach.

      - `packages: BetaPackages`

        Package manager configuration.

        - `type: optional "packages"`

          Package configuration type

          default: packages

        - `apt: array of string`

          Ubuntu/Debian packages to install

        - `cargo: array of string`

          Rust packages to install

        - `gem: array of string`

          Ruby packages to install

        - `go: array of string`

          Go packages to install

        - `npm: array of string`

          Node.js packages to install

        - `pip: array of string`

          Python packages to install

    - `BetaSelfHostedConfig object`

      Configuration for self-hosted environments.

      - `type: "self_hosted"`

        Environment type

  - `created_at: string`

    RFC 3339 timestamp of when the environment was created

  - `description: string or null`

    User-provided description for the environment; `null` when unset

  - `metadata: map[string]`

    User-provided metadata key-value pairs

  - `name: string`

    Human-readable name for the environment

  - `updated_at: string`

    RFC 3339 timestamp of when the environment was last updated

  - `scope: optional "organization" or "account"`

    The visibility scope for this environment. `organization` means visible to all accounts. `account` means visible only to the owning account.

    - `"organization"`

    - `"account"`
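
Two fields of the returned object affect later updates: `config.type` is fixed after creation, and a non-null `archived_at` marks an environment that cannot be updated. The sketch below reads both from a `BetaEnvironment` body. `describe_environment` is a hypothetical helper, the sample body is trimmed to the relevant fields, and the text matching assumes no `metadata` entry has the key `type` with the value `cloud` or `self_hosted`.

```bash
# Hypothetical helper: prints "<config type> <active|archived>" for a response body.
describe_environment() (
  body=$1
  # archived_at is null unless the environment has been archived.
  if printf '%s\n' "$body" | grep -Eq '"archived_at":[[:space:]]*null'; then
    state=active
  else
    state=archived
  fi
  # Assumption: only config.type carries the value "cloud" or "self_hosted".
  config_type=$(printf '%s\n' "$body" |
    grep -Eo '"type":[[:space:]]*"(cloud|self_hosted)"' |
    head -n 1 | cut -d'"' -f4)
  echo "$config_type $state"
)

# Trimmed sample body, for illustration only.
describe_environment '{"type": "environment", "archived_at": null, "config": {"type": "self_hosted"}}'
# prints "self_hosted active"
```

Text matching keeps the sketch free of extra dependencies; a JSON parser such as `jq` is the safer choice for production scripts.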

## Errors

Any method can also return the general [HTTP errors](https://platform.claude.com/docs/en/api/errors?sdk=http).

Each code below is the value of `error.details.error_code` in the response body.

- `claude_code_key_creator_not_member` (HTTP status 400)

  The API key belongs to the Claude Code workspace, and the user who created it is no longer a member of the organization or of that workspace.

- `environment_archived` (HTTP status 400)

  The environment is archived, so it cannot be updated.

- `invalid_config_type_change` (HTTP status 400)

  `config.type` differs from the environment's stored type, which cannot change after creation.

- `organization_on_hold` (HTTP status 400)

  Anthropic has disabled the organization for trust and safety reasons. An organization disabled for any other reason, such as billing, does not receive this code. When present, `appeal_url` is where the organization can appeal.

- `environment_update_disabled` (HTTP status 403)

  Anthropic has turned off updating environments for this organization. Existing environments still work as they are.
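
Four of these codes share HTTP status 400, so a client needs `error.details.error_code` to tell them apart. A minimal sketch follows; `explain_error` and its messages are hypothetical, and the sample body is trimmed to the one documented field path.

```bash
# Hypothetical helper: prints a short explanation for an error response body.
explain_error() (
  # Assumption: "error_code" appears once in the body, as a JSON string.
  code=$(printf '%s\n' "$1" |
    sed -n 's/.*"error_code":[[:space:]]*"\([^"]*\)".*/\1/p')
  case "$code" in
    claude_code_key_creator_not_member)
      echo 'The API key creator is no longer a member.' ;;
    environment_archived)
      echo 'The environment is archived.' ;;
    invalid_config_type_change)
      echo 'config.type does not match the stored type.' ;;
    organization_on_hold)
      echo 'The organization is on hold; check appeal_url if present.' ;;
    environment_update_disabled)
      echo 'Environment updates are turned off for this organization.' ;;
    *)
      # Missing or unlisted code: fall back to general HTTP error handling.
      echo 'Unrecognized error.' ;;
  esac
)

# Trimmed sample body, for illustration only.
explain_error '{"error": {"details": {"error_code": "environment_archived"}}}'
# prints "The environment is archived."
```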

## Example

```bash
# -d makes curl send a POST request; this body updates only the description.
curl "https://api.anthropic.com/v1/environments/$ENVIRONMENT_ID" \
    -H 'Content-Type: application/json' \
    -H 'anthropic-version: 2026-10-21' \
    -H 'anthropic-beta: managed-agents-2026-04-01' \
    -H "Authorization: Bearer $ANTHROPIC_API_KEY" \
    -d '{
          "description": "Python environment with data-analysis packages."
        }'
```

### Response (200)

```json
{
  "id": "env_011CZkZ9X2dpNyB7HsEFoRfW",
  "archived_at": null,
  "config": {
    "networking": {
      "allow_mcp_servers": false,
      "allow_package_managers": true,
      "allowed_hosts": [
        "api.example.com"
      ],
      "type": "limited"
    },
    "packages": {
      "apt": [],
      "cargo": [],
      "gem": [],
      "go": [],
      "npm": [],
      "pip": [
        "pandas",
        "numpy"
      ],
      "type": "packages"
    },
    "type": "cloud"
  },
  "created_at": "2026-03-15T10:00:00Z",
  "description": "Python environment with data-analysis packages.",
  "metadata": {},
  "name": "python-data-analysis",
  "type": "environment",
  "updated_at": "2026-03-15T10:00:00Z",
  "scope": "organization"
}
```
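
The request above changes only `description`. A `config` update might look like the sketch below, which sets `pip` packages under `limited` networking and therefore sends `allow_package_managers: true`. It assumes a `cloud` environment; `update_packages` is a hypothetical helper and `scipy` is an illustrative package.

```bash
# Hypothetical helper: updates the pip packages of a cloud environment.
# Usage: update_packages ENVIRONMENT_ID
update_packages() {
  # config.type must match the stored type ("cloud" is assumed here).
  # allowed_hosts and allow_mcp_servers are omitted, so they keep their values.
  curl "https://api.anthropic.com/v1/environments/$1" \
      -H 'Content-Type: application/json' \
      -H 'anthropic-version: 2026-10-21' \
      -H 'anthropic-beta: managed-agents-2026-04-01' \
      -H "Authorization: Bearer $ANTHROPIC_API_KEY" \
      -d '{
            "config": {
              "type": "cloud",
              "networking": {
                "type": "limited",
                "allow_package_managers": true
              },
              "packages": {
                "pip": ["pandas", "numpy", "scipy"]
              }
            }
          }'
}
```

Call it as `update_packages "$ENVIRONMENT_ID"`. This page does not state whether package lists are merged or replaced, and sending the complete `pip` list requests the same set of packages under either behavior.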

## Example (Claude Platform on AWS)

```bash
# curl signs the request with AWS Signature Version 4 using the --user credentials.
curl "https://aws-external-anthropic.$AWS_REGION.api.aws/v1/environments/$ENVIRONMENT_ID" \
    -H 'Content-Type: application/json' \
    -H 'anthropic-version: 2026-10-21' \
    -H 'anthropic-beta: managed-agents-2026-04-01' \
    --aws-sigv4 "aws:amz:$AWS_REGION:aws-external-anthropic" \
    --user "$AWS_ACCESS_KEY_ID:$AWS_SECRET_ACCESS_KEY" \
    -H "x-amz-security-token: $AWS_SESSION_TOKEN" \
    -H "anthropic-workspace-id: $ANTHROPIC_AWS_WORKSPACE_ID" \
    -d '{
          "description": "Python environment with data-analysis packages."
        }'
```

## Example (Google Cloud, Anthropic managed)

```bash
# The bearer token comes from gcloud Application Default Credentials.
curl "https://claude.googleapis.com/v1/projects/$ANTHROPIC_GOOGLE_CLOUD_PROJECT/locations/global/workspaces/$ANTHROPIC_GOOGLE_CLOUD_WORKSPACE_ID/invoke/v1/environments/$ENVIRONMENT_ID" \
    -H 'Content-Type: application/json' \
    -H 'anthropic-version: 2026-10-21' \
    -H 'anthropic-beta: managed-agents-2026-04-01' \
    -H "Authorization: Bearer $(gcloud auth application-default print-access-token)" \
    -d '{
          "description": "Python environment with data-analysis packages."
        }'
```