---
title: Update External Key
url: https://platform.claude.com/docs/en/api/beta/organization/external_keys/update
---

# Update External Key

**POST** `/v1/organizations/external_keys/{external_key_id}`

Partially update an external key config. Omitted fields are left unchanged.

`display_name` is always editable. `geo` and `provider_config` cannot
be changed once any workspace references this config, and a Google Cloud
key's provider and `key_name` cannot be changed at all.
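
These rules can be sketched as a client-side pre-check. `can_update` is a hypothetical helper, not part of the API. It assumes that "referenced by a workspace" corresponds to `attachment.type` being `attached`, and it does not model other server-side checks such as the Workspace Policy.

```bash
# Hypothetical helper: succeeds (exit 0) if FIELD looks editable.
# Usage: can_update FIELD PROVIDER ATTACHMENT
#   PROVIDER:   the config's current provider_config.type (aws, gcp, azure)
#   ATTACHMENT: the config's attachment.type (attached, unattached)
can_update() {
  case "$1" in
    display_name) return 0 ;;                # always editable
    geo) [ "$3" = "unattached" ] ;;          # locked once attached (assumption: attached == referenced)
    provider_config)
      # A GCP config has only type and key_name, and neither can change.
      [ "$3" = "unattached" ] && [ "$2" != "gcp" ] ;;
    *) return 1 ;;                           # not a body parameter
  esac
}

if can_update geo aws attached; then echo "allowed"; else echo "blocked"; fi  # prints "blocked"
```

The server remains the authority; a check like this only avoids sending requests that are likely to be rejected.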

## Path parameters

- `external_key_id: string`

  ID of the External Key, as returned in the config's `id` field.

  maxLength: 2048

## Headers

- `"anthropic-version": optional string`

  The version of the Claude API you want to use.

  Read more about [versioning and our version history](https://platform.claude.com/docs/en/api/versioning?sdk=http).

## Body parameters

- `display_name: optional string or null`

  Human-friendly display name.

  minLength: 1, maxLength: 255

- `geo: optional "us" or null`

  Data residency geo. Only `us` is supported.

- `provider_config: optional BetaAWSExternalKeyConfig or BetaGCPExternalKeyConfig or BetaAzureExternalKeyConfigParam or null`

  KMS provider, key identity, and authentication details.

  - `BetaAWSExternalKeyConfig object`

    - `type: "aws"`

    - `kms_arn: string`

      Full ARN of the AWS KMS key. On Claude Platform on AWS, alias ARNs are rejected, and your organization's own key must be a single-Region key.

      maxLength: 2048

    - `region: optional string or null`

      AWS region. Derived from `kms_arn` if omitted.

    - `role_arn: optional string or null`

      **Deprecated**: Leave this field out.

      IAM role ARN. This field is ignored.

  - `BetaGCPExternalKeyConfig object`

    - `type: "gcp"`

    - `key_name: string`

      Full resource name of the Cloud KMS key.

  - `BetaAzureExternalKeyConfigParam object`

    Azure Key Vault provider configuration.

    - `type: "azure"`

    - `key_name: string`

      Name of the key within the vault.

    - `tenant_id: string`

      Azure AD tenant ID.

    - `vault_uri: string`

      Key Vault data-plane URI: `https://{vault-name}.vault.azure.net` or `https://{hsm-name}.managedhsm.azure.net`.

    - `client_id: optional string or null`

      Azure AD application (client) ID. Omit it to use Anthropic's multitenant app; provide it only when using a single-tenant app registration in the customer's directory.
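
The request bodies below sketch a `provider_config` update for AWS and Azure, assuming every non-optional field of the chosen variant must be sent. `aws_body` and `azure_body` are hypothetical helpers, and the Azure values are placeholders. Google Cloud is left out because its provider and `key_name` cannot be changed.

```bash
# Hypothetical helpers that print a JSON request body.
# Assumption: arguments contain no characters that need JSON escaping.

# Usage: aws_body KMS_ARN
# region is omitted (derived from kms_arn); role_arn is deprecated and left out.
aws_body() {
  printf '{"provider_config": {"type": "aws", "kms_arn": "%s"}}\n' "$1"
}

# Usage: azure_body KEY_NAME TENANT_ID VAULT_URI
# client_id is omitted, which selects Anthropic's multitenant app.
azure_body() {
  printf '{"provider_config": {"type": "azure", "key_name": "%s", "tenant_id": "%s", "vault_uri": "%s"}}\n' \
    "$1" "$2" "$3"
}

aws_body "arn:aws:kms:us-east-1:111122223333:key/abcd1234-5678-90ab-cdef-000011112222"
# Placeholder Azure values, not a real vault or tenant.
azure_body "example-key" "00000000-0000-0000-0000-000000000000" "https://example-vault.vault.azure.net"
```

Either output can be passed to curl as the body, for example `-d "$(aws_body "$KMS_ARN")"`, while no workspace references the config.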

## Returns

- `BetaExternalKey object`

  CMEK external key config belonging to the caller's organization.

  Configs are organization-scoped. Workspaces attach to a config; once any
  workspace references it, the provider fields become effectively immutable,
  because existing encrypted data needs the config to be decrypted.

  - `type: "external_key"`

    default: external_key

  - `id: string`

    Identifier of the external key config: a tagged ID prefixed `ekey_`, or, on Claude Platform on AWS, an AWS KMS key's ARN.

  - `attachment: BetaExternalKeyAttachedAttachment or BetaExternalKeyUnattachedAttachment`

    Whether any workspace uses this config to encrypt its data. Live and archived workspaces count (an archived workspace's data remains encrypted under the config); deleted workspaces do not. Only an `attached` config is used by the encryption path; an `unattached` config is inert and can be deleted.

    - `BetaExternalKeyAttachedAttachment object`

      - `type: "attached"`

        default: attached

    - `BetaExternalKeyUnattachedAttachment object`

      - `type: "unattached"`

        default: unattached

  - `created_at: string`

    format: date-time

  - `display_name: string or null`

    Human-friendly display name. Null if none was set.

  - `geo: string`

    Data residency geo. Selects the region this key is used in.

  - `provider_config: BetaAWSExternalKeyConfig or BetaGCPExternalKeyConfig or BetaAzureExternalKeyConfig`

    KMS provider, key identity, and authentication details.

    - `BetaAWSExternalKeyConfig object`

      - `type: "aws"`

      - `kms_arn: string`

        Full ARN of the AWS KMS key. On Claude Platform on AWS, alias ARNs are rejected, and your organization's own key must be a single-Region key.

        maxLength: 2048

      - `region: optional string or null`

        AWS region. Derived from `kms_arn` if omitted.

      - `role_arn: optional string or null`

        **Deprecated**: Leave this field out.

        IAM role ARN. This field is ignored.

    - `BetaGCPExternalKeyConfig object`

      - `type: "gcp"`

      - `key_name: string`

        Full resource name of the Cloud KMS key.

    - `BetaAzureExternalKeyConfig object`

      - `type: "azure"`

      - `key_name: string`

        Name of the key within the vault.

      - `tenant_id: string`

        Azure AD tenant ID.

      - `vault_uri: string`

        Key Vault data-plane URI: `https://{vault-name}.vault.azure.net` or `https://{hsm-name}.managedhsm.azure.net`.

      - `client_id: optional string or null`

        Azure AD application (client) ID. Omit it to use Anthropic's multitenant app; provide it only when using a single-tenant app registration in the customer's directory.

  - `updated_at: string`

    format: date-time

  - `user_profile_id: string or null`

    ID of the user profile the key is bound to, or null if the key is not bound to one. A key bound to a user profile can only be attached to a Workspace that has the same user profile. A key that isn't bound can only be attached to a Workspace that has no user profile.
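
The two `user_profile_id` rules reduce to one comparison: the key and the Workspace must have the same user profile, or both must have none. A minimal sketch, where `profiles_match` is a hypothetical helper and an empty string stands in for null:

```bash
# Hypothetical helper. Usage: profiles_match KEY_PROFILE_ID WORKSPACE_PROFILE_ID
# Assumption: an empty string represents null (no user profile).
profiles_match() {
  [ "$1" = "$2" ]
}

# A bound key and a Workspace with no user profile do not match.
if profiles_match "uprof_01SDCCSbTxrXDpWc1phhtcfK" ""; then echo "match"; else echo "mismatch"; fi  # prints "mismatch"
```

A match is necessary for attaching a key, but the server may apply further checks.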

## Errors

In addition to the codes below, any method can return the general [HTTP errors](https://platform.claude.com/docs/en/api/errors?sdk=http).

Each code below is the value of `error.details.error_code` in the response body.

- `external_key_in_workspace_policy` (HTTP status 400)

  The External Key can't be deleted or reconfigured while the organization's Workspace Policy lists it as an allowed key.

- `sandbox_egress_restricted` (HTTP status 403)

  The request came from a Claude sandbox with restricted network access, which is not allowed to make this request. Send it from outside the sandbox, or from a sandbox with unrestricted network access.
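
One way to act on these codes is to read `error.details.error_code` from the saved response body and branch on it. This is a sketch assuming `jq` is installed; `error_code_of` and `explain_error` are hypothetical helpers, and the messages are paraphrases rather than API output.

```bash
# Hypothetical helper: print error.details.error_code from a JSON file, or nothing if absent.
# Assumption: jq is installed.
error_code_of() {
  jq -r '.error.details.error_code // empty' "$1"
}

# Hypothetical helper: map an error code to a suggested next step.
explain_error() {
  case "$1" in
    external_key_in_workspace_policy)
      echo "Key is listed as allowed in the Workspace Policy; it can't be reconfigured while listed." ;;
    sandbox_egress_restricted)
      echo "Send the request from outside the sandbox or from one with unrestricted network access." ;;
    *)
      echo "No endpoint-specific code; check the HTTP status." ;;
  esac
}

explain_error "sandbox_egress_restricted"
```

After saving a response with `curl -o response.json`, the helpers combine as `explain_error "$(error_code_of response.json)"`.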

## Example

```bash
# -d makes curl send a POST. An empty body leaves every field unchanged.
curl "https://api.anthropic.com/v1/organizations/external_keys/$EXTERNAL_KEY_ID" \
    -H 'Content-Type: application/json' \
    -H 'anthropic-version: 2026-10-21' \
    -H "Authorization: Bearer $ANTHROPIC_API_KEY" \
    -d '{}'
```

### Response (200)

```json
{
  "id": "ekey_01SDCCSbTxrXDpWc1phhtcfK",
  "attachment": {
    "type": "attached"
  },
  "created_at": "2024-10-30T23:58:27.427722Z",
  "display_name": "prod-us-key",
  "geo": "us",
  "provider_config": {
    "kms_arn": "arn:aws:kms:us-east-1:111122223333:key/abcd1234-5678-90ab-cdef-000011112222",
    "type": "aws",
    "region": "us-east-1",
    "role_arn": "arn:aws:iam::111122223333:role/anthropic-cmek"
  },
  "type": "external_key",
  "updated_at": "2024-10-30T23:58:27.427722Z",
  "user_profile_id": "uprof_01SDCCSbTxrXDpWc1phhtcfK"
}
```
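
The example request sends an empty body, so it changes nothing. A minimal sketch of an actual update that renames a key, reusing the same URL and headers; `rename_external_key` is a hypothetical wrapper, and it assumes the name contains no control characters such as newlines.

```bash
# Hypothetical wrapper. Usage: rename_external_key KEY_ID NEW_NAME
rename_external_key() {
  key_id="$1"
  new_name="$2"

  # display_name must be 1 to 255 characters long.
  if [ "${#new_name}" -lt 1 ] || [ "${#new_name}" -gt 255 ]; then
    echo "display_name must be 1 to 255 characters" >&2
    return 1
  fi

  # Escape backslashes and double quotes for JSON (assumption: no control characters).
  escaped=$(printf '%s\n' "$new_name" | sed 's/\\/\\\\/g; s/"/\\"/g')

  # Only display_name is sent, so geo and provider_config stay unchanged.
  curl -sS "https://api.anthropic.com/v1/organizations/external_keys/$key_id" \
      -H 'Content-Type: application/json' \
      -H 'anthropic-version: 2026-10-21' \
      -H "Authorization: Bearer $ANTHROPIC_API_KEY" \
      -d "{\"display_name\": \"$escaped\"}"
}
```

Call it as `rename_external_key "$EXTERNAL_KEY_ID" "prod-us-key"`. Because `display_name` is always editable, this applies to attached configs too.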

## Example (Claude Platform on AWS)

```bash
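# Signs the request with AWS SigV4. The x-amz-security-token header is needed for temporary credentials.
curl "https://aws-external-anthropic.$AWS_REGION.api.aws/v1/organizations/external_keys/$EXTERNAL_KEY_ID" \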
    -H 'Content-Type: application/json' \
    -H 'anthropic-version: 2026-10-21' \
    --aws-sigv4 "aws:amz:$AWS_REGION:aws-external-anthropic" \
    --user "$AWS_ACCESS_KEY_ID:$AWS_SECRET_ACCESS_KEY" \
    -H "x-amz-security-token: $AWS_SESSION_TOKEN" \
    -H "anthropic-workspace-id: $ANTHROPIC_AWS_WORKSPACE_ID" \
    -d '{}'
```

## Example (Google Cloud, Anthropic managed)

```bash
# Authenticates with an access token from Application Default Credentials.
curl "https://claude.googleapis.com/v1/projects/$ANTHROPIC_GOOGLE_CLOUD_PROJECT/locations/global/claudeOrganization/invoke/v1/organizations/external_keys/$EXTERNAL_KEY_ID" \
    -H 'Content-Type: application/json' \
    -H 'anthropic-version: 2026-10-21' \
    -H "Authorization: Bearer $(gcloud auth application-default print-access-token)" \
    -d '{}'
```