---
title: Update External Storage
url: https://platform.claude.com/docs/en/api/beta/organization/external_storage/update
---

# Update External Storage

**POST** `/v1/organizations/external_storage/{external_storage_id}`

Rename External Storage or clear its display name. The request works in any storage status.

## Path parameters

- `external_storage_id: string`

  The External Storage ID, which starts with `estrg_`. On Claude Platform on AWS, storage whose `provider_config.type` is `aws` uses its bucket ARN as its ID instead: `arn:<partition>:s3:::<bucket_name>`, where `<partition>` is the AWS partition of the bucket's region.
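
Because the ID takes one of two shapes, it can help to build or check it before sending a request. This is a minimal sketch: `bucket_arn` and `storage_id_kind` are hypothetical helpers, and the check looks only at the shape of the string, so it can't tell whether the storage exists.

```bash
# Hypothetical helper: build a bucket ARN from a partition and a bucket name.
bucket_arn() {
  printf 'arn:%s:s3:::%s\n' "$1" "$2"
}

# Hypothetical helper: report which documented ID shape a string matches.
storage_id_kind() {
  case "$1" in
    estrg_?*)       echo "estrg" ;;
    arn:?*:s3:::?*) echo "bucket_arn" ;;
    *)              echo "unknown" ;;
  esac
}

# Assumption: the bucket is in a standard commercial region, so the partition is "aws".
bucket_arn aws acme-safety-retention               # arn:aws:s3:::acme-safety-retention
storage_id_kind estrg_01SDCCSbTxrXDpWc1phhtcfK     # estrg
```

The partition is a parameter because it depends on the bucket's region; for example, AWS GovCloud (US) regions use `aws-us-gov`.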

## Headers

- `"anthropic-version": optional string`

  The version of the Claude API you want to use.

  Read more about [versioning and our version history](https://platform.claude.com/docs/en/api/versioning?sdk=http).

- `"anthropic-beta": array of AnthropicBeta`

  This endpoint is in beta: requests must send `efs-2026-10-01` in this header.

  - `string`

  - `"computer-use-2024-10-22"`

  - `"computer-use-2025-01-24"`

  - `"output-128k-2025-02-19"`

  - `"mcp-client-2025-04-04"`

  - `"mcp-client-2025-11-20"`

  - `"dev-full-thinking-2025-05-14"`

  - `"interleaved-thinking-2025-05-14"`

  - `"code-execution-2025-05-22"`

  - `"context-1m-2025-08-07"`

  - `"context-management-2025-06-27"`

  - `"model-context-window-exceeded-2025-08-26"`

  - `"fast-mode-2026-02-01"`

  - `"output-300k-2026-03-24"`

  - `"user-profiles-2026-03-24"`

  - `"user-profiles-2026-08-18"`

  - `"user-profiles-2026-09-04"`

  - `"advisor-tool-2026-03-01"`

  - `"managed-agents-2026-04-01"`

  - `"dreaming-2026-04-21"`

  - `"thinking-token-count-2026-05-13"`

  - `"server-side-fallback-2026-06-01"`

  - `"server-side-fallback-2026-07-01"`

  - `"fallback-credit-2026-06-01"`

  - `"fallback-credit-2026-07-01"`

  - `"agent-memory-2026-07-22"`

  - `"mid-conversation-tool-changes-2026-07-01"`

  - `"compact-2026-01-12"`

  - `"computer-use-2025-11-24"`

  - `"mcp-tunnels-2026-06-22"`

  - `"structured-outputs-2025-11-13"`

  - `"task-budgets-2026-03-13"`

  - `"thinking-display-updates-2026-08-18"`

  - `"mid-conversation-output-config-2026-07-01"`

  - `"thinking-binding-controls-2026-08-01"`

  - `"mid-conversation-system-clear-at-2026-08-21"`

  - `"compact-2026-09-04"`

  - `"inline-tools-2026-09-15"`

  - `"mcp-client-2026-09-15"`

  - `"ce-plugins-2026-09-01"`

  - `"spend-limit-reads-2026-09-26"`

  - `"telemetry-destinations-2026-08-11"`

  - `"webhooks-2026-10-07"`

  - `"admin-user-sign-out-2026-10-08"`

  - `"message-threads-2026-08-12"`

  - `"analytics-usage-cost-2026-08-24"`

  - `"experimental-claude-tag-2026-10-21"`

  - `"admin-ip-allowlist-2026-10-22"`

  - `"ce-claude-code-managed-settings-2026-10-06"`

  - `"ce-connectors-2026-09-16"`

  - `"ce-project-tags-2026-10-09"`

  - `"efs-2026-10-01"`

  - `"google-managed-data-controls-2026-09-01"`

  - `"mcp-client-2026-11-21"`

  - `"platform-efs-attestation-2026-11-05"`

  - `"resumption-2026-10-08"`

  - `"thinking-display-titles-2026-12-01"`

  - `"user-profiles-billing-2026-10-01"`

## Body parameters

- `display_name: string or null`

  Human-friendly display name. Send `null` to clear it; an empty string is below the minimum length.

  minLength: 1, maxLength: 255
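
The sketch below builds the request body for both cases and applies the length limits locally. `rename_body` is a hypothetical helper. It rejects control characters rather than escaping them.

```bash
# Hypothetical helper: print the JSON body for this endpoint.
# No argument clears the name; one argument sets it.
rename_body() {
  if [ "$#" -eq 0 ]; then
    printf '%s\n' '{"display_name": null}'
    return 0
  fi

  if [ "${#1}" -lt 1 ] || [ "${#1}" -gt 255 ]; then
    echo "display_name must be 1 to 255 characters" >&2
    return 1
  fi

  # Limitation of this sketch: control characters are rejected, not escaped.
  case "$1" in
    *[[:cntrl:]]*) echo "control characters are not handled" >&2; return 1 ;;
  esac

  # Escape backslashes first, then double quotes, to keep the JSON valid.
  escaped=$(printf '%s\n' "$1" | sed -e 's/\\/\\\\/g' -e 's/"/\\"/g')
  printf '{"display_name": "%s"}\n' "$escaped"
}

rename_body "Production bucket"   # {"display_name": "Production bucket"}
rename_body                       # {"display_name": null}
```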

## Returns

- `BetaExternalStorage object`

  A storage bucket in the organization's own cloud account. Anthropic writes
  inference data to it from each Workspace it is attached to.

  - `type: "external_storage"`

    default: external_storage

  - `id: string`

    The External Storage ID, which starts with `estrg_`. On Claude Platform on AWS, storage whose `provider_config.type` is `aws` uses its bucket ARN as its ID instead: `arn:<partition>:s3:::<bucket_name>`, where `<partition>` is the AWS partition of the bucket's region.

  - `created_at: string`

    format: date-time

  - `display_name: string or null`

    Human-friendly display name. Null if none was set.

  - `provider_config: BetaAWSExternalStorageConfig or BetaGCPExternalStorageConfig`

    - `BetaAWSExternalStorageConfig object`

      An Amazon S3 bucket.

      - `type: "aws"`

        default: aws

      - `account_id: string`

        12-digit ID of the AWS account that owns the bucket.

      - `bucket_name: string`

        The bucket's name, without `s3://`.

      - `region: string`

        The bucket's AWS region.

    - `BetaGCPExternalStorageConfig object`

      A Google Cloud Storage bucket.

      - `type: "gcp"`

        default: gcp

      - `bucket_name: string`

        The bucket's name, without `gs://`.

      - `project_number: string`

        Number of the Google Cloud project that holds the bucket.

      - `region: string`

        The bucket's Google Cloud region.

  - `setup_template_version: string or null`

    The version of Anthropic's setup template whose IAM role names this storage was found to use when it was activated. Null if no version was recorded, such as for storage that isn't activated yet or isn't on S3.

  - `status: BetaPendingConfigurationExternalStorageStatus or BetaAvailableExternalStorageStatus or BetaActiveExternalStorageStatus or BetaDrainingExternalStorageStatus`

    - `BetaPendingConfigurationExternalStorageStatus object`

      The storage isn't verified yet.

      - `type: "pending_configuration"`

        default: pending_configuration

    - `BetaAvailableExternalStorageStatus object`

      The storage is verified, no Workspace has it attached, and Anthropic doesn't use
      the bucket.

      - `type: "available"`

        default: available

      - `healthy: boolean`

        Whether the bucket passed its latest recorded check. It can stay `true` after the bucket stops working, so don't use it for monitoring.

      - `last_checked_at: string`

        When the bucket's latest recorded check ran, in RFC 3339 format.

        format: date-time

    - `BetaActiveExternalStorageStatus object`

      At least one Workspace has the storage attached.

      - `type: "active"`

        default: active

      - `healthy: boolean`

        Whether the bucket passed its latest recorded check. It can stay `true` after the bucket stops working, so don't use it for monitoring.

      - `last_checked_at: string`

        When the bucket's latest recorded check ran, in RFC 3339 format.

        format: date-time

    - `BetaDrainingExternalStorageStatus object`

      No Workspace has the storage attached. A Workspace can attach it again, unless
      `removal_started` is true.

      - `type: "draining"`

        default: draining

      - `healthy: boolean`

        Whether the bucket passed its latest recorded check. It can stay `true` after the bucket stops working, so don't use it for monitoring.

      - `last_checked_at: string`

        When the bucket's latest recorded check ran, in RFC 3339 format.

        format: date-time

      - `removal_started: boolean`

        True once a delete has started removing this storage. Removal can't be undone: the storage can no longer be attached, and another delete finishes the removal.

        default: false

  - `updated_at: string`

    format: date-time

  - `user_profile_id: string or null`

    The ID of the user profile the storage is bound to, or null if it isn't bound to one.
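
Both `provider_config` and `status` are unions distinguished by their `type` field, so a client can branch on `type` before reading variant-specific fields. This is a minimal sketch, assuming the values were already extracted from the response; `bucket_uri`, `describe_status`, and their output strings are hypothetical.

```bash
# Hypothetical helper: restore the scheme that bucket_name omits.
# Arguments: provider_config.type, provider_config.bucket_name
bucket_uri() {
  case "$1" in
    aws) printf 's3://%s\n' "$2" ;;
    gcp) printf 'gs://%s\n' "$2" ;;
    *)   echo "unrecognized provider: $1" >&2; return 1 ;;
  esac
}

# Hypothetical helper: summarize a status object.
# Arguments: status.type, status.removal_started (draining only, default false)
describe_status() {
  case "$1" in
    pending_configuration) echo "not verified yet" ;;
    available)             echo "verified, not attached" ;;
    active)                echo "attached to at least one Workspace" ;;
    draining)
      if [ "${2:-false}" = "true" ]; then
        echo "removal started, can't be attached"
      else
        echo "not attached, can be attached again"
      fi
      ;;
    *) echo "unrecognized status: $1" >&2; return 1 ;;
  esac
}

bucket_uri aws acme-safety-retention   # s3://acme-safety-retention
describe_status draining true          # removal started, can't be attached
```

The sketch ignores `healthy` on purpose, because that field can stay `true` after the bucket stops working.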

## Errors

Each code below is the value of `error.details.error_code` in the response body.

Like any method, this one can also return the general [HTTP errors](https://platform.claude.com/docs/en/api/errors?sdk=http).

- `invalid_storage_arn` (HTTP status 400)

  On Claude Platform on AWS, the External Storage ID in the request is neither a bucket ARN nor an `estrg_` ID, or it is the `estrg_` ID of AWS storage. Identify AWS storage by its bucket ARN, `arn:<partition>:s3:::<bucket_name>`, which responses return as its `id`.

- `sandbox_egress_restricted` (HTTP status 403)

  The request came from a Claude sandbox with restricted network access, and such sandboxes can't call this endpoint. Send the request from outside the sandbox, or from a sandbox with unrestricted network access.
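
A script can read `error.details.error_code` and map it to a next step. This is a minimal sketch: `error_code` and `error_hint` are hypothetical helpers, and the sample body is a hypothetical fragment that contains only the documented field, not a full error response.

```bash
# Hypothetical helper: print the "error_code" string from JSON on stdin.
# Assumption: the key appears once and its value is on the same line.
error_code() {
  sed -n 's/.*"error_code"[[:space:]]*:[[:space:]]*"\([^"]*\)".*/\1/p'
}

# Hypothetical helper: suggest a next step from the HTTP status and error code.
error_hint() {
  case "$1:$2" in
    400:invalid_storage_arn)       echo "use the bucket ARN as the ID" ;;
    403:sandbox_egress_restricted) echo "send from outside the restricted sandbox" ;;
    *)                             echo "see the general HTTP errors" ;;
  esac
}

# Hypothetical fragment: real error bodies may carry other fields.
sample='{"error": {"details": {"error_code": "invalid_storage_arn"}}}'
error_hint 400 "$(printf '%s\n' "$sample" | error_code)"   # use the bucket ARN as the ID
```

If `jq` is available, `jq -r '.error.details.error_code'` is a sturdier way to read the field than a `sed` pattern.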

## Example

```bash
curl "https://api.anthropic.com/v1/organizations/external_storage/$EXTERNAL_STORAGE_ID" \
    -H 'Content-Type: application/json' \
    -H 'anthropic-version: 2026-10-21' \
    -H 'anthropic-beta: efs-2026-10-01' \
    -H "Authorization: Bearer $ANTHROPIC_API_KEY" \
    -d '{
          "display_name": "x"
        }'
```

### Response (200)

```json
{
  "id": "estrg_01SDCCSbTxrXDpWc1phhtcfK",
  "created_at": "2024-10-30T23:58:27.427722Z",
  "display_name": "display_name",
  "provider_config": {
    "account_id": "111122223333",
    "bucket_name": "acme-safety-retention",
    "region": "us-east-1",
    "type": "aws"
  },
  "setup_template_version": "2",
  "status": {
    "type": "pending_configuration"
  },
  "type": "external_storage",
  "updated_at": "2024-10-30T23:58:27.427722Z",
  "user_profile_id": "uprof_01SDCCSbTxrXDpWc1phhtcfK"
}
```
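
Clearing the name uses the same request with `null` as the value. This minimal sketch wraps it in `clear_display_name`, a hypothetical helper, and assumes `ANTHROPIC_API_KEY` is set; the URL and headers are copied from the example above.

```bash
# Hypothetical helper: clear the display name of the storage given as $1.
# Assumption: ANTHROPIC_API_KEY is set. curl sends POST because -d is present.
clear_display_name() {
  curl "https://api.anthropic.com/v1/organizations/external_storage/$1" \
      -H 'Content-Type: application/json' \
      -H 'anthropic-version: 2026-10-21' \
      -H 'anthropic-beta: efs-2026-10-01' \
      -H "Authorization: Bearer $ANTHROPIC_API_KEY" \
      -d '{"display_name": null}'
}
```

Call it as `clear_display_name "$EXTERNAL_STORAGE_ID"`. The value is the JSON literal `null`, not the string `"null"`, which would rename the storage instead.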

## Example (Claude Platform on AWS)

```bash
curl "https://aws-external-anthropic.$AWS_REGION.api.aws/v1/organizations/external_storage/$EXTERNAL_STORAGE_ID" \
    -H 'Content-Type: application/json' \
    -H 'anthropic-version: 2026-10-21' \
    -H 'anthropic-beta: efs-2026-10-01' \
    --aws-sigv4 "aws:amz:$AWS_REGION:aws-external-anthropic" \
    --user "$AWS_ACCESS_KEY_ID:$AWS_SECRET_ACCESS_KEY" \
    -H "x-amz-security-token: $AWS_SESSION_TOKEN" \
    -H "anthropic-workspace-id: $ANTHROPIC_AWS_WORKSPACE_ID" \
    -d '{
          "display_name": "x"
        }'
```
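
For AWS storage, the ID in this path is the bucket ARN. The sketch below builds the ARN and sends `x-amz-security-token` only when a session token exists, since only temporary AWS credentials have one. `aws_update_storage` is a hypothetical helper.

```bash
# Hypothetical helper. Arguments: partition, bucket name, JSON body.
# Assumes the same environment variables as the example above.
aws_update_storage() {
  arn="arn:$1:s3:::$2"
  body=$3

  # Reuse the positional parameters as the curl argument list.
  set -- \
      -H 'Content-Type: application/json' \
      -H 'anthropic-version: 2026-10-21' \
      -H 'anthropic-beta: efs-2026-10-01' \
      --aws-sigv4 "aws:amz:$AWS_REGION:aws-external-anthropic" \
      --user "$AWS_ACCESS_KEY_ID:$AWS_SECRET_ACCESS_KEY" \
      -H "anthropic-workspace-id: $ANTHROPIC_AWS_WORKSPACE_ID"

  # Add the session token header only when a token is set.
  if [ -n "${AWS_SESSION_TOKEN:-}" ]; then
    set -- "$@" -H "x-amz-security-token: $AWS_SESSION_TOKEN"
  fi

  curl "https://aws-external-anthropic.$AWS_REGION.api.aws/v1/organizations/external_storage/$arn" \
      "$@" -d "$body"
}
```

For example, `aws_update_storage aws acme-safety-retention '{"display_name": null}'` would clear the name. The `--aws-sigv4` option needs curl 7.75.0 or later.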