---
title: Update Federation Issuer
url: https://platform.claude.com/docs/en/api/beta/organization/federation/issuers/update
---

# Update Federation Issuer

**POST** `/v1/organizations/federation_issuers/{federation_issuer_id}`

**Requires an OAuth access token with the `org:admin` scope**, from `ant auth login --scope org:admin` or a workload identity federation rule; Admin API keys are not accepted. See [Manage WIF with the Admin API](https://platform.claude.com/docs/en/manage-claude/wif-admin-api?sdk=http).

Partially update a federation issuer.

Setting `jwks` replaces the entire JWKS configuration; it is not merged with
the existing one. Archived issuers cannot be updated, and attempting to do so
returns 400. Create a new issuer instead.

To update an issuer that backs a rule with a scope other than
`workspace:developer` or `workspace:inference`, you may need a Console
session. See [Permissions and
constraints](https://platform.claude.com/docs/en/manage-claude/wif-admin-api?sdk=http#permissions-and-constraints).
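
Because `jwks` is replaced as a whole, a field such as `ca_cert_pem` likely
needs to be sent again whenever you change the key source. The following is a
minimal sketch of building such a body, assuming the CA certificate is in a
local PEM file and the URL contains no characters that need JSON escaping. The
helper name `explicit_jwks_body` is hypothetical.

```bash
# Hypothetical helper: print an update body that points the issuer at a fixed JWKS URL.
# Usage: explicit_jwks_body JWKS_URL CA_PEM_FILE
# Assumption: JWKS_URL contains no quotes or backslashes, so it needs no JSON escaping.
explicit_jwks_body() (
  # Turn each line break into a literal \n so the PEM fits in a JSON string.
  ca_pem=$(awk '{ printf "%s\\n", $0 }' "$2")

  # Include ca_cert_pem explicitly, since the new jwks object replaces the old one.
  printf '{"jwks":{"type":"explicit_url","url":"%s","ca_cert_pem":"%s"}}\n' "$1" "$ca_pem"
)
```

The output can be passed to curl, for example
`-d "$(explicit_jwks_body https://idp.example.com/jwks ca.pem)"`, where the URL
and file name are placeholders.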

## Path parameters

- `federation_issuer_id: string`

  ID of the federation issuer to update.

## Headers

- `"anthropic-version": optional string`

  The version of the Claude API you want to use.

  Read more about [versioning and our version history](https://platform.claude.com/docs/en/api/versioning?sdk=http).

- `"anthropic-beta": optional array of AnthropicBeta`

  Optional header to specify the beta version(s) you want to use.

  - `string`

  - `"computer-use-2024-10-22"`

  - `"computer-use-2025-01-24"`

  - `"output-128k-2025-02-19"`

  - `"mcp-client-2025-04-04"`

  - `"mcp-client-2025-11-20"`

  - `"dev-full-thinking-2025-05-14"`

  - `"interleaved-thinking-2025-05-14"`

  - `"code-execution-2025-05-22"`

  - `"context-1m-2025-08-07"`

  - `"context-management-2025-06-27"`

  - `"model-context-window-exceeded-2025-08-26"`

  - `"fast-mode-2026-02-01"`

  - `"output-300k-2026-03-24"`

  - `"user-profiles-2026-03-24"`

  - `"user-profiles-2026-08-18"`

  - `"user-profiles-2026-09-04"`

  - `"advisor-tool-2026-03-01"`

  - `"managed-agents-2026-04-01"`

  - `"dreaming-2026-04-21"`

  - `"thinking-token-count-2026-05-13"`

  - `"server-side-fallback-2026-06-01"`

  - `"server-side-fallback-2026-07-01"`

  - `"fallback-credit-2026-06-01"`

  - `"fallback-credit-2026-07-01"`

  - `"agent-memory-2026-07-22"`

  - `"mid-conversation-tool-changes-2026-07-01"`

  - `"compact-2026-01-12"`

  - `"computer-use-2025-11-24"`

  - `"mcp-tunnels-2026-06-22"`

  - `"structured-outputs-2025-11-13"`

  - `"task-budgets-2026-03-13"`

  - `"thinking-display-updates-2026-08-18"`

  - `"mid-conversation-output-config-2026-07-01"`

  - `"thinking-binding-controls-2026-08-01"`

  - `"mid-conversation-system-clear-at-2026-08-21"`

  - `"compact-2026-09-04"`

  - `"inline-tools-2026-09-15"`

  - `"mcp-client-2026-09-15"`

  - `"ce-plugins-2026-09-01"`

  - `"spend-limit-reads-2026-09-26"`

  - `"telemetry-destinations-2026-08-11"`

  - `"webhooks-2026-10-07"`

  - `"admin-user-sign-out-2026-10-08"`

  - `"message-threads-2026-08-12"`

  - `"analytics-usage-cost-2026-08-24"`

  - `"experimental-claude-tag-2026-10-21"`

  - `"admin-ip-allowlist-2026-10-22"`

  - `"ce-claude-code-managed-settings-2026-10-06"`

  - `"ce-connectors-2026-09-16"`

  - `"ce-project-tags-2026-10-09"`

  - `"efs-2026-10-01"`

  - `"google-managed-data-controls-2026-09-01"`

  - `"mcp-client-2026-11-21"`

  - `"platform-efs-attestation-2026-11-05"`

  - `"resumption-2026-10-08"`

  - `"thinking-display-titles-2026-12-01"`

  - `"user-profiles-billing-2026-10-01"`

## Body parameters

- `check_jti: optional boolean or null`

  Whether the jwt-bearer exchange enforces JTI single-use (replay protection) for tokens from this issuer. Applies only to assertions carrying a `jti` claim; tokens without one are accepted without single-use enforcement.

- `issuer_url: optional string or null`

  Replaces the `iss` claim value that incoming JWTs must match. For discovery-mode issuers without a `discovery_base`, Anthropic also fetches the OIDC discovery document and signing keys from this URL, so changing it repoints the JWKS source. Changing the issuer URL to a well-known shared platform is rejected while any live rule under this issuer would leave tenant identity unconstrained.

  minLength: 1

- `jwks: optional BetaJWKSDiscovery or BetaJWKSExplicitURL or BetaJWKSInline or null`

  Replaces the entire JWKS configuration.

  - `BetaJWKSDiscovery object`

    JWKS via the issuer's OIDC discovery document.

    - `type: "discovery"`

    - `ca_cert_pem: optional string or null`

      Optional custom CA (PEM) for TLS verification of the JWKS fetch.

      maxLength: 8192

    - `discovery_base: optional string or null`

      Set when the discovery URL differs from `issuer_url`.

  - `BetaJWKSExplicitURL object`

    JWKS fetched from a fixed endpoint.

    - `type: "explicit_url"`

    - `url: string`

      JWKS endpoint.

      minLength: 1

    - `ca_cert_pem: optional string or null`

      Optional custom CA (PEM) for TLS verification of the JWKS fetch.

      maxLength: 8192

  - `BetaJWKSInline object`

    JWKS supplied directly; no network fetch.

    - `type: "inline"`

    - `keys: array of map[unknown]`

      Inline JWK objects.

      minItems: 1

- `jwks_polling_disabled: optional boolean or null`

  Set to `false` to re-enable polling after the system has paused it. Polling can only be paused automatically, so sending `true` is rejected.

- `max_jwt_lifetime_seconds: optional number or null`

  Maximum allowed iat→exp spread for assertions from this issuer (1-176400 seconds, i.e. up to 49h). Assertions must carry both `iat` and `exp`; a missing `iat` is rejected.

  minimum: 1, maximum: 176400

- `name: optional string or null`

  Replaces the slug identifier (lowercase letters, digits, and hyphens). Must be unique within the organization; a duplicate name returns 409.

  minLength: 1, maxLength: 255
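
The limits on `name` and `max_jwt_lifetime_seconds` can be checked locally before sending a request. This is a minimal sketch, assuming "lowercase" means ASCII `a-z` and that the lifetime is a whole number of seconds; the server may apply further rules. The helper name `rename_and_cap_body` is hypothetical.

```bash
# Hypothetical helper: validate two fields, then print a partial-update body.
# Usage: rename_and_cap_body NAME LIFETIME_SECONDS
rename_and_cap_body() (
  LC_ALL=C # Make the a-z range match ASCII lowercase only.
  name=$1
  lifetime=$2

  # Assumption: a valid slug uses only ASCII a-z, 0-9, and hyphens.
  case $name in
    '' | *[!a-z0-9-]*) echo "invalid name: $name" >&2; exit 1 ;;
  esac
  [ "${#name}" -le 255 ] || { echo "name exceeds 255 characters" >&2; exit 1; }

  # Assumption: whole seconds only. Rejecting a leading 0 also rejects the value 0.
  case $lifetime in
    '' | 0* | *[!0-9]*) echo "invalid lifetime: $lifetime" >&2; exit 1 ;;
  esac
  [ "$lifetime" -le 176400 ] || { echo "lifetime exceeds 176400 seconds" >&2; exit 1; }

  printf '{"name":"%s","max_jwt_lifetime_seconds":%s}\n' "$name" "$lifetime"
)

rename_and_cap_body github-actions 3600
# prints {"name":"github-actions","max_jwt_lifetime_seconds":3600}
```

Uniqueness of `name` cannot be checked from the value alone, so a 409 is still possible.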

## Returns

- `BetaFederationIssuer object`

  Registered external OIDC identity provider.

  Records an external IdP the organization trusts for the RFC 7523
  jwt-bearer grant. The `issuer_url` must match the JWT `iss` claim exactly.

  - `type: "federation_issuer"`

    default: federation_issuer

  - `id: string`

    Tagged ID of the federation issuer.

  - `archived_at: string or null`

    If set, all rules referencing this issuer reject token exchange.

    format: date-time

  - `archived_by_actor_id: string or null`

    Tagged ID (`user_`/`svac_`) of the actor that archived this issuer.

  - `check_jti: boolean`

    Whether the jwt-bearer exchange enforces JTI single-use (replay protection) for tokens from this issuer. Applies only to assertions carrying a `jti` claim; tokens without one are accepted without single-use enforcement.

  - `created_at: string`

    When this issuer was created.

    format: date-time

  - `created_by_actor_id: string or null`

    Tagged ID (`user_`/`svac_`) of the actor that created this issuer.

  - `issuer_url: string`

    The `iss` claim value. Incoming JWTs must match exactly.

  - `jwks: BetaJWKSDiscovery or BetaJWKSExplicitURL or BetaJWKSInline`

    How signing keys are obtained for signature verification.

    - `BetaJWKSDiscovery object`

      JWKS via the issuer's OIDC discovery document.

      - `type: "discovery"`

      - `ca_cert_pem: optional string or null`

        Optional custom CA (PEM) for TLS verification of the JWKS fetch.

        maxLength: 8192

      - `discovery_base: optional string or null`

        Set when the discovery URL differs from `issuer_url`.

    - `BetaJWKSExplicitURL object`

      JWKS fetched from a fixed endpoint.

      - `type: "explicit_url"`

      - `url: string`

        JWKS endpoint.

        minLength: 1

      - `ca_cert_pem: optional string or null`

        Optional custom CA (PEM) for TLS verification of the JWKS fetch.

        maxLength: 8192

    - `BetaJWKSInline object`

      JWKS supplied directly; no network fetch.

      - `type: "inline"`

      - `keys: array of map[unknown]`

        Inline JWK objects.

        minItems: 1

  - `jwks_polling_disabled_at: string or null`

    If set, Anthropic's JWKS poller has paused polling for this issuer after repeated fetch failures. Once the upstream JWKS endpoint is fixed, re-enable polling by sending `jwks_polling_disabled: false` to the issuer update endpoint (POST). You may need a Console session for this if the issuer backs a rule with any scope other than `workspace:developer` or `workspace:inference`. See [Permissions and constraints](https://platform.claude.com/docs/en/manage-claude/wif-admin-api?sdk=http#permissions-and-constraints).

    format: date-time

  - `max_jwt_lifetime_seconds: number`

    Maximum allowed iat→exp spread for assertions from this issuer (1-176400 seconds, i.e. up to 49h). Assertions must carry both `iat` and `exp`; a missing `iat` is rejected.

  - `name: string`

    Admin-chosen slug identifier.

  - `poll_status: BetaFederationIssuerPollStatus or null`

    Live state of Anthropic's JWKS polling for this issuer. Populated on both single-issuer retrieval and list responses, including for archived issuers. Typically null for inline-key issuers (no polling), when poll status is temporarily unavailable, or when polling has not started yet.

    - `consecutive_failures: number`

      Consecutive fetch failures since the last success.

    - `last_fetched_at: string or null`

      When the last successful fetch completed.

      format: date-time

    - `next_poll_at: string or null`

      When the next fetch is scheduled. Null if paused.

      format: date-time

  - `updated_at: string`

    When this issuer was last updated.

    format: date-time

  - `updated_by_actor_id: string or null`

    Tagged ID (`user_`/`svac_`) of the actor that last updated this issuer.
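
The `jwks_polling_disabled_at` field indicates when polling needs to be re-enabled. One possible sketch, assuming a `BetaFederationIssuer` object has been saved to a local file and the upstream JWKS endpoint is already fixed, is shown here. The helper name `resume_polling_if_paused` and the variable `OAUTH_ACCESS_TOKEN` (an `org:admin` OAuth token) are hypothetical.

```bash
# Hypothetical helper: re-enable JWKS polling only if it is currently paused.
# Usage: resume_polling_if_paused ISSUER_ID ISSUER_JSON_FILE
# Assumption: OAUTH_ACCESS_TOKEN holds an OAuth access token with the org:admin scope.
resume_polling_if_paused() {
  # A quoted value means a timestamp is set (paused); null means polling is not paused.
  if grep -Eq '"jwks_polling_disabled_at"[[:space:]]*:[[:space:]]*"' "$2"; then
    curl "https://api.anthropic.com/v1/organizations/federation_issuers/$1" \
        -H 'Content-Type: application/json' \
        -H 'anthropic-version: 2026-10-21' \
        -H "Authorization: Bearer $OAUTH_ACCESS_TOKEN" \
        -d '{"jwks_polling_disabled":false}'
  else
    echo "Polling is not paused for $1."
  fi
}
```

The `grep` check keeps the sketch free of dependencies; a JSON parser is more robust for production scripts.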

## Errors

In addition to the codes listed here, any method can return the general [HTTP errors](https://platform.claude.com/docs/en/api/errors?sdk=http).

Each code below is the value of `error.details.error_code` in the response body.

- `sandbox_egress_restricted` (HTTP status 403)

  The request came from a Claude sandbox with restricted network access, and such sandboxes are not allowed to call this endpoint. Send it from outside the sandbox, or from a sandbox with unrestricted network access.
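
A script can branch on the HTTP status and error code to report the failures described on this page. This is a minimal sketch rather than an exhaustive error map: it assumes other causes can produce the same status codes, so it also prints the raw response body. The helper name `update_issuer` and the variable `OAUTH_ACCESS_TOKEN` (an `org:admin` OAuth token) are hypothetical.

```bash
# Hypothetical helper: send an update and explain common failures.
# Usage: update_issuer ISSUER_ID JSON_BODY
# Assumption: OAUTH_ACCESS_TOKEN holds an OAuth access token with the org:admin scope.
update_issuer() (
  body_file=$(mktemp)
  trap 'rm -f "$body_file"' EXIT

  # Write the response body to a file and capture only the HTTP status code.
  status=$(curl -sS -o "$body_file" -w '%{http_code}' \
      "https://api.anthropic.com/v1/organizations/federation_issuers/$1" \
      -H 'Content-Type: application/json' \
      -H 'anthropic-version: 2026-10-21' \
      -H "Authorization: Bearer $OAUTH_ACCESS_TOKEN" \
      -d "$2")

  case $status in
    200) cat "$body_file"; exit 0 ;;
    400) echo "Bad request: the issuer may be archived." >&2 ;;
    403)
      # Match the error code string anywhere in the body.
      if grep -q '"sandbox_egress_restricted"' "$body_file"; then
        echo "Blocked by sandbox network restrictions." >&2
      else
        echo "Forbidden." >&2
      fi
      ;;
    409) echo "Conflict: the name may already be in use." >&2 ;;
    *) echo "Unexpected status: $status" >&2 ;;
  esac

  # Print the raw error body for details, then report failure to the caller.
  cat "$body_file" >&2
  exit 1
)
```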

## Example

```bash
curl https://api.anthropic.com/v1/organizations/federation_issuers/$FEDERATION_ISSUER_ID \
    -H 'Content-Type: application/json' \
    -H 'anthropic-version: 2026-10-21' \
    -H "Authorization: Bearer $ANTHROPIC_API_KEY" \
    -d '{}'
```

### Response (200)

```json
{
  "id": "fdis_01SDCCSbTxrXDpWc1phhtcfK",
  "archived_at": "2019-12-27T18:11:19.117Z",
  "archived_by_actor_id": "archived_by_actor_id",
  "check_jti": true,
  "created_at": "2024-10-30T23:58:27.427722Z",
  "created_by_actor_id": "created_by_actor_id",
  "issuer_url": "https://token.actions.githubusercontent.com",
  "jwks": {
    "type": "discovery",
    "ca_cert_pem": "ca_cert_pem",
    "discovery_base": "discovery_base"
  },
  "jwks_polling_disabled_at": "2019-12-27T18:11:19.117Z",
  "max_jwt_lifetime_seconds": 0,
  "name": "github-actions",
  "poll_status": {
    "consecutive_failures": 0,
    "last_fetched_at": "2019-12-27T18:11:19.117Z",
    "next_poll_at": "2019-12-27T18:11:19.117Z"
  },
  "type": "federation_issuer",
  "updated_at": "2024-10-30T23:58:27.427722Z",
  "updated_by_actor_id": "updated_by_actor_id"
}
```
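
The request above sends an empty body. As a sketch of a request that changes a field, the following rotates inline keys, assuming each key is a single JWK object in its own file. Since `jwks` is replaced as a whole, it sends both the old and new key so that tokens signed with either can presumably still be verified during the overlap. The helper name `rotate_inline_keys` and the variable `OAUTH_ACCESS_TOKEN` (an `org:admin` OAuth token) are hypothetical.

```bash
# Hypothetical helper: replace the inline key set with the old and new key together.
# Usage: rotate_inline_keys ISSUER_ID OLD_JWK_FILE NEW_JWK_FILE
# Assumptions: each file holds one JWK object, and OAUTH_ACCESS_TOKEN holds an
# OAuth access token with the org:admin scope.
rotate_inline_keys() (
  # List both keys, because any key left out is no longer part of the configuration.
  body=$(printf '{"jwks":{"type":"inline","keys":[%s,%s]}}' "$(cat "$2")" "$(cat "$3")")

  curl "https://api.anthropic.com/v1/organizations/federation_issuers/$1" \
      -H 'Content-Type: application/json' \
      -H 'anthropic-version: 2026-10-21' \
      -H "Authorization: Bearer $OAUTH_ACCESS_TOKEN" \
      -d "$body"
)
```

Once tokens signed with the old key have expired, a second update containing only the new key would complete the rotation.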