---
title: Update Federation Rule
url: https://platform.claude.com/docs/en/api/beta/organization/federation/rules/update
---

# Update Federation Rule

**POST** `/v1/organizations/federation_rules/{federation_rule_id}`

**Requires an OAuth access token with the `org:admin` scope**, from `ant auth login --scope org:admin` or a workload identity federation rule; Admin API keys are not accepted. See [Manage WIF with the Admin API](https://platform.claude.com/docs/en/manage-claude/wif-admin-api?sdk=http).

Partially update a federation rule.

`issuer_id` is immutable. When set, `match` and `target` are each replaced
as whole objects. Referenced service accounts and workspaces must exist in
your organization; invalid references are rejected with a 400 error.
Archived rules cannot be updated (the request returns 400); create a new
rule instead.

Rules on well-known shared issuers (GitHub Actions, GitLab, Buildkite,
Terraform Cloud, Google) must constrain tenant identity via an
identity-bearing claim, a tenant-pinning subject prefix (such as
`repo:YOUR_ORG/...`), or a CEL condition that references one of those
identity claims (e.g. `claims.repository_owner`). On these issuers, the
requirement is re-checked on every update: if an existing rule's stored
`match` does not yet constrain tenant identity, any update (even a rename
or description change) must also supply a conforming `match` in the same
request.

With an OAuth token, you can manage rules whose `oauth_scope` is
`workspace:developer` or `workspace:inference`. For other scopes, you may
need a Console session. See
[Permissions and constraints](https://platform.claude.com/docs/en/manage-claude/wif-admin-api?sdk=http#permissions-and-constraints).
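
As a minimal sketch of the shared-issuer requirement, the two helpers below build a request body that renames a GitHub Actions rule and supplies a tenant-constraining `match` in the same request. The helper names are hypothetical, and the sketch assumes that `repo:<org>/*` counts as a tenant-pinning prefix and that the arguments need no JSON escaping.

```bash
# Hypothetical helper: rename the rule and pin the tenant with a subject prefix.
# Assumption: repo:<org>/* qualifies as a tenant-pinning prefix.
# Assumption: neither argument contains characters that need JSON escaping.
rename_with_prefix_body() {
  new_name=$1   # new slug for the rule
  github_org=$2 # organization that owns the repositories
  # The trailing * makes subject_prefix a prefix match instead of an exact match.
  printf '{"name":"%s","match":{"subject_prefix":"repo:%s/*"}}\n' \
    "$new_name" "$github_org"
}

# Hypothetical helper: same rename, pinning the tenant with a CEL condition.
rename_with_condition_body() {
  new_name=$1
  github_org=$2
  # The quotes around the CEL string literal are escaped for JSON.
  printf '{"name":"%s","match":{"condition":"claims.repository_owner == \\"%s\\""}}\n' \
    "$new_name" "$github_org"
}

rename_with_prefix_body prod-deploy-pipeline my-org
# prints {"name":"prod-deploy-pipeline","match":{"subject_prefix":"repo:my-org/*"}}
```

Because `match` is replaced as a whole object, any `audience`, `claims`, or `condition` you want to keep has to be included in the new `match` as well.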

## Path parameters

- `federation_rule_id: string`

  ID of the federation rule to update.

## Headers

- `"anthropic-version": optional string`

  The version of the Claude API you want to use.

  Read more about [versioning and our version history](https://platform.claude.com/docs/en/api/versioning?sdk=http).

- `"anthropic-beta": optional array of AnthropicBeta`

  Optional header to specify the beta version(s) you want to use.

  - `string`

  - `"computer-use-2024-10-22"`

  - `"computer-use-2025-01-24"`

  - `"output-128k-2025-02-19"`

  - `"mcp-client-2025-04-04"`

  - `"mcp-client-2025-11-20"`

  - `"dev-full-thinking-2025-05-14"`

  - `"interleaved-thinking-2025-05-14"`

  - `"code-execution-2025-05-22"`

  - `"context-1m-2025-08-07"`

  - `"context-management-2025-06-27"`

  - `"model-context-window-exceeded-2025-08-26"`

  - `"fast-mode-2026-02-01"`

  - `"output-300k-2026-03-24"`

  - `"user-profiles-2026-03-24"`

  - `"user-profiles-2026-08-18"`

  - `"user-profiles-2026-09-04"`

  - `"advisor-tool-2026-03-01"`

  - `"managed-agents-2026-04-01"`

  - `"dreaming-2026-04-21"`

  - `"thinking-token-count-2026-05-13"`

  - `"server-side-fallback-2026-06-01"`

  - `"server-side-fallback-2026-07-01"`

  - `"fallback-credit-2026-06-01"`

  - `"fallback-credit-2026-07-01"`

  - `"agent-memory-2026-07-22"`

  - `"mid-conversation-tool-changes-2026-07-01"`

  - `"compact-2026-01-12"`

  - `"computer-use-2025-11-24"`

  - `"mcp-tunnels-2026-06-22"`

  - `"structured-outputs-2025-11-13"`

  - `"task-budgets-2026-03-13"`

  - `"thinking-display-updates-2026-08-18"`

  - `"mid-conversation-output-config-2026-07-01"`

  - `"thinking-binding-controls-2026-08-01"`

  - `"mid-conversation-system-clear-at-2026-08-21"`

  - `"compact-2026-09-04"`

  - `"inline-tools-2026-09-15"`

  - `"mcp-client-2026-09-15"`

  - `"ce-plugins-2026-09-01"`

  - `"spend-limit-reads-2026-09-26"`

  - `"telemetry-destinations-2026-08-11"`

  - `"webhooks-2026-10-07"`

  - `"admin-user-sign-out-2026-10-08"`

  - `"message-threads-2026-08-12"`

  - `"analytics-usage-cost-2026-08-24"`

  - `"experimental-claude-tag-2026-10-21"`

  - `"admin-ip-allowlist-2026-10-22"`

  - `"ce-claude-code-managed-settings-2026-10-06"`

  - `"ce-connectors-2026-09-16"`

  - `"ce-project-tags-2026-10-09"`

  - `"efs-2026-10-01"`

  - `"google-managed-data-controls-2026-09-01"`

  - `"mcp-client-2026-11-21"`

  - `"platform-efs-attestation-2026-11-05"`

  - `"resumption-2026-10-08"`

  - `"thinking-display-titles-2026-12-01"`

  - `"user-profiles-billing-2026-10-01"`
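
A small sketch of sending more than one beta, assuming the `anthropic-beta` array is serialized as a single comma-separated header value. The `beta_header` helper is hypothetical, and the two beta names are taken from the list above only to show the format; this page does not say that either is needed for this endpoint.

```bash
# Hypothetical helper: join beta names into one anthropic-beta header line.
# Assumption: the array is sent as a comma-separated header value.
beta_header() {
  # Setting IFS inside the subshell makes "$*" join the arguments with commas.
  joined=$(IFS=,; printf '%s' "$*")
  printf 'anthropic-beta: %s\n' "$joined"
}

beta_header compact-2026-01-12 fast-mode-2026-02-01
# prints anthropic-beta: compact-2026-01-12,fast-mode-2026-02-01
```

The output can be passed to curl as `-H "$(beta_header ...)"`.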

## Body parameters

- `applies_to_all_workspaces: optional boolean or null`

  When `true`, enables this rule for every workspace in the organization (including workspaces created later). Setting `false` is rejected with 400 if no workspace would remain enabled; a rule with only a legacy `workspace_id` binding continues to mint tokens.

- `attributes: optional map[string] or null`

  Replaces the `{name: expr}` CEL expressions that extract named values from claims. Send `null` to clear them. Not yet supported; any non-empty value is rejected with 400.

- `description: optional string or null`

  Replaces the description. Omit to leave unchanged; send `null` to clear (the field is stored as an empty string).

  maxLength: 2000

- `match: optional BetaFederationRuleMatch or null`

  Replaces the entire match object. All populated matcher fields must pass.

  - `audience: optional string or null`

    Exact match against the `aud` claim (against any element if `aud` is an array). When omitted, the JWT's `aud` must still equal Anthropic's expected audience for the issuer; setting this field overrides that default.

    maxLength: 1024

  - `claims: optional map[string] or null`

    Exact-match `{claim: value}` pairs against top-level claims. Only string-valued claims can be matched; use `condition` for non-string claims.

  - `condition: optional string or null`

    CEL expression over claims for logic the structural fields can't express. Must evaluate to a boolean and may reference only the `claims` variable; a constant-true expression (such as `true`) is rejected with 400.

    maxLength: 4096

  - `subject_prefix: optional string or null`

    Matches the verified JWT's `sub` claim. The match is exact unless the value ends with `*`, in which case it is a prefix match. Example: `repo:my-org/my-repo:ref:refs/heads/main`.

    maxLength: 1024

- `name: optional string or null`

  Replaces the slug identifier (lowercase letters, digits, and hyphens). Must be unique within the organization; a duplicate name returns 409.

  minLength: 1, maxLength: 255

- `oauth_scope: optional string or null`

  Replaces the space-separated OAuth scopes granted on minted tokens. With an OAuth token, you can set `workspace:developer` or `workspace:inference`. To set other scopes, such as `org:admin`, you may need a Console session. See [Permissions and constraints](https://platform.claude.com/docs/en/manage-claude/wif-admin-api?sdk=http#permissions-and-constraints).

  minLength: 1

- `target: optional BetaServiceAccountTarget or null`

  Replaces the entire target object. Currently always a `service_account` target.

  - `type: "service_account"`

  - `service_account_id: string`

    Tagged ID of the service account to mint tokens for.

  - `service_account_name: optional string or null`

    Service account's display name at read time. Ignored on writes.

- `token_lifetime_seconds: optional number or null`

  Replaces the lifetime in seconds for access tokens minted via this rule (60-86400). Minted tokens are capped at `max(60, min(this value, 2 × remaining assertion validity))` seconds.

  minimum: 60, maximum: 86400

- `workspace_id: optional string or null`

  Replaces the single workspace the rule is currently enabled for (the previous enablement is removed). Rejected with 400 if the rule is enabled for more than one workspace; use the `/federation_rules/{federation_rule_id}/workspaces` sub-resource instead.
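
The `subject_prefix` matching rule and the `token_lifetime_seconds` cap described above can be tried locally before you send an update. This is a sketch that restates the documented behavior, not the server's implementation; both function names and the sample values are hypothetical.

```bash
# Hypothetical helper: succeeds if a JWT sub value satisfies subject_prefix.
subject_matches() {
  pattern=$1
  sub=$2
  case $pattern in
    *'*')
      # Trailing *: drop it and compare the rest as a literal prefix.
      prefix=${pattern%?}
      case $sub in
        "$prefix"*) return 0 ;;
        *) return 1 ;;
      esac
      ;;
    *)
      # No trailing *: the values must be identical.
      [ "$sub" = "$pattern" ]
      ;;
  esac
}

# Hypothetical helper: max(60, min(configured, 2 x remaining assertion validity)).
capped_lifetime() {
  configured=$1 # token_lifetime_seconds on the rule
  remaining=$2  # seconds until the incoming assertion expires
  cap=$((2 * remaining))
  if [ "$configured" -lt "$cap" ]; then cap=$configured; fi
  if [ "$cap" -lt 60 ]; then cap=60; fi
  echo "$cap"
}

if subject_matches 'repo:my-org/*' 'repo:my-org/my-repo:ref:refs/heads/main'; then
  echo "subject matches"
fi

capped_lifetime 3600 300  # prints 600 (limited by the assertion)
capped_lifetime 3600 7200 # prints 3600 (limited by the rule)
capped_lifetime 3600 10   # prints 60 (raised to the floor)
```

As the first lifetime case shows, raising `token_lifetime_seconds` has no effect once the value exceeds twice the assertion's remaining validity.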

## Returns

- `BetaFederationRule object`

  Authorization rule binding an external OIDC identity to Anthropic.

  The rule evaluates the match conditions and mints an OAuth access token
  for the resolved target, scoped to a single workspace where the rule is
  enabled (the caller chooses the workspace at exchange time when the rule
  is enabled for more than one). For rules enabled via `workspace_ids` or
  `applies_to_all_workspaces`, the target service account must be a member
  of that workspace (it is implicitly a member of the default workspace);
  rules carrying only the legacy `workspace_id` binding do not enforce
  this membership check.

  - `type: "federation_rule"`

    default: federation_rule

  - `id: string`

    Tagged ID of the federation rule.

  - `applies_to_all_workspaces: boolean`

    When `true`, this rule is enabled for every workspace in the organization (including ones created after the rule), and `workspace_ids` is ignored at exchange time.

  - `archived_at: string or null`

    If set, this rule is archived and rejects token exchange.

    format: date-time

  - `archived_by_actor_id: string or null`

    Tagged ID (`user_`/`svac_`) of the actor that archived this rule.

  - `attributes: map[string] or null`

    CEL expressions extracting named values from claims. Not yet supported; always null.

  - `created_at: string`

    When this rule was created.

    format: date-time

  - `created_by_actor_id: string or null`

    Tagged ID (`user_`/`svac_`) of the actor that created this rule.

  - `description: string or null`

    Optional free-text description.

  - `issuer_id: string`

    Tagged ID of the issuer whose tokens this rule accepts.

  - `issuer_name: string or null`

    Issuer's display name at read time.

  - `match: BetaFederationRuleMatch`

    Conditions the verified JWT must satisfy for this rule to apply. All populated matcher fields must pass.

    - `audience: optional string or null`

      Exact match against the `aud` claim (against any element if `aud` is an array). When omitted, the JWT's `aud` must still equal Anthropic's expected audience for the issuer; setting this field overrides that default.

      maxLength: 1024

    - `claims: optional map[string] or null`

      Exact-match `{claim: value}` pairs against top-level claims. Only string-valued claims can be matched; use `condition` for non-string claims.

    - `condition: optional string or null`

      CEL expression over claims for logic the structural fields can't express. Must evaluate to a boolean and may reference only the `claims` variable; a constant-true expression (such as `true`) is rejected with 400.

      maxLength: 4096

    - `subject_prefix: optional string or null`

      Matches the verified JWT's `sub` claim. The match is exact unless the value ends with `*`, in which case it is a prefix match. Example: `repo:my-org/my-repo:ref:refs/heads/main`.

      maxLength: 1024

  - `name: string`

    Admin-chosen slug identifier.

  - `oauth_scope: string`

    Space-separated OAuth scopes granted on the minted token.

  - `target: BetaServiceAccountTarget`

    What this rule targets. Check `type` before reading the other fields. Tokens minted via a rule whose target `type` is `service_account` act as that service account.

    - `type: "service_account"`

    - `service_account_id: string`

      Tagged ID of the service account to mint tokens for.

    - `service_account_name: optional string or null`

      Service account's display name at read time. Ignored on writes.

  - `token_lifetime_seconds: number`

    Lifetime in seconds of access tokens minted via this rule. Minted tokens are capped at `max(60, min(this value, 2 × remaining assertion validity))` seconds.

  - `updated_at: string`

    When this rule was last updated.

    format: date-time

  - `updated_by_actor_id: string or null`

    Tagged ID (`user_`/`svac_`) of the actor that last updated this rule.

  - `workspace_id: string or null`

    Legacy single-workspace binding. Prefer `workspace_ids` and the `/federation_rules/{federation_rule_id}/workspaces` sub-resource for managing workspace enablement.

  - `workspace_ids: array of string`

    Tagged IDs of the workspaces this rule is enabled for. May be empty for older rules that only carry the legacy `workspace_id` binding. Ignored at exchange time when `applies_to_all_workspaces` is true (the list may still be non-empty).
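
The way `applies_to_all_workspaces`, `workspace_ids`, and the legacy `workspace_id` interact at exchange time can be sketched as follows. The function name and workspace IDs are hypothetical, and the sketch covers rules enabled via `applies_to_all_workspaces` or `workspace_ids` and rules that carry only the legacy binding.

```bash
# Hypothetical helper. Arguments:
#   APPLIES_TO_ALL LEGACY_WORKSPACE_ID REQUESTED_WORKSPACE [WORKSPACE_IDS...]
workspace_enablement() {
  applies_to_all=$1
  legacy_id=$2
  requested=$3
  shift 3
  # applies_to_all_workspaces wins; workspace_ids is ignored in that case.
  if [ "$applies_to_all" = true ]; then
    echo "enabled, membership required"
    return
  fi
  # Otherwise look for the requested workspace in workspace_ids.
  for ws in "$@"; do
    if [ "$ws" = "$requested" ]; then
      echo "enabled, membership required"
      return
    fi
  done
  # Rules carrying only the legacy binding do not enforce membership.
  if [ "$#" -eq 0 ] && [ -n "$legacy_id" ] && [ "$legacy_id" = "$requested" ]; then
    echo "enabled, membership not enforced"
    return
  fi
  echo "not enabled"
}

workspace_enablement true  ''   ws-c ws-a      # prints enabled, membership required
workspace_enablement false ''   ws-c ws-a ws-b # prints not enabled
workspace_enablement false ws-a ws-a           # prints enabled, membership not enforced
```

Where membership is required, it is already satisfied for the default workspace, since the service account is implicitly a member there.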

## Errors

Any method can also return the general [HTTP errors](https://platform.claude.com/docs/en/api/errors?sdk=http).

Each code below is the value of `error.details.error_code` in the response body.

- `sandbox_egress_restricted` (HTTP status 403)

  The request came from a Claude sandbox with restricted network access, which is not allowed to make this request. Send it from outside the sandbox, or from a sandbox with unrestricted network access.
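
One way a script might act on these failures is sketched below, using the status codes mentioned on this page. The `explain_failure` helper and its messages are hypothetical, the sample body is abbreviated to the `error.details.error_code` path, and the `sed` extraction assumes `error_code` appears once in the body.

```bash
# Hypothetical helper: turn an HTTP status and response body into a hint.
explain_failure() {
  http_status=$1
  body=$2
  # Assumption: "error_code" appears once, so a simple pattern can extract it.
  code=$(printf '%s\n' "$body" | sed -n 's/.*"error_code" *: *"\([^"]*\)".*/\1/p')
  case "$http_status:$code" in
    403:sandbox_egress_restricted) echo "send the request from outside the restricted sandbox" ;;
    409:*) echo "name already in use; choose another" ;;
    400:*) echo "request rejected; check the rule state and the request body" ;;
    *) echo "see the general HTTP errors" ;;
  esac
}

# Abbreviated sample body showing only the documented error_code path.
explain_failure 403 '{"error":{"details":{"error_code":"sandbox_egress_restricted"}}}'
# prints send the request from outside the restricted sandbox
```

For anything beyond a quick script, a real JSON parser is a safer way to read `error.details.error_code` than pattern matching.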

## Example

```bash
curl https://api.anthropic.com/v1/organizations/federation_rules/$FEDERATION_RULE_ID \
    -H 'Content-Type: application/json' \
    -H 'anthropic-version: 2026-10-21' \
    -H "Authorization: Bearer $ANTHROPIC_API_KEY" \
    -d '{}'
```

### Response (200)

```json
{
  "id": "fdrl_01SDCCSbTxrXDpWc1phhtcfK",
  "applies_to_all_workspaces": true,
  "archived_at": "2019-12-27T18:11:19.117Z",
  "archived_by_actor_id": "archived_by_actor_id",
  "attributes": {
    "foo": "string"
  },
  "created_at": "2024-10-30T23:58:27.427722Z",
  "created_by_actor_id": "created_by_actor_id",
  "description": "description",
  "issuer_id": "issuer_id",
  "issuer_name": "issuer_name",
  "match": {
    "audience": "audience",
    "claims": {
      "foo": "string"
    },
    "condition": "condition",
    "subject_prefix": "subject_prefix"
  },
  "name": "prod-deploy-pipeline",
  "oauth_scope": "oauth_scope",
  "target": {
    "service_account_id": "svac_01SDCCSbTxrXDpWc1phhtcfK",
    "type": "service_account",
    "service_account_name": "service_account_name"
  },
  "token_lifetime_seconds": 0,
  "type": "federation_rule",
  "updated_at": "2024-10-30T23:58:27.427722Z",
  "updated_by_actor_id": "updated_by_actor_id",
  "workspace_id": "workspace_id",
  "workspace_ids": [
    "string"
  ]
}
```
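
The example request sends an empty body. As a sketch of a partial update that changes something, the wrapper below clears the description with `null` and sets a new token lifetime. The `update_rule` function, the `OAUTH_ACCESS_TOKEN` variable name, and the value `900` are hypothetical, and the sketch assumes that omitted fields are left unchanged, as documented for `description`.

```bash
# Hypothetical wrapper: update_rule RULE_ID OAUTH_TOKEN JSON_BODY
update_rule() {
  # -d sends the body as a POST; -sS hides the progress meter but shows errors.
  curl -sS "https://api.anthropic.com/v1/organizations/federation_rules/$1" \
      -H 'Content-Type: application/json' \
      -H 'anthropic-version: 2026-10-21' \
      -H "Authorization: Bearer $2" \
      -d "$3"
}

# null clears the description; 900 is an illustrative value within 60-86400.
# Assumption: fields left out of the body (such as match and target) are unchanged.
body='{"description":null,"token_lifetime_seconds":900}'
```

Call it as `update_rule "$FEDERATION_RULE_ID" "$OAUTH_ACCESS_TOKEN" "$body"`. On a well-known shared issuer, the body also needs a conforming `match` if the stored one does not yet constrain tenant identity.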