---
title: Update Google-Managed Data Controls
url: https://platform.claude.com/docs/en/api/beta/user_profiles/providers/google/data_controls/update
---

# Update Google-Managed Data Controls

**POST** `/v1/user_profiles/{user_profile_id}/providers/google/data_controls`

Turn a control on or off, or change the key or bucket set for a region. Controls and regions that you leave out stay as they are.
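
The per-region merge can be sketched as a small local model. It makes no API call, and the `merge_regions` helper, the `region=value` notation, and the short key IDs are hypothetical. The rule that `null` removes a region comes from the body parameters.

```bash
# Hypothetical model of the per-region merge (not part of the API).
# Usage: merge_regions "<current pairs>" "<update pairs>"
# Each argument is a space-separated list of region=value pairs.
merge_regions() {
  current=$1
  update=$2
  result=""
  # Keep every current region that the update leaves out.
  for pair in $current; do
    region=${pair%%=*}
    case " $update" in
      *" $region="*) ;;               # the update names this region
      *) result="$result $pair" ;;    # left out, so it stays as it is
    esac
  done
  # Add every region that the update sets; null adds nothing, which removes it.
  for pair in $update; do
    [ "${pair#*=}" = "null" ] || result="$result $pair"
  done
  printf '%s\n' "${result# }"
}

merge_regions "us=ekey_A eu=ekey_B" "eu=ekey_C"  # us=ekey_A eu=ekey_C
merge_regions "us=ekey_A eu=ekey_B" "us=null"    # eu=ekey_B
```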

## Path parameters

- `user_profile_id: string`

  The ID of the user profile whose Google-managed data controls you want to update (`uprof_...`).

## Headers

- `"anthropic-version": optional string`

  The version of the Claude API you want to use.

  Read more about [versioning and our version history](https://platform.claude.com/docs/en/api/versioning?sdk=http).

- `"anthropic-beta": optional array of AnthropicBeta`

  This endpoint is in beta: requests must send `google-managed-data-controls-2026-09-01` in this header.

  - `string`

  - `"computer-use-2024-10-22"`

  - `"computer-use-2025-01-24"`

  - `"output-128k-2025-02-19"`

  - `"mcp-client-2025-04-04"`

  - `"mcp-client-2025-11-20"`

  - `"dev-full-thinking-2025-05-14"`

  - `"interleaved-thinking-2025-05-14"`

  - `"code-execution-2025-05-22"`

  - `"context-1m-2025-08-07"`

  - `"context-management-2025-06-27"`

  - `"model-context-window-exceeded-2025-08-26"`

  - `"fast-mode-2026-02-01"`

  - `"output-300k-2026-03-24"`

  - `"user-profiles-2026-03-24"`

  - `"user-profiles-2026-08-18"`

  - `"user-profiles-2026-09-04"`

  - `"advisor-tool-2026-03-01"`

  - `"managed-agents-2026-04-01"`

  - `"dreaming-2026-04-21"`

  - `"thinking-token-count-2026-05-13"`

  - `"server-side-fallback-2026-06-01"`

  - `"server-side-fallback-2026-07-01"`

  - `"fallback-credit-2026-06-01"`

  - `"fallback-credit-2026-07-01"`

  - `"agent-memory-2026-07-22"`

  - `"mid-conversation-tool-changes-2026-07-01"`

  - `"compact-2026-01-12"`

  - `"computer-use-2025-11-24"`

  - `"mcp-tunnels-2026-06-22"`

  - `"structured-outputs-2025-11-13"`

  - `"task-budgets-2026-03-13"`

  - `"thinking-display-updates-2026-08-18"`

  - `"mid-conversation-output-config-2026-07-01"`

  - `"thinking-binding-controls-2026-08-01"`

  - `"mid-conversation-system-clear-at-2026-08-21"`

  - `"compact-2026-09-04"`

  - `"inline-tools-2026-09-15"`

  - `"mcp-client-2026-09-15"`

  - `"ce-plugins-2026-09-01"`

  - `"spend-limit-reads-2026-09-26"`

  - `"telemetry-destinations-2026-08-11"`

  - `"webhooks-2026-10-07"`

  - `"admin-user-sign-out-2026-10-08"`

  - `"message-threads-2026-08-12"`

  - `"analytics-usage-cost-2026-08-24"`

  - `"experimental-claude-tag-2026-10-21"`

  - `"admin-ip-allowlist-2026-10-22"`

  - `"ce-claude-code-managed-settings-2026-10-06"`

  - `"ce-connectors-2026-09-16"`

  - `"ce-project-tags-2026-10-09"`

  - `"efs-2026-10-01"`

  - `"google-managed-data-controls-2026-09-01"`

  - `"mcp-client-2026-11-21"`

  - `"platform-efs-attestation-2026-11-05"`

  - `"resumption-2026-10-08"`

  - `"thinking-display-titles-2026-12-01"`

  - `"user-profiles-billing-2026-10-01"`

- `"anthropic-workspace-id": optional string`

  Optional header to select the Workspace for this request. The value is a Workspace ID (for example, `wrkspc_011CZkZaBF1tNoB5wlCeusgy`).

  Only needed for credentials that can act on more than one Workspace. A credential that belongs to a specific Workspace may omit it; if sent, it must match that Workspace.
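
One way to assemble these headers is sketched here. The `print_headers` helper is hypothetical, and the version and beta values are copied from the example request on this page, so they may differ from the ones you need.

```bash
# Hypothetical helper: prints one request header per line.
# Usage: print_headers [workspace_id]
print_headers() {
  printf 'Content-Type: application/json\n'
  printf 'anthropic-version: 2026-10-21\n'
  # The Google-managed data controls beta is required for this endpoint.
  printf 'anthropic-beta: user-profiles-2026-09-04,google-managed-data-controls-2026-09-01\n'
  # Send the Workspace header only when a Workspace ID is given.
  if [ -n "${1:-}" ]; then
    printf 'anthropic-workspace-id: %s\n' "$1"
  fi
}

print_headers wrkspc_011CZkZaBF1tNoB5wlCeusgy
```

You can write the output to a file and pass it with `-H @headers.txt` in curl 7.55.0 or later. The credential header is left out so that the API key is not written to disk.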

## Body parameters

- `cmek: optional BetaGoogleManagedCMEKControlParams`

  The customer-managed encryption key control. Leave it out to keep the control as it is. Send `cmek`, `storage`, or both.

  - `BetaGoogleManagedCMEKDisabledParams object`

    Turns the control off and removes every region's key.

    - `type: "disabled"`

  - `BetaGoogleManagedCMEKEnabledParams object`

    Turns the control on, or changes its keys while it is on.

    - `type: "enabled"`

    - `external_key_ids: optional map[string] or null`

      The External Key to use in each region, keyed by region code, such as `us` or `eu`. An External Key ID (`ekey_...`) sets that region's key, `null` removes it, and a region you leave out keeps its key. While the control is on, at least one region must have a key.

- `storage: optional BetaGoogleManagedStorageControlParams`

  The customer-owned storage control. Leave it out to keep the control as it is. Send `cmek`, `storage`, or both.

  - `BetaGoogleManagedStorageDisabledParams object`

    Turns the control off and removes every region's bucket.

    - `type: "disabled"`

  - `BetaGoogleManagedStorageEnabledParams object`

    Turns the control on, or changes its buckets while it is on.

    - `type: "enabled"`

    - `buckets: optional map[BetaGoogleManagedBucketReference]`

      The bucket to use in each region, keyed by region code, such as `us` or `eu`. An object with `project_number` and `bucket_name` sets that region's bucket, `null` removes it, and a region you leave out keeps its bucket. A bucket can serve only one region. While the control is on, at least one region must have a bucket.

      - `bucket_name: string`

        The bucket's Cloud Storage name.

      - `project_number: string`

        The number of the Google Cloud project that holds the bucket, in decimal.
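
The body shapes above can be sketched as small builders. The helper names, the project number, and the bucket name are hypothetical, and the sketch assumes that no value contains a character that needs JSON escaping.

```bash
# Hypothetical helpers. Assumption: values need no JSON escaping.

# Usage: cmek_body region=ekey_... [region=null ...]
cmek_body() {
  entries=""
  for pair in "$@"; do
    region=${pair%%=*}
    key=${pair#*=}
    # Quote key IDs; leave null bare so that it removes the region's key.
    [ "$key" = "null" ] || key="\"$key\""
    entries="$entries${entries:+,}\"$region\":$key"
  done
  printf '{"cmek":{"type":"enabled","external_key_ids":{%s}}}\n' "$entries"
}

# Usage: storage_body region project_number bucket_name
storage_body() {
  printf '{"storage":{"type":"enabled","buckets":{"%s":{"project_number":"%s","bucket_name":"%s"}}}}\n' \
    "$1" "$2" "$3"
}

# Usage: disable_body cmek|storage
disable_body() {
  printf '{"%s":{"type":"disabled"}}\n' "$1"
}

cmek_body us=ekey_01SDCCSbTxrXDpWc1phhtcfK eu=null  # set us, remove eu
storage_body eu 123456789012 example-eu-bucket       # hypothetical bucket
disable_body storage                                 # remove every bucket
```

`project_number` is sent as a quoted string, not a JSON number. Because an enabled control needs at least one region, use the `disabled` shape rather than `null` to remove the last key or bucket.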

## Returns

- `BetaGoogleManagedDataControls object`

  A user profile's encryption key and storage bucket settings for Claude on Google Cloud's Agent Platform. Every user profile has one of these objects. You can read and update it, but not create or delete it.

  Keys and buckets are set for each region. A request's region depends on the Google endpoint it is sent to:

  - `us` is the US multi-region endpoint and the regional endpoint of every location whose name starts with `us-`.

  - `eu` is the EU multi-region endpoint and the regional endpoint of every location whose name starts with `europe-`.

  - `sg` is the `asia-southeast1` regional endpoint.

  - `global` is the global endpoint, wherever Google serves the request.

  Anthropic may add regions.

  - `type: "google_managed_data_controls"`

    Object type. Always `google_managed_data_controls`.

  - `bucket_label_value: string`

    The label value that every bucket set up for this profile must have. It never changes.

  - `cmek: BetaGoogleManagedCMEKControl`

    The customer-managed encryption key control: the key in the end customer's Google Cloud KMS that is set for each region.

    - `BetaGoogleManagedCMEKDisabled object`

      The control is off and has no keys.

      - `type: "disabled"`

      - `retired_keys: array of BetaGoogleManagedRetiredKey`

        Keys that a region has retired, earliest `expires_at` first.

        - `expires_at: string`

          When this entry is removed, in RFC 3339 format.

          format: date-time

        - `external_key_id: string`

          The ID of the retired External Key (`ekey_...`).

        - `region: string`

          The code of the region that retired the key.

    - `BetaGoogleManagedCMEKEnabled object`

      The control is on and has a key for at least one region.

      - `type: "enabled"`

      - `external_key_ids: map[string]`

        The ID of the External Key configured for each region (`ekey_...`), keyed by region code. A region with no key is left out.

      - `retired_keys: array of BetaGoogleManagedRetiredKey`

        Keys that a region has retired, earliest `expires_at` first.

        - `expires_at: string`

          When this entry is removed, in RFC 3339 format.

          format: date-time

        - `external_key_id: string`

          The ID of the retired External Key (`ekey_...`).

        - `region: string`

          The code of the region that retired the key.

      - `status: map[BetaGoogleManagedCMEKRegionStatus]`

        Each region's status for the control, keyed by region code. A region that is not offered to your organization may have no entry, and Anthropic may add regions.

        - `BetaGoogleManagedCMEKRegionNotConfigured object`

          No key is set for this region.

          - `type: "not_configured"`

          - `effective_external_key_id: string or null`

            The ID of the External Key that the region applies now (`ekey_...`). While a replacement key is `pending` or `failed`, this is the previous key. `null` when the region applies no key.

        - `BetaGoogleManagedCMEKRegionPending object`

          The region is validating the configured key, or the key has passed validation and the region has not started to apply it.

          - `type: "pending"`

          - `effective_external_key_id: string or null`

            The ID of the External Key that the region applies now (`ekey_...`). While a replacement key is `pending` or `failed`, this is the previous key. `null` when the region applies no key.

          - `error: string or null`

            Why the latest validation attempt failed. `null` when no attempt has failed.

        - `BetaGoogleManagedCMEKRegionActive object`

          The configured key passed validation, and the region applies it.

          - `type: "active"`

          - `effective_external_key_id: string or null`

            The ID of the External Key that the region applies now (`ekey_...`). While a replacement key is `pending` or `failed`, this is the previous key. `null` when the region applies no key.

          - `error: string or null`

            Why Google Cloud KMS refused the region's latest use of the key. `null` when the region has no refusal to report. A `null` does not mean that the key works.

          - `last_checked_at: string or null`

            When the region last received a successful response from Google Cloud KMS for the key, in RFC 3339 format. `null` when the region has no successful response to report.

            format: date-time

          - `validated_at: string`

            When the status last became `active`, in RFC 3339 format.

            format: date-time

        - `BetaGoogleManagedCMEKRegionFailed object`

          The region stopped retrying validation before the configured key passed. To restart validation, send the region a key again. It can be the same key.

          - `type: "failed"`

          - `effective_external_key_id: string or null`

            The ID of the External Key that the region applies now (`ekey_...`). While a replacement key is `pending` or `failed`, this is the previous key. `null` when the region applies no key.

          - `error: string`

            Why the region cannot use the configured key.

        - `BetaGoogleManagedCMEKRegionSuspended object`

          Anthropic has withdrawn or paused its approval of customer-managed keys for this profile, so the region does not apply the control.

          - `type: "suspended"`

          - `effective_external_key_id: string or null`

            The ID of the External Key that the region applies now (`ekey_...`). While a replacement key is `pending` or `failed`, this is the previous key. `null` when the region applies no key.

  - `storage: BetaGoogleManagedStorageControl`

    The customer-owned storage control: the end customer's Cloud Storage bucket that is set for each region.

    - `BetaGoogleManagedStorageDisabled object`

      The control is off and has no buckets.

      - `type: "disabled"`

      - `retired_buckets: array of BetaGoogleManagedRetiredBucket`

        Buckets that a region has retired, earliest `expires_at` first.

        - `bucket_name: string`

          The bucket's Cloud Storage name.

        - `expires_at: string`

          When this entry is removed, in RFC 3339 format.

          format: date-time

        - `project_number: string`

          The number of the Google Cloud project that holds the bucket, in decimal.

        - `region: string`

          The code of the region that retired the bucket.

    - `BetaGoogleManagedStorageEnabled object`

      The control is on and has a bucket for at least one region.

      - `type: "enabled"`

      - `buckets: map[BetaGoogleManagedStorageBucket]`

        The bucket configured for each region, keyed by region code. A region with no bucket is left out.

        - `bucket_name: string`

          The bucket's Cloud Storage name.

        - `kms_key_name: string or null`

          The resource name of the Cloud KMS key that the bucket uses to encrypt objects by default. `null` until the region has confirmed the bucket, or when the bucket has no default key.

        - `location: string or null`

          The bucket's location, as Cloud Storage reports it. `null` until the region has confirmed the bucket.

        - `project_id: string or null`

          The ID of the project that holds the bucket. `null` until the region has confirmed the bucket.

        - `project_number: string`

          The number of the Google Cloud project that holds the bucket, in decimal.

      - `retired_buckets: array of BetaGoogleManagedRetiredBucket`

        Buckets that a region has retired, earliest `expires_at` first.

        - `bucket_name: string`

          The bucket's Cloud Storage name.

        - `expires_at: string`

          When this entry is removed, in RFC 3339 format.

          format: date-time

        - `project_number: string`

          The number of the Google Cloud project that holds the bucket, in decimal.

        - `region: string`

          The code of the region that retired the bucket.

      - `status: map[BetaGoogleManagedStorageRegionStatus]`

        Each region's status for the control, keyed by region code. A region that is not offered to your organization may have no entry, and Anthropic may add regions.

        - `BetaGoogleManagedStorageRegionNotConfigured object`

          No bucket is set for this region.

          - `type: "not_configured"`

          - `effective_bucket: BetaGoogleManagedBucketReference or null`

            The bucket that the region applies now. While a replacement bucket is `pending` or `failed`, this is the previous bucket. `null` when the region applies no bucket.

            - `bucket_name: string`

              The bucket's Cloud Storage name.

            - `project_number: string`

              The number of the Google Cloud project that holds the bucket, in decimal.

        - `BetaGoogleManagedStorageRegionPending object`

          The region is verifying the configured bucket.

          - `type: "pending"`

          - `effective_bucket: BetaGoogleManagedBucketReference or null`

            The bucket that the region applies now. While a replacement bucket is `pending` or `failed`, this is the previous bucket. `null` when the region applies no bucket.

          - `failed_checks: array of BetaGoogleManagedStorageFailedCheck`

            The checks that the latest reported verification attempt failed. Empty when none has failed.

            - `check: "label_mismatch" or "location_mismatch" or "encryption" or 8 more`

              Which check failed, such as `label_mismatch` or `grant_mismatch`. Anthropic may add values.

              - `"label_mismatch"`

              - `"location_mismatch"`

              - `"encryption"`

              - `"versioning"`

              - `"bucket_settings"`

              - `"lifecycle_rules"`

              - `"deletion_policy"`

              - `"grant_mismatch"`

              - `"kms_key_refused"`

              - `"probe_failed"`

              - `"project_not_verified"`

            - `message: string`

              What failed and, where the end customer can fix it, what to change.

            - `role: "ingest" or "read" or "maintenance" or 2 more or null`

              The account's kind of access, such as `ingest`, when the check concerns one of the accounts that Anthropic uses to reach the bucket. `null` for any other check. Anthropic may add values.

              - `"ingest"`

              - `"read"`

              - `"maintenance"`

              - `"media_erasure"`

              - `"verify"`

        - `BetaGoogleManagedStorageRegionActive object`

          The configured bucket passed verification, and the region applies it.

          - `type: "active"`

          - `effective_bucket: BetaGoogleManagedBucketReference or null`

            The bucket that the region applies now. While a replacement bucket is `pending` or `failed`, this is the previous bucket. `null` when the region applies no bucket.

          - `failed_checks: array of BetaGoogleManagedStorageFailedCheck`

            The checks that the latest reported daily verification failed. Empty when it passed.

            - `check: "label_mismatch" or "location_mismatch" or "encryption" or 8 more`

              Which check failed, such as `label_mismatch` or `grant_mismatch`. Anthropic may add values.

            - `message: string`

              What failed and, where the end customer can fix it, what to change.

            - `role: "ingest" or "read" or "maintenance" or 2 more or null`

              The account's kind of access, such as `ingest`, when the check concerns one of the accounts that Anthropic uses to reach the bucket. `null` for any other check. Anthropic may add values.

          - `validated_at: string`

            When the status last became `active`, in RFC 3339 format.

            format: date-time

        - `BetaGoogleManagedStorageRegionFailed object`

          The region stopped retrying verification before the configured bucket passed. To restart verification, send the region a bucket again. It can be the same bucket.

          - `type: "failed"`

          - `effective_bucket: BetaGoogleManagedBucketReference or null`

            The bucket that the region applies now. While a replacement bucket is `pending` or `failed`, this is the previous bucket. `null` when the region applies no bucket.

          - `failed_checks: array of BetaGoogleManagedStorageFailedCheck`

            The checks that the latest reported verification attempt failed.

            - `check: "label_mismatch" or "location_mismatch" or "encryption" or 8 more`

              Which check failed, such as `label_mismatch` or `grant_mismatch`. Anthropic may add values.

            - `message: string`

              What failed and, where the end customer can fix it, what to change.

            - `role: "ingest" or "read" or "maintenance" or 2 more or null`

              The account's kind of access, such as `ingest`, when the check concerns one of the accounts that Anthropic uses to reach the bucket. `null` for any other check. Anthropic may add values.

        - `BetaGoogleManagedStorageRegionSuspended object`

          Anthropic has withdrawn or paused its approval of customer-owned storage for this profile, so the region does not apply the control.

          - `type: "suspended"`

          - `effective_bucket: BetaGoogleManagedBucketReference or null`

            The bucket that the region applies now. While a replacement bucket is `pending` or `failed`, this is the previous bucket. `null` when the region applies no bucket.

  - `updated_at: string`

    When an update last changed a control, or a region's status last changed, in RFC 3339 format. A region entering or leaving `suspended`, a change to `last_checked_at` alone, and the removal of a retired entry do not change this value.

    format: date-time

  - `user_profile_id: string`

    The ID of the user profile that these controls belong to (`uprof_...`).
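
The endpoint-to-region rules in the object description can be sketched as a lookup. The `region_for_location` helper is hypothetical, and it assumes that you name the two multi-region endpoints `us` and `eu` and the global endpoint `global`.

```bash
# Hypothetical helper: prints the region code for a Google endpoint location.
# Assumption: multi-region endpoints are passed as "us" or "eu",
# and the global endpoint as "global".
region_for_location() {
  case $1 in
    us | us-*) echo us ;;
    eu | europe-*) echo eu ;;
    asia-southeast1) echo sg ;;
    global) echo global ;;
    *)
      # No documented mapping; Anthropic may add regions later.
      echo "no known region for $1" >&2
      return 1
      ;;
  esac
}

region_for_location us-east5         # us
region_for_location europe-west1     # eu
region_for_location asia-southeast1  # sg
```

Failing on an unknown location, rather than falling back to `global`, avoids setting a key or bucket on a region that does not serve your requests.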

## Example

```bash
# Turn on the CMEK control with a key for `us`. Passing -d makes curl send a POST.
curl "https://api.anthropic.com/v1/user_profiles/$USER_PROFILE_ID/providers/google/data_controls" \
    -H 'Content-Type: application/json' \
    -H 'anthropic-version: 2026-10-21' \
    -H 'anthropic-beta: user-profiles-2026-09-04,google-managed-data-controls-2026-09-01' \
    -H "Authorization: Bearer $ANTHROPIC_API_KEY" \
    -d '{
          "cmek": {
            "type": "enabled",
            "external_key_ids": {
              "us": "ekey_01SDCCSbTxrXDpWc1phhtcfK"
            }
          }
        }'
```
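
A single request can also update both controls. This minimal sketch wraps the same call in a hypothetical `update_data_controls` function; the project number and bucket name are placeholders, not real resources.

```bash
# Hypothetical wrapper. Usage: update_data_controls user_profile_id json_body
update_data_controls() {
  curl -sS "https://api.anthropic.com/v1/user_profiles/$1/providers/google/data_controls" \
    -H 'Content-Type: application/json' \
    -H 'anthropic-version: 2026-10-21' \
    -H 'anthropic-beta: user-profiles-2026-09-04,google-managed-data-controls-2026-09-01' \
    -H "Authorization: Bearer $ANTHROPIC_API_KEY" \
    -d "$2"
}

# Sets the us key and the us bucket together (placeholder project and bucket).
body='{
  "cmek": {
    "type": "enabled",
    "external_key_ids": {"us": "ekey_01SDCCSbTxrXDpWc1phhtcfK"}
  },
  "storage": {
    "type": "enabled",
    "buckets": {"us": {"project_number": "123456789012", "bucket_name": "example-us-bucket"}}
  }
}'
```

Run `update_data_controls "$USER_PROFILE_ID" "$body"` to send it. If a region's status is `failed`, sending the same key or bucket again restarts validation or verification.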

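### Response (200)

This sample shows a profile with both controls off and one key retired from `us`. A request that turns `cmek` on returns `"type": "enabled"` with `external_key_ids` and a per-region `status` instead.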

```json
{
  "bucket_label_value": "2f6d8c3a-91b4-4e57-8a0c-d5e1f7b3a924",
  "cmek": {
    "retired_keys": [
      {
        "expires_at": "2026-09-29T09:14:03Z",
        "external_key_id": "ekey_01SDCCSbTxrXDpWc1phhtcfK",
        "region": "us"
      }
    ],
    "type": "disabled"
  },
  "storage": {
    "retired_buckets": [],
    "type": "disabled"
  },
  "type": "google_managed_data_controls",
  "updated_at": "2026-08-30T09:14:03Z",
  "user_profile_id": "uprof_011CZkZCu8hGbp5mYRQgUmz9"
}
```
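
An enabled control reports a `status` for each region, which a client might summarize as sketched here. Both helper names and the summary wording are hypothetical, and `report_statuses` assumes that `jq` is installed.

```bash
# Hypothetical helper: prints a short summary for a region status type.
describe_status() {
  case $1 in
    not_configured) echo "nothing set for this region" ;;
    pending) echo "wait: not applied yet" ;;
    active) echo "applied" ;;
    failed) echo "send the key or bucket again to restart" ;;
    suspended) echo "not applied: approval withdrawn or paused" ;;
    *) echo "unrecognized status" ;;
  esac
}

# Hypothetical helper (requires jq). Reads a response on standard input.
# Usage: report_statuses cmek|storage < response.json
report_statuses() {
  # A disabled control has no status map, so fall back to an empty object.
  jq -r --arg c "$1" '(.[$c].status // {}) | to_entries[] | "\(.key) \(.value.type)"' |
    while read -r region type; do
      printf '%s: %s\n' "$region" "$(describe_status "$type")"
    done
}

describe_status failed  # send the key or bucket again to restart
```

For the sample response, `report_statuses` prints nothing because both controls are off. An `active` region can still report a problem, so also check `error` for keys and `failed_checks` for buckets.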