---
title: Update Google-Managed Project Data Controls
url: https://platform.claude.com/docs/en/api/beta/organization/providers/google/projects/data_controls/update
---

# Update Google-Managed Project Data Controls

**POST** `/v1/organizations/providers/google/projects/{project_number}/data_controls`

Turn a control on or off, or change the key or bucket set for a region. Controls and regions that you leave out stay as they are.
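
Within a control that stays on, an update to a per-region map such as `external_key_ids` behaves like a merge: a value sets a region, `null` removes it, and an omitted region is kept. The following is a minimal local sketch of that rule, assuming `jq` is installed. The `preview_region_map` helper is hypothetical and only predicts the result; it does not call the API.

```bash
# Hypothetical helper: predicts a per-region map after an update.
# Usage: preview_region_map CURRENT_JSON CHANGE_JSON
# Assumption: jq is installed.
preview_region_map() {
  # Keys in the change override the current keys, then null values are dropped.
  # -S sorts the keys so that the output is easy to compare.
  jq -c -n -S --argjson current "$1" --argjson change "$2" \
    '$current + $change | with_entries(select(.value != null))'
}
```

For example, with placeholder key IDs, `preview_region_map '{"us":"ekey_A","eu":"ekey_B","sg":"ekey_C"}' '{"us":"ekey_D","eu":null}'` prints `{"sg":"ekey_C","us":"ekey_D"}`: `us` is replaced, `eu` is removed, and `sg` is kept.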

Your organization must have proved that it owns the project. Only one organization at a time can have controls turned on for a project.

**Requires a credential that identifies a user or a service account**:

- An OAuth access token with the `org:admin` scope, or
- An organization-scoped API key that belongs to a user or service account whose organization role can update these controls. The `admin`, `owner` and `primary_owner` roles can.

An Admin API key gets a `403` error.

## Path parameters

- `project_number: string`

  The Google Cloud project's number, such as `123456789012`, not its project ID.
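
A project ID and a project number are easy to mix up in a script. The following is a minimal sketch of a guard, assuming that a project number contains only decimal digits and that the `gcloud` CLI is installed and signed in. The helpers `is_project_number` and `resolve_project_number` are hypothetical.

```bash
# Hypothetical helper: succeeds only for a non-empty string of decimal digits.
# Assumption: a project number is digits only, like 123456789012.
is_project_number() {
  case "$1" in
    '' | *[!0-9]*) return 1 ;;
    *) return 0 ;;
  esac
}

# Hypothetical helper: prints the argument if it is already a project number,
# and otherwise treats it as a project ID and looks up the number with gcloud.
resolve_project_number() {
  if is_project_number "$1"; then
    printf '%s\n' "$1"
  else
    gcloud projects describe "$1" --format='value(projectNumber)'
  fi
}
```

With a placeholder project ID, `PROJECT_NUMBER="$(resolve_project_number my-project)"` sets the value to put in the path.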

## Headers

- `"anthropic-version": optional string`

  The version of the Claude API you want to use.

  Read more about [versioning and our version history](https://platform.claude.com/docs/en/api/versioning?sdk=http).

- `"anthropic-beta": array of AnthropicBeta`

  This endpoint is in beta: requests must send `google-managed-data-controls-2026-09-01` in this header.

  - `string`

  - `"computer-use-2024-10-22"`

  - `"computer-use-2025-01-24"`

  - `"output-128k-2025-02-19"`

  - `"mcp-client-2025-04-04"`

  - `"mcp-client-2025-11-20"`

  - `"dev-full-thinking-2025-05-14"`

  - `"interleaved-thinking-2025-05-14"`

  - `"code-execution-2025-05-22"`

  - `"context-1m-2025-08-07"`

  - `"context-management-2025-06-27"`

  - `"model-context-window-exceeded-2025-08-26"`

  - `"fast-mode-2026-02-01"`

  - `"output-300k-2026-03-24"`

  - `"user-profiles-2026-03-24"`

  - `"user-profiles-2026-08-18"`

  - `"user-profiles-2026-09-04"`

  - `"advisor-tool-2026-03-01"`

  - `"managed-agents-2026-04-01"`

  - `"dreaming-2026-04-21"`

  - `"thinking-token-count-2026-05-13"`

  - `"server-side-fallback-2026-06-01"`

  - `"server-side-fallback-2026-07-01"`

  - `"fallback-credit-2026-06-01"`

  - `"fallback-credit-2026-07-01"`

  - `"agent-memory-2026-07-22"`

  - `"mid-conversation-tool-changes-2026-07-01"`

  - `"compact-2026-01-12"`

  - `"computer-use-2025-11-24"`

  - `"mcp-tunnels-2026-06-22"`

  - `"structured-outputs-2025-11-13"`

  - `"task-budgets-2026-03-13"`

  - `"thinking-display-updates-2026-08-18"`

  - `"mid-conversation-output-config-2026-07-01"`

  - `"thinking-binding-controls-2026-08-01"`

  - `"mid-conversation-system-clear-at-2026-08-21"`

  - `"compact-2026-09-04"`

  - `"inline-tools-2026-09-15"`

  - `"mcp-client-2026-09-15"`

  - `"ce-plugins-2026-09-01"`

  - `"spend-limit-reads-2026-09-26"`

  - `"telemetry-destinations-2026-08-11"`

  - `"webhooks-2026-10-07"`

  - `"admin-user-sign-out-2026-10-08"`

  - `"message-threads-2026-08-12"`

  - `"analytics-usage-cost-2026-08-24"`

  - `"experimental-claude-tag-2026-10-21"`

  - `"admin-ip-allowlist-2026-10-22"`

  - `"ce-claude-code-managed-settings-2026-10-06"`

  - `"ce-connectors-2026-09-16"`

  - `"ce-project-tags-2026-10-09"`

  - `"efs-2026-10-01"`

  - `"google-managed-data-controls-2026-09-01"`

  - `"mcp-client-2026-11-21"`

  - `"platform-efs-attestation-2026-11-05"`

  - `"resumption-2026-10-08"`

  - `"thinking-display-titles-2026-12-01"`

  - `"user-profiles-billing-2026-10-01"`
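
Because every request needs the beta header, it can help to set the headers in one place. The following is a minimal sketch that reuses the URL, version and `Authorization` header from the example request on this page. The `update_data_controls` helper is hypothetical, and joining several beta names with commas in one header is an assumption.

```bash
# Hypothetical helper: POSTs a JSON body to the update endpoint.
# Usage: update_data_controls PROJECT_NUMBER JSON_BODY [EXTRA_BETA]
# Assumption: ANTHROPIC_API_KEY holds a credential that can update these controls.
update_data_controls() {
  # This beta name is required on every request to the endpoint.
  betas='google-managed-data-controls-2026-09-01'
  # Assumption: extra beta names are comma-separated in the same header.
  if [ -n "${3:-}" ]; then
    betas="$betas,$3"
  fi
  # Passing -d makes curl send a POST request.
  curl -sS "https://api.anthropic.com/v1/organizations/providers/google/projects/$1/data_controls" \
      -H 'Content-Type: application/json' \
      -H 'anthropic-version: 2026-10-21' \
      -H "anthropic-beta: $betas" \
      -H "Authorization: Bearer $ANTHROPIC_API_KEY" \
      -d "$2"
}
```

Starting from the required beta name means that adding another beta cannot drop it by accident.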

## Body parameters

- `cmek: optional BetaGoogleManagedProjectCMEKControlParams`

  The customer-managed encryption key control. Leave it out to keep the control as it is. Send `cmek`, `storage`, or both.

  - `BetaGoogleManagedProjectCMEKDisabledParams object`

    Turns the control off and removes every region's key.

    - `type: "disabled"`

  - `BetaGoogleManagedProjectCMEKEnabledParams object`

    Turns the control on, or changes its keys while it is on.

    - `type: "enabled"`

    - `external_key_ids: optional map[string]`

      The External Key to use in each region, keyed by region code, such as `us` or `eu`. An External Key ID (`ekey_...`) sets that region's key, `null` removes it, and a region you leave out keeps its key. While the control is on, at least one region must have a key.

- `storage: optional BetaGoogleManagedProjectStorageControlParams`

  The customer-owned storage control. Leave it out to keep the control as it is. Send `cmek`, `storage`, or both.

  - `BetaGoogleManagedProjectStorageDisabledParams object`

    Turns the control off and removes every region's bucket.

    - `type: "disabled"`

  - `BetaGoogleManagedProjectStorageEnabledParams object`

    Turns the control on, or changes its buckets while it is on.

    - `type: "enabled"`

    - `buckets: optional map[BetaGoogleManagedProjectBucketReference]`

      The bucket to use in each region, keyed by region code, such as `us` or `eu`. An object with `project_number` and `bucket_name` sets that region's bucket, `null` removes it, and a region you leave out keeps its bucket. A bucket can serve only one region. While the control is on, at least one region must have a bucket.

      - `bucket_name: string`

        The bucket's Cloud Storage name.

      - `project_number: string`

        The number of the Google Cloud project that holds the bucket, in decimal.
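
The parameters above can be combined into small bodies that change one region and leave the rest alone. The following is a minimal sketch, assuming that the arguments contain no characters that need JSON escaping. The helpers `cmek_region_body` and `storage_region_body` and the bucket name `example-bucket-us` are hypothetical.

```bash
# Hypothetical helper: prints a body that sets or removes one region's key.
# Usage: cmek_region_body REGION [EXTERNAL_KEY_ID]  (omit the ID to send null)
# Assumption: arguments need no JSON escaping.
cmek_region_body() {
  if [ -n "${2:-}" ]; then value="\"$2\""; else value=null; fi
  printf '{"cmek":{"type":"enabled","external_key_ids":{"%s":%s}}}\n' "$1" "$value"
}

# Hypothetical helper: prints a body that sets or removes one region's bucket.
# Usage: storage_region_body REGION [PROJECT_NUMBER BUCKET_NAME]
storage_region_body() {
  if [ -n "${2:-}" ]; then
    value="$(printf '{"project_number":"%s","bucket_name":"%s"}' "$2" "$3")"
  else
    value=null
  fi
  printf '{"storage":{"type":"enabled","buckets":{"%s":%s}}}\n' "$1" "$value"
}

# Set the key for us. The eu key and the storage control are left as they are.
cmek_region_body us ekey_01SDCCSbTxrXDpWc1phhtcfK

# Remove the key for eu.
cmek_region_body eu
# prints {"cmek":{"type":"enabled","external_key_ids":{"eu":null}}}

# Set the bucket for us (example-bucket-us is a placeholder name).
storage_region_body us 123456789012 example-bucket-us
```

An enabled control must keep at least one region, so to remove the last key or bucket, send `"type": "disabled"` for that control instead of `null` for the region.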

## Returns

- `BetaGoogleManagedProjectDataControls object`

  A Google Cloud project's encryption key and storage bucket settings for Claude on Google Cloud's Agent Platform. Your organization has one of these objects for each Google Cloud project that it has proved it owns. You can read and update it, but not create or delete it.

  Keys and buckets are set for each region. A request's region depends on the Google endpoint it is sent to:

  - `us` is the US multi-region endpoint and the regional endpoint of every location whose name starts with `us-`.
  - `eu` is the EU multi-region endpoint and the regional endpoint of every location whose name starts with `europe-`.
  - `sg` is the `asia-southeast1` regional endpoint.
  - `global` is the global endpoint, wherever Google serves the request.

  Anthropic may add regions.

  - `type: "google_managed_project_data_controls"`

    Object type. Always `google_managed_project_data_controls`.

    default: google_managed_project_data_controls

  - `cmek: BetaGoogleManagedProjectCMEKControl`

    The customer-managed encryption key control: the key in your Google Cloud KMS that is set for each region. It covers the project's requests that name no user profile, and those that name a user profile with no key of its own for the project.

    - `BetaGoogleManagedProjectCMEKDisabled object`

      The control is off and has no keys.

      - `type: "disabled"`

        default: disabled

      - `retired_keys: array of BetaGoogleManagedProjectRetiredKey`

        Keys that a region has retired, earliest `expires_at` first.

        - `expires_at: string`

          When this entry is removed, in RFC 3339 format.

          format: date-time

        - `external_key_id: string`

          The ID of the retired External Key (`ekey_...`).

        - `region: string`

          The code of the region that retired the key.

    - `BetaGoogleManagedProjectCMEKEnabled object`

      The control is on and has a key for at least one region.

      - `type: "enabled"`

        default: enabled

      - `external_key_ids: map[string]`

        The ID of the External Key configured for each region (`ekey_...`), keyed by region code. A region with no key is left out.

      - `retired_keys: array of BetaGoogleManagedProjectRetiredKey`

        Keys that a region has retired, earliest `expires_at` first.

        - `expires_at: string`

          When this entry is removed, in RFC 3339 format.

          format: date-time

        - `external_key_id: string`

          The ID of the retired External Key (`ekey_...`).

        - `region: string`

          The code of the region that retired the key.

      - `status: map[BetaGoogleManagedProjectCMEKRegionStatus]`

        Each region's status for the control, keyed by region code. A region that is not offered to your organization may have no entry, and Anthropic may add regions.

        - `BetaGoogleManagedProjectCMEKRegionNotConfigured object`

          No key is set for this region.

          - `type: "not_configured"`

            default: not_configured

          - `effective_external_key_id: string or null`

            The ID of the External Key that the region applies now (`ekey_...`). While a replacement key is `pending` or `failed`, this is the previous key. `null` when the region applies no key.

        - `BetaGoogleManagedProjectCMEKRegionPending object`

          The region is validating the configured key, or the key has passed validation and the region has not started to apply it.

          - `type: "pending"`

            default: pending

          - `effective_external_key_id: string or null`

            The ID of the External Key that the region applies now (`ekey_...`). While a replacement key is `pending` or `failed`, this is the previous key. `null` when the region applies no key.

          - `error: string or null`

            Why the latest validation attempt failed. `null` when no attempt has failed.

        - `BetaGoogleManagedProjectCMEKRegionActive object`

          The configured key passed validation, and the region applies it.

          - `type: "active"`

            default: active

          - `effective_external_key_id: string or null`

            The ID of the External Key that the region applies now (`ekey_...`). While a replacement key is `pending` or `failed`, this is the previous key. `null` when the region applies no key.

          - `error: string or null`

            Why Google Cloud KMS refused the region's latest use of the key. `null` when the region has no refusal to report. A `null` does not mean that the key works.

          - `last_checked_at: string or null`

            When the region last received a successful response from Google Cloud KMS for the key, in RFC 3339 format. `null` when it has none to report.

            format: date-time

          - `validated_at: string`

            When the status last became `active`, in RFC 3339 format.

            format: date-time

        - `BetaGoogleManagedProjectCMEKRegionFailed object`

          The region stopped retrying validation before the configured key passed. To restart validation, send a key for the region again. It can be the same key.

          - `type: "failed"`

            default: failed

          - `effective_external_key_id: string or null`

            The ID of the External Key that the region applies now (`ekey_...`). While a replacement key is `pending` or `failed`, this is the previous key. `null` when the region applies no key.

          - `error: string`

            Why the region cannot use the configured key.

        - `BetaGoogleManagedProjectCMEKRegionSuspended object`

          Anthropic has withdrawn or paused its approval of customer-managed keys for this project, so the region does not apply the control.

          - `type: "suspended"`

            default: suspended

          - `effective_external_key_id: string or null`

            The ID of the External Key that the region applies now (`ekey_...`). While a replacement key is `pending` or `failed`, this is the previous key. `null` when the region applies no key.

  - `project_number: string`

    The number of the Google Cloud project that these controls belong to, in decimal.

  - `storage: BetaGoogleManagedProjectStorageControl`

    The customer-owned storage control: the Cloud Storage bucket of yours that is set for each region. It covers the project's requests that name no user profile, and those that name a user profile with no bucket of its own for the project.

    - `BetaGoogleManagedProjectStorageDisabled object`

      The control is off and has no buckets.

      - `type: "disabled"`

        default: disabled

      - `retired_buckets: array of BetaGoogleManagedProjectRetiredBucket`

        Buckets that a region has retired, earliest `expires_at` first.

        - `bucket_name: string`

          The bucket's Cloud Storage name.

        - `expires_at: string`

          When this entry is removed, in RFC 3339 format.

          format: date-time

        - `project_number: string`

          The number of the Google Cloud project that holds the bucket, in decimal.

        - `region: string`

          The code of the region that retired the bucket.

    - `BetaGoogleManagedProjectStorageEnabled object`

      The control is on and has a bucket for at least one region.

      - `type: "enabled"`

        default: enabled

      - `buckets: map[BetaGoogleManagedProjectStorageBucket]`

        The bucket configured for each region, keyed by region code. A region with no bucket is left out.

        - `bucket_name: string`

          The bucket's Cloud Storage name.

        - `kms_key_name: string or null`

          The resource name of the Cloud KMS key that the bucket uses by default to encrypt objects. `null` until the region has confirmed the bucket, and when the bucket has no default key.

        - `location: string or null`

          The bucket's location, as Cloud Storage reports it. `null` until the region has confirmed the bucket.

        - `project_id: string or null`

          The ID of the project that holds the bucket. `null` until the region has confirmed the bucket.

        - `project_number: string`

          The number of the Google Cloud project that holds the bucket, in decimal.

      - `retired_buckets: array of BetaGoogleManagedProjectRetiredBucket`

        Buckets that a region has retired, earliest `expires_at` first.

        - `bucket_name: string`

          The bucket's Cloud Storage name.

        - `expires_at: string`

          When this entry is removed, in RFC 3339 format.

          format: date-time

        - `project_number: string`

          The number of the Google Cloud project that holds the bucket, in decimal.

        - `region: string`

          The code of the region that retired the bucket.

      - `status: map[BetaGoogleManagedProjectStorageRegionStatus]`

        Each region's status for the control, keyed by region code. A region that is not offered to your organization may have no entry, and Anthropic may add regions.

        - `BetaGoogleManagedProjectStorageRegionNotConfigured object`

          No bucket is set for this region.

          - `type: "not_configured"`

            default: not_configured

          - `effective_bucket: BetaGoogleManagedProjectEffectiveBucket or null`

            The bucket that the region applies now. While a replacement bucket is `pending` or `failed`, this is the previous bucket. `null` when the region applies no bucket.

            - `bucket_name: string`

              The bucket's Cloud Storage name.

            - `project_number: string`

              The number of the Google Cloud project that holds the bucket, in decimal.

        - `BetaGoogleManagedProjectStorageRegionPending object`

          The region is verifying the configured bucket.

          - `type: "pending"`

            default: pending

          - `effective_bucket: BetaGoogleManagedProjectEffectiveBucket or null`

            The bucket that the region applies now. While a replacement bucket is `pending` or `failed`, this is the previous bucket. `null` when the region applies no bucket.

          - `failed_checks: array of BetaGoogleManagedProjectStorageFailedCheck`

            The checks that the latest reported verification attempt failed. Empty when none has failed.

            - `check: "bucket_settings" or "deletion_policy" or "encryption" or 8 more`

              Which check failed, such as `label_mismatch` or `grant_mismatch`. Anthropic may add values.

              - `"bucket_settings"`

              - `"deletion_policy"`

              - `"encryption"`

              - `"grant_mismatch"`

              - `"kms_key_refused"`

              - `"label_mismatch"`

              - `"lifecycle_rules"`

              - `"location_mismatch"`

              - `"probe_failed"`

              - `"project_not_verified"`

              - `"versioning"`

            - `message: string`

              What failed and, where you can fix it, what to change.

            - `role: "ingest" or "maintenance" or "media_erasure" or 2 more or null`

              For a check about one of the accounts that Anthropic uses to reach the bucket, the kind of access that account has, such as `ingest`. `null` for any other check. Anthropic may add values.

              - `"ingest"`

              - `"maintenance"`

              - `"media_erasure"`

              - `"read"`

              - `"verify"`

        - `BetaGoogleManagedProjectStorageRegionActive object`

          The configured bucket passed verification, and the region applies it.

          - `type: "active"`

            default: active

          - `effective_bucket: BetaGoogleManagedProjectEffectiveBucket or null`

            The bucket that the region applies now. While a replacement bucket is `pending` or `failed`, this is the previous bucket. `null` when the region applies no bucket.

          - `failed_checks: array of BetaGoogleManagedProjectStorageFailedCheck`

            The checks that the latest reported daily verification failed. Empty when it passed.

            - `check: "bucket_settings" or "deletion_policy" or "encryption" or 8 more`

              Which check failed, such as `label_mismatch` or `grant_mismatch`. Anthropic may add values.

            - `message: string`

              What failed and, where you can fix it, what to change.

            - `role: "ingest" or "maintenance" or "media_erasure" or 2 more or null`

              For a check about one of the accounts that Anthropic uses to reach the bucket, the kind of access that account has, such as `ingest`. `null` for any other check. Anthropic may add values.

          - `validated_at: string`

            When the status last became `active`, in RFC 3339 format.

            format: date-time

        - `BetaGoogleManagedProjectStorageRegionFailed object`

          The region stopped retrying verification before the configured bucket passed. To restart verification, send a bucket for the region again. It can be the same bucket.

          - `type: "failed"`

            default: failed

          - `effective_bucket: BetaGoogleManagedProjectEffectiveBucket or null`

            The bucket that the region applies now. While a replacement bucket is `pending` or `failed`, this is the previous bucket. `null` when the region applies no bucket.

          - `failed_checks: array of BetaGoogleManagedProjectStorageFailedCheck`

            The checks that the last reported verification attempt failed.

            - `check: "bucket_settings" or "deletion_policy" or "encryption" or 8 more`

              Which check failed, such as `label_mismatch` or `grant_mismatch`. Anthropic may add values.

            - `message: string`

              What failed and, where you can fix it, what to change.

            - `role: "ingest" or "maintenance" or "media_erasure" or 2 more or null`

              For a check about one of the accounts that Anthropic uses to reach the bucket, the kind of access that account has, such as `ingest`. `null` for any other check. Anthropic may add values.

        - `BetaGoogleManagedProjectStorageRegionSuspended object`

          Anthropic has withdrawn or paused its approval of customer-owned storage for this project, so the region does not apply the control.

          - `type: "suspended"`

            default: suspended

          - `effective_bucket: BetaGoogleManagedProjectEffectiveBucket or null`

            The bucket that the region applies now. While a replacement bucket is `pending` or `failed`, this is the previous bucket. `null` when the region applies no bucket.

  - `updated_at: string`

    When an update last changed a control, or a region's status last changed, in RFC 3339 format. This value does not change when a region enters or leaves `suspended`, when only `last_checked_at` changes, or when a retired entry is removed.

    format: date-time
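
To find which key or bucket covers your traffic, map the Google endpoint you call to its region code. The following is a minimal sketch of the mapping described for `BetaGoogleManagedProjectDataControls`. The `region_for_endpoint` helper is hypothetical, and it assumes that you name the multi-region and global endpoints `us`, `eu` and `global`, and each regional endpoint by its location.

```bash
# Hypothetical helper: prints the region code for a Google endpoint.
# Assumption: multi-region and global endpoints are passed as us, eu or global.
region_for_endpoint() {
  case "$1" in
    us | us-*) echo us ;;
    eu | europe-*) echo eu ;;
    asia-southeast1) echo sg ;;
    global) echo global ;;
    # No documented region matches, so fail instead of guessing.
    *) return 1 ;;
  esac
}

region_for_endpoint us-east5        # prints us
region_for_endpoint europe-west1    # prints eu
region_for_endpoint asia-southeast1 # prints sg
```

Failing on an unknown location is deliberate: Anthropic may add regions, and a guessed code could point at the wrong key or bucket.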

## Errors

Any method can also return the general [HTTP errors](https://platform.claude.com/docs/en/api/errors?sdk=http).

Each code below is the value of `error.details.error_code` in the response body.

- `cmek_not_approved` (HTTP status 400)

  Anthropic has not approved customer-managed encryption keys for the organization, project or user profile this request applies to, or has paused or withdrawn its approval. If you did not expect this, contact Anthropic.

- `external_key_not_found` (HTTP status 400)

  The organization has no active External Key with this ID. The message names the field.

- `external_key_provider_mismatch` (HTTP status 400)

  The External Key is held by a key management service that this endpoint does not accept. The message names the field and the service that the endpoint accepts.

- `gcp_project_not_verified` (HTTP status 400)

  The organization has not proved that it owns the Google Cloud project that holds the key or bucket. The message names the field.

- `key_profile_mismatch` (HTTP status 400)

  After this request, the External Key and the Workspace would not have the same user profile. A key and its Workspace must have the same user profile, or both must have none.

- `organization_not_eligible` (HTTP status 400)

  The feature isn't offered to this organization. The error's `message` names the kind of organization or, when it names none, says to contact your Anthropic account team.

- `region_not_supported` (HTTP status 400)

  The request names a region code that the control does not accept from this organization. The message names the field.

- `storage_not_approved` (HTTP status 400)

  Anthropic has not approved keeping data in a customer-owned storage bucket for the organization, project or user profile this request applies to, or has paused or withdrawn its approval. If you did not expect this, contact Anthropic.

- `sandbox_egress_restricted` (HTTP status 403)

  The request came from a Claude sandbox with restricted network access, which is not allowed to make this request. Send it from outside the sandbox, or from a sandbox with unrestricted network access.

- `gcp_project_controlled_by_another_organization` (HTTP status 409)

  Another organization has data controls turned on for this Google Cloud project, or turned them off recently. The message says how long to wait.

- `storage_in_use` (HTTP status 409)

  The bucket is already in use, or was in use recently. Name a different bucket.

- `authorization_check_unavailable` (HTTP status 503)

  One of the organization's approvals from Anthropic could not be read at the time of the request, so nothing was changed. Retry the request, waiting for the `Retry-After` delay if the response gives one.
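
A client can branch on `error.details.error_code` to decide whether retrying makes sense. The following is a minimal sketch, assuming `jq` is installed. The helpers `error_code_of` and `next_step_for_error` are hypothetical, and the grouping and labels are one reading of the descriptions above, not part of the API.

```bash
# Hypothetical helper: reads a response body on stdin and prints its error code,
# or nothing if the body has none. Assumption: jq is installed.
error_code_of() {
  jq -r '.error.details.error_code // empty'
}

# Hypothetical helper: maps an error code to an illustrative next step.
next_step_for_error() {
  case "$1" in
    # Nothing was changed, so the same request can be sent again.
    authorization_check_unavailable) echo retry ;;
    # The message says how long to wait.
    gcp_project_controlled_by_another_organization) echo wait ;;
    cmek_not_approved | storage_not_approved) echo contact-anthropic ;;
    organization_not_eligible) echo not-eligible ;;
    sandbox_egress_restricted) echo change-network ;;
    external_key_not_found | external_key_provider_mismatch | \
    gcp_project_not_verified | key_profile_mismatch | \
    region_not_supported | storage_in_use) echo fix-request-or-setup ;;
    # Unknown or missing code: fall back to the general HTTP error handling.
    *) echo check-http-status ;;
  esac
}

next_step_for_error storage_in_use # prints fix-request-or-setup
```

With the response body saved in a hypothetical `response.json`, `next_step_for_error "$(error_code_of < response.json)"` chains the two helpers.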

## Example

```bash
curl https://api.anthropic.com/v1/organizations/providers/google/projects/$PROJECT_NUMBER/data_controls \
    -H 'Content-Type: application/json' \
    -H 'anthropic-version: 2026-10-21' \
    -H 'anthropic-beta: google-managed-data-controls-2026-09-01' \
    -H "Authorization: Bearer $ANTHROPIC_API_KEY" \
    -d '{}'
```

### Response (200)

```json
{
  "cmek": {
    "retired_keys": [
      {
        "expires_at": "2019-12-27T18:11:19.117Z",
        "external_key_id": "ekey_01SDCCSbTxrXDpWc1phhtcfK",
        "region": "us"
      }
    ],
    "type": "disabled"
  },
  "project_number": "123456789012",
  "storage": {
    "retired_buckets": [
      {
        "bucket_name": "bucket_name",
        "expires_at": "2019-12-27T18:11:19.117Z",
        "project_number": "project_number",
        "region": "us"
      }
    ],
    "type": "disabled"
  },
  "type": "google_managed_project_data_controls",
  "updated_at": "2019-12-27T18:11:19.117Z"
}
```
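
When a control is on, its `status` map shows what each region applies now, which can differ from what you configured while a replacement is `pending` or `failed`. The following is a minimal sketch for reading those fields from a response, assuming `jq` is installed. The helpers `summarize_regions` and `list_failed_checks` and their output format are hypothetical.

```bash
# Hypothetical helper: reads a response on stdin and prints one line per region:
# control, region code, status, and the key or bucket in effect ("-" if none).
# A disabled control has no status map, so it is treated as an empty map.
# Assumption: jq is installed.
summarize_regions() {
  jq -r '
    (.cmek.status // {} | to_entries[]
      | "cmek \(.key) \(.value.type) \(.value.effective_external_key_id // "-")"),
    (.storage.status // {} | to_entries[]
      | "storage \(.key) \(.value.type) \(.value.effective_bucket.bucket_name // "-")")
  '
}

# Hypothetical helper: prints each failed storage check with its region code,
# check name, role ("-" if null), and message.
list_failed_checks() {
  jq -r '
    .storage.status // {} | to_entries[] | .key as $region
    | (.value.failed_checks // [])[]
    | "\($region) \(.check) \(.role // "-"): \(.message)"
  '
}
```

Both helpers print nothing for a response in which both controls are `disabled`. An `active` storage region can still report failed checks from its daily verification, so `list_failed_checks` does not filter by status.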