---
title: Update Organization Webhook Endpoint
url: https://platform.claude.com/docs/en/api/beta/organization/webhooks/update
---

# Update Organization Webhook Endpoint

**POST** `/v1/organizations/webhooks/{webhook_endpoint_id}`

Update an organization webhook endpoint. Only the fields you send are changed; fields you omit keep their current values.

Every request must include the beta header `anthropic-beta: webhooks-2026-10-07`. A request without it returns `404`, exactly as if this API did not exist. Anthropic turns on organization webhook endpoints one organization at a time; until they are on for yours, requests also return `404`. Organization webhook endpoints are in beta and are not available to organizations with HIPAA readiness enabled.
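
Because a `404` has more than one possible cause, it can help to rule out the header first. The following is a minimal sketch; `explain_status` and its messages are hypothetical.

```bash
# Hypothetical helper: suggest what to check for a given HTTP status code.
# $1 = HTTP status code, $2 = value that was sent in the anthropic-beta header.
explain_status() {
  case "$1" in
    200) echo "updated" ;;
    404)
      # Several betas can be sent as one comma-separated value.
      case ",$2," in
        *,webhooks-2026-10-07,*) echo "check organization access" ;;
        *) echo "missing beta header" ;;
      esac
      ;;
    *) echo "unexpected status $1" ;;
  esac
}

explain_status 404 ""                     # missing beta header
explain_status 404 "webhooks-2026-10-07"  # check organization access
```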

## Path parameters

- `webhook_endpoint_id: string`

  ID of the webhook endpoint.

  maxLength: 2048
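
A client can check the length limit before building the request URL. This is a minimal sketch, assuming the ID contains only URL-safe characters; `webhook_url` and `example_id` are hypothetical names.

```bash
# Hypothetical helper: print the update URL for a webhook endpoint ID.
# Assumption: the ID is URL-safe, so it is not percent-encoded here.
webhook_url() {
  # Reject an empty ID or one longer than the 2048-character limit.
  if [ -z "$1" ] || [ "${#1}" -gt 2048 ]; then
    echo "webhook_endpoint_id must be 1 to 2048 characters" >&2
    return 1
  fi
  printf 'https://api.anthropic.com/v1/organizations/webhooks/%s\n' "$1"
}

# "example_id" is a placeholder, not a real ID format.
webhook_url "example_id"
```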

## Headers

- `"anthropic-version": optional string`

  The version of the Claude API you want to use.

  Read more about [versioning and our version history](https://platform.claude.com/docs/en/api/versioning?sdk=http).

- `"anthropic-beta": array of AnthropicBeta`

  This endpoint is in beta: requests must send `webhooks-2026-10-07` in this header.

  - `string`

  - `"computer-use-2024-10-22"`

  - `"computer-use-2025-01-24"`

  - `"output-128k-2025-02-19"`

  - `"mcp-client-2025-04-04"`

  - `"mcp-client-2025-11-20"`

  - `"dev-full-thinking-2025-05-14"`

  - `"interleaved-thinking-2025-05-14"`

  - `"code-execution-2025-05-22"`

  - `"context-1m-2025-08-07"`

  - `"context-management-2025-06-27"`

  - `"model-context-window-exceeded-2025-08-26"`

  - `"fast-mode-2026-02-01"`

  - `"output-300k-2026-03-24"`

  - `"user-profiles-2026-03-24"`

  - `"user-profiles-2026-08-18"`

  - `"user-profiles-2026-09-04"`

  - `"advisor-tool-2026-03-01"`

  - `"managed-agents-2026-04-01"`

  - `"dreaming-2026-04-21"`

  - `"thinking-token-count-2026-05-13"`

  - `"server-side-fallback-2026-06-01"`

  - `"server-side-fallback-2026-07-01"`

  - `"fallback-credit-2026-06-01"`

  - `"fallback-credit-2026-07-01"`

  - `"agent-memory-2026-07-22"`

  - `"mid-conversation-tool-changes-2026-07-01"`

  - `"compact-2026-01-12"`

  - `"computer-use-2025-11-24"`

  - `"mcp-tunnels-2026-06-22"`

  - `"structured-outputs-2025-11-13"`

  - `"task-budgets-2026-03-13"`

  - `"thinking-display-updates-2026-08-18"`

  - `"mid-conversation-output-config-2026-07-01"`

  - `"thinking-binding-controls-2026-08-01"`

  - `"mid-conversation-system-clear-at-2026-08-21"`

  - `"compact-2026-09-04"`

  - `"inline-tools-2026-09-15"`

  - `"mcp-client-2026-09-15"`

  - `"ce-plugins-2026-09-01"`

  - `"spend-limit-reads-2026-09-26"`

  - `"telemetry-destinations-2026-08-11"`

  - `"webhooks-2026-10-07"`

  - `"admin-user-sign-out-2026-10-08"`

  - `"message-threads-2026-08-12"`

  - `"analytics-usage-cost-2026-08-24"`

  - `"experimental-claude-tag-2026-10-21"`

  - `"admin-ip-allowlist-2026-10-22"`

  - `"ce-claude-code-managed-settings-2026-10-06"`

  - `"ce-connectors-2026-09-16"`

  - `"ce-project-tags-2026-10-09"`

  - `"efs-2026-10-01"`

  - `"google-managed-data-controls-2026-09-01"`

  - `"mcp-client-2026-11-21"`

  - `"platform-efs-attestation-2026-11-05"`

  - `"resumption-2026-10-08"`

  - `"thinking-display-titles-2026-12-01"`

  - `"user-profiles-billing-2026-10-01"`
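
Since `anthropic-beta` takes an array, a client that also opts into other betas has to keep `webhooks-2026-10-07` in the value. One possible way to guarantee that is sketched here, assuming array values are sent comma-separated in a single header; `beta_header` is a hypothetical helper.

```bash
# Hypothetical helper: print an anthropic-beta header that always includes
# the beta this endpoint requires, followed by any extra betas passed in.
beta_header() {
  required="webhooks-2026-10-07"
  value="$required"
  for beta in "$@"; do
    # Skip the required beta if the caller passed it again.
    if [ "$beta" != "$required" ]; then
      # Assumption: multiple betas are joined with commas.
      value="$value,$beta"
    fi
  done
  printf 'anthropic-beta: %s\n' "$value"
}

beta_header                 # anthropic-beta: webhooks-2026-10-07
beta_header efs-2026-10-01  # anthropic-beta: webhooks-2026-10-07,efs-2026-10-01
```

The output can be passed to curl as `-H "$(beta_header)"`.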

## Body parameters

- `description: optional string`

  Notes about the endpoint.

- `enabled_events: optional array of "external_key.failed" or "external_key.recovered" or "external_storage.failed" or 4 more`

  The event types to deliver to the endpoint. The list you send replaces the whole set instead of adding to it; an empty list leaves the set unchanged.

  - `"external_key.failed"`

  - `"external_key.recovered"`

  - `"external_storage.failed"`

  - `"external_storage.recovered"`

  - `"user_profile.enforcement_action_opened"`

  - `"user_profile.enforcement_action_resolved"`

  - `"user_profile.program_status_updated"`

- `name: optional string`

  A short label for the endpoint.

- `state: optional "disabled" or "enabled"`

  `disabled` stops deliveries. `enabled` resumes them and clears `disabled_reason`. Events that occur while the endpoint is disabled are never delivered, even after you re-enable it.

  - `"disabled"`

  - `"enabled"`

- `url: optional string`

  The HTTPS URL that deliveries are sent to.

  minLength: 1
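
Because `enabled_events` replaces the whole set, a request body has to list every event type you want to keep, not only the new ones. A minimal sketch of building such a body follows; `events_body` is a hypothetical helper, and refusing an empty list is a client-side choice, not API behavior.

```bash
# Hypothetical helper: print a JSON body that sets enabled_events.
# Pass the complete set of event types you want delivered.
events_body() {
  # An empty list would leave the set unchanged, so treat it as a mistake.
  if [ "$#" -eq 0 ]; then
    echo "pass at least one event type" >&2
    return 1
  fi
  items=""
  for event in "$@"; do
    # Accept only the documented event types.
    case "$event" in
      external_key.failed|external_key.recovered) ;;
      external_storage.failed|external_storage.recovered) ;;
      user_profile.enforcement_action_opened) ;;
      user_profile.enforcement_action_resolved) ;;
      user_profile.program_status_updated) ;;
      *) echo "unknown event type: $event" >&2; return 1 ;;
    esac
    # Add a comma before every item except the first.
    items="${items:+$items,}\"$event\""
  done
  printf '{"enabled_events":[%s]}\n' "$items"
}

events_body external_key.failed external_key.recovered
# {"enabled_events":["external_key.failed","external_key.recovered"]}
```

An empty list cannot be used to stop all deliveries; send `"state": "disabled"` for that.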

## Returns

- `BetaOrganizationWebhookEndpoint object`

  A webhook endpoint that belongs to the organization rather than to one of its workspaces.

  - `id: string`

    ID of the webhook endpoint.

  - `created_at: string`

    When the endpoint was created, in RFC 3339 format.

    format: date-time

  - `description: string`

    Notes about the endpoint. An empty string when none were given.

  - `disabled_reason: string`

    Why Anthropic disabled the endpoint automatically. An empty string when the endpoint is enabled, or when you disabled it.

  - `enabled_events: array of "external_key.failed" or "external_key.recovered" or "external_storage.failed" or 4 more`

    The event types delivered to the endpoint.

    - `"external_key.failed"`

    - `"external_key.recovered"`

    - `"external_storage.failed"`

    - `"external_storage.recovered"`

    - `"user_profile.enforcement_action_opened"`

    - `"user_profile.enforcement_action_resolved"`

    - `"user_profile.program_status_updated"`

  - `name: string`

    A short label for the endpoint. An empty string when none was given.

  - `state: BetaOrganizationWebhookEndpointState`

    Whether deliveries are sent to the endpoint.

    - `"disabled"`

    - `"enabled"`

  - `updated_at: string`

    When the endpoint was last changed, in RFC 3339 format.

    format: date-time

  - `url: string`

    The HTTPS URL that deliveries are sent to.
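
Read together, `state` and `disabled_reason` tell you who stopped deliveries. The sketch here shows one way to combine them; `describe_state`, its messages, and the sample reason text are hypothetical.

```bash
# Hypothetical helper: summarize an endpoint from two response fields.
# $1 = state, $2 = disabled_reason (may be an empty string).
describe_state() {
  if [ "$1" = "enabled" ]; then
    echo "delivering events"
  elif [ -n "$2" ]; then
    # A non-empty reason means Anthropic disabled the endpoint automatically.
    printf 'disabled by Anthropic: %s\n' "$2"
  else
    # Disabled with an empty reason means you disabled it.
    echo "disabled by you"
  fi
}

describe_state enabled ""                # delivering events
describe_state disabled ""               # disabled by you
# "sample reason" is a placeholder, not a real disabled_reason value.
describe_state disabled "sample reason"  # disabled by Anthropic: sample reason
```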

## Example

```bash
# -d makes curl send a POST; the empty JSON object sends no fields to change.
curl "https://api.anthropic.com/v1/organizations/webhooks/$WEBHOOK_ENDPOINT_ID" \
    -H 'Content-Type: application/json' \
    -H 'anthropic-version: 2026-10-21' \
    -H 'anthropic-beta: webhooks-2026-10-07' \
    -H "Authorization: Bearer $ANTHROPIC_API_KEY" \
    -d '{}'
```

### Response (200)

```json
{
  "id": "id",
  "created_at": "2019-12-27T18:11:19.117Z",
  "description": "description",
  "disabled_reason": "disabled_reason",
  "enabled_events": [
    "external_key.failed"
  ],
  "name": "name",
  "state": "disabled",
  "updated_at": "2019-12-27T18:11:19.117Z",
  "url": "url"
}
```
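
The example request above sends an empty body. To pause or resume deliveries, you could send only `state`, which leaves the other settings as they are. This is a minimal sketch that reuses the same URL and headers; `set_endpoint_state` is a hypothetical wrapper, and it assumes `ANTHROPIC_API_KEY` is set.

```bash
# Hypothetical wrapper: change only the state of a webhook endpoint.
# $1 = webhook endpoint ID, $2 = "enabled" or "disabled".
# Assumption: ANTHROPIC_API_KEY is set in the environment.
set_endpoint_state() {
  case "$2" in
    enabled|disabled) ;;
    *) echo "state must be enabled or disabled" >&2; return 2 ;;
  esac
  # --fail makes curl exit non-zero on HTTP errors such as 404.
  curl --silent --show-error --fail \
      "https://api.anthropic.com/v1/organizations/webhooks/$1" \
      -H 'Content-Type: application/json' \
      -H 'anthropic-version: 2026-10-21' \
      -H 'anthropic-beta: webhooks-2026-10-07' \
      -H "Authorization: Bearer $ANTHROPIC_API_KEY" \
      -d "{\"state\": \"$2\"}"
}
```

For example, `set_endpoint_state "$WEBHOOK_ENDPOINT_ID" disabled` stops deliveries and `set_endpoint_state "$WEBHOOK_ENDPOINT_ID" enabled` resumes them. Events that occur between the two calls are not delivered.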