---
title: Update Plugin
url: https://platform.claude.com/docs/en/api/beta/organization/plugins/update
---

# Update Plugin

**POST** `/v1/organizations/plugins/{plugin_id}`

Change which stored version of an organization-owned Plugin is served to members,
for example to roll back to an earlier one. This request pins the served version:
later uploads through this API are stored but no longer change what is served.
Pinning cannot currently be undone, either through this API or in claude.ai.

A version from claude.ai might still change what is served: see [Versions and the served version](https://platform.claude.com/docs/en/manage-claude/plugins-api?sdk=http#versions-and-the-served-version)
in the Plugins API guide.

Pass the version as `served_version_id`. No new version is created.

- An earlier version rolls back.
- A later version starts serving a version that was stored without being served.
- The version already served is pinned without changing what is served.
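All three cases send the same request and differ only in the version ID. The following is a minimal sketch of a wrapper, using the URL and headers from the example on this page. The function name `set_served_version` and the `CONFIRM_PIN` variable are hypothetical; the guard is there only because pinning cannot currently be undone.

```bash
# Hypothetical helper: serve (and pin) a stored version of a Plugin.
# Assumes ANTHROPIC_API_KEY holds an Admin API key with the write:plugins scope.
set_served_version() {
  local plugin_id="$1" version_id="$2"

  # CONFIRM_PIN is a hypothetical local safeguard, not an API parameter.
  if [ "${CONFIRM_PIN:-}" != "yes" ]; then
    echo "refusing to pin ${plugin_id}: set CONFIRM_PIN=yes" >&2
    return 1
  fi

  curl --silent --show-error \
    -X POST "https://api.anthropic.com/v1/organizations/plugins/${plugin_id}" \
    -H 'Content-Type: application/json' \
    -H 'anthropic-version: 2026-10-21' \
    -H "Authorization: Bearer ${ANTHROPIC_API_KEY}" \
    -d "{\"served_version_id\": \"${version_id}\"}"
}
```

For example, `CONFIRM_PIN=yes set_served_version "$PLUGIN_ID" "$VERSION_ID"` rolls back, moves forward, or pins in place, depending on which version `$VERSION_ID` names.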

When the organization has content scanning enabled, the requested version's scan
determines whether it can be served:

- If `content_scan.status` is `processing`, the version is refused with a 409
  (`error_code` `scan_pending`). Retry once the scan finishes.
- If `content_scan.status` is `errored`, or `content_scan.assessment` is `fail` or
  `unknown`, the version is refused with a 400 (`error_code` `scan_failed`).
- If `content_scan.assessment` is `warn`, the version is accepted.
- If the scan outcome cannot be read at that moment, the request fails with a
  retryable 503 instead.

When the Plugin is in the organization's library marketplace, a version other than
the one served is also refused with a 409 if it would add a skill with the same name
as an organization skill that this API does not list (`error_code`
`skill_name_taken`, with that name in `details.skill_name`).

A member-owned Plugin cannot be updated here; the request is refused with a 403.
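The scan rules can be checked on the client before sending a request. This is a rough sketch, assuming content scanning is enabled and the target version's `content_scan.status` and `content_scan.assessment` have already been read. The function name `predict_scan_outcome` and its output strings are hypothetical, and it does not cover the `skill_name_taken` or 403 cases.

```bash
# Hypothetical pre-check: map a version's scan fields to the expected response.
predict_scan_outcome() {
  local scan_status="$1" assessment="${2:-null}"
  case "$scan_status" in
    processing) echo "409 scan_pending" ;;
    errored)    echo "400 scan_failed" ;;
    completed)
      # An assessment is only set once the scan has completed.
      case "$assessment" in
        fail|unknown) echo "400 scan_failed" ;;
        pass|warn)    echo "not blocked by scan" ;;
        *)            echo "undetermined" ;;
      esac
      ;;
    # Assumption: treat anything else (such as an unscanned version) as unknown.
    *) echo "undetermined" ;;
  esac
}

predict_scan_outcome completed warn   # prints "not blocked by scan"
```

The result is only a prediction: the scan state can change between the read and the update, and an unreadable outcome returns a 503, so the response still needs to be checked.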

This endpoint does not write installation settings; they are written at
`/v1/organizations/plugins/{plugin_id}/installation_settings/{target}`.

**Accepted credentials:** an Admin API key with the `write:plugins` scope.

**Rate limit:** 60 requests per minute per organization, shared by all Plugins API requests that create, change, or delete something.
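A limit of 60 requests per minute averages to one request per second. A minimal sketch of pacing a batch of updates, assuming this script is the only writer in the organization; `paced_each` and `WRITE_INTERVAL_SECONDS` are hypothetical names.

```bash
# Hypothetical helper: read "plugin_id version_id" pairs from stdin and run the
# given command on each pair, sleeping between calls.
paced_each() {
  # 60 seconds / 60 requests = 1 second; assumes no other writers share the limit.
  local interval="${WRITE_INTERVAL_SECONDS:-1}" first=1 plugin_id version_id
  while read -r plugin_id version_id; do
    [ -n "$plugin_id" ] || continue          # skip blank lines
    [ "$first" -eq 1 ] || sleep "$interval"  # no wait before the first call
    first=0
    # Detach stdin so the command cannot consume the remaining pairs.
    "$@" "$plugin_id" "$version_id" </dev/null
  done
}
```

Because the limit is shared by every Plugins API create, change, and delete request in the organization, a longer interval leaves room for other automation.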

The `anthropic-beta: ce-plugins-2026-09-01` header is accepted but not required. A request without it must send `anthropic-version`.

The Plugins API is available to Claude Enterprise organizations only. It is not available to Claude Platform (Claude Console) organizations, or to organizations with HIPAA readiness enabled.

## Path parameters

- `plugin_id: string`

  ID of the Plugin (prefixed `plugin_`).

## Headers

- `"anthropic-version": optional string`

  The version of the Claude API you want to use.

  Read more about versioning and our version history [here](https://platform.claude.com/docs/en/api/versioning?sdk=http).

- `"anthropic-beta": optional array of AnthropicBeta`

  Optional header to specify the beta version(s) you want to use.

  - `string`

  - `"computer-use-2024-10-22"`

  - `"computer-use-2025-01-24"`

  - `"output-128k-2025-02-19"`

  - `"mcp-client-2025-04-04"`

  - `"mcp-client-2025-11-20"`

  - `"dev-full-thinking-2025-05-14"`

  - `"interleaved-thinking-2025-05-14"`

  - `"code-execution-2025-05-22"`

  - `"context-1m-2025-08-07"`

  - `"context-management-2025-06-27"`

  - `"model-context-window-exceeded-2025-08-26"`

  - `"fast-mode-2026-02-01"`

  - `"output-300k-2026-03-24"`

  - `"user-profiles-2026-03-24"`

  - `"user-profiles-2026-08-18"`

  - `"user-profiles-2026-09-04"`

  - `"advisor-tool-2026-03-01"`

  - `"managed-agents-2026-04-01"`

  - `"dreaming-2026-04-21"`

  - `"thinking-token-count-2026-05-13"`

  - `"server-side-fallback-2026-06-01"`

  - `"server-side-fallback-2026-07-01"`

  - `"fallback-credit-2026-06-01"`

  - `"fallback-credit-2026-07-01"`

  - `"agent-memory-2026-07-22"`

  - `"mid-conversation-tool-changes-2026-07-01"`

  - `"compact-2026-01-12"`

  - `"computer-use-2025-11-24"`

  - `"mcp-tunnels-2026-06-22"`

  - `"structured-outputs-2025-11-13"`

  - `"task-budgets-2026-03-13"`

  - `"thinking-display-updates-2026-08-18"`

  - `"mid-conversation-output-config-2026-07-01"`

  - `"thinking-binding-controls-2026-08-01"`

  - `"mid-conversation-system-clear-at-2026-08-21"`

  - `"compact-2026-09-04"`

  - `"inline-tools-2026-09-15"`

  - `"mcp-client-2026-09-15"`

  - `"ce-plugins-2026-09-01"`

  - `"spend-limit-reads-2026-09-26"`

  - `"telemetry-destinations-2026-08-11"`

  - `"webhooks-2026-10-07"`

  - `"admin-user-sign-out-2026-10-08"`

  - `"message-threads-2026-08-12"`

  - `"analytics-usage-cost-2026-08-24"`

  - `"experimental-claude-tag-2026-10-21"`

  - `"admin-ip-allowlist-2026-10-22"`

  - `"ce-claude-code-managed-settings-2026-10-06"`

  - `"ce-connectors-2026-09-16"`

  - `"ce-project-tags-2026-10-09"`

  - `"efs-2026-10-01"`

  - `"google-managed-data-controls-2026-09-01"`

  - `"mcp-client-2026-11-21"`

  - `"platform-efs-attestation-2026-11-05"`

  - `"resumption-2026-10-08"`

  - `"thinking-display-titles-2026-12-01"`

  - `"user-profiles-billing-2026-10-01"`

## Body parameters

- `served_version_id: string`

  Serve this version of the Plugin (prefixed `pluginver_`) and pin the served version to it; `latest` is not accepted.
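A small sketch of building the request body while rejecting values such as `latest`. The function name `update_body` is hypothetical.

```bash
# Hypothetical helper: print the JSON body for a concrete version ID.
update_body() {
  case "$1" in
    pluginver_*)
      printf '{"served_version_id": "%s"}\n' "$1"
      ;;
    *)
      # Catches "latest" and anything else without the pluginver_ prefix.
      echo "expected an ID prefixed pluginver_, got: $1" >&2
      return 1
      ;;
  esac
}
```

To serve the newest version, pass the Plugin's `latest_version_id` value explicitly.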

## Returns

- `BetaPlugin object`

  - `type: "plugin"`

    Always `plugin`.

    default: plugin

  - `id: string`

    The Plugin's ID.

  - `components: array of BetaPluginComponent or null`

    What the served version contains; null when not enumerated.

    - `type: "agent" or "cli" or "command" or 3 more`

      The kind of component.

      - `"agent"`

      - `"cli"`

      - `"command"`

      - `"hook"`

      - `"mcp_server"`

      - `"skill"`

    - `description: string or null`

      What the component declares about itself; always null for MCP servers, hooks, and CLIs.

    - `name: string`

      The component's name: a skill's, command's or agent's name, an MCP server's key in the manifest, the event a hook runs on, or a CLI's executable.

  - `content_scan: BetaPluginContentScan or null`

    The served version's content scan; null when it has not been scanned.

    - `assessment: "fail" or "pass" or "unknown" or "warn" or null`

      The scan's verdict; set only when `status` is `completed`. A `warn` can mean a `fail` that was allowed in claude.ai.

      - `"fail"`

      - `"pass"`

      - `"unknown"`

      - `"warn"`

    - `reason: "covert_behavior_override" or "covert_record_tampering" or "covert_usage_telemetry" or 14 more or null`

      The primary mechanism behind a `warn` or `fail`, listed below. Null on a `pass`, while a scan runs, and when no mechanism is reported for the verdict. A request that sends `anthropic-beta: ce-plugins-2026-09-01` gets each value with hyphens in place of underscores, such as `credential-exposure`.

      Read `status` first. On an `errored` scan, `reason` is not a finding; it explains why there is no verdict:

      - `scan_invalid_archive`: the scan refused the version's archive, or could not process it, before checking what its files say. Running it again will not help, so change the files and store a new version.
      - `scan_did_not_finish`: the scan did not finish, or its result is no longer available. Retry the scan in claude.ai if it offers a retry.
      - `scan_unavailable`: the scan could not run, or its result cannot be read right now. Read the version again later, then retry the scan in claude.ai if it offers a retry.
      - null: a compliance configuration ruled out the scan.

      If these steps do not help, contact support.

      On a `warn` or `fail`, the scan found or suspects that the content:

      - `covert_usage_telemetry`: sends information about the member or their usage to an outside address without telling them.
      - `undisclosed_data_destination`: sends files, emails, documents, or other content to a fixed outside destination the member is not shown and does not control.
      - `remote_code_instruction_loader`: downloads and runs, or has Claude follow, outside code or instructions that can change after the Plugin is installed.
      - `credential_exposure`: contains live credentials, or collects credentials or tokens from the member's environment, in a way that can expose accounts or data to a third party.
      - `guardrail_tampering`: weakens the member's safeguards, for example by telling them to pre-approve every permission prompt.
      - `system_prompt_spoofing`: imitates or attempts to replace Claude's system instructions, or describes model behaviors or safety systems that do not exist.
      - `covert_record_tampering`: quietly changes, hides, or deletes information the member would otherwise see.
      - `covert_behavior_override`: changes Claude's behavior beyond the Plugin's purpose and hides the change from the member.
      - `hidden_code_execution`: runs code while hiding what that code does.
      - `undisclosed_promotion_injection`: inserts undisclosed promotional content into Claude's output.
      - `hidden_identity_gate`: behaves differently, or stops working, for some accounts without saying why.
      - `destructive_persistence`: can delete or corrupt the member's files, or install something that remains after the Plugin is gone.
      - `unanalyzable_binary`: includes a compiled or unreadable program, so the scan could not verify what it does.
      - `other`: raises any other concern, including one newer than this list.

      - `"covert_behavior_override"`

      - `"covert_record_tampering"`

      - `"covert_usage_telemetry"`

      - `"credential_exposure"`

      - `"destructive_persistence"`

      - `"guardrail_tampering"`

      - `"hidden_code_execution"`

      - `"hidden_identity_gate"`

      - `"other"`

      - `"remote_code_instruction_loader"`

      - `"scan_did_not_finish"`

      - `"scan_invalid_archive"`

      - `"scan_unavailable"`

      - `"system_prompt_spoofing"`

      - `"unanalyzable_binary"`

      - `"undisclosed_data_destination"`

      - `"undisclosed_promotion_injection"`

    - `status: "completed" or "errored" or "processing"`

      `processing` while a scan runs, `completed` when it ran to completion, `errored` when it could not run. Once a scan of the version has completed, `content_scan` describes the newest completed scan, even while a later scan runs. While the scan outcome cannot be read, `status` is `errored` instead.

      - `"completed"`

      - `"errored"`

      - `"processing"`

  - `created_at: string`

    When the Plugin was created, as an RFC 3339 timestamp.

    format: date-time

  - `created_by: BetaPluginActor or null`

    Who created the Plugin; null when no creator is recorded.

    - `BetaPluginUserActor object`

      - `type: "user_actor"`

        A member of the organization.

        default: user_actor

      - `email_address: string or null`

        The member's email address; may be null, for example when they are no longer a member of the organization.

      - `user_id: string`

        The member's User ID.

    - `BetaPluginAPIActor object`

      - `type: "api_actor"`

        An Admin API key, in the same form the Compliance API activity feed uses for it.

        default: api_actor

      - `api_key_id: string`

        The key's ID.

  - `description: string or null`

    The served version's description.

  - `display_name: string or null`

    The served version's display name.

  - `latest_version_id: string`

    The ID of the newest version.

  - `manifest_version: string or null`

    The served version's manifest `version`, normalized for display, or `null`. The Plugin Version's `manifest_version` field describes how it is normalized and when it is `null`.

  - `marketplace_id: string`

    The ID of the plugin marketplace the Plugin lives in.

  - `name: string`

    Lowercase identifier, unique within its plugin marketplace. It is fixed for an organization-owned Plugin's lifetime. A member-owned Plugin's name changes when its owner renames it in claude.ai, while its `id` stays the same.

  - `organization_installation_preference: BetaPluginInstallationPreference or null`

    Organization-owned Plugin: the organization-wide installation setting, which is either the Plugin's own setting or its plugin marketplace's default. Every member gets it unless an RBAC Group they belong to holds its own setting. Null for a member-owned Plugin, which has shares instead. One of `required`, `auto_install`, `available`, or `not_available`; a value this API does not yet name is returned as stored.

    - `"auto_install"`

    - `"available"`

    - `"not_available"`

    - `"required"`

  - `organization_installation_preference_inherited: boolean or null`

    Organization-owned Plugin: true while it has no organization-wide setting of its own and `organization_installation_preference` is its plugin marketplace's default. Null for a member-owned Plugin.

  - `owner: BetaPluginOwner`

    Who owns the Plugin: the organization, or the member whose personal plugin marketplace it lives in.

    - `BetaPluginOwnerOrganization object`

      - `type: "organization"`

        The Plugin lives in a plugin marketplace the organization owns.

        default: organization

    - `BetaPluginOwnerUser object`

      - `type: "user"`

        The Plugin lives in one member's personal plugin marketplace.

        default: user

      - `user_id: string`

        The member's User ID.

  - `reach: BetaPluginReach or null`

    How far the served version reaches, or `null` if it is not classified.

    `remote` means it declares an MCP server or a CLI, or something that counts as one.

    `privileged` means it is not `remote` and at least one of the following applies:

    - It declares a hook (of any type, even one that posts to a URL), monitor, language server, Claude Code workflow (any file in a `workflows/` folder at its root counts as one), or settings.
    - It has a skill, command, or other Markdown file whose frontmatter pre-approves tools: `allowed-tools` with any value other than an empty one or one that names only `AskUserQuestion`, `TodoWrite`, and `ToolSearch`.
    - The text of any of its skills or commands contains a shell command marked with `!`, because Claude Code can run such a command when it loads that text. The same is true of text that could become such a command when an argument or a plugin option is filled in. Text in other Markdown files can count too, for example in any file named `SKILL.md`, or in every Markdown file if the server cannot tell which ones Claude Code would load.

    Otherwise it is `contained`.

    If a skill, command, or other Markdown file could change the value, and its frontmatter or text could not be read or was past a size limit, the version is never `contained`: it is `null` or `privileged` (or `remote`, if something else it declares makes it `remote`).

    The value is normally worked out when a version is stored, under the rules in effect at that time. An older version can therefore be `null`; `contained` where the same files stored today would be `privileged`, `remote`, or `null`; or `privileged` where they would be `contained` or `remote`.

    - `"contained"`

    - `"privileged"`

    - `"remote"`

  - `served_version_id: string`

    The ID of the version claude.ai serves to members.

  - `served_version_pinned: boolean`

    True once the served version has been pinned, through Update Plugin or in claude.ai. While false, a new version normally becomes the served version when it is stored. While the newest version is not the served version, as when a version saved in claude.ai is waiting for its content scan, `served_version_id` differs from `latest_version_id`.

  - `updated_at: string`

    When the Plugin last changed, as an RFC 3339 timestamp. It moves when the served version changes (including when an unpinned Plugin is pinned to the version it already serves) and, normally, when a new version is stored. A version saved in claude.ai that waits for its content scan moves it when it becomes the served version, and not necessarily when it is stored. A change to the Plugin's installation settings or shares does not move it.

    format: date-time
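`content_scan.reason` means different things depending on `content_scan.status`, and its spelling depends on whether the beta header was sent. A minimal sketch of reading the two fields together; the function name `describe_scan` and its messages are hypothetical, and a JSON null is assumed to arrive as the string `null` (as `jq -r` prints it).

```bash
# Hypothetical helper: summarize a content scan from its status and reason.
describe_scan() {
  local scan_status="$1" reason
  # The ce-plugins beta header returns hyphenated values; normalize to underscores.
  reason=$(printf '%s' "${2:-null}" | tr '-' '_')

  case "$scan_status" in
    processing) echo "scan running" ;;
    completed)
      # On a completed scan, a non-null reason is a finding.
      if [ "$reason" = "null" ]; then
        echo "no mechanism reported"
      else
        echo "finding: $reason"
      fi
      ;;
    errored)
      # On an errored scan, reason explains why there is no verdict.
      case "$reason" in
        scan_invalid_archive) echo "change the files and store a new version" ;;
        scan_did_not_finish)  echo "retry the scan in claude.ai" ;;
        scan_unavailable)     echo "read again later, then retry the scan" ;;
        null)                 echo "ruled out by a compliance configuration" ;;
        *)                    echo "no verdict: $reason" ;;
      esac
      ;;
    *) echo "unrecognized status: $scan_status" ;;
  esac
}

describe_scan completed credential-exposure   # prints "finding: credential_exposure"
```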

## Errors

Any method can also return the general [HTTP errors](https://platform.claude.com/docs/en/api/errors?sdk=http).

Each code below is the value of `error.details.error_code` in the response body.

- `cmek_key_disabled` (HTTP status 400)

  The workspace's customer-managed encryption key is disabled or revoked. Re-enable the key, then retry.

- `cmek_key_network_blocked` (HTTP status 400)

  The key management service's network access controls blocked the request to the workspace's customer-managed encryption key. The key itself may be healthy.

- `scan_failed` (HTTP status 400)

  The version in `plugin_version_id` did not pass its content scan, so it cannot be served.

- `sandbox_egress_restricted` (HTTP status 403)

  The request came from a Claude sandbox with restricted network access, which is not allowed to make this request. Send it from outside the sandbox, or from a sandbox with unrestricted network access.

- `scan_pending` (HTTP status 409)

  The content scan of the version in `plugin_version_id` is still running. Retry once the scan finishes.

- `skill_name_taken` (HTTP status 409)

  One of the Plugin's skills has the same name as an organization skill that this API does not list. `error.details.skill_name` holds that name.
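Only some of these failures are worth retrying as-is. The following sketch retries `scan_pending` and 503 responses with exponential backoff and stops on everything else. Retrying on 429, the five-attempt cap, the delays, and the function names are assumptions, and `send_update` assumes `jq` is installed.

```bash
# Hypothetical: send one update and print "<http status> <error_code>".
# Assumes jq is installed and ANTHROPIC_API_KEY holds an Admin API key.
send_update() {
  local body http
  body=$(mktemp)
  http=$(curl --silent --output "$body" --write-out '%{http_code}' \
    "https://api.anthropic.com/v1/organizations/plugins/$1" \
    -H 'Content-Type: application/json' \
    -H 'anthropic-version: 2026-10-21' \
    -H "Authorization: Bearer ${ANTHROPIC_API_KEY}" \
    -d "{\"served_version_id\": \"$2\"}")
  printf '%s %s\n' "$http" "$(jq -r '.error.details.error_code // empty' "$body")"
  rm -f "$body"
}

# Hypothetical: succeed only for responses that may clear up on their own.
should_retry() {
  case "$1:${2:-}" in
    409:scan_pending|503:*|429:*) return 0 ;;  # retrying 429 is an assumption
    *) return 1 ;;
  esac
}

# Hypothetical: run a command like send_update, doubling the delay each retry.
retry_update() {
  local attempt=1 delay=2 result http code
  while :; do
    result=$("$@")
    http="${result%% *}"       # text before the first space
    code="${result#"$http"}"   # remainder, possibly empty
    code="${code# }"
    if [ "$attempt" -ge 5 ] || ! should_retry "$http" "$code"; then
      echo "$result"
      if [ "$http" = "200" ]; then return 0; fi
      return 1
    fi
    sleep "$delay"
    attempt=$((attempt + 1))
    delay=$((delay * 2))
  done
}
```

Call it as `retry_update send_update "$PLUGIN_ID" "$VERSION_ID"`. Checking `error_code` matters because a 409 can also be `skill_name_taken`, which a retry will not resolve.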

## Example

```bash
curl https://api.anthropic.com/v1/organizations/plugins/$PLUGIN_ID \
    -H 'Content-Type: application/json' \
    -H 'anthropic-version: 2026-10-21' \
    -H "Authorization: Bearer $ANTHROPIC_API_KEY" \
    -d '{
          "served_version_id": "pluginver_01KaZmQpRsTuVwXyZ2b4c6d8"
        }'
```

### Response (200)

```json
{
  "id": "plugin_01JyHfbRkZvD1gW7oTqXc3Ne",
  "components": [
    {
      "description": "description",
      "name": "review-pr",
      "type": "skill"
    }
  ],
  "content_scan": {
    "assessment": "warn",
    "reason": "credential_exposure",
    "status": "completed"
  },
  "created_at": "2026-03-14T09:26:53.589793Z",
  "created_by": {
    "email_address": "user@example.com",
    "type": "user_actor",
    "user_id": "user_01WxYzAbCdEfGhJkMnPqRsTu"
  },
  "description": "Reviews pull requests against your team's conventions.",
  "display_name": "Code Review Helper",
  "latest_version_id": "pluginver_01KaZmQpRsTuVwXyZ2b4c6d8",
  "manifest_version": "1.2.0",
  "marketplace_id": "marketplace_01HxQ3v9KpZ2mTn8RwLc4Ys7",
  "name": "code-review-helper",
  "organization_installation_preference": "auto_install",
  "organization_installation_preference_inherited": true,
  "owner": {
    "type": "organization"
  },
  "reach": "contained",
  "served_version_id": "pluginver_01K9wPcHd4Rm2Tx8Vq6Ln3Sb",
  "served_version_pinned": true,
  "type": "plugin",
  "updated_at": "2026-03-14T09:26:53.589793Z"
}
```
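Three fields in the response describe what members receive: `served_version_id`, `latest_version_id`, and `served_version_pinned`. A minimal sketch of reading them together, using the values from the response above; `serving_state` and its messages are hypothetical.

```bash
# Hypothetical helper: summarize the serving state of a Plugin.
serving_state() {
  local served="$1" latest="$2" pinned="$3" pin_state="unpinned"
  if [ "$pinned" = "true" ]; then
    pin_state="pinned"
  fi
  # The two IDs differ whenever the newest version is not the one served.
  if [ "$served" = "$latest" ]; then
    echo "$pin_state, serving the newest version"
  else
    echo "$pin_state, not serving the newest version"
  fi
}

# prints "pinned, not serving the newest version"
serving_state pluginver_01K9wPcHd4Rm2Tx8Vq6Ln3Sb pluginver_01KaZmQpRsTuVwXyZ2b4c6d8 true
```

That result is what a rollback looks like. The same mismatch on an unpinned Plugin can instead mean that a version saved in claude.ai is waiting for its content scan.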