---
title: Update Plugin Marketplace
url: https://platform.claude.com/docs/en/api/beta/organization/plugin_marketplaces/update
---

# Update Plugin Marketplace

**POST** `/v1/organizations/plugin_marketplaces/{marketplace_id}`

Set the default installation setting of one of the organization's own plugin
marketplaces. Every Plugin in the marketplace that has no setting of its own uses
this default as its organization-wide setting, including Plugins added later.

Pass the new default as `default_installation_preference` in the request body. A
member's personal marketplace cannot be updated with this endpoint (HTTP status 403).
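
The precedence rule is a simple fallback: a Plugin's own setting wins, and the marketplace default fills in otherwise. A minimal sketch, assuming an empty string stands for "no setting of its own"; `effective_preference` is a hypothetical helper, not part of the API.

```bash
# Hypothetical helper, for illustration only.
# $1: the Plugin's own setting (assumption: empty when it has none)
# $2: the marketplace's default_installation_preference
effective_preference() {
  # ${1:-$2} expands to $1 when it is non-empty, otherwise to $2.
  printf '%s\n' "${1:-$2}"
}

effective_preference "" available          # prints: available
effective_preference required available    # prints: required
```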

**Accepted credentials:** an Admin API key with the `write:plugins` scope.

**Rate limit:** 60 requests per minute per organization, shared by all Plugins API requests that create, change, or delete something.
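
A budget of 60 requests per 60 seconds averages one write per second, so a script that updates many marketplaces can pace itself. A minimal sketch, assuming no other client is writing through the Plugins API for the organization at the same time; `paced_each`, `PACE_SECONDS`, and the sample IDs are hypothetical.

```bash
# Hypothetical knob: seconds to wait between writes.
# Assumption: this script is the organization's only writer, so 1 second is enough.
PACE_SECONDS="${PACE_SECONDS:-1}"

# Hypothetical helper. Usage: paced_each COMMAND ID...
# Runs COMMAND once per ID, pausing between runs, and stops at the first failure.
paced_each() {
  cmd="$1"
  shift
  first=1
  for id in "$@"; do
    [ "$first" -eq 1 ] || sleep "$PACE_SECONDS"
    first=0
    "$cmd" "$id" || return 1
  done
}

# echo stands in for a command that sends the update request.
paced_each echo marketplace_a marketplace_b
```

Because the limit is shared, raise `PACE_SECONDS` when other jobs also create, change, or delete Plugins API resources.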

The `anthropic-beta: ce-plugins-2026-09-01` header is accepted but not required. A request without it must send `anthropic-version`. The Plugins API is available to Claude Enterprise organizations only. It is not available to Claude Platform (Claude Console) organizations, or to organizations with HIPAA readiness enabled.
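
The header rule means a request needs at least one of the two headers. A minimal pre-flight sketch, assuming header names are written in lowercase; `headers_ok` is a hypothetical helper, not part of the API.

```bash
# Hypothetical helper. Succeeds when the header lines passed as arguments include
# anthropic-version or the Plugins beta. Assumption: names are lowercase.
headers_ok() {
  for h in "$@"; do
    case "$h" in
      anthropic-version:*) return 0 ;;
      anthropic-beta:*ce-plugins-2026-09-01*) return 0 ;;
    esac
  done
  return 1
}

headers_ok 'anthropic-version: 2026-10-21' && echo ok          # prints: ok
headers_ok 'Content-Type: application/json' || echo missing    # prints: missing
```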

## Path parameters

- `marketplace_id: string`

  ID of the plugin marketplace (prefixed `marketplace_`).

## Headers

- `"anthropic-version": optional string`

  The version of the Claude API you want to use.

  Read more about [versioning and our version history](https://platform.claude.com/docs/en/api/versioning?sdk=http).

- `"anthropic-beta": optional array of AnthropicBeta`

  Optional header to specify the beta version(s) you want to use.

  - `string`

  - `"computer-use-2024-10-22"`

  - `"computer-use-2025-01-24"`

  - `"output-128k-2025-02-19"`

  - `"mcp-client-2025-04-04"`

  - `"mcp-client-2025-11-20"`

  - `"dev-full-thinking-2025-05-14"`

  - `"interleaved-thinking-2025-05-14"`

  - `"code-execution-2025-05-22"`

  - `"context-1m-2025-08-07"`

  - `"context-management-2025-06-27"`

  - `"model-context-window-exceeded-2025-08-26"`

  - `"fast-mode-2026-02-01"`

  - `"output-300k-2026-03-24"`

  - `"user-profiles-2026-03-24"`

  - `"user-profiles-2026-08-18"`

  - `"user-profiles-2026-09-04"`

  - `"advisor-tool-2026-03-01"`

  - `"managed-agents-2026-04-01"`

  - `"dreaming-2026-04-21"`

  - `"thinking-token-count-2026-05-13"`

  - `"server-side-fallback-2026-06-01"`

  - `"server-side-fallback-2026-07-01"`

  - `"fallback-credit-2026-06-01"`

  - `"fallback-credit-2026-07-01"`

  - `"agent-memory-2026-07-22"`

  - `"mid-conversation-tool-changes-2026-07-01"`

  - `"compact-2026-01-12"`

  - `"computer-use-2025-11-24"`

  - `"mcp-tunnels-2026-06-22"`

  - `"structured-outputs-2025-11-13"`

  - `"task-budgets-2026-03-13"`

  - `"thinking-display-updates-2026-08-18"`

  - `"mid-conversation-output-config-2026-07-01"`

  - `"thinking-binding-controls-2026-08-01"`

  - `"mid-conversation-system-clear-at-2026-08-21"`

  - `"compact-2026-09-04"`

  - `"inline-tools-2026-09-15"`

  - `"mcp-client-2026-09-15"`

  - `"ce-plugins-2026-09-01"`

  - `"spend-limit-reads-2026-09-26"`

  - `"telemetry-destinations-2026-08-11"`

  - `"webhooks-2026-10-07"`

  - `"admin-user-sign-out-2026-10-08"`

  - `"message-threads-2026-08-12"`

  - `"analytics-usage-cost-2026-08-24"`

  - `"experimental-claude-tag-2026-10-21"`

  - `"admin-ip-allowlist-2026-10-22"`

  - `"ce-claude-code-managed-settings-2026-10-06"`

  - `"ce-connectors-2026-09-16"`

  - `"ce-project-tags-2026-10-09"`

  - `"efs-2026-10-01"`

  - `"google-managed-data-controls-2026-09-01"`

  - `"mcp-client-2026-11-21"`

  - `"platform-efs-attestation-2026-11-05"`

  - `"resumption-2026-10-08"`

  - `"thinking-display-titles-2026-12-01"`

  - `"user-profiles-billing-2026-10-01"`

## Body parameters

- `default_installation_preference: BetaPluginInstallationPreference`

  The organization-wide installation setting applied to every Plugin in the marketplace that has no setting of its own. One of `required`, `auto_install`, `available`, `not_available`. Once set, it can be changed but not removed.

  - `"auto_install"`

  - `"available"`

  - `"not_available"`

  - `"required"`
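
Checking the value locally catches a typo before it spends a request. A minimal sketch that accepts only the four values listed above; `build_body` is a hypothetical helper, not part of the API.

```bash
# Hypothetical helper. Prints the JSON request body for a listed value;
# prints an error to stderr and fails for anything else.
build_body() {
  case "$1" in
    auto_install|available|not_available|required)
      printf '{"default_installation_preference": "%s"}\n' "$1"
      ;;
    *)
      echo "unsupported value: '$1'" >&2
      return 1
      ;;
  esac
}

build_body auto_install
# prints: {"default_installation_preference": "auto_install"}
```

An empty value is rejected too, which matches the rule that the default can be changed but not removed.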

## Returns

- `BetaPluginMarketplace object`

  - `type: "plugin_marketplace"`

    Always `plugin_marketplace`.

    default: plugin_marketplace

  - `id: string`

    The plugin marketplace's ID, prefixed `marketplace_`.

  - `created_at: string`

    When the plugin marketplace was created, as an RFC 3339 timestamp.

    format: date-time

  - `default_installation_preference: BetaPluginInstallationPreference or null`

    For an organization plugin marketplace, the organization-wide setting applied to every Plugin in it that has no setting of its own. Null for a member's personal plugin marketplace. One of `required`, `auto_install`, `available`, `not_available`; a value this API does not yet name is returned as stored.

    - `"auto_install"`

    - `"available"`

    - `"not_available"`

    - `"required"`

  - `last_sync_ended_at: string or null`

    When the most recently finished synchronization attempt ended, whatever its outcome, as an RFC 3339 timestamp. For a repository plugin marketplace on which no synchronization has run yet, this is its creation time. Null for a plugin marketplace that is not synchronized from a repository.

    format: date-time

  - `last_sync_read_sha: string or null`

    The commit read by the last synchronization attempt that reached the repository, whether or not its content was then accepted (see `sync_status`). An attempt that ends `failed_auth` or `failed_transient` leaves it unchanged. Null until an attempt first reads the repository, and for a plugin marketplace that is not synchronized from a repository.

  - `name: string`

    The plugin marketplace's name, fixed for its lifetime.

  - `owner: BetaPluginOwner`

    The organization, or the member whose personal plugin marketplace it is.

    - `BetaPluginOwnerOrganization object`

      - `type: "organization"`

        The Plugin lives in a plugin marketplace the organization owns.

        default: organization

    - `BetaPluginOwnerUser object`

      - `type: "user"`

        The Plugin lives in one member's personal plugin marketplace.

        default: user

      - `user_id: string`

        The member's User ID.

  - `source: BetaPluginMarketplaceSource`

    Where the plugin marketplace's Plugins come from. `manual` means they are uploaded. `github`, `gitlab`, or `public_git` means they are synchronized from the Git repository the owner connected, and nothing can be uploaded to such a marketplace. `directory` is Anthropic's own catalog, which this API does not list. A value this API does not yet name is returned as stored.

    - `"directory"`

    - `"github"`

    - `"gitlab"`

    - `"manual"`

    - `"public_git"`

  - `sync_status: "failed_auth" or "failed_content" or "failed_limits" or 3 more or null`

    Outcome of the plugin marketplace's most recent synchronization: one of `success`, `in_progress`, `failed_content`, `failed_transient`, `failed_auth`, `failed_limits`; a value this API does not yet name is returned as stored. Null until a synchronization is first attempted, so it is always null for a `manual` plugin marketplace.

    - `"failed_auth"`

    - `"failed_content"`

    - `"failed_limits"`

    - `"failed_transient"`

    - `"in_progress"`

    - `"success"`
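
Because unnamed values are returned as stored, a client that branches on `sync_status` should keep a fallback case. A minimal sketch that also shows how each outcome relates to `last_sync_read_sha`, assuming JSON null is passed as the string `null`; `describe_sync` and its messages are hypothetical.

```bash
# Hypothetical helper. $1: sync_status (assumption: JSON null arrives as "null").
describe_sync() {
  case "$1" in
    null)        echo "never synchronized" ;;
    success)     echo "synchronized" ;;
    in_progress) echo "synchronizing" ;;
    # These outcomes leave last_sync_read_sha as it was.
    failed_auth|failed_transient)
      echo "failed, last_sync_read_sha unchanged" ;;
    # last_sync_read_sha is the commit last read, whether or not its content was accepted.
    failed_content|failed_limits)
      echo "failed, last_sync_read_sha may name an unaccepted commit" ;;
    # Fallback for values the API does not yet name.
    *)           echo "unrecognized status: $1" ;;
  esac
}

describe_sync failed_auth    # prints: failed, last_sync_read_sha unchanged
```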

## Errors

Any method can also return the general [HTTP errors](https://platform.claude.com/docs/en/api/errors?sdk=http).

Each code below is the value of `error.details.error_code` in the response body.

- `sandbox_egress_restricted` (HTTP status 403)

  The request came from a Claude sandbox with restricted network access, and such a sandbox is not allowed to call this endpoint. Send the request from outside the sandbox, or from a sandbox with unrestricted network access.
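
A 403 has more than one possible cause (a personal marketplace also returns it), so reading the error code identifies the sandbox case. A minimal sketch, assuming the body contains at most one `error_code` key; `error_code_of` is a hypothetical helper, and the sample body is hypothetical and trimmed to the documented path.

```bash
# Hypothetical helper. Reads a response body on stdin and prints the error_code
# value, or nothing if absent. Assumption: at most one "error_code" key appears.
error_code_of() {
  sed -n 's/.*"error_code"[[:space:]]*:[[:space:]]*"\([^"]*\)".*/\1/p'
}

# Hypothetical body, trimmed to error.details.error_code.
body='{"error": {"details": {"error_code": "sandbox_egress_restricted"}}}'

if [ "$(printf '%s\n' "$body" | error_code_of)" = "sandbox_egress_restricted" ]; then
  echo "resend from outside the restricted sandbox"
fi
```

The `sed` pattern keeps the sketch free of extra dependencies; a JSON parser such as `jq` is more robust in real scripts.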

## Example

```bash
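# ANTHROPIC_API_KEY must hold an Admin API key with the write:plugins scope.
# curl sends a POST because -d supplies a request body.
curl "https://api.anthropic.com/v1/organizations/plugin_marketplaces/$MARKETPLACE_ID" \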
    -H 'Content-Type: application/json' \
    -H 'anthropic-version: 2026-10-21' \
    -H "Authorization: Bearer $ANTHROPIC_API_KEY" \
    -d '{
          "default_installation_preference": "available"
        }'
```

### Response (200)

```json
{
  "id": "marketplace_01HxQ3v9KpZ2mTn8RwLc4Ys7",
  "created_at": "2026-03-14T09:26:53.589793Z",
  "default_installation_preference": "auto_install",
  "last_sync_ended_at": "2026-03-14T09:26:53.589793Z",
  "last_sync_read_sha": "9fceb02d0ae598e95dc970b74767f19372d61af8",
  "name": "engineering-tools",
  "owner": {
    "type": "organization"
  },
  "source": "directory",
  "sync_status": "success",
  "type": "plugin_marketplace"
}
```
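
Since the response carries the marketplace object, a script can check the HTTP status and print the returned default. A minimal sketch reusing the URL and headers from the request above; `set_marketplace_default` is a hypothetical helper, not part of the API.

```bash
# Hypothetical helper. $1: marketplace ID, $2: new default.
# Requires ANTHROPIC_API_KEY (Admin API key with the write:plugins scope).
set_marketplace_default() {
  # -w appends the HTTP status code on its own final line.
  response=$(curl -sS -w '\n%{http_code}' \
    "https://api.anthropic.com/v1/organizations/plugin_marketplaces/$1" \
    -H 'Content-Type: application/json' \
    -H 'anthropic-version: 2026-10-21' \
    -H "Authorization: Bearer $ANTHROPIC_API_KEY" \
    -d "{\"default_installation_preference\": \"$2\"}") || return 1

  http_status=$(printf '%s\n' "$response" | tail -n 1)
  returned=$(printf '%s\n' "$response" | sed -n \
    's/.*"default_installation_preference"[[:space:]]*:[[:space:]]*"\([^"]*\)".*/\1/p')

  if [ "$http_status" = "200" ]; then
    echo "returned: $returned"
  else
    echo "update failed (HTTP $http_status)" >&2
    return 1
  fi
}
```

Call it as `set_marketplace_default "$MARKETPLACE_ID" available`; a nonzero exit status means the request did not return HTTP 200.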