---
title: Update Project Tags
url: https://platform.claude.com/docs/en/api/beta/organization/apps/projects/tags/update
---

# Update Project Tags

**POST** `/v1/organizations/apps/projects/{claude_project_id}/tags`

Set or remove a project's tags by merging the changes into its existing tags. Keys that you don't name keep their values.

Not every project can have tags. See [Which projects can have tags](https://platform.claude.com/docs/en/manage-claude/project-tags?sdk=http#which-projects-can-have-tags).

If you set a tag using an upgraded project's classic ID, the tag stays on the classic project and doesn't reach the upgraded project.

The update is all-or-nothing: either every change applies to the project that the request names, or none does. A project can have values for at most 16 tag keys, archived keys included. The limit applies to the merged result, so one request can remove a tag and add another even when the project is at the limit.
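
The merge rules can be modeled locally. The following is a minimal sketch, assuming Bash 4 or later; it makes no API call and is not the server's implementation. The `merge_tags` helper, the tag names, and the argument convention (`key=value` sets a value, a bare `key` stands in for `null`) are hypothetical.

```bash
# Hypothetical starting tags for a project.
declare -A tags=([team]=search [env]=staging)
MAX_TAGS=16 # limit on tag keys that have values

# Hypothetical helper: "key=value" sets a value, a bare "key" removes it.
merge_tags() {
  local -A result=()
  local key change

  # Work on a copy so that a rejected request changes nothing.
  for key in "${!tags[@]}"; do result[$key]=${tags[$key]}; done

  for change in "$@"; do
    if [[ $change == *=* ]]; then
      result[${change%%=*}]=${change#*=}
    else
      unset "result[$change]"
    fi
  done

  # Check the limit against the merged result, not each step.
  if (( ${#result[@]} > MAX_TAGS )); then
    echo "rejected: result would have ${#result[@]} tags" >&2
    return 1
  fi

  # Commit every change at once.
  tags=()
  for key in "${!result[@]}"; do tags[$key]=${result[$key]}; done
}

# Remove env, add owner, and leave team untouched.
merge_tags env owner=ana
```

Because the count is taken after all changes, a project with 16 tags can swap one key for another in a single call.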

**Accepted credentials:** an organization-level Admin API key with the `write:project_tags` scope.

Every request must include the beta header `anthropic-beta: ce-project-tags-2026-10-09`. The SDKs and the `ant` CLI send it for you. A request without it, or from an organization that doesn't have access to project tags, returns `404`. The Admin API for project tags is in beta for eligible Claude Enterprise organizations. See [Before you begin](https://platform.claude.com/docs/en/manage-claude/project-tags?sdk=http#before-you-begin).

A write that returns `503` may still have been applied. Retrying the same request is safe.
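
One way to handle `503` is to resend the same body after a growing delay. This is a minimal sketch: the `update_tags_with_retry` name, the four-attempt cap, and the 1, 2, and 4 second delays are assumptions, not requirements of the API. The URL and headers match the example on this page.

```bash
# Hypothetical helper: update_tags_with_retry PROJECT_ID JSON_BODY
update_tags_with_retry() {
  local project_id=$1 body=$2
  local max_attempts=4 # assumed cap
  local attempt response status

  for (( attempt = 1; attempt <= max_attempts; attempt++ )); do
    # -w appends the HTTP status code on its own final line.
    response=$(curl -sS -w '\n%{http_code}' \
      "https://api.anthropic.com/v1/organizations/apps/projects/$project_id/tags" \
      -H 'Content-Type: application/json' \
      -H 'anthropic-version: 2026-10-21' \
      -H 'anthropic-beta: ce-project-tags-2026-10-09' \
      -H "Authorization: Bearer $ANTHROPIC_API_KEY" \
      -d "$body") || return 1
    status=${response##*$'\n'}

    # Any status other than 503 ends the loop: print the body and report the outcome.
    if [[ $status != 503 ]]; then
      printf '%s\n' "${response%$'\n'*}"
      if [[ $status == 200 ]]; then return 0; else return 1; fi
    fi

    # Assumed exponential backoff: 1, 2, then 4 seconds.
    if (( attempt < max_attempts )); then sleep $(( 2 ** (attempt - 1) )); fi
  done

  echo "still 503 after $max_attempts attempts" >&2
  return 1
}
```

Call it as `update_tags_with_retry "$CLAUDE_PROJECT_ID" '{"tags": {"foo": "x"}}'`. Each change names a final value rather than an increment, so resending the same body asks for the same result.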

## Path parameters

- `claude_project_id: string`

  ID of the project. Treat it as an opaque string. These endpoints don't list projects. To get the ID, see [Find a project's ID](https://platform.claude.com/docs/en/manage-claude/project-tags?sdk=http#find-a-projects-id).

## Headers

- `"anthropic-version": optional string`

  The version of the Claude API you want to use.

  Read more about [versioning and our version history](https://platform.claude.com/docs/en/api/versioning?sdk=http).

- `"anthropic-beta": array of AnthropicBeta`

  This endpoint is in beta: requests must send `ce-project-tags-2026-10-09` in this header.

  - `string`

  - `"computer-use-2024-10-22"`

  - `"computer-use-2025-01-24"`

  - `"output-128k-2025-02-19"`

  - `"mcp-client-2025-04-04"`

  - `"mcp-client-2025-11-20"`

  - `"dev-full-thinking-2025-05-14"`

  - `"interleaved-thinking-2025-05-14"`

  - `"code-execution-2025-05-22"`

  - `"context-1m-2025-08-07"`

  - `"context-management-2025-06-27"`

  - `"model-context-window-exceeded-2025-08-26"`

  - `"fast-mode-2026-02-01"`

  - `"output-300k-2026-03-24"`

  - `"user-profiles-2026-03-24"`

  - `"user-profiles-2026-08-18"`

  - `"user-profiles-2026-09-04"`

  - `"advisor-tool-2026-03-01"`

  - `"managed-agents-2026-04-01"`

  - `"dreaming-2026-04-21"`

  - `"thinking-token-count-2026-05-13"`

  - `"server-side-fallback-2026-06-01"`

  - `"server-side-fallback-2026-07-01"`

  - `"fallback-credit-2026-06-01"`

  - `"fallback-credit-2026-07-01"`

  - `"agent-memory-2026-07-22"`

  - `"mid-conversation-tool-changes-2026-07-01"`

  - `"compact-2026-01-12"`

  - `"computer-use-2025-11-24"`

  - `"mcp-tunnels-2026-06-22"`

  - `"structured-outputs-2025-11-13"`

  - `"task-budgets-2026-03-13"`

  - `"thinking-display-updates-2026-08-18"`

  - `"mid-conversation-output-config-2026-07-01"`

  - `"thinking-binding-controls-2026-08-01"`

  - `"mid-conversation-system-clear-at-2026-08-21"`

  - `"compact-2026-09-04"`

  - `"inline-tools-2026-09-15"`

  - `"mcp-client-2026-09-15"`

  - `"ce-plugins-2026-09-01"`

  - `"spend-limit-reads-2026-09-26"`

  - `"telemetry-destinations-2026-08-11"`

  - `"webhooks-2026-10-07"`

  - `"admin-user-sign-out-2026-10-08"`

  - `"message-threads-2026-08-12"`

  - `"analytics-usage-cost-2026-08-24"`

  - `"experimental-claude-tag-2026-10-21"`

  - `"admin-ip-allowlist-2026-10-22"`

  - `"ce-claude-code-managed-settings-2026-10-06"`

  - `"ce-connectors-2026-09-16"`

  - `"ce-project-tags-2026-10-09"`

  - `"efs-2026-10-01"`

  - `"google-managed-data-controls-2026-09-01"`

  - `"mcp-client-2026-11-21"`

  - `"platform-efs-attestation-2026-11-05"`

  - `"resumption-2026-10-08"`

  - `"thinking-display-titles-2026-12-01"`

  - `"user-profiles-billing-2026-10-01"`

## Body parameters

- `tags: map[string]`

  Changes to merge into the project's tags, at most 64 tag keys. Each name must match a tag key's `key` exactly, including letter case. A string of 1 to 256 characters sets or replaces the tag key's value, and `null` removes it. Tag keys that you don't name keep their values, and `{}` changes nothing.
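
A client can catch some invalid values before it sends a request. This sketch applies part of the `invalid_tag_value` rules listed under Errors, assuming Bash 4 or later and a UTF-8 locale so that `${#value}` counts characters. The `looks_like_valid_tag_value` name is hypothetical.

```bash
# Hypothetical pre-check. Returns 0 if the value passes these local checks.
looks_like_valid_tag_value() {
  local value=$1

  # Length must be 1 to 256 characters (assumes a UTF-8 locale).
  if (( ${#value} < 1 || ${#value} > 256 )); then return 1; fi

  # No leading or trailing whitespace.
  if [[ $value == [[:space:]]* || $value == *[[:space:]] ]]; then return 1; fi

  # No "anthropic:" prefix in any letter case.
  if [[ ${value,,} == anthropic:* ]]; then return 1; fi

  # No control characters, which include newlines and tabs.
  if [[ $value == *[[:cntrl:]]* ]]; then return 1; fi

  return 0
}

looks_like_valid_tag_value 'cost center 42' && echo 'passes local checks'
```

The check doesn't detect invisible or blank-looking Unicode characters, and it knows nothing about a key's value list, so the API response remains the final word.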

## Returns

- `BetaProjectTags object`

  A project's tags.

  - `type: "project_tags"`

    Object type. Always `project_tags`.

    default: project_tags

  - `claude_project_id: string`

    The project's ID. Treat it as an opaque string.

  - `tags: map[string]`

    The project's tags. Each name is a tag key's `key`, and each value is the project's value for that key. Archived keys are included. A key with no value is absent, and the object is empty when the project has no tags.

## Errors

Any method can also return the general [HTTP errors](https://platform.claude.com/docs/en/api/errors?sdk=http).

Each code below is the value of `error.details.error_code` in the response body.

- `cmek_key_disabled` (HTTP status 400)

  The workspace's customer-managed encryption key is disabled or revoked. Re-enable the key, then retry.

- `invalid_tag_value` (HTTP status 400)

  A tag value is invalid. A value must be a string of 1 to 256 characters with no leading or trailing whitespace, no `anthropic:` prefix in any letter case, and no control, line-break, invisible, or blank-looking characters. A project's tags also accept `null`, which removes a key's value.

- `tag_key_archived` (HTTP status 400)

  The tag key is archived. Values cannot be added to it, and a project's value for it can only be removed or sent back unchanged.

- `tag_value_archived` (HTTP status 400)

  The tag key accepts any value except the archived values on its list, and this value is archived. Only a project that already has the value can keep it. Use another value.

- `tag_value_not_on_list` (HTTP status 400)

  The tag key accepts only its active listed values, or the value the project already has. Add the value to the list first; an archived value must be made active again in claude.ai's settings.

- `too_many_unlisted_tag_values` (HTTP status 400)

  The tag key accepts any value and has reached its limit of distinct values that are not on its list. Use a value the key has had before, use another tag key, or have an owner switch the key to a list in claude.ai's settings and add the value to that list.

- `unknown_tag_key` (HTTP status 400)

  A key in `tags` does not exactly match the name of one of the organization's tag keys (case-sensitive).

- `sandbox_egress_restricted` (HTTP status 403)

  The request came from a Claude sandbox with restricted network access, and such sandboxes can't make this request. Send it from outside the sandbox, or from a sandbox with unrestricted network access.
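
A script can branch on these codes to decide what to fix before it tries again. This is a minimal sketch: the `suggest_fix` name and the message wording are hypothetical, and the sample body shows only the documented `error.details.error_code` path. It pulls the code out with a regular expression instead of a JSON parser, which assumes `error_code` appears once in the body.

```bash
# Hypothetical helper: print a next step for an error response body.
suggest_fix() {
  local body=$1 code=''
  local pattern='"error_code"[[:space:]]*:[[:space:]]*"([a-z_]+)"'

  # Assumes the body contains at most one error_code field.
  if [[ $body =~ $pattern ]]; then code=${BASH_REMATCH[1]}; fi

  case $code in
    cmek_key_disabled)            echo 'Re-enable the encryption key, then retry.' ;;
    invalid_tag_value)            echo 'Correct the tag value.' ;;
    tag_key_archived)             echo 'Remove the value or send it back unchanged.' ;;
    tag_value_archived)           echo 'Use another value.' ;;
    tag_value_not_on_list)        echo 'Add or reactivate the value on the list first.' ;;
    too_many_unlisted_tag_values) echo 'Reuse a value, use another key, or switch the key to a list.' ;;
    unknown_tag_key)              echo 'Check the spelling and letter case of the key.' ;;
    sandbox_egress_restricted)    echo 'Send the request from an unrestricted network.' ;;
    *)                            echo 'See the general HTTP errors.' ;;
  esac
}

# Trimmed sample body with only the documented path.
suggest_fix '{"error": {"details": {"error_code": "unknown_tag_key"}}}'
# prints: Check the spelling and letter case of the key.
```

If `jq` is available, `jq -r '.error.details.error_code'` reads the exact path and is sturdier than the regular expression.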

## Example

```bash
curl "https://api.anthropic.com/v1/organizations/apps/projects/$CLAUDE_PROJECT_ID/tags" \
    -H 'Content-Type: application/json' \
    -H 'anthropic-version: 2026-10-21' \
    -H 'anthropic-beta: ce-project-tags-2026-10-09' \
    -H "Authorization: Bearer $ANTHROPIC_API_KEY" \
    -d '{
          "tags": {
            "foo": "x"
          }
        }'
```

### Response (200)

```json
{
  "claude_project_id": "claude_project_id",
  "tags": {
    "foo": "string"
  },
  "type": "project_tags"
}
```
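
The request above only sets a value. The following sketch sets one tag and removes another in the same request. The `swap_tags` function and the `cost_center` and `legacy_team` keys are hypothetical; substitute keys that exist in your organization.

```bash
# Hypothetical helper. Expects CLAUDE_PROJECT_ID and ANTHROPIC_API_KEY to be set.
# cost_center and legacy_team are hypothetical tag keys: a string sets or
# replaces a value, and an unquoted null removes one.
swap_tags() {
  curl "https://api.anthropic.com/v1/organizations/apps/projects/$CLAUDE_PROJECT_ID/tags" \
      -H 'Content-Type: application/json' \
      -H 'anthropic-version: 2026-10-21' \
      -H 'anthropic-beta: ce-project-tags-2026-10-09' \
      -H "Authorization: Bearer $ANTHROPIC_API_KEY" \
      -d '{
            "tags": {
              "cost_center": "1042",
              "legacy_team": null
            }
          }'
}
```

After `swap_tags` succeeds, `legacy_team` should be absent from the returned `tags`, because a key with no value is omitted, and keys that the body doesn't name keep their values.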