---
title: Update RBAC Group
url: https://platform.claude.com/docs/en/api/beta/organization/rbac_groups/update
---

# Update RBAC Group

**POST** `/v1/organizations/rbac_groups/{rbac_group_id}`

Update an RBAC Group's name. Groups provisioned by an identity provider (source type `"scim"`) cannot be modified via the API.

The RBAC Groups API is available to Claude Enterprise organizations only.
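
Because SCIM-provisioned groups cannot be modified, a client may want to check a group's source type before sending the request. This is a minimal sketch that assumes you already know the group's `source_type` value. The `can_rename_group` helper is hypothetical and not part of the API.

```bash
# Hypothetical helper: exits 0 only when the source type permits an API rename.
can_rename_group() {
  case "$1" in
    direct)
      return 0
      ;;
    scim)
      echo "skip: SCIM-provisioned groups cannot be modified via the API" >&2
      return 1
      ;;
    *)
      # Assumption: treat any undocumented source type as not safe to rename.
      echo "skip: unrecognized source type '$1'" >&2
      return 1
      ;;
  esac
}

if can_rename_group "direct"; then
  echo "ok to rename"
fi
```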

## Path parameters

- `rbac_group_id: string`

  ID of the RBAC Group.

## Headers

- `"anthropic-version": optional string`

  The version of the Claude API you want to use.

  Read more about [versioning and version history](https://platform.claude.com/docs/en/api/versioning?sdk=http).

## Body parameters

- `name: optional string or null`

  Name of the RBAC Group. Names are not required to be unique.

  minLength: 1, maxLength: 255
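
The length limits on `name` can be checked locally before building the request body. This is a minimal sketch using a hypothetical `build_rename_body` helper. It rejects control characters as a simplification rather than as a documented API rule.

```bash
# Hypothetical helper: validates a name and prints the JSON request body.
build_rename_body() {
  local name="$1"
  local escaped

  # Enforce minLength 1 and maxLength 255.
  if [ "${#name}" -lt 1 ] || [ "${#name}" -gt 255 ]; then
    echo "name must be 1 to 255 characters" >&2
    return 1
  fi

  # Simplification: refuse control characters instead of JSON-escaping them.
  case "$name" in
    *[[:cntrl:]]*)
      echo "name contains control characters" >&2
      return 1
      ;;
  esac

  # Escape backslashes first, then double quotes, so the JSON stays valid.
  escaped=$(printf '%s\n' "$name" | sed -e 's/\\/\\\\/g' -e 's/"/\\"/g')
  printf '{"name": "%s"}\n' "$escaped"
}

build_rename_body 'Engineering'  # prints {"name": "Engineering"}
```

The output can be passed to `curl` with `-d "$(build_rename_body 'Engineering')"`.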

## Returns

- `BetaRBACGroup object`

  - `type: "rbac_group"`

    Object type.

    For RBAC Groups, this is always `"rbac_group"`.

    default: rbac_group

  - `id: string`

    ID of the RBAC Group.

  - `created_at: string`

    RFC 3339 timestamp of when the RBAC Group was created.

    format: date-time

  - `name: string`

    Name of the RBAC Group. Names are not required to be unique.

  - `role_ids: array of string or null`

    RBAC Role IDs attached to this RBAC Group. Role attachment is managed in the admin settings and is read-only on this API. `null` means role data was temporarily unavailable, not that the group has no roles (an empty list); retry to get the actual value.

  - `source_type: "direct" or "scim"`

    How the RBAC Group was created: `"direct"` for groups created directly (for example, in the organization's admin settings), or `"scim"` for groups provisioned by an identity provider.

    - `"direct"`

    - `"scim"`

  - `updated_at: string`

    RFC 3339 timestamp of when the RBAC Group was last updated.

    format: date-time
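
Since `role_ids` distinguishes `null` from an empty list, a client should not treat the two as equivalent. This is a minimal sketch that assumes the response body is held in a shell string. The `classify_role_ids` helper and its output labels are hypothetical, and it uses pattern matching in place of a real JSON parser.

```bash
# Hypothetical helper: reports the state of role_ids in a response body.
classify_role_ids() {
  local compact
  # Remove whitespace so pretty-printed and compact JSON match the same patterns.
  compact=$(printf '%s' "$1" | tr -d ' \t\r\n')

  case "$compact" in
    *'"role_ids":null'*) echo "unavailable" ;;  # role data missing for now: retry
    *'"role_ids":[]'*)   echo "none" ;;         # the group has no roles attached
    *'"role_ids":['*)    echo "attached" ;;     # one or more role IDs present
    *)                   echo "missing"; return 1 ;;  # field not found in the body
  esac
}

classify_role_ids '{"role_ids": null}'  # prints unavailable
classify_role_ids '{"role_ids": []}'    # prints none
```

Only the `unavailable` result suggests a retry. In production code, a JSON parser is likely a sturdier choice than string patterns.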

## Errors

Like any method, this one can also return the general [HTTP errors](https://platform.claude.com/docs/en/api/errors?sdk=http).

Each code below is the value of `error.details.error_code` in the response body.

- `sandbox_egress_restricted` (HTTP status 403)

  The request came from a Claude sandbox with restricted network access, and such sandboxes are not allowed to make this request. Send it from outside the sandbox, or from a sandbox with unrestricted network access.
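
A 403 status alone may not identify the cause, so a client can also inspect `error.details.error_code`. This is a minimal sketch: the `explain_error` helper is hypothetical, and the sample body is an assumption that contains only the documented field path, not a full error response.

```bash
# Hypothetical helper: takes an HTTP status and a response body, prints a hint.
explain_error() {
  local status="$1"
  local code
  # Assumption: the "error_code" key and its value appear on the same line.
  code=$(printf '%s\n' "$2" |
    sed -n 's/.*"error_code"[[:space:]]*:[[:space:]]*"\([^"]*\)".*/\1/p' |
    head -n 1)

  if [ "$status" = "403" ] && [ "$code" = "sandbox_egress_restricted" ]; then
    echo "resend from outside the restricted sandbox"
  else
    # Fall back to the general HTTP error handling for anything else.
    echo "general error: status $status, code ${code:-none}"
  fi
}

# Hypothetical sample body, reduced to the documented field path.
body='{"error": {"details": {"error_code": "sandbox_egress_restricted"}}}'
explain_error 403 "$body"  # prints resend from outside the restricted sandbox
```

With `curl`, the status can be captured using `-w '%{http_code}'` while `-o` writes the body to a file.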

## Example

```bash
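# Requires RBAC_GROUP_ID and ANTHROPIC_API_KEY to be set in the environment.
# The -d flag makes curl send a POST request.
curl "https://api.anthropic.com/v1/organizations/rbac_groups/$RBAC_GROUP_ID" \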
    -H 'Content-Type: application/json' \
    -H 'anthropic-version: 2026-10-21' \
    -H "Authorization: Bearer $ANTHROPIC_API_KEY" \
    -d '{
          "name": "Engineering"
        }'
```

### Response (200)

```json
{
  "id": "rbac_group_012rppKaSVsmTo6NqRDXQXNF",
  "created_at": "2024-10-30T23:58:27.427722Z",
  "name": "Engineering",
  "role_ids": [
    "rbac_role_016J8xVtKpDq3Wy9ZmN2hR4s"
  ],
  "source_type": "direct",
  "type": "rbac_group",
  "updated_at": "2024-10-30T23:58:27.427722Z"
}
```