---
title: Update RBAC Group Default Claude Code Managed Settings
url: https://platform.claude.com/docs/en/api/beta/organization/claude_code/managed_settings/rbac_group_default/update
---

# Update RBAC Group Default Claude Code Managed Settings

**POST** `/v1/organizations/claude_code/managed_settings/rbac_group_default`

Set or replace the default Claude Code managed settings, or clear them with `null`.

**Accepted credentials:** an organization-level Admin API key with the `write:claude_code_managed_settings` scope.

Every request must include the beta header `anthropic-beta: ce-claude-code-managed-settings-2026-10-06`. A request without it, or from an organization not enabled for this beta, returns `404`. The Claude Code Managed Settings API is in beta and is available to Claude Enterprise organizations only.

A write that returns `503` may still have been applied. Retrying the same request is safe.
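
A minimal sketch of that retry rule, sending the required beta header and retrying only on `503`. The function name `post_default_settings`, the `response.json` output file, the three attempts, and the doubling delay are illustrative assumptions, not part of the API.

```bash
# Hypothetical helper: POST a JSON body file, retrying only on HTTP 503.
# Assumptions: 3 attempts with 1 s and 2 s pauses; body saved to response.json.
post_default_settings() {
  body_file=$1
  delay=1
  for attempt in 1 2 3; do
    # -o saves the response body; -w prints only the HTTP status code.
    # "|| true" keeps a network failure (status 000) from aborting the script.
    http_status=$(curl -sS -o response.json -w '%{http_code}' \
        https://api.anthropic.com/v1/organizations/claude_code/managed_settings/rbac_group_default \
        -H 'Content-Type: application/json' \
        -H 'anthropic-version: 2026-10-21' \
        -H 'anthropic-beta: ce-claude-code-managed-settings-2026-10-06' \
        -H "Authorization: Bearer $ANTHROPIC_API_KEY" \
        --data-binary "@$body_file") || true
    # Stop on any status other than 503, or after the last attempt.
    if [ "$http_status" != 503 ] || [ "$attempt" -eq 3 ]; then
      break
    fi
    sleep "$delay"
    delay=$((delay * 2))
  done
  echo "$http_status"
  # Exit successfully only on 200.
  [ "$http_status" = 200 ]
}
```

Call it as `post_default_settings body.json`. Reading the body from a file avoids operating-system limits on the length of a single command-line argument, which a large settings document can exceed.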

## Headers

- `"anthropic-version": optional string`

  The version of the Claude API you want to use.

  Read more about [versioning and our version history](https://platform.claude.com/docs/en/api/versioning?sdk=http).

- `"anthropic-beta": array of AnthropicBeta`

  This endpoint is in beta: requests must send `ce-claude-code-managed-settings-2026-10-06` in this header.

  - `string`

  - `"computer-use-2024-10-22"`

  - `"computer-use-2025-01-24"`

  - `"output-128k-2025-02-19"`

  - `"mcp-client-2025-04-04"`

  - `"mcp-client-2025-11-20"`

  - `"dev-full-thinking-2025-05-14"`

  - `"interleaved-thinking-2025-05-14"`

  - `"code-execution-2025-05-22"`

  - `"context-1m-2025-08-07"`

  - `"context-management-2025-06-27"`

  - `"model-context-window-exceeded-2025-08-26"`

  - `"fast-mode-2026-02-01"`

  - `"output-300k-2026-03-24"`

  - `"user-profiles-2026-03-24"`

  - `"user-profiles-2026-08-18"`

  - `"user-profiles-2026-09-04"`

  - `"advisor-tool-2026-03-01"`

  - `"managed-agents-2026-04-01"`

  - `"dreaming-2026-04-21"`

  - `"thinking-token-count-2026-05-13"`

  - `"server-side-fallback-2026-06-01"`

  - `"server-side-fallback-2026-07-01"`

  - `"fallback-credit-2026-06-01"`

  - `"fallback-credit-2026-07-01"`

  - `"agent-memory-2026-07-22"`

  - `"mid-conversation-tool-changes-2026-07-01"`

  - `"compact-2026-01-12"`

  - `"computer-use-2025-11-24"`

  - `"mcp-tunnels-2026-06-22"`

  - `"structured-outputs-2025-11-13"`

  - `"task-budgets-2026-03-13"`

  - `"thinking-display-updates-2026-08-18"`

  - `"mid-conversation-output-config-2026-07-01"`

  - `"thinking-binding-controls-2026-08-01"`

  - `"mid-conversation-system-clear-at-2026-08-21"`

  - `"compact-2026-09-04"`

  - `"inline-tools-2026-09-15"`

  - `"mcp-client-2026-09-15"`

  - `"ce-plugins-2026-09-01"`

  - `"spend-limit-reads-2026-09-26"`

  - `"telemetry-destinations-2026-08-11"`

  - `"webhooks-2026-10-07"`

  - `"admin-user-sign-out-2026-10-08"`

  - `"message-threads-2026-08-12"`

  - `"analytics-usage-cost-2026-08-24"`

  - `"experimental-claude-tag-2026-10-21"`

  - `"admin-ip-allowlist-2026-10-22"`

  - `"ce-claude-code-managed-settings-2026-10-06"`

  - `"ce-connectors-2026-09-16"`

  - `"ce-project-tags-2026-10-09"`

  - `"efs-2026-10-01"`

  - `"google-managed-data-controls-2026-09-01"`

  - `"mcp-client-2026-11-21"`

  - `"platform-efs-attestation-2026-11-05"`

  - `"resumption-2026-10-08"`

  - `"thinking-display-titles-2026-12-01"`

  - `"user-profiles-billing-2026-10-01"`

## Body parameters

- `settings: map[unknown] or null`

  The whole settings document, as a JSON object of Claude Code managed settings. An object replaces any stored document; `null` clears the default settings. The document can be at most 1 MiB, measured as compact JSON with non-ASCII characters written as Unicode escapes.
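
Because the limit is measured on a normalized form, the size of the file on disk can differ from the size that counts. A sketch of a local pre-check follows, assuming `python3` is available and that its `json.dumps` output closely matches the server's measurement. The helper names `settings_size` and `fits_limit` are hypothetical.

```bash
# Hypothetical helper: print the size of a settings file as compact,
# ASCII-only JSON. Assumption: this approximates the server's measurement.
settings_size() {
  python3 -c '
import json, sys
with open(sys.argv[1], encoding="utf-8") as f:
    doc = json.load(f)
# No whitespace after separators; non-ASCII characters become Unicode escapes.
print(len(json.dumps(doc, separators=(",", ":"), ensure_ascii=True)))
' "$1"
}

# Hypothetical helper: succeed when the file is at most 1 MiB (1048576 bytes).
fits_limit() {
  [ "$(settings_size "$1")" -le 1048576 ]
}
```

Indentation does not count toward the limit, but each non-ASCII character does count at its escaped length. For example, `é` takes 2 bytes in UTF-8 and 6 bytes as `\u00e9`.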

## Returns

- `BetaClaudeCodeRBACGroupDefaultManagedSettings object`

  - `type: "claude_code_rbac_group_default_managed_settings"`

    Always `claude_code_rbac_group_default_managed_settings`.

    default: claude_code_rbac_group_default_managed_settings

  - `settings: map[unknown] or null`

    The default settings document, or `null` if none are set or the document can no longer be read. To tell these cases apart, check `updated_at`, which is `null` only when none are set. An unreadable document stays `null` until it is replaced.

  - `updated_at: string or null`

    When the default settings last changed, in RFC 3339 format, or `null` if none are set.

    format: date-time
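
Taken together, `settings` and `updated_at` describe three possible states. One way to classify a response body is sketched here, assuming `python3` for JSON parsing. The function name `default_state` and the labels it prints are hypothetical.

```bash
# Hypothetical helper: read a response body on stdin and print its state.
default_state() {
  python3 -c '
import json, sys
body = json.load(sys.stdin)
if body["settings"] is not None:
    print("set")         # a readable document is stored
elif body["updated_at"] is None:
    print("unset")       # no default settings are set
else:
    print("unreadable")  # a document exists but cannot be read; replace it
'
}

echo '{"settings": null, "updated_at": null}' | default_state  # prints "unset"
```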

## Errors

Each code below is the value of `error.details.error_code` in the response body.

Any method can also return the general [HTTP errors](https://platform.claude.com/docs/en/api/errors?sdk=http).

- `cmek_feature_unsupported` (HTTP status 400)

  The stored settings document cannot currently be read or replaced. Contact support. If you no longer need these settings, you can instead delete the group's settings or clear the default.

- `cmek_key_disabled` (HTTP status 400)

  The workspace's customer-managed encryption key is disabled or revoked. Re-enable the key, then retry.

- `request_body_timeout` (HTTP status 400)

  The request body did not finish arriving in time, so nothing was done. Send a smaller body, or send it over a faster connection.

- `settings_document_limit_exceeded` (HTTP status 400)

  The organization has reached its limit on settings documents, which counts unused documents too. An owner can remove unused documents in claude.ai. Deleting a group's settings or clearing the default settings also frees a document if nothing else uses it. None of these options works once the organization has also reached its settings history limit.

- `settings_history_limit_exceeded` (HTTP status 400)

  The organization has reached its settings history limit, a cap on stored versions of its settings documents. Nothing in the API or claude.ai lowers the count, so contact support. At this limit, requests to create or delete group settings, create or clear the default settings, or reorder are refused. Changing the mode still works, unless it would copy the organization settings into a new default.

- `sandbox_egress_restricted` (HTTP status 403)

  The request came from a Claude sandbox with restricted network access, and such sandboxes are not allowed to make this request. Send it from outside the sandbox, or from a sandbox with unrestricted network access.
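
The codes above can be mapped to a next step in a script. This sketch assumes `python3` for JSON parsing and that general HTTP errors may omit `error.details.error_code`. The function name `next_step` is hypothetical, and its messages are short paraphrases of the guidance for each code.

```bash
# Hypothetical helper: read an error body on stdin and print a suggested action.
next_step() {
  # Assumption: "details" may be missing, so fall back to an empty code.
  code=$(python3 -c '
import json, sys
error = json.load(sys.stdin).get("error") or {}
print((error.get("details") or {}).get("error_code") or "")
')
  case $code in
    cmek_feature_unsupported)         echo "contact support or clear the default" ;;
    cmek_key_disabled)                echo "re-enable the key, then retry" ;;
    request_body_timeout)             echo "send a smaller body or use a faster connection" ;;
    settings_document_limit_exceeded) echo "free a settings document" ;;
    settings_history_limit_exceeded)  echo "contact support" ;;
    sandbox_egress_restricted)        echo "send from outside the restricted sandbox" ;;
    *)                                echo "see the general HTTP errors" ;;
  esac
}
```

Branching on `error_code` rather than the HTTP status matters here because five of the six codes share status 400.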

## Example

```bash
curl https://api.anthropic.com/v1/organizations/claude_code/managed_settings/rbac_group_default \
    -H 'Content-Type: application/json' \
    -H 'anthropic-version: 2026-10-21' \
    -H 'anthropic-beta: ce-claude-code-managed-settings-2026-10-06' \
    -H "Authorization: Bearer $ANTHROPIC_API_KEY" \
    -d '{
          "settings": {
            "permissions": {
              "deny": [
                "Read(./.env)"
              ]
            }
          }
        }'
```

### Response (200)

```json
{
  "settings": {
    "foo": "bar"
  },
  "type": "claude_code_rbac_group_default_managed_settings",
  "updated_at": "2019-12-27T18:11:19.117Z"
}
```
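
Clearing the default uses the same endpoint and headers, with `settings` set to `null`. A minimal sketch follows, wrapped in a hypothetical `clear_default_settings` function so that nothing is cleared until you call it.

```bash
# Hypothetical helper: clear the default settings by sending a JSON null.
clear_default_settings() {
  curl https://api.anthropic.com/v1/organizations/claude_code/managed_settings/rbac_group_default \
      -H 'Content-Type: application/json' \
      -H 'anthropic-version: 2026-10-21' \
      -H 'anthropic-beta: ce-claude-code-managed-settings-2026-10-06' \
      -H "Authorization: Bearer $ANTHROPIC_API_KEY" \
      -d '{"settings": null}'
}
```

Going by the field descriptions under Returns, a successful clear should report `null` for both `settings` and `updated_at`.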