---
title: Update Service Account
url: https://platform.claude.com/docs/en/api/beta/organization/service_accounts/update
---

# Update Service Account

**POST** `/v1/organizations/service_accounts/{service_account_id}`

**Requires an OAuth access token with the `org:admin` scope.** Obtain one from `ant auth login --scope org:admin` or through a workload identity federation (WIF) rule. Admin API keys are not accepted. See [Manage WIF with the Admin API](https://platform.claude.com/docs/en/manage-claude/wif-admin-api?sdk=http).

Update a service account.

Only `description` and `organization_role` are mutable; `name` cannot be
changed. Updating an archived service account returns HTTP 400. Setting
`organization_role` to `admin`, even if the account already has that role, may
require an interactive credential (a user OAuth token or a Console session). See
[Permissions and
constraints](https://platform.claude.com/docs/en/manage-claude/wif-admin-api?sdk=http#permissions-and-constraints).
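
The mutability rules can also be checked locally before a request is sent. The following is a minimal sketch: `check_update` and its messages are hypothetical, not part of the API or the `ant` CLI, and the server remains the authority on what is accepted.

```bash
# check_update is a hypothetical local helper.
# Usage: check_update FIELD VALUE
check_update() {
  case "$1" in
    description) echo "ok" ;;
    organization_role)
      case "$2" in
        # Granting admin is allowed but may need an interactive credential.
        admin) echo "ok (may need an interactive credential)" ;;
        developer | null) echo "ok" ;;
        *) echo "invalid role: $2" >&2; return 1 ;;
      esac
      ;;
    # Every other field, including name, is rejected.
    *) echo "not a mutable field: $1" >&2; return 1 ;;
  esac
}

check_update organization_role admin
# prints: ok (may need an interactive credential)
```

This sketch cannot tell whether the account is archived, so a 400 response is still possible.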

## Path parameters

- `service_account_id: string`

  ID of the service account to update.

## Headers

- `"anthropic-version": optional string`

  The version of the Claude API you want to use.

  For details and the version history, see [Versioning](https://platform.claude.com/docs/en/api/versioning?sdk=http).

- `"anthropic-beta": optional array of AnthropicBeta`

  Optional header to specify the beta version(s) you want to use.

  - `string`

  - `"computer-use-2024-10-22"`

  - `"computer-use-2025-01-24"`

  - `"output-128k-2025-02-19"`

  - `"mcp-client-2025-04-04"`

  - `"mcp-client-2025-11-20"`

  - `"dev-full-thinking-2025-05-14"`

  - `"interleaved-thinking-2025-05-14"`

  - `"code-execution-2025-05-22"`

  - `"context-1m-2025-08-07"`

  - `"context-management-2025-06-27"`

  - `"model-context-window-exceeded-2025-08-26"`

  - `"fast-mode-2026-02-01"`

  - `"output-300k-2026-03-24"`

  - `"user-profiles-2026-03-24"`

  - `"user-profiles-2026-08-18"`

  - `"user-profiles-2026-09-04"`

  - `"advisor-tool-2026-03-01"`

  - `"managed-agents-2026-04-01"`

  - `"dreaming-2026-04-21"`

  - `"thinking-token-count-2026-05-13"`

  - `"server-side-fallback-2026-06-01"`

  - `"server-side-fallback-2026-07-01"`

  - `"fallback-credit-2026-06-01"`

  - `"fallback-credit-2026-07-01"`

  - `"agent-memory-2026-07-22"`

  - `"mid-conversation-tool-changes-2026-07-01"`

  - `"compact-2026-01-12"`

  - `"computer-use-2025-11-24"`

  - `"mcp-tunnels-2026-06-22"`

  - `"structured-outputs-2025-11-13"`

  - `"task-budgets-2026-03-13"`

  - `"thinking-display-updates-2026-08-18"`

  - `"mid-conversation-output-config-2026-07-01"`

  - `"thinking-binding-controls-2026-08-01"`

  - `"mid-conversation-system-clear-at-2026-08-21"`

  - `"compact-2026-09-04"`

  - `"inline-tools-2026-09-15"`

  - `"mcp-client-2026-09-15"`

  - `"ce-plugins-2026-09-01"`

  - `"spend-limit-reads-2026-09-26"`

  - `"telemetry-destinations-2026-08-11"`

  - `"webhooks-2026-10-07"`

  - `"admin-user-sign-out-2026-10-08"`

  - `"message-threads-2026-08-12"`

  - `"analytics-usage-cost-2026-08-24"`

  - `"experimental-claude-tag-2026-10-21"`

  - `"admin-ip-allowlist-2026-10-22"`

  - `"ce-claude-code-managed-settings-2026-10-06"`

  - `"ce-connectors-2026-09-16"`

  - `"ce-project-tags-2026-10-09"`

  - `"efs-2026-10-01"`

  - `"google-managed-data-controls-2026-09-01"`

  - `"mcp-client-2026-11-21"`

  - `"platform-efs-attestation-2026-11-05"`

  - `"resumption-2026-10-08"`

  - `"thinking-display-titles-2026-12-01"`

  - `"user-profiles-billing-2026-10-01"`

## Body parameters

- `description: optional string or null`

  Replaces the description. Omit to leave unchanged; send `null` to clear (the field is stored as an empty string).

  maxLength: 2000

- `organization_role: optional "admin" or "developer" or null`

  Replaces the org-level role. Omit or send `null` to leave unchanged; unlike `description`, `null` does not clear this field.

  - `"admin"`

  - `"developer"`

## Returns

- `BetaServiceAccount object`

  Named non-human identity within the caller's organization.

  A service account is purely an identity: a name within an organization.
  Authorization is defined on whatever references it (federation rules).

  - `type: "service_account"`

    default: service_account

  - `id: string`

    Tagged ID of the service account.

  - `archived_at: string or null`

    If set, this service account is archived.

    format: date-time

  - `archived_by_actor_id: string or null`

    Tagged ID (`user_`/`svac_`) of the actor that archived this service account.

  - `created_at: string`

    When this service account was created.

    format: date-time

  - `created_by_actor_id: string or null`

    Tagged ID (`user_`/`svac_`) of the actor that created this service account.

  - `description: string or null`

    Optional free-text description.

  - `name: string`

    Admin-chosen slug identifier.

  - `organization_role: "admin" or "developer"`

    Org-level role. A token with `org:admin` scope can do only what the service account's roles allow. Rules granting `org:admin` are managed in the Console.

    - `"admin"`

    - `"developer"`

  - `updated_at: string`

    When this service account was last updated.

    format: date-time

  - `updated_by_actor_id: string or null`

    Tagged ID (`user_`/`svac_`) of the actor that last updated this service account.
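
As a rough illustration of reading these fields, the sketch below derives the archive state from `archived_at` and the actor type from the tagged ID prefix. The helpers `string_field` and `describe_account` are hypothetical, the sample object is trimmed to two fields, and the extraction assumes values contain no escaped quotes.

```bash
# string_field is a hypothetical helper: print a string field, or nothing if it is null.
# Assumption: the value contains no escaped double quotes.
string_field() {
  printf '%s\n' "$1" | sed -n "s/.*\"$2\": *\"\([^\"]*\)\".*/\1/p"
}

# describe_account is a hypothetical helper that summarizes a response object.
describe_account() {
  # A non-null archived_at means the account is archived.
  if [ -n "$(string_field "$1" archived_at)" ]; then
    state="archived"
  else
    state="active"
  fi
  # The tagged ID prefix identifies the kind of actor.
  case "$(string_field "$1" updated_by_actor_id)" in
    user_*) actor="user" ;;
    svac_*) actor="service account" ;;
    *) actor="unknown actor" ;;
  esac
  echo "$state, last updated by $actor"
}

describe_account '{"archived_at": null, "updated_by_actor_id": "svac_01SDCCSbTxrXDpWc1phhtcfK"}'
# prints: active, last updated by service account
```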

## Errors

Each code below is the value of `error.details.error_code` in the response body. In addition to these codes, any method can return the general [HTTP errors](https://platform.claude.com/docs/en/api/errors?sdk=http).

- `sandbox_egress_restricted` (HTTP status 403)

  The request came from a Claude sandbox with restricted network access, which cannot call this endpoint. Send it from outside the sandbox or from a sandbox with unrestricted network access.
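
One way to act on these failures is to branch on the HTTP status together with `error.details.error_code`. This is a minimal sketch: `explain_result` and its messages are hypothetical, and the sample body is reduced to that one path, so real error bodies may carry more fields.

```bash
# explain_result is a hypothetical helper.
# Usage: explain_result HTTP_STATUS RESPONSE_BODY
explain_result() {
  http_status=$1
  # Extract error_code if present; otherwise the variable is empty.
  code=$(printf '%s\n' "$2" | sed -n 's/.*"error_code": *"\([^"]*\)".*/\1/p')
  case "$http_status:$code" in
    200:*) echo "updated" ;;
    403:sandbox_egress_restricted) echo "retry from outside the restricted sandbox" ;;
    # An archived account is one documented cause of a 400, not necessarily the only one.
    400:*) echo "bad request: check whether the account is archived" ;;
    *) echo "HTTP $http_status: see the general HTTP errors" ;;
  esac
}

explain_result 403 '{"error": {"details": {"error_code": "sandbox_egress_restricted"}}}'
# prints: retry from outside the restricted sandbox
```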

## Example

```bash
curl https://api.anthropic.com/v1/organizations/service_accounts/$SERVICE_ACCOUNT_ID \
    -H 'Content-Type: application/json' \
    -H 'anthropic-version: 2026-10-21' \
    -H "Authorization: Bearer $ANTHROPIC_API_KEY" \
    -d '{}'
```

### Response (200)

```json
{
  "id": "svac_01SDCCSbTxrXDpWc1phhtcfK",
  "archived_at": "2019-12-27T18:11:19.117Z",
  "archived_by_actor_id": "archived_by_actor_id",
  "created_at": "2024-10-30T23:58:27.427722Z",
  "created_by_actor_id": "created_by_actor_id",
  "description": "description",
  "name": "ci-deploy-bot",
  "organization_role": "admin",
  "type": "service_account",
  "updated_at": "2024-10-30T23:58:27.427722Z",
  "updated_by_actor_id": "updated_by_actor_id"
}
```
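
The example request sends an empty body, so it omits both mutable fields. A minimal sketch of a reusable call that changes them follows. The function name `update_service_account`, the variable `OAUTH_ACCESS_TOKEN` (assumed to hold an `org:admin` OAuth access token), and the sample description are hypothetical.

```bash
# update_service_account is a hypothetical wrapper around curl.
# Assumption: OAUTH_ACCESS_TOKEN holds an OAuth access token with the org:admin scope.
# Usage: update_service_account SERVICE_ACCOUNT_ID JSON_BODY
update_service_account() {
  # -sS hides the progress meter but still reports errors;
  # -w appends the HTTP status code after the response body.
  curl -sS -X POST \
      "https://api.anthropic.com/v1/organizations/service_accounts/$1" \
      -H 'Content-Type: application/json' \
      -H 'anthropic-version: 2026-10-21' \
      -H "Authorization: Bearer $OAUTH_ACCESS_TOKEN" \
      -w '\n%{http_code}\n' \
      -d "$2"
}

# Set a new description and change the role to developer:
#   update_service_account "$SERVICE_ACCOUNT_ID" \
#       '{"description": "Deploys from CI", "organization_role": "developer"}'
# Clear the description and leave the role unchanged:
#   update_service_account "$SERVICE_ACCOUNT_ID" '{"description": null}'
```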