---
title: Update Service Account Workspace Member
url: https://platform.claude.com/docs/en/api/beta/organization/workspaces/service_accounts/update
---

# Update Service Account Workspace Member

**POST** `/v1/organizations/workspaces/{workspace_id}/service_accounts/{service_account_id}`

**Requires an OAuth access token with the `org:admin` scope**, from `ant auth login --scope org:admin` or a workload identity federation rule; Admin API keys are not accepted. See [Manage WIF with the Admin API](https://platform.claude.com/docs/en/manage-claude/wif-admin-api?sdk=http).

Change a service account's role in a workspace.

The new `workspace_role` replaces the current one. Only explicit
memberships can be updated; to set a role on the implicit
default-workspace membership, add the service account explicitly with
`POST /workspaces/{workspace_id}/service_accounts`. Requests that target
an archived workspace return 400. Requests that target an archived
service account are rejected.
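
The choice between updating and adding a membership can be sketched as a small path selector. This is a minimal sketch, assuming the add endpoint shares the `/v1/organizations` prefix used by this endpoint; `role_request_path` and the IDs are hypothetical names.

```bash
# Hypothetical helper: print the path to POST to when setting a role.
# Arguments: workspace ID, service account ID, the membership's `implicit` flag.
role_request_path() {
  local workspace_id="$1" service_account_id="$2" implicit="$3"
  # Assumption: the add endpoint lives under the same /v1/organizations prefix.
  local base="/v1/organizations/workspaces/${workspace_id}/service_accounts"
  if [ "$implicit" = "true" ]; then
    # Implicit memberships cannot be updated, so use the add endpoint.
    printf '%s\n' "$base"
  else
    # Explicit memberships are updated in place.
    printf '%s/%s\n' "$base" "$service_account_id"
  fi
}

# Placeholder IDs for illustration only.
role_request_path wrkspc_example svac_example false
# /v1/organizations/workspaces/wrkspc_example/service_accounts/svac_example
```

The sketch only selects the path; the add endpoint defines its own request body.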

## Path parameters

- `workspace_id: string`

  ID of the workspace.

- `service_account_id: string`

  ID of the service account.

## Headers

- `"anthropic-version": optional string`

  The version of the Claude API you want to use.

  Read more about [versioning and our version history](https://platform.claude.com/docs/en/api/versioning?sdk=http).

- `"anthropic-beta": optional array of AnthropicBeta`

  Optional header to specify the beta version(s) you want to use.

  - `string`

  - `"computer-use-2024-10-22"`

  - `"computer-use-2025-01-24"`

  - `"output-128k-2025-02-19"`

  - `"mcp-client-2025-04-04"`

  - `"mcp-client-2025-11-20"`

  - `"dev-full-thinking-2025-05-14"`

  - `"interleaved-thinking-2025-05-14"`

  - `"code-execution-2025-05-22"`

  - `"context-1m-2025-08-07"`

  - `"context-management-2025-06-27"`

  - `"model-context-window-exceeded-2025-08-26"`

  - `"fast-mode-2026-02-01"`

  - `"output-300k-2026-03-24"`

  - `"user-profiles-2026-03-24"`

  - `"user-profiles-2026-08-18"`

  - `"user-profiles-2026-09-04"`

  - `"advisor-tool-2026-03-01"`

  - `"managed-agents-2026-04-01"`

  - `"dreaming-2026-04-21"`

  - `"thinking-token-count-2026-05-13"`

  - `"server-side-fallback-2026-06-01"`

  - `"server-side-fallback-2026-07-01"`

  - `"fallback-credit-2026-06-01"`

  - `"fallback-credit-2026-07-01"`

  - `"agent-memory-2026-07-22"`

  - `"mid-conversation-tool-changes-2026-07-01"`

  - `"compact-2026-01-12"`

  - `"computer-use-2025-11-24"`

  - `"mcp-tunnels-2026-06-22"`

  - `"structured-outputs-2025-11-13"`

  - `"task-budgets-2026-03-13"`

  - `"thinking-display-updates-2026-08-18"`

  - `"mid-conversation-output-config-2026-07-01"`

  - `"thinking-binding-controls-2026-08-01"`

  - `"mid-conversation-system-clear-at-2026-08-21"`

  - `"compact-2026-09-04"`

  - `"inline-tools-2026-09-15"`

  - `"mcp-client-2026-09-15"`

  - `"ce-plugins-2026-09-01"`

  - `"spend-limit-reads-2026-09-26"`

  - `"telemetry-destinations-2026-08-11"`

  - `"webhooks-2026-10-07"`

  - `"admin-user-sign-out-2026-10-08"`

  - `"message-threads-2026-08-12"`

  - `"analytics-usage-cost-2026-08-24"`

  - `"experimental-claude-tag-2026-10-21"`

  - `"admin-ip-allowlist-2026-10-22"`

  - `"ce-claude-code-managed-settings-2026-10-06"`

  - `"ce-connectors-2026-09-16"`

  - `"ce-project-tags-2026-10-09"`

  - `"efs-2026-10-01"`

  - `"google-managed-data-controls-2026-09-01"`

  - `"mcp-client-2026-11-21"`

  - `"platform-efs-attestation-2026-11-05"`

  - `"resumption-2026-10-08"`

  - `"thinking-display-titles-2026-12-01"`

  - `"user-profiles-billing-2026-10-01"`

## Body parameters

- `workspace_role: BetaNoBillingWorkspaceRole`

  New role for the service account in this workspace.

  - `"workspace_admin"`

  - `"workspace_developer"`

  - `"workspace_restricted_developer"`

  - `"workspace_user"`

## Returns

- `BetaServiceAccountWorkspaceMember object`

  - `type: "service_account_workspace_member"`

    default: service_account_workspace_member

  - `created_by_actor_id: string or null`

    Tagged ID (`user_...`/`svac_...`) of the actor who created this membership.

  - `implicit: boolean or null`

    `true` when this is the implicit default-workspace membership, which every service account has when no explicit membership exists. Implicit memberships have role `workspace_user` and cannot be removed.

  - `service_account_id: string`

    Tagged service account ID (`svac_...`).

  - `workspace_id: string`

    Tagged workspace ID (`wrkspc_...`).

  - `workspace_role: BetaWorkspaceRole`

    Role of the service account in this workspace. Service accounts cannot hold the `workspace_billing` role.

    - `"workspace_admin"`

    - `"workspace_billing"`

    - `"workspace_developer"`

    - `"workspace_restricted_developer"`

    - `"workspace_user"`

## Errors

In addition to the codes listed below, any method can return the general [HTTP errors](https://platform.claude.com/docs/en/api/errors?sdk=http).

Each code below is the value of `error.details.error_code` in the response body.

- `sandbox_egress_restricted` (HTTP status 403)

  The request came from a Claude sandbox with restricted network access, which is not allowed to make this request. Send it from outside the sandbox, or from a sandbox with unrestricted network access.
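
A caller can combine the HTTP status with `error.details.error_code` to decide what to do next. A minimal sketch, assuming `error_code` appears at most once in the body; `explain_failure`, its messages, and the trimmed sample body are hypothetical.

```bash
# Hypothetical helper: map an HTTP status and response body to a next step.
explain_failure() {
  local http_status="$1" body="$2" code
  # Assumption: "error_code" occurs at most once, on one line with its value.
  code=$(printf '%s\n' "$body" |
    sed -n 's/.*"error_code"[[:space:]]*:[[:space:]]*"\([^"]*\)".*/\1/p')
  if [ "$http_status" = "403" ] && [ "$code" = "sandbox_egress_restricted" ]; then
    echo "resend from outside the restricted sandbox"
  elif [ "$http_status" = "400" ]; then
    # An archived workspace is one documented cause of a 400.
    echo "check whether the workspace is archived"
  else
    echo "see the general HTTP errors (status $http_status)"
  fi
}

# Hypothetical body, trimmed to the field the helper reads.
explain_failure 403 '{"error": {"details": {"error_code": "sandbox_egress_restricted"}}}'
# resend from outside the restricted sandbox
```

With curl, `-o FILE` saves the body and `-w '%{http_code}'` prints the status, which supplies both arguments.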

## Example

```bash
curl https://api.anthropic.com/v1/organizations/workspaces/$WORKSPACE_ID/service_accounts/$SERVICE_ACCOUNT_ID \
    -H 'Content-Type: application/json' \
    -H 'anthropic-version: 2026-10-21' \
    -H "Authorization: Bearer $ANTHROPIC_API_KEY" \
    -d '{
          "workspace_role": "workspace_admin"
        }'
```

### Response (200)

```json
{
  "created_by_actor_id": "created_by_actor_id",
  "implicit": true,
  "service_account_id": "service_account_id",
  "type": "service_account_workspace_member",
  "workspace_id": "workspace_id",
  "workspace_role": "workspace_admin"
}
```