---
title: Update Session (Amazon Bedrock)
url: https://platform.claude.com/docs/en/api/beta/bedrock/sessions/update
---

# Update Session (Amazon Bedrock)

**POST** `/anthropic/v1/sessions/{session_id}`

Updates an existing session's agent tools and MCP servers, budget, metadata, or title.

## Path parameters

- `session_id: string`

  Unique identifier of the session to update.
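
A minimal sketch of building the request path. The helper name `update_session_path` and the sample ID are hypothetical.

```python
def update_session_path(session_id: str) -> str:
    """Hypothetical helper: return the path for the update request."""
    return f"/anthropic/v1/sessions/{session_id}"


# Hypothetical ID; not a real session.
path = update_session_path("sesn_01" + "A" * 22)
```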

## Headers

- `"anthropic-version": optional string`

  The version of the Claude API you want to use.

  Read more about [versioning and our version history](https://platform.claude.com/docs/en/api/versioning?sdk=http).

- `"anthropic-beta": optional array of AnthropicBeta`

  Although this header is typed as optional, this endpoint is in beta, so requests must include `managed-agents-2026-04-01` in it.

  - `string`

  - `"computer-use-2024-10-22"`

  - `"computer-use-2025-01-24"`

  - `"output-128k-2025-02-19"`

  - `"mcp-client-2025-04-04"`

  - `"mcp-client-2025-11-20"`

  - `"dev-full-thinking-2025-05-14"`

  - `"interleaved-thinking-2025-05-14"`

  - `"code-execution-2025-05-22"`

  - `"context-1m-2025-08-07"`

  - `"context-management-2025-06-27"`

  - `"model-context-window-exceeded-2025-08-26"`

  - `"fast-mode-2026-02-01"`

  - `"output-300k-2026-03-24"`

  - `"user-profiles-2026-03-24"`

  - `"user-profiles-2026-08-18"`

  - `"user-profiles-2026-09-04"`

  - `"advisor-tool-2026-03-01"`

  - `"managed-agents-2026-04-01"`

  - `"dreaming-2026-04-21"`

  - `"thinking-token-count-2026-05-13"`

  - `"server-side-fallback-2026-06-01"`

  - `"server-side-fallback-2026-07-01"`

  - `"fallback-credit-2026-06-01"`

  - `"fallback-credit-2026-07-01"`

  - `"agent-memory-2026-07-22"`

  - `"mid-conversation-tool-changes-2026-07-01"`

  - `"compact-2026-01-12"`

  - `"computer-use-2025-11-24"`

  - `"mcp-tunnels-2026-06-22"`

  - `"structured-outputs-2025-11-13"`

  - `"task-budgets-2026-03-13"`

  - `"thinking-display-updates-2026-08-18"`

  - `"mid-conversation-output-config-2026-07-01"`

  - `"thinking-binding-controls-2026-08-01"`

  - `"mid-conversation-system-clear-at-2026-08-21"`

  - `"compact-2026-09-04"`

  - `"inline-tools-2026-09-15"`

  - `"mcp-client-2026-09-15"`

  - `"ce-plugins-2026-09-01"`

  - `"spend-limit-reads-2026-09-26"`

  - `"telemetry-destinations-2026-08-11"`

  - `"webhooks-2026-10-07"`

  - `"admin-user-sign-out-2026-10-08"`

  - `"message-threads-2026-08-12"`

  - `"analytics-usage-cost-2026-08-24"`

  - `"experimental-claude-tag-2026-10-21"`

  - `"admin-ip-allowlist-2026-10-22"`

  - `"ce-claude-code-managed-settings-2026-10-06"`

  - `"ce-connectors-2026-09-16"`

  - `"ce-project-tags-2026-10-09"`

  - `"efs-2026-10-01"`

  - `"google-managed-data-controls-2026-09-01"`

  - `"mcp-client-2026-11-21"`

  - `"platform-efs-attestation-2026-11-05"`

  - `"resumption-2026-10-08"`

  - `"thinking-display-titles-2026-12-01"`

  - `"user-profiles-billing-2026-10-01"`
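
One way to make sure the required beta value is always sent is sketched here. It sends `2026-10-21` as the `anthropic-version`, and it assumes that multiple beta values are joined with commas in a single header and that the body is JSON. Authentication is left out, and `build_headers` is a hypothetical helper.

```python
from collections.abc import Iterable

REQUIRED_BETA = "managed-agents-2026-04-01"


def build_headers(
    extra_betas: Iterable[str] = (),
    version: str = "2026-10-21",
) -> dict[str, str]:
    """Hypothetical helper: return request headers, without authentication."""
    # dict.fromkeys drops duplicates while keeping the required beta first.
    betas = dict.fromkeys([REQUIRED_BETA, *extra_betas])
    return {
        "content-type": "application/json",  # Assumption: JSON body.
        "anthropic-version": version,
        "anthropic-beta": ",".join(betas),  # Assumption: comma-separated.
    }


headers = build_headers(["agent-memory-2026-07-22"])
```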

## Body parameters

- `agent: optional BetaManagedAgentsBedrockSessionAgentUpdate or null`

  Agent configuration update. Only `tools` and `mcp_servers` are updatable mid-session. The session must not be running. Null is treated as absent.

  - `mcp_servers: optional array of BetaManagedAgentsGatewayMCPServerParams or null`

    Replacement MCP server list. Full replacement: the provided array becomes the new value. Send an empty array or null to clear; omit to preserve.

    - `BetaManagedAgentsAWSAgentCoreGatewayMCPServerParams object`

      MCP server connection through an Amazon Bedrock AgentCore gateway.

      - `type: "aws_agentcore_gateway"`

      - `gateway_arn: string`

        ARN of the gateway. Each of an agent's MCP servers must name a different gateway.

        minLength: 1, maxLength: 2048, pattern: `^arn:aws:bedrock-agentcore:[a-z]{2}(-[a-z]+)+-[0-9]:[0-9]{12}:gateway/([0-9a-z]-?){1,48}-[0-9a-z]{10}$`

      - `name: string`

        Unique name for this server, referenced by `mcp_toolset` configurations. 1-255 characters.

        minLength: 1, maxLength: 255

  - `tools: optional array of BetaManagedAgentsBedrockAgentToolParams or null`

    Replacement tool list. Full replacement: the provided array becomes the new value. Send an empty array or null to clear; omit to preserve. `web_fetch` and `web_search` are not supported on Amazon Bedrock: a `configs` entry that names either fails with a 400 error.

    - `BetaManagedAgentsAgentToolset20260401Params object`

      Configuration for built-in agent tools. Use this to enable or disable groups of tools available to the agent.

      - `type: "agent_toolset_20260401"`

      - `configs: optional array of BetaManagedAgentsAgentToolConfigParams`

        Per-tool configuration overrides.

        - `BetaManagedAgentsBashToolConfigParams object`

          Configuration override for the bash tool.

          - `type: optional "bash"`

          - `name: "bash"`

            Must be "bash".

          - `enabled: optional boolean or null`

            Whether this tool is enabled and available to Claude. Overrides the `default_config` setting.

          - `permission_policy: optional BetaManagedAgentsAlwaysAllowPolicy or BetaManagedAgentsAlwaysAskPolicy or BetaManagedAgentsAutoPolicy or null`

            Permission policy for this tool. Controls whether tool calls are auto-approved or require confirmation.

            - `BetaManagedAgentsAlwaysAllowPolicy object`

              Tool calls are automatically approved without user confirmation.

              - `type: "always_allow"`

            - `BetaManagedAgentsAlwaysAskPolicy object`

              Tool calls require user confirmation before execution.

              - `type: "always_ask"`

            - `BetaManagedAgentsAutoPolicy object`

              The server decides each tool call individually. Using the tool, its input, and the session content so far, it judges whether the call is safe to execute or high-risk, then allows a safe call and denies a high-risk one. If the server cannot reach a judgment, the call evaluates to ask or, for some causes, to deny (for example, when the organization is out of credits or has reached a spend limit).

              - `type: "auto"`

        - `BetaManagedAgentsEditToolConfigParams object`

          Configuration override for the edit tool.

          - `type: optional "edit"`

          - `name: "edit"`

            Must be "edit".

          - `enabled: optional boolean or null`

            Whether this tool is enabled and available to Claude. Overrides the `default_config` setting.

          - `permission_policy: optional BetaManagedAgentsAlwaysAllowPolicy or BetaManagedAgentsAlwaysAskPolicy or BetaManagedAgentsAutoPolicy or null`

            Permission policy for this tool. Controls whether tool calls are auto-approved or require confirmation.

            - `BetaManagedAgentsAlwaysAllowPolicy object`

              Tool calls are automatically approved without user confirmation.

            - `BetaManagedAgentsAlwaysAskPolicy object`

              Tool calls require user confirmation before execution.

            - `BetaManagedAgentsAutoPolicy object`

              The server decides each tool call individually. Using the tool, its input, and the session content so far, it judges whether the call is safe to execute or high-risk, then allows a safe call and denies a high-risk one. If the server cannot reach a judgment, the call evaluates to ask or, for some causes, to deny (for example, when the organization is out of credits or has reached a spend limit).

        - `BetaManagedAgentsReadToolConfigParams object`

          Configuration override for the read tool.

          - `type: optional "read"`

          - `name: "read"`

            Must be "read".

          - `enabled: optional boolean or null`

            Whether this tool is enabled and available to Claude. Overrides the `default_config` setting.

          - `permission_policy: optional BetaManagedAgentsAlwaysAllowPolicy or BetaManagedAgentsAlwaysAskPolicy or BetaManagedAgentsAutoPolicy or null`

            Permission policy for this tool. Controls whether tool calls are auto-approved or require confirmation.

            - `BetaManagedAgentsAlwaysAllowPolicy object`

              Tool calls are automatically approved without user confirmation.

            - `BetaManagedAgentsAlwaysAskPolicy object`

              Tool calls require user confirmation before execution.

            - `BetaManagedAgentsAutoPolicy object`

              The server decides each tool call individually. Using the tool, its input, and the session content so far, it judges whether the call is safe to execute or high-risk, then allows a safe call and denies a high-risk one. If the server cannot reach a judgment, the call evaluates to ask or, for some causes, to deny (for example, when the organization is out of credits or has reached a spend limit).

        - `BetaManagedAgentsWriteToolConfigParams object`

          Configuration override for the write tool.

          - `type: optional "write"`

          - `name: "write"`

            Must be "write".

          - `enabled: optional boolean or null`

            Whether this tool is enabled and available to Claude. Overrides the `default_config` setting.

          - `permission_policy: optional BetaManagedAgentsAlwaysAllowPolicy or BetaManagedAgentsAlwaysAskPolicy or BetaManagedAgentsAutoPolicy or null`

            Permission policy for this tool. Controls whether tool calls are auto-approved or require confirmation.

            - `BetaManagedAgentsAlwaysAllowPolicy object`

              Tool calls are automatically approved without user confirmation.

            - `BetaManagedAgentsAlwaysAskPolicy object`

              Tool calls require user confirmation before execution.

            - `BetaManagedAgentsAutoPolicy object`

              The server decides each tool call individually. Using the tool, its input, and the session content so far, it judges whether the call is safe to execute or high-risk, then allows a safe call and denies a high-risk one. If the server cannot reach a judgment, the call evaluates to ask or, for some causes, to deny (for example, when the organization is out of credits or has reached a spend limit).

        - `BetaManagedAgentsGlobToolConfigParams object`

          Configuration override for the glob tool.

          - `type: optional "glob"`

          - `name: "glob"`

            Must be "glob".

          - `enabled: optional boolean or null`

            Whether this tool is enabled and available to Claude. Overrides the `default_config` setting.

          - `permission_policy: optional BetaManagedAgentsAlwaysAllowPolicy or BetaManagedAgentsAlwaysAskPolicy or BetaManagedAgentsAutoPolicy or null`

            Permission policy for this tool. Controls whether tool calls are auto-approved or require confirmation.

            - `BetaManagedAgentsAlwaysAllowPolicy object`

              Tool calls are automatically approved without user confirmation.

            - `BetaManagedAgentsAlwaysAskPolicy object`

              Tool calls require user confirmation before execution.

            - `BetaManagedAgentsAutoPolicy object`

              The server decides each tool call individually. Using the tool, its input, and the session content so far, it judges whether the call is safe to execute or high-risk, then allows a safe call and denies a high-risk one. If the server cannot reach a judgment, the call evaluates to ask or, for some causes, to deny (for example, when the organization is out of credits or has reached a spend limit).

        - `BetaManagedAgentsGrepToolConfigParams object`

          Configuration override for the grep tool.

          - `type: optional "grep"`

          - `name: "grep"`

            Must be "grep".

          - `enabled: optional boolean or null`

            Whether this tool is enabled and available to Claude. Overrides the `default_config` setting.

          - `permission_policy: optional BetaManagedAgentsAlwaysAllowPolicy or BetaManagedAgentsAlwaysAskPolicy or BetaManagedAgentsAutoPolicy or null`

            Permission policy for this tool. Controls whether tool calls are auto-approved or require confirmation.

            - `BetaManagedAgentsAlwaysAllowPolicy object`

              Tool calls are automatically approved without user confirmation.

            - `BetaManagedAgentsAlwaysAskPolicy object`

              Tool calls require user confirmation before execution.

            - `BetaManagedAgentsAutoPolicy object`

              The server decides each tool call individually. Using the tool, its input, and the session content so far, it judges whether the call is safe to execute or high-risk, then allows a safe call and denies a high-risk one. If the server cannot reach a judgment, the call evaluates to ask or, for some causes, to deny (for example, when the organization is out of credits or has reached a spend limit).

        - `BetaManagedAgentsWebFetchToolConfigParams object`

          Configuration override for the `web_fetch` tool. Not supported on Amazon Bedrock: a `configs` entry that names this tool fails with a 400 error.

          - `type: optional "web_fetch"`

          - `name: "web_fetch"`

            Must be "web_fetch".

          - `allowed_domains: optional array of string`

            Only fetch URLs whose host is one of these domains or a subdomain of one. Each entry is a plain hostname like "docs.example.com" (no scheme, port, or path). At most 64 entries; an empty list is rejected (omit the field instead). Cannot be combined with `blocked_domains`.

          - `blocked_domains: optional array of string`

            Never fetch URLs whose host is one of these domains or a subdomain of one. Each entry is a plain hostname like "ads.example.com" (no scheme, port, or path). At most 64 entries; an empty list is rejected (omit the field instead). Cannot be combined with `allowed_domains`.

          - `enabled: optional boolean or null`

            Whether this tool is enabled and available to Claude. Overrides the `default_config` setting.

          - `max_content_tokens: optional number or null`

            Maximum number of tokens of fetched text content to include in context per call. Does not apply to binary content such as PDFs.

            format: int32

          - `permission_policy: optional BetaManagedAgentsAlwaysAllowPolicy or BetaManagedAgentsAlwaysAskPolicy or BetaManagedAgentsAutoPolicy or null`

            Permission policy for this tool. Controls whether tool calls are auto-approved or require confirmation.

            - `BetaManagedAgentsAlwaysAllowPolicy object`

              Tool calls are automatically approved without user confirmation.

            - `BetaManagedAgentsAlwaysAskPolicy object`

              Tool calls require user confirmation before execution.

            - `BetaManagedAgentsAutoPolicy object`

              The server decides each tool call individually. Using the tool, its input, and the session content so far, it judges whether the call is safe to execute or high-risk, then allows a safe call and denies a high-risk one. If the server cannot reach a judgment, the call evaluates to ask or, for some causes, to deny (for example, when the organization is out of credits or has reached a spend limit).

          - `url_sources: optional BetaManagedAgentsWebFetchURLSourcesParams or null`

            Which sources contribute URLs the tool may fetch. Omit to allow every source.

            - `client_tool_results: optional BetaManagedAgentsWebFetchURLSourceToolFilterParams or null`

              Which custom tools' results contribute URLs that may be fetched: "all" (the default), "none", or an "only" or "except" list. Each name in a list must be a custom tool in the same `tools` array.

              - `BetaManagedAgentsWebFetchURLSourceShorthand = "all" or "none"`

                String form of a url_sources value that has no field other than its type: "all" means {"type": "all"} and "none" means {"type": "none"}.

                - `"all"`

                - `"none"`

              - `BetaManagedAgentsWebFetchURLSourceToolFilter = BetaManagedAgentsWebFetchURLSourceAll or BetaManagedAgentsWebFetchURLSourceNone or BetaManagedAgentsWebFetchURLSourceOnly or BetaManagedAgentsWebFetchURLSourceExcept`

                Which tools' results contribute URLs that may be fetched.

                - `BetaManagedAgentsWebFetchURLSourceAll object`

                  Every URL from this source may be fetched. This is the default.

                  - `type: "all"`

                - `BetaManagedAgentsWebFetchURLSourceNone object`

                  This source contributes no URLs that may be fetched.

                  - `type: "none"`

                - `BetaManagedAgentsWebFetchURLSourceOnly object`

                  Only the named tools' results contribute URLs that may be fetched.

                  - `type: "only"`

                  - `tools: array of BetaManagedAgentsWebFetchURLSourceToolReference`

                    The tools whose results contribute. Between 1 and 128 entries, each with a different name. An empty list is rejected; use "none" to exclude every tool's results.

                    - `type: "tool_reference"`

                      Must be "tool_reference".

                    - `name: string`

                      Name of the tool. Matching is exact and case-sensitive.

                      minLength: 1, maxLength: 128

                - `BetaManagedAgentsWebFetchURLSourceExcept object`

                  Every tool's results contribute URLs that may be fetched, except the named tools' results.

                  - `type: "except"`

                  - `tools: array of BetaManagedAgentsWebFetchURLSourceToolReference`

                    The tools whose results do not contribute. Between 1 and 128 entries, each with a different name. An empty list is rejected; use "all" to include every tool's results.

                    - `type: "tool_reference"`

                      Must be "tool_reference".

                    - `name: string`

                      Name of the tool. Matching is exact and case-sensitive.

                      minLength: 1, maxLength: 128

            - `server_tool_results: optional BetaManagedAgentsWebFetchURLSourceToolFilterParams or null`

              Which of the `web_search` and `web_fetch` tools' results contribute URLs that may be fetched: "all" (the default), "none", or an "only" or "except" list. Each name in a list must be "web_search" or "web_fetch".

            - `user_input: optional BetaManagedAgentsWebFetchURLSourceUserInputParams or null`

              Whether URLs in the text of user messages may be fetched: "all" (the default) or "none".

              - `BetaManagedAgentsWebFetchURLSourceShorthand = "all" or "none"`

                String form of a url_sources value that has no field other than its type: "all" means {"type": "all"} and "none" means {"type": "none"}.

              - `BetaManagedAgentsWebFetchURLSourceUserInput = BetaManagedAgentsWebFetchURLSourceAll or BetaManagedAgentsWebFetchURLSourceNone`

                Whether URLs in the text of user messages may be fetched.

                - `BetaManagedAgentsWebFetchURLSourceAll object`

                  Every URL from this source may be fetched. This is the default.

                - `BetaManagedAgentsWebFetchURLSourceNone object`

                  This source contributes no URLs that may be fetched.

        - `BetaManagedAgentsWebSearchToolConfigParams object`

          Configuration override for the web_search tool.

          - `type: optional "web_search"`

          - `name: "web_search"`

            Must be "web_search".

          - `allowed_domains: optional array of string`

            Only return search results whose host is one of these domains or a subdomain of one. Each entry is a plain hostname like "docs.example.com" (no scheme or port; an optional path suffix is accepted). At most 64 entries; an empty list is rejected (omit the field instead). Cannot be combined with `blocked_domains`.

          - `blocked_domains: optional array of string`

            Never return search results whose host is one of these domains or a subdomain of one. Each entry is a plain hostname like "ads.example.com" (no scheme or port; an optional path suffix is accepted). At most 64 entries; an empty list is rejected (omit the field instead). Cannot be combined with `allowed_domains`.

          - `enabled: optional boolean or null`

            Whether this tool is enabled and available to Claude. Overrides the `default_config` setting.

          - `permission_policy: optional BetaManagedAgentsAlwaysAllowPolicy or BetaManagedAgentsAlwaysAskPolicy or BetaManagedAgentsAutoPolicy or null`

            Permission policy for this tool. Controls whether tool calls are auto-approved or require confirmation.

            - `BetaManagedAgentsAlwaysAllowPolicy object`

              Tool calls are automatically approved without user confirmation.

            - `BetaManagedAgentsAlwaysAskPolicy object`

              Tool calls require user confirmation before execution.

            - `BetaManagedAgentsAutoPolicy object`

              The server decides each tool call individually. Using the tool, its input, and the session content so far, it judges whether the call is safe to execute or high-risk, then allows a safe call and denies a high-risk one. If the server cannot reach a judgment, the call evaluates to ask or, for some causes, to deny (for example, when the organization is out of credits or has reached a spend limit).

          - `user_location: optional BetaManagedAgentsUserLocation or null`

            Approximate user location for search result localization.

            - `type: "approximate"`

              Location precision. Only "approximate" is supported.

            - `city: optional string or null`

              City name.

              minLength: 1, maxLength: 255

            - `country: optional string or null`

              Two-letter ISO 3166-1 country code, uppercase.

              pattern: `^[A-Z]{2}$`

            - `region: optional string or null`

              Region or state name.

              minLength: 1, maxLength: 255

            - `timezone: optional string or null`

              IANA timezone identifier, e.g. "America/Los_Angeles".

              minLength: 1, maxLength: 255

      - `default_config: optional BetaManagedAgentsAgentToolsetDefaultConfigParams or null`

        Default configuration applied to all tools in this set.

        - `enabled: optional boolean or null`

          Whether tools are enabled and available to Claude by default. Defaults to true if not specified.

        - `permission_policy: optional BetaManagedAgentsAlwaysAllowPolicy or BetaManagedAgentsAlwaysAskPolicy or BetaManagedAgentsAutoPolicy or null`

          Default permission policy for tools. Controls whether tool calls are auto-approved or require confirmation.

          - `BetaManagedAgentsAlwaysAllowPolicy object`

            Tool calls are automatically approved without user confirmation.

          - `BetaManagedAgentsAlwaysAskPolicy object`

            Tool calls require user confirmation before execution.

          - `BetaManagedAgentsAutoPolicy object`

            The server decides each tool call individually. Using the tool, its input, and the session content so far, it judges whether the call is safe to execute or high-risk, then allows a safe call and denies a high-risk one. If the server cannot reach a judgment, the call evaluates to ask or, for some causes, to deny (for example, when the organization is out of credits or has reached a spend limit).

    - `BetaManagedAgentsMCPToolsetParams object`

      Configuration for tools from an MCP server defined in `mcp_servers`.

      - `type: "mcp_toolset"`

      - `mcp_server_name: string`

        Name of the MCP server. Must match a server name from the `mcp_servers` array. 1-255 characters.

        minLength: 1, maxLength: 255

      - `configs: optional array of BetaManagedAgentsMCPToolConfigParams`

        Per-tool configuration overrides.

        - `name: string`

          Name of the MCP tool to configure. 1-128 characters.

          minLength: 1, maxLength: 128

        - `enabled: optional boolean or null`

          Whether this tool is enabled. Overrides the `default_config` setting.

        - `permission_policy: optional BetaManagedAgentsAlwaysAllowPolicy or BetaManagedAgentsAlwaysAskPolicy or BetaManagedAgentsAutoPolicy or null`

          Permission policy for this tool. Overrides the `default_config` setting.

          - `BetaManagedAgentsAlwaysAllowPolicy object`

            Tool calls are automatically approved without user confirmation.

          - `BetaManagedAgentsAlwaysAskPolicy object`

            Tool calls require user confirmation before execution.

          - `BetaManagedAgentsAutoPolicy object`

            The server decides each tool call individually. Using the tool, its input, and the session content so far, it judges whether the call is safe to execute or high-risk, then allows a safe call and denies a high-risk one. If the server cannot reach a judgment, the call evaluates to ask or, for some causes, to deny (for example, when the organization is out of credits or has reached a spend limit).

      - `default_config: optional BetaManagedAgentsMCPToolsetDefaultConfigParams or null`

        Default configuration for all tools from this server.

        - `enabled: optional boolean or null`

          Whether tools are enabled by default. Defaults to true if not specified.

        - `permission_policy: optional BetaManagedAgentsAlwaysAllowPolicy or BetaManagedAgentsAlwaysAskPolicy or BetaManagedAgentsAutoPolicy or null`

          Default permission policy for tools from this server.

          - `BetaManagedAgentsAlwaysAllowPolicy object`

            Tool calls are automatically approved without user confirmation.

          - `BetaManagedAgentsAlwaysAskPolicy object`

            Tool calls require user confirmation before execution.

          - `BetaManagedAgentsAutoPolicy object`

            The server decides each tool call individually. Using the tool, its input, and the session content so far, it judges whether the call is safe to execute or high-risk, then allows a safe call and denies a high-risk one. If the server cannot reach a judgment, the call evaluates to ask or, for some causes, to deny (for example, when the organization is out of credits or has reached a spend limit).

    - `BetaManagedAgentsCustomToolParams object`

      A custom tool that the API client runs, rather than the agent. Calls reach the client as `agent.custom_tool_use` events, and each event says what the client does next. The tool's `permission_policy` sets how the server decides each call: it allows the call (`always_allow`), asks for a `user.tool_confirmation` first (`always_ask`), or judges each call and then allows it, asks for confirmation, or refuses it (`auto`).

      - `type: "custom"`

      - `description: string`

        Description of what the tool does, shown to the agent to help it decide when to use the tool.

        minLength: 1

      - `input_schema: BetaManagedAgentsCustomToolInputSchema`

        JSON Schema defining the expected input parameters for the tool.

        - `type: "object"`

        - `properties: optional map[unknown] or null`

        - `required: optional array of string or null`

      - `name: string`

        Unique name for the tool. 1-128 characters; letters, digits, underscores, and hyphens.

        minLength: 1, maxLength: 128, pattern: `^[a-zA-Z0-9_-]{1,128}$`

      - `permission_policy: optional BetaManagedAgentsAlwaysAllowPolicy or BetaManagedAgentsAlwaysAskPolicy or BetaManagedAgentsAutoPolicy or null`

        Permission policy for this tool, evaluated by the server for each call. Defaults to `always_allow`. The decision is in `evaluated_permission` on the call's `agent.custom_tool_use` event.

        On allow, the client runs the tool and sends `user.custom_tool_result`.

        On ask, the client first answers with a `user.tool_confirmation` that names the event ID. If it allowed the call, it then runs the tool and sends `user.custom_tool_result` for the same ID.

        On deny, the client does not run the tool. The server closes the call with an error result itself, any result the client sends for that ID has no effect, and the agent continues.

        - `BetaManagedAgentsAlwaysAllowPolicy object`

          Tool calls are automatically approved without user confirmation.

        - `BetaManagedAgentsAlwaysAskPolicy object`

          Tool calls require user confirmation before execution.

        - `BetaManagedAgentsAutoPolicy object`

          The server decides each tool call individually. Using the tool, its input, and the session content so far, it judges whether the call is safe to execute or high-risk, then allows a safe call and denies a high-risk one. If the server cannot reach a judgment, the call evaluates to ask or, for some causes, to deny (for example, when the organization is out of credits or has reached a spend limit).

    - `BetaManagedAgentsMemoryToolset20261030Params object`

      Gives an agent the memory tools, through which it reads and writes the memory stores attached to its session. An entry with `type` alone enables every memory tool with `always_allow`.

      A thread is offered a memory tool only if its own agent's entry enables it and the session has a `memory_store` resource. A tool that writes also needs a store attached with `read_write` access.

      - `type: "memory_toolset_20261030"`

      - `configs: optional array of BetaManagedAgentsMemoryToolConfigParams or null`

        Per-tool configuration overrides. Null is treated as an empty array.

        - `type: optional BetaManagedAgentsMemoryToolName`

          Optional. Must equal `name`.

          - `"memory_list"`

          - `"memory_read"`

          - `"memory_search"`

          - `"memory_write"`

          - `"memory_str_replace"`

          - `"memory_append"`

          - `"memory_delete"`

        - `name: BetaManagedAgentsMemoryToolName`

          The memory tool this entry configures. At most one entry per tool.

        - `enabled: optional boolean or null`

          Whether this tool is enabled and available to Claude. Overrides the `default_config` setting.

        - `permission_policy: optional BetaManagedAgentsAlwaysAllowPolicy or BetaManagedAgentsAlwaysAskPolicy or BetaManagedAgentsAutoPolicy or null`

          Permission policy for this tool. Overrides the `default_config` setting.

          - `BetaManagedAgentsAlwaysAllowPolicy object`

            Tool calls are automatically approved without user confirmation.

          - `BetaManagedAgentsAlwaysAskPolicy object`

            Tool calls require user confirmation before execution.

          - `BetaManagedAgentsAutoPolicy object`

            The server decides each tool call individually. Using the tool, its input, and the session content so far, it judges whether the call is safe to execute or high-risk, then allows a safe call and denies a high-risk one. If the server cannot reach a judgment, the call evaluates to ask or, for some causes, to deny (for example, when the organization is out of credits or has reached a spend limit).

      - `default_config: optional BetaManagedAgentsAgentToolsetDefaultConfigParams or null`

        Default configuration applied to all tools in this set. Defaults: `enabled` true, `permission_policy` `always_allow`.

- `budget: optional BetaManagedAgentsBudgetLimit or null`

  Enforced spend ceiling for the session. Send an object to replace the budget of a session that was created with one, send `null` to remove it, or omit this field to keep it. A budget cannot be added to a session created without one, and a removed budget cannot be re-added. You can change the budget until the session is terminated.

  An object fails with a 400 error if its `max_list_cost` is at or below the session's consumed list cost, or if the session has used a model that has no list price. `null` skips those two checks, and it changes nothing on a session that has no budget.

  A change restarts the work that the budget stopped, without a new event from the client. In a session that has an `s3_mount` or `s3_object` resource, restarting the work also starts the sandbox if none is running. If the sandbox does not start, the update still succeeds. In such a session, `session.error` events report a failed mount or copy, or a `working_directory` that cannot be created, and can report other causes.

  If the service does not support this field, the request fails with a 400 error that names `budget`, even when the value is `null`, and nothing is saved. Retrying the same request does not help. To make the other changes, send the request again without this field; the session's budget then stays as it was.

  - `type: "limit"`

  - `max_list_cost: BetaMonetaryAmount`

    Maximum list cost the session may accrue. List price is used regardless of any negotiated discount, so the cap takes effect when or before actual charges reach this amount.

    - `amount: string`

      Amount in minor units of the currency, as an integer decimal string with no leading zeros: "2500" is $25.00 and "50" is fifty cents. The value is a string rather than a number so that no floating-point rounding is ever applied.

      maxLength: 19, pattern: ^(0|[1-9]\d*)$

    - `currency: BetaCurrency`

      Uppercase ISO 4217 currency code. Only `USD` is currently supported; the accepted set is closed and grows only when a new currency is priced.

- `metadata: optional map[string] or null`

  Changes to the metadata. Set a key to a string to add or replace it, or to `null` to delete it. Omit this field to keep the metadata as it is. Do not set the whole field to `null`, because that does not clear the metadata: the service either ignores the `null` or fails the request with a 400 error and saves nothing. To clear the metadata, set each key to `null`.

- `title: optional string or null`

  Human-readable session title. Null leaves the title unchanged.

  minLength: 1, maxLength: 500
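
Because an omitted field, `null`, and a value each mean something different for `budget`, a client needs a way to express all three. A minimal sketch of building the request body, assuming USD budgets given as dollar strings; `OMIT`, `usd_to_minor_units`, `build_update_body`, and the sample title are hypothetical names, not part of any SDK:

```python
import json
from decimal import Decimal

# Hypothetical sentinel meaning "leave this field out of the request".
OMIT = object()


def usd_to_minor_units(dollars: str) -> str:
    """Hypothetical helper: convert "25.00" to the integer string "2500"."""
    cents = Decimal(dollars) * 100  # Decimal avoids floating-point rounding
    if cents <= 0 or cents != cents.to_integral_value():
        raise ValueError("amount must be a positive whole number of cents")
    amount = str(int(cents))  # int() drops the fraction and any leading zeros
    if len(amount) > 19:
        raise ValueError("amount exceeds maxLength 19")
    return amount


def build_update_body(budget_usd=OMIT, metadata=OMIT, title=OMIT) -> dict:
    """Hypothetical helper: include only the fields the caller passed."""
    body = {}
    if budget_usd is None:
        body["budget"] = None  # null removes the budget
    elif budget_usd is not OMIT:
        body["budget"] = {
            "type": "limit",
            "max_list_cost": {
                "amount": usd_to_minor_units(budget_usd),
                "currency": "USD",
            },
        }
    if metadata is None:
        # A null metadata field does not clear anything, so reject it early.
        raise ValueError("set each metadata key to None instead")
    if metadata is not OMIT:
        body["metadata"] = metadata
    if title is not OMIT:
        body["title"] = title
    return body


# Hypothetical values: raise the cap to $25.00 and rename the session.
print(json.dumps(build_update_body(budget_usd="25.00", title="Nightly triage")))
```

If the service rejects the request with a 400 error that names `budget`, calling the helper again without `budget_usd` produces a body that carries only the other changes.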
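
The `metadata` field behaves as a per-key patch rather than a full replacement. A minimal sketch that models this locally, assuming keys absent from the patch are left untouched; `apply_metadata_patch`, `clear_all_patch`, and the sample keys are hypothetical:

```python
from typing import Dict, Optional


def apply_metadata_patch(
    current: Dict[str, str], patch: Dict[str, Optional[str]]
) -> Dict[str, str]:
    """Hypothetical local model of how the service applies a metadata patch."""
    result = dict(current)  # assumption: keys not in the patch are kept
    for key, value in patch.items():
        if value is None:
            result.pop(key, None)  # null deletes the key
        else:
            result[key] = value  # a string adds or replaces the key
    return result


def clear_all_patch(current: Dict[str, str]) -> Dict[str, None]:
    """Hypothetical helper: clear metadata by setting every known key to null."""
    return {key: None for key in current}


# Hypothetical metadata: replace "env", delete "ticket", keep "team".
before = {"team": "infra", "env": "staging", "ticket": "open"}
after = apply_metadata_patch(before, {"env": "prod", "ticket": None})
print(after)  # {'team': 'infra', 'env': 'prod'}
```

Clearing the metadata this way requires knowing the current keys before sending the update.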

## Returns
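
Some fields of the returned session object can be null or absent and carry an implied default: a missing `budget` means no budget, and a custom tool with no `permission_policy` means `always_allow`. A minimal sketch of reading them, assuming the response is already parsed from JSON into a dict and the currency is `USD`; the helper names and sample values are hypothetical:

```python
import re
from decimal import Decimal
from typing import Optional

# Pattern documented for the session `id` field.
SESSION_ID = re.compile(r"^sesn_(local_)?01[1-9A-HJ-NP-Za-km-z]{22,}$")


def is_session_id(value: str) -> bool:
    """Hypothetical helper: check the documented pattern and maxLength 64."""
    return len(value) <= 64 and SESSION_ID.fullmatch(value) is not None


def budget_dollars(session: dict) -> Optional[Decimal]:
    """Hypothetical helper: return the cap in dollars, or None if there is none."""
    budget = session.get("budget")  # absent and null both mean no budget
    if budget is None:
        return None
    # Assumption: USD, so the amount is in cents; shift two decimal places.
    return Decimal(budget["max_list_cost"]["amount"]).scaleb(-2)


def custom_tool_policy(tool: dict) -> str:
    """Hypothetical helper: an absent policy on a custom tool means always_allow."""
    policy = tool.get("permission_policy")
    return policy["type"] if policy else "always_allow"


# Hypothetical, abbreviated session object.
session = {
    "id": "sesn_01" + "A" * 22,
    "budget": {
        "type": "limit",
        "max_list_cost": {"amount": "2500", "currency": "USD"},
    },
}
print(is_session_id(session["id"]), budget_dollars(session))  # True 25.00
```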
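
The `web_fetch` tool configuration in the returned object describes its URL sources with `all`, `none`, `only`, and `except` filters. A minimal sketch of interpreting one `client_tool_results` or `server_tool_results` filter on the client side, not the service's own logic; `tool_results_allowed` and the tool names are hypothetical:

```python
from typing import Optional


def tool_results_allowed(source_filter: Optional[dict], tool_name: str) -> bool:
    """Hypothetical helper: may URLs in this tool's results be fetched?"""
    if source_filter is None:
        return True  # null means not set, which allows every tool's results
    kind = source_filter["type"]
    if kind == "all":
        return True
    if kind == "none":
        return False
    # Names are compared exactly, so set membership is case-sensitive.
    names = {ref["name"] for ref in source_filter.get("tools", [])}
    if kind == "only":
        return tool_name in names
    if kind == "except":
        return tool_name not in names
    raise ValueError(f"unknown filter type: {kind}")


# Hypothetical filter that admits results from a single custom tool.
only_lookup = {
    "type": "only",
    "tools": [{"type": "tool_reference", "name": "lookup_docs"}],
}
print(tool_results_allowed(only_lookup, "lookup_docs"))  # True
print(tool_results_allowed(only_lookup, "Lookup_Docs"))  # False
```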

- `BetaManagedAgentsBedrockSession object`

  A Managed Agents `session` on Amazon Bedrock.

  - `type: "session"`

  - `id: string`

    Unique identifier of the session.

    maxLength: 64, pattern: ^sesn_(local_)?01[1-9A-HJ-NP-Za-km-z]{22,}$

  - `agent: BetaManagedAgentsBedrockSessionAgent`

    The session's copy of its agent.

    - `type: "agent"`

    - `id: string`

      Unique identifier of the agent.

    - `description: string or null`

      Description of what the agent does. Null if unset.

    - `mcp_servers: array of BetaManagedAgentsGatewayMCPServer`

      MCP servers the agent connects to.

      - `BetaManagedAgentsAWSAgentCoreGatewayMCPServer object`

        MCP server connection through an Amazon Bedrock AgentCore gateway as returned in API responses.

        - `type: "aws_agentcore_gateway"`

        - `gateway_arn: string`

          ARN of the gateway.

        - `name: string`

          Unique name of this server, referenced by `mcp_toolset` configurations.

    - `model: BetaManagedAgentsModelConfig`

      Model the agent uses.

      - `id: BetaManagedAgentsModel`

        The model that powers the agent.

        See [models](https://docs.anthropic.com/en/docs/models-overview) for additional details and options.

        - `"claude-opus-5-6"`

          Powerful intelligence for coding, knowledge work, and long-running agents

        - `"claude-sonnet-5-6"`

          Efficient model for coding and agents

        - `"claude-fable-5-2"`

          Built for the most ambitious work in coding, enterprise workflows, and the sciences

        - `"claude-haiku-5-5"`

          Fastest model for high-volume, real-time tasks

        - `"claude-sonnet-5-5"`

          Efficient model for coding and agents

        - `"claude-opus-5-5"`

          Powerful intelligence for coding, knowledge work, and long-running agents

        - `"claude-fable-5-1"`

          Frontier intelligence for ambitious tasks across coding, scientific discovery, and enterprise workflows

        - `"claude-sonnet-5"`

          Efficient model for coding and agents

        - `"claude-fable-5"`

          Next generation of intelligence for the hardest knowledge work and coding problems

        - `"claude-opus-5"`

          Powerful intelligence for long-running agents and coding

        - `"claude-opus-4-8"`

          Powerful intelligence for long-running agents and coding

        - `"claude-opus-4-7"`

          Powerful intelligence for long-running agents and coding

        - `"claude-opus-4-6"`

          Powerful intelligence for long-running agents and coding

        - `"claude-sonnet-4-6"`

          Best combination of speed and intelligence

        - `"claude-haiku-4-5"`

        - `"claude-haiku-4-5-20251001"`

        - `"claude-opus-4-5"`

          **Deprecated**: Will reach end-of-life on January 22, 2027. Please migrate to claude-opus-5-5. Visit https://docs.anthropic.com/en/docs/resources/model-deprecations for more information.

          Powerful intelligence for long-running agents and coding

        - `"claude-opus-4-5-20251101"`

          **Deprecated**: Will reach end-of-life on January 22, 2027. Please migrate to claude-opus-5-5. Visit https://docs.anthropic.com/en/docs/resources/model-deprecations for more information.

          Powerful intelligence for long-running agents and coding

        - `string`

      - `effort: optional BetaManagedAgentsEffortLow or BetaManagedAgentsEffortMedium or BetaManagedAgentsEffortHigh or 2 more`

        How hard Claude works on each inference call. One of `low`, `medium`, `high`, `xhigh`, `max`. Always present; resolved to the per-model default at save time when not supplied.

        - `BetaManagedAgentsEffortLow object`

          Low effort. Favors latency over reasoning depth.

          - `type: "low"`

        - `BetaManagedAgentsEffortMedium object`

          Medium effort. Balances latency and reasoning depth.

          - `type: "medium"`

        - `BetaManagedAgentsEffortHigh object`

          High effort. Favors reasoning depth.

          - `type: "high"`

        - `BetaManagedAgentsEffortXHigh object`

          Extra-high effort. Not all models accept this level.

          - `type: "xhigh"`

        - `BetaManagedAgentsEffortMax object`

          Maximum effort. Favors reasoning depth over latency.

          - `type: "max"`

      - `inference_geo: optional string`

        Geographic region for model inference. When unset, requests use the workspace's `default_inference_geo`.

      - `speed: optional "standard" or "fast"`

        Inference speed mode. `fast` provides significantly faster output token generation at premium pricing. Defaults to `standard`. Not all models support `fast`; invalid combinations are rejected at create time.

        - `"standard"`

        - `"fast"`

    - `multiagent: BetaManagedAgentsBedrockSessionMultiagent or null`

      Resolved multiagent orchestration configuration. Null when the agent is single-threaded.

      - `BetaManagedAgentsBedrockSessionMultiagentCoordinator object`

        Resolved coordinator topology with full agent definitions for each roster member.

        - `type: "coordinator"`

        - `agents: array of BetaManagedAgentsBedrockSessionRosterEntry`

          Full `agent` definitions the coordinator may spawn as session threads.

          - `BetaManagedAgentsBedrockSessionThreadAgent object`

            Resolved `agent` definition for a single `session_thread` on Amazon Bedrock. Snapshot of the agent at thread creation time. The multiagent roster is not repeated here; read it from the session's `agent`.

            - `type: "agent"`

            - `id: string`

              Unique identifier of the agent.

            - `description: string or null`

              Description of what the agent does. Null if unset.

            - `mcp_servers: array of BetaManagedAgentsGatewayMCPServer`

              MCP servers the agent connects to.

              - `BetaManagedAgentsAWSAgentCoreGatewayMCPServer object`

                MCP server connection through an Amazon Bedrock AgentCore gateway as returned in API responses.

            - `model: BetaManagedAgentsModelConfig`

              Model the agent uses.

            - `name: string`

              Human-readable name of the agent.

            - `skills: array of BetaManagedAgentsSandboxSkill`

              Folders of skills available to the agent, with `{session_id}` filled in.

              - `BetaManagedAgentsSandboxPathSkill object`

                A folder in the session's sandbox that contains skills, as returned in API responses.

                - `type: "sandbox_path"`

                - `path: string`

                  Absolute path of the folder.

              - `BetaManagedAgentsS3MountSkill object`

                An S3 folder that contains skills, as returned in API responses.

                - `type: "s3_mount"`

                - `mount_path: string`

                  Where the folder is mounted in the sandbox.

                - `region: string`

                  AWS Region of the bucket.

                - `s3_uri: string`

                  The S3 folder, with exactly one trailing `/`. `{session_id}` is returned as written.

            - `system: string or null`

              System prompt. Null if unset.

            - `tools: array of BetaManagedAgentsBedrockAgentTool`

              Tool configurations available to the agent.

              - `BetaManagedAgentsAgentToolset20260401 object`

                - `type: "agent_toolset_20260401"`

                - `configs: array of BetaManagedAgentsAgentToolConfig`

                  - `BetaManagedAgentsBashToolConfig object`

                    Configuration for the bash tool.

                    - `type: "bash"`

                    - `enabled: boolean`

                    - `name: "bash"`

                    - `permission_policy: BetaManagedAgentsAlwaysAllowPolicy or BetaManagedAgentsAlwaysAskPolicy or BetaManagedAgentsAutoPolicy`

                      Permission policy for tool execution.

                      - `BetaManagedAgentsAlwaysAllowPolicy object`

                        Tool calls are automatically approved without user confirmation.

                        - `type: "always_allow"`

                      - `BetaManagedAgentsAlwaysAskPolicy object`

                        Tool calls require user confirmation before execution.

                        - `type: "always_ask"`

                      - `BetaManagedAgentsAutoPolicy object`

                        The server evaluates each tool call individually. From the tool, its input, and the session content so far, it judges whether the call is safe to execute or high-risk: safe calls evaluate to allow, and high-risk calls evaluate to deny. A call the server cannot judge evaluates to ask or, for some causes, to deny (for example, when the organization is out of credits or has reached a spend limit).

                        - `type: "auto"`

                  - `BetaManagedAgentsEditToolConfig object`

                    Configuration for the edit tool.

                    - `type: "edit"`

                    - `enabled: boolean`

                    - `name: "edit"`

                    - `permission_policy: BetaManagedAgentsAlwaysAllowPolicy or BetaManagedAgentsAlwaysAskPolicy or BetaManagedAgentsAutoPolicy`

                      Permission policy for tool execution.

                      - `BetaManagedAgentsAlwaysAllowPolicy object`

                        Tool calls are automatically approved without user confirmation.

                      - `BetaManagedAgentsAlwaysAskPolicy object`

                        Tool calls require user confirmation before execution.

                      - `BetaManagedAgentsAutoPolicy object`

                        The server evaluates each tool call individually. From the tool, its input, and the session content so far, it judges whether the call is safe to execute or high-risk: safe calls evaluate to allow, and high-risk calls evaluate to deny. A call the server cannot judge evaluates to ask or, for some causes, to deny (for example, when the organization is out of credits or has reached a spend limit).

                  - `BetaManagedAgentsReadToolConfig object`

                    Configuration for the read tool.

                    - `type: "read"`

                    - `enabled: boolean`

                    - `name: "read"`

                    - `permission_policy: BetaManagedAgentsAlwaysAllowPolicy or BetaManagedAgentsAlwaysAskPolicy or BetaManagedAgentsAutoPolicy`

                      Permission policy for tool execution.

                      - `BetaManagedAgentsAlwaysAllowPolicy object`

                        Tool calls are automatically approved without user confirmation.

                      - `BetaManagedAgentsAlwaysAskPolicy object`

                        Tool calls require user confirmation before execution.

                      - `BetaManagedAgentsAutoPolicy object`

                        The server evaluates each tool call individually. From the tool, its input, and the session content so far, it judges whether the call is safe to execute or high-risk: safe calls evaluate to allow, and high-risk calls evaluate to deny. A call the server cannot judge evaluates to ask or, for some causes, to deny (for example, when the organization is out of credits or has reached a spend limit).

                  - `BetaManagedAgentsWriteToolConfig object`

                    Configuration for the write tool.

                    - `type: "write"`

                    - `enabled: boolean`

                    - `name: "write"`

                    - `permission_policy: BetaManagedAgentsAlwaysAllowPolicy or BetaManagedAgentsAlwaysAskPolicy or BetaManagedAgentsAutoPolicy`

                      Permission policy for tool execution.

                      - `BetaManagedAgentsAlwaysAllowPolicy object`

                        Tool calls are automatically approved without user confirmation.

                      - `BetaManagedAgentsAlwaysAskPolicy object`

                        Tool calls require user confirmation before execution.

                      - `BetaManagedAgentsAutoPolicy object`

                        The server evaluates each tool call individually. From the tool, its input, and the session content so far, it judges whether the call is safe to execute or high-risk: safe calls evaluate to allow, and high-risk calls evaluate to deny. A call the server cannot judge evaluates to ask or, for some causes, to deny (for example, when the organization is out of credits or has reached a spend limit).

                  - `BetaManagedAgentsGlobToolConfig object`

                    Configuration for the glob tool.

                    - `type: "glob"`

                    - `enabled: boolean`

                    - `name: "glob"`

                    - `permission_policy: BetaManagedAgentsAlwaysAllowPolicy or BetaManagedAgentsAlwaysAskPolicy or BetaManagedAgentsAutoPolicy`

                      Permission policy for tool execution.

                      - `BetaManagedAgentsAlwaysAllowPolicy object`

                        Tool calls are automatically approved without user confirmation.

                      - `BetaManagedAgentsAlwaysAskPolicy object`

                        Tool calls require user confirmation before execution.

                      - `BetaManagedAgentsAutoPolicy object`

                        The server evaluates each tool call individually. From the tool, its input, and the session content so far, it judges whether the call is safe to execute or high-risk: safe calls evaluate to allow, and high-risk calls evaluate to deny. A call the server cannot judge evaluates to ask or, for some causes, to deny (for example, when the organization is out of credits or has reached a spend limit).

                  - `BetaManagedAgentsGrepToolConfig object`

                    Configuration for the grep tool.

                    - `type: "grep"`

                    - `enabled: boolean`

                    - `name: "grep"`

                    - `permission_policy: BetaManagedAgentsAlwaysAllowPolicy or BetaManagedAgentsAlwaysAskPolicy or BetaManagedAgentsAutoPolicy`

                      Permission policy for tool execution.

                      - `BetaManagedAgentsAlwaysAllowPolicy object`

                        Tool calls are automatically approved without user confirmation.

                      - `BetaManagedAgentsAlwaysAskPolicy object`

                        Tool calls require user confirmation before execution.

                      - `BetaManagedAgentsAutoPolicy object`

                        The server evaluates each tool call individually. From the tool, its input, and the session content so far, it judges whether the call is safe to execute or high-risk: safe calls evaluate to allow, and high-risk calls evaluate to deny. A call the server cannot judge evaluates to ask or, for some causes, to deny (for example, when the organization is out of credits or has reached a spend limit).

                  - `BetaManagedAgentsWebFetchToolConfig object`

                    Configuration for the web_fetch tool.

                    - `type: "web_fetch"`

                    - `enabled: boolean`

                    - `name: "web_fetch"`

                    - `permission_policy: BetaManagedAgentsAlwaysAllowPolicy or BetaManagedAgentsAlwaysAskPolicy or BetaManagedAgentsAutoPolicy`

                      Permission policy for tool execution.

                      - `BetaManagedAgentsAlwaysAllowPolicy object`

                        Tool calls are automatically approved without user confirmation.

                      - `BetaManagedAgentsAlwaysAskPolicy object`

                        Tool calls require user confirmation before execution.

                      - `BetaManagedAgentsAutoPolicy object`

                        The server evaluates each tool call individually. From the tool, its input, and the session content so far, it judges whether the call is safe to execute or high-risk: safe calls evaluate to allow, and high-risk calls evaluate to deny. A call the server cannot judge evaluates to ask or, for some causes, to deny (for example, when the organization is out of credits or has reached a spend limit).

                    - `url_sources: BetaManagedAgentsWebFetchURLSources or null`

                      Which sources contribute URLs the tool may fetch, always in the object form. Null when not set, which allows every source.

                      - `client_tool_results: BetaManagedAgentsWebFetchURLSourceToolFilter or null`

                        Which custom tools' results contribute URLs that may be fetched. Null when not set, which allows every custom tool's results.

                        - `BetaManagedAgentsWebFetchURLSourceAll object`

                          Every URL from this source may be fetched. This is the default.

                          - `type: "all"`

                        - `BetaManagedAgentsWebFetchURLSourceNone object`

                          This source contributes no URLs that may be fetched.

                          - `type: "none"`

                        - `BetaManagedAgentsWebFetchURLSourceOnly object`

                          Only the named tools' results contribute URLs that may be fetched.

                          - `type: "only"`

                          - `tools: array of BetaManagedAgentsWebFetchURLSourceToolReference`

                            The tools whose results contribute. Between 1 and 128 entries, each with a unique name. An empty list is rejected; use the `"none"` type to allow no tool's results.

                            - `type: "tool_reference"`

                              Must be "tool_reference".

                            - `name: string`

                              Name of the tool. Matched exactly and case-sensitively.

                              minLength: 1, maxLength: 128

                        - `BetaManagedAgentsWebFetchURLSourceExcept object`

                          Every tool's results contribute URLs that may be fetched, except the named tools' results.

                          - `type: "except"`

                          - `tools: array of BetaManagedAgentsWebFetchURLSourceToolReference`

                            The tools whose results do not contribute. Between 1 and 128 entries, each with a unique name. An empty list is rejected; use the `"all"` type to include every tool's results.

                            - `type: "tool_reference"`

                              Must be "tool_reference".

                            - `name: string`

                              Name of the tool. Matched exactly and case-sensitively.

                              minLength: 1, maxLength: 128

                      - `server_tool_results: BetaManagedAgentsWebFetchURLSourceToolFilter or null`

                        Which of the `web_search` and `web_fetch` tools' results contribute URLs that may be fetched. Null when not set, which allows both.

                      - `user_input: BetaManagedAgentsWebFetchURLSourceUserInput or null`

                        Whether URLs in the text of user messages may be fetched. Null when not set, which allows them.

                        - `BetaManagedAgentsWebFetchURLSourceAll object`

                          Every URL from this source may be fetched. This is the default.

                        - `BetaManagedAgentsWebFetchURLSourceNone object`

                          This source contributes no URLs that may be fetched.

                    - `allowed_domains: optional array of string`

                    - `blocked_domains: optional array of string`

                    - `max_content_tokens: optional number or null`

                      format: int32

                  - `BetaManagedAgentsWebSearchToolConfig object`

                    Configuration for the web_search tool.

                    - `type: "web_search"`

                    - `enabled: boolean`

                    - `name: "web_search"`

                    - `permission_policy: BetaManagedAgentsAlwaysAllowPolicy or BetaManagedAgentsAlwaysAskPolicy or BetaManagedAgentsAutoPolicy`

                      Permission policy for tool execution.

                      - `BetaManagedAgentsAlwaysAllowPolicy object`

                        Tool calls are automatically approved without user confirmation.

                      - `BetaManagedAgentsAlwaysAskPolicy object`

                        Tool calls require user confirmation before execution.

                      - `BetaManagedAgentsAutoPolicy object`

                        The server evaluates each tool call individually. From the tool, its input, and the session content so far, it judges whether the call is safe to execute or high-risk: safe calls evaluate to allow, and high-risk calls evaluate to deny. A call the server cannot judge evaluates to ask or, for some causes, to deny (for example, when the organization is out of credits or has reached a spend limit).

                    - `allowed_domains: optional array of string`

                    - `blocked_domains: optional array of string`

                    - `user_location: optional BetaManagedAgentsUserLocation or null`

                      Approximate user location for search result localization.

                      - `type: "approximate"`

                        Location precision. Only "approximate" is supported.

                      - `city: optional string or null`

                        City name.

                        minLength: 1, maxLength: 255

                      - `country: optional string or null`

                        Two-letter ISO 3166-1 country code, uppercase.

                        pattern: ^[A-Z]{2}$

                      - `region: optional string or null`

                        Region or state name.

                        minLength: 1, maxLength: 255

                      - `timezone: optional string or null`

                        IANA timezone identifier, e.g. "America/Los_Angeles".

                        minLength: 1, maxLength: 255

                - `default_config: BetaManagedAgentsAgentToolsetDefaultConfig`

                  Resolved default configuration for agent tools.

                  - `enabled: boolean`

                  - `permission_policy: BetaManagedAgentsAlwaysAllowPolicy or BetaManagedAgentsAlwaysAskPolicy or BetaManagedAgentsAutoPolicy`

                    Permission policy for tool execution.

                    - `BetaManagedAgentsAlwaysAllowPolicy object`

                      Tool calls are automatically approved without user confirmation.

                    - `BetaManagedAgentsAlwaysAskPolicy object`

                      Tool calls require user confirmation before execution.

                    - `BetaManagedAgentsAutoPolicy object`

                      The server evaluates each tool call individually. From the tool, its input, and the session content so far, it judges whether the call is safe to execute or high-risk: safe calls evaluate to allow, and high-risk calls evaluate to deny. A call the server cannot judge evaluates to ask or, for some causes, to deny (for example, when the organization is out of credits or has reached a spend limit).

              - `BetaManagedAgentsMCPToolset object`

                - `type: "mcp_toolset"`

                - `configs: array of BetaManagedAgentsMCPToolConfig`

                  - `enabled: boolean`

                  - `name: string`

                  - `permission_policy: BetaManagedAgentsAlwaysAllowPolicy or BetaManagedAgentsAlwaysAskPolicy or BetaManagedAgentsAutoPolicy`

                    Permission policy for tool execution.

                    - `BetaManagedAgentsAlwaysAllowPolicy object`

                      Tool calls are automatically approved without user confirmation.

                    - `BetaManagedAgentsAlwaysAskPolicy object`

                      Tool calls require user confirmation before execution.

                    - `BetaManagedAgentsAutoPolicy object`

                      The server evaluates each tool call individually. From the tool, its input, and the session content so far, it judges whether the call is safe to execute or high-risk: safe calls evaluate to allow, and high-risk calls evaluate to deny. A call the server cannot judge evaluates to ask or, for some causes, to deny (for example, when the organization is out of credits or has reached a spend limit).

                - `default_config: BetaManagedAgentsMCPToolsetDefaultConfig`

                  Resolved default configuration for all tools from an MCP server.

                  - `enabled: boolean`

                  - `permission_policy: BetaManagedAgentsAlwaysAllowPolicy or BetaManagedAgentsAlwaysAskPolicy or BetaManagedAgentsAutoPolicy`

                    Permission policy for tool execution.

                    - `BetaManagedAgentsAlwaysAllowPolicy object`

                      Tool calls are automatically approved without user confirmation.

                    - `BetaManagedAgentsAlwaysAskPolicy object`

                      Tool calls require user confirmation before execution.

                    - `BetaManagedAgentsAutoPolicy object`

                      The server evaluates each tool call individually. From the tool, its input, and the session content so far, it judges whether the call is safe to execute or high-risk: safe calls evaluate to allow, and high-risk calls evaluate to deny. A call the server cannot judge evaluates to ask or, for some causes, to deny (for example, when the organization is out of credits or has reached a spend limit).

                - `mcp_server_name: string`

              - `BetaManagedAgentsCustomTool object`

                A custom tool as returned in API responses.

                - `type: "custom"`

                - `description: string`

                - `input_schema: BetaManagedAgentsCustomToolInputSchema`

                  JSON Schema for custom tool input parameters.

                  - `type: "object"`

                  - `properties: optional map[unknown] or null`

                  - `required: optional array of string or null`

                - `name: string`

                - `permission_policy: optional BetaManagedAgentsAlwaysAllowPolicy or BetaManagedAgentsAlwaysAskPolicy or BetaManagedAgentsAutoPolicy`

                  Permission policy for this tool. Can be absent when none was set; an absent policy means `always_allow`.

                  - `BetaManagedAgentsAlwaysAllowPolicy object`

                    Tool calls are automatically approved without user confirmation.

                  - `BetaManagedAgentsAlwaysAskPolicy object`

                    Tool calls require user confirmation before execution.

                  - `BetaManagedAgentsAutoPolicy object`

                    The server evaluates each tool call individually. From the tool, its input, and the session content so far, it judges whether the call is safe to execute or high-risk: safe calls evaluate to allow, and high-risk calls evaluate to deny. A call the server cannot judge evaluates to ask or, for some causes, to deny (for example, when the organization is out of credits or has reached a spend limit).

              - `BetaManagedAgentsMemoryToolset20261030 object`

                The memory toolset of an agent, with every default filled in.

                - `type: "memory_toolset_20261030"`

                - `configs: array of BetaManagedAgentsMemoryToolConfig`

                  The entries the request sent, in the order it sent them. Empty if it sent none.

                  - `type: BetaManagedAgentsMemoryToolName`

                    The same value as `name`.

                    - `"memory_list"`

                    - `"memory_read"`

                    - `"memory_search"`

                    - `"memory_write"`

                    - `"memory_str_replace"`

                    - `"memory_append"`

                    - `"memory_delete"`

                  - `enabled: boolean`

                  - `name: BetaManagedAgentsMemoryToolName`

                    Memory tool identifier. `memory_list`, `memory_read`, and `memory_search` are read tools. `memory_write`, `memory_str_replace`, `memory_append`, and `memory_delete` are write tools.

                  - `permission_policy: BetaManagedAgentsAlwaysAllowPolicy or BetaManagedAgentsAlwaysAskPolicy or BetaManagedAgentsAutoPolicy`

                    Permission policy for tool execution.

                    - `BetaManagedAgentsAlwaysAllowPolicy object`

                      Tool calls are automatically approved without user confirmation.

                    - `BetaManagedAgentsAlwaysAskPolicy object`

                      Tool calls require user confirmation before execution.

                    - `BetaManagedAgentsAutoPolicy object`

                      The server evaluates each tool call individually. From the tool, its input, and the session content so far, it judges whether the call is safe to execute or high-risk: safe calls evaluate to allow, and high-risk calls evaluate to deny. A call the server cannot judge evaluates to ask or, for some causes, to deny (for example, when the organization is out of credits or has reached a spend limit).

                - `default_config: BetaManagedAgentsAgentToolsetDefaultConfig`

                  Resolved default configuration for agent tools.

            - `version: number`

              Version of the agent the snapshot was taken from.

              format: int32

    - `name: string`

      Human-readable name of the agent.

    - `skills: array of BetaManagedAgentsSandboxSkill`

      Folders of skills available to the agent, with `{session_id}` filled in.

      - `BetaManagedAgentsSandboxPathSkill object`

        A folder in the session's sandbox that contains skills, as returned in API responses.

      - `BetaManagedAgentsS3MountSkill object`

        An S3 folder that contains skills, as returned in API responses.

    - `system: string or null`

      System prompt. Null if unset.

    - `tools: array of BetaManagedAgentsBedrockAgentTool`

      Tool configurations available to the agent.

      - `BetaManagedAgentsAgentToolset20260401 object`

      - `BetaManagedAgentsMCPToolset object`

      - `BetaManagedAgentsCustomTool object`

        A custom tool as returned in API responses.

      - `BetaManagedAgentsMemoryToolset20261030 object`

        The memory toolset of an agent, with every default filled in.

    - `version: number`

      Version of the agent the session was created from.

      format: int32

  - `archived_at: string or null`

    When the session was archived. Null if not archived.

    format: date-time

  - `budget: BetaManagedAgentsBudgetLimit or null`

    The session's enforced spend ceiling, or null when no budget is set. The field can also be absent, which likewise means no budget.

    - `type: "limit"`

    - `max_list_cost: BetaMonetaryAmount`

      Maximum list cost the session may accrue. List price is used regardless of any negotiated discount, so the cap takes effect at or before the point where the actual charge reaches this amount.

      - `amount: string`

        Amount in minor units of the currency, as an integer decimal string with no leading zeros: `"2500"` is $25.00 and `"50"` is fifty cents. The value is a string rather than a number so that no floating-point rounding is ever applied.

        maxLength: 19, pattern: ^(0|[1-9]\d*)$

      - `currency: BetaCurrency`

        Uppercase ISO 4217 currency code. `USD` is currently the only supported currency; the accepted set is closed and grows only when a new currency is priced.

  - `created_at: string`

    When the session was created.

    format: date-time

  - `created_by: BetaManagedAgentsCallerIdentity or null`

    The caller that created the session. Null when no creator was recorded.

    - `BetaManagedAgentsPersonActor object`

      A person who signed in through an identity provider.

      - `type: "person_actor"`

      - `issuer: string`

        The person's identity provider.

        maxLength: 512

      - `subject: string`

        The person's subject at that identity provider.

        maxLength: 1024

    - `BetaManagedAgentsRoleActor object`

      An IAM role.

      - `type: "role_actor"`

      - `arn: string`

        The IAM role's ARN.

        maxLength: 768

      - `role_id: string`

        The IAM role's unique ID.

        maxLength: 128

    - `BetaManagedAgentsIAMUserActor object`

      An IAM user.

      - `type: "iam_user_actor"`

      - `arn: string`

        The IAM user's ARN at the time of the request. Renaming the user changes its ARN but not its ID.

        maxLength: 768

      - `iam_user_id: string`

        The IAM user's unique ID.

        maxLength: 128

    - `BetaManagedAgentsRootUserActor object`

      The root user of an AWS account.

      - `type: "root_user_actor"`

      - `arn: string`

        The root user's ARN.

        maxLength: 768

  - `environment_id: string`

    ARN of the sandbox where the session's built-in tools run.

  - `metadata: map[string]`

    Arbitrary key-value metadata.

  - `outcome_evaluations: array of BetaManagedAgentsOutcomeEvaluationResource`

    Per-outcome evaluation state. Amazon Bedrock does not support outcomes, so the list is empty unless the session already holds an outcome evaluation.

    - `type: "outcome_evaluation"`

    - `completed_at: string or null`

      When the outcome reached a terminal result. Null while `pending`/`running`/`evaluating`.

      format: date-time

    - `description: string`

      What the agent should produce.

    - `explanation: string or null`

      Grader's verdict text from the most recent evaluation. For `satisfied`, it explains why the criteria are met; for `needs_revision` (intermediate), what is missing; for `failed`, why the outcome is unrecoverable.

    - `iteration: number`

      0-indexed revision cycle the outcome is currently on.

      format: int32

    - `outcome_id: string`

      Server-generated ID for this outcome (`outc_...`).

    - `result: string`

      Current evaluation state. `pending` before the agent begins work; `running` while producing or revising; `evaluating` while the grader scores; `satisfied`/`max_iterations_reached`/`failed`/`interrupted` are terminal.

  - `resource_arn: string or null`

    ARN of the session itself, not of an IAM role. It never changes. Null for a session that was created without one.

    maxLength: 512

  - `resources: array of BetaManagedAgentsBedrockSessionResource`

    Resources of the session's sandbox. They cannot be changed after the session is created.

    - `BetaManagedAgentsBedrockMemoryStoreResource object`

      A memory store attached to an agent session on Amazon Bedrock. `name` and `description` are copied from the memory store when the session is created.

      - `type: "memory_store"`

      - `id: string`

        Unique identifier of the resource.

        pattern: ^sesrsc_(local_)?01[1-9A-HJ-NP-Za-km-z]{22}$

      - `access: "read_write" or "read_only"`

        Access mode for the store. Defaults to `read_write` when the request did not set it.

        - `"read_write"`

        - `"read_only"`

      - `created_at: string`

        When the resource was created.

        format: date-time

      - `description: string`

        Description of the memory store when the session was created. Empty string when the store has none.

      - `instructions: string or null`

        Per-attachment guidance for the agent on how to use this store. Null if unset.

      - `memory_store_id: string`

        ID of the attached memory store (`memstore_...`).

      - `name: string`

        Display name of the memory store when the session was created.

      - `updated_at: string`

        When the resource was last updated.

        format: date-time

    - `BetaManagedAgentsS3MountResource object`

      An S3 folder mounted into the session's sandbox.

      - `type: "s3_mount"`

      - `id: string`

        Unique identifier of the resource.

        pattern: ^sesrsc_(local_)?01[1-9A-HJ-NP-Za-km-z]{22}$

      - `created_at: string`

        When the resource was created.

        format: date-time

      - `description: string or null`

        What the folder holds. Null if unset.

      - `instructions: string or null`

        How the agent should use the folder. Null if unset.

      - `is_output: boolean`

        Whether the agent writes finished work here.

      - `mount_as: "read_write" or "read_only"`

        The mode the folder is mounted in each time the sandbox starts, as set when the session was created. It does not report the folder's current mode.

        - `"read_write"`

        - `"read_only"`

      - `mount_path: string`

        Where the folder is mounted in the sandbox.

      - `region: string`

        AWS Region of the bucket.

      - `s3_uri: string`

        The S3 folder, with `{session_id}` filled in and exactly one trailing `/`.

      - `updated_at: string`

        When the resource was last updated.

        format: date-time

    - `BetaManagedAgentsS3ObjectResource object`

      One S3 object copied into the session's sandbox.

      - `type: "s3_object"`

      - `id: string`

        Unique identifier of the resource.

        pattern: ^sesrsc_(local_)?01[1-9A-HJ-NP-Za-km-z]{22}$

      - `created_at: string`

        When the resource was created.

        format: date-time

      - `description: string or null`

        What the file holds. Null if unset.

      - `instructions: string or null`

        How the agent should use the file. Null if unset.

      - `mount_path: string`

        Full path of the copied file in the sandbox.

      - `region: string`

        AWS Region of the bucket.

      - `s3_uri: string`

        The S3 object, with `{session_id}` filled in.

      - `updated_at: string`

        When the resource was last updated.

        format: date-time

    - `BetaManagedAgentsSandboxPathResource object`

      A folder or file that the session's sandbox already holds.

      - `type: "sandbox_path"`

      - `id: string`

        Unique identifier of the resource.

        pattern: ^sesrsc_(local_)?01[1-9A-HJ-NP-Za-km-z]{22}$

      - `created_at: string`

        When the resource was created.

        format: date-time

      - `description: string or null`

        What the path holds. Null if unset.

      - `instructions: string or null`

        How the agent should use the path. Null if unset.

      - `is_output: boolean`

        Whether the agent writes finished work here.

      - `path: string`

        Absolute path of the folder or file.

      - `updated_at: string`

        When the resource was last updated.

        format: date-time

  - `stats: BetaManagedAgentsSessionStats`

    Timing statistics for the session.

    - `active_seconds: optional number`

      Cumulative time in seconds spent in `running` status, summed over each thread's own active time. Excludes idle time.

      format: double

    - `duration_seconds: optional number`

      Elapsed time in seconds since the session was created. For terminated sessions, the value is frozen at the final update.

      format: double

  - `status: "rescheduling" or "running" or "idle" or "terminated"`

    Current status of the session.

    - `"rescheduling"`

      A transient error occurred and the session is retrying automatically.

    - `"running"`

      Agent is actively executing.

    - `"idle"`

      Agent is waiting for input, including user messages or tool confirmations. Sessions start in `idle`.

    - `"terminated"`

      Session has ended, either because it completed or because of an error.

  - `title: string or null`

    Human-readable session title. Null until set.

  - `updated_at: string`

    When the session was last updated.

    format: date-time

  - `usage: BetaManagedAgentsSessionUsage`

    Cumulative usage for the session: tokens, active time, list cost, and server-executed tool requests.

    - `active_seconds: optional number`

      Cumulative time in seconds during which the session had at least one thread in `running` status. Overlapping activity from concurrent threads is counted once, unlike `stats.active_seconds`, which sums each thread's own active time. The session's runtime cost is priced on this duration.

      format: double

    - `cache_creation: optional BetaManagedAgentsCacheCreationUsage`

      Tokens used to create prompt cache entries, broken down by cache TTL.

      - `ephemeral_1h_input_tokens: optional number`

        Tokens used to create 1-hour ephemeral cache entries.

        format: int64

      - `ephemeral_5m_input_tokens: optional number`

        Tokens used to create 5-minute ephemeral cache entries.

        format: int64

    - `cache_read_input_tokens: optional number`

      Total tokens read from prompt cache.

      format: int64

    - `input_tokens: optional number`

      Total input tokens consumed across all turns.

      format: int64

    - `list_cost: optional BetaMonetaryAmount or null`

      Cumulative list cost of the session across all turns, priced at public list rates. Absent until cost tracking is available for the session.

    - `output_tokens: optional number`

      Total output tokens generated across all turns.

      format: int64

    - `server_tool_use: optional BetaManagedAgentsServerToolUsage or null`

      Cumulative server-executed tool usage across all turns. Absent until server-tool tracking is available for the session.

      - `web_fetch_requests: optional number`

        Number of server-executed web fetch requests.

        format: int32

      - `web_search_requests: optional number`

        Number of server-executed web search requests.

        format: int32

  - `working_directory: string`

    Absolute path in the sandbox where the session's built-in tools start.

  - `execution_identity: optional BetaManagedAgentsBedrockExecutionIdentity or null`

    The IAM role the session runs as, given as an object: `{"type": "aws_role", "role_arn": "<role ARN>"}`. The role is set when the session is created and does not change. It is not the execution role of the sandbox that `environment_id` names. This field is null only for a session that was stored with no role; no request can create such a session.

    - `BetaManagedAgentsAWSRoleExecutionIdentity object`

      An AWS IAM role principal as returned in API responses.

      - `type: "aws_role"`

      - `role_arn: string`

        The IAM role's ARN.
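
The difference between `stats.active_seconds` and `usage.active_seconds` comes down to summing time intervals versus merging them. The sketch below illustrates that distinction and is not the server's implementation. The functions `sum_active` and `union_active`, and the input format (one `start end` pair of non-negative whole seconds per line), are hypothetical.

```bash
# Hypothetical input: one "start end" running interval per line, in whole seconds.

# Like stats.active_seconds: add up every interval, overlap included.
sum_active() {
  total=0
  while read -r start end; do
    total=$((total + end - start))
  done
  echo "$total"
}

# Like usage.active_seconds: count overlapping time only once.
union_active() {
  sort -n | {
    total=0
    covered=0  # end of the time already counted
    while read -r start end; do
      # Skip the part of this interval that was already counted.
      if [ "$start" -lt "$covered" ]; then start=$covered; fi
      if [ "$end" -gt "$start" ]; then
        total=$((total + end - start))
        covered=$end
      fi
    done
    echo "$total"
  }
}

# Two made-up threads that overlap for 30 seconds.
printf '0 60\n30 90\n' | sum_active    # 120
printf '0 60\n30 90\n' | union_active  # 90
```

The two figures agree when threads never overlap, and the merged figure is never larger than the summed one.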
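
A client that reads `outcome_evaluations` may need to tell terminal `result` values from in-progress ones. A minimal sketch follows; the function name `outcome_is_terminal` is hypothetical, and treating unrecognized values as non-terminal is an assumption.

```bash
# Hypothetical helper: succeeds (exit status 0) when an outcome result is terminal.
outcome_is_terminal() {
  case $1 in
    satisfied|max_iterations_reached|failed|interrupted) return 0 ;;
    # Assumption: anything else (pending, running, evaluating, unknown) is not terminal.
    *) return 1 ;;
  esac
}

for result in evaluating satisfied; do
  if outcome_is_terminal "$result"; then
    echo "$result: terminal"
  else
    echo "$result: in progress"
  fi
done
```

Because `result` is typed as a plain string, a non-null `completed_at` can serve as a second signal that the outcome has finished.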

## Example

```bash
# Set the session title. -d makes this a POST; --aws-sigv4 signs it with the AWS credentials.
curl "https://bedrock.$AWS_REGION.amazonaws.com/anthropic/v1/sessions/$SESSION_ID" \
    -H 'Content-Type: application/json' \
    -H 'anthropic-version: 2026-10-21' \
    -H 'anthropic-beta: managed-agents-2026-04-01' \
    --aws-sigv4 "aws:amz:$AWS_REGION:bedrock" \
    --user "$AWS_ACCESS_KEY_ID:$AWS_SECRET_ACCESS_KEY" \
    -H "x-amz-security-token: $AWS_SESSION_TOKEN" \
    -d '{
          "title": "Claim 2291"
        }'
```
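
The `x-amz-security-token` header carries the session token that comes with temporary AWS credentials. As a sketch, the request above can be wrapped so the header is sent only when `AWS_SESSION_TOKEN` is set. The function name `update_session` is hypothetical, and the sketch assumes a `curl` build that supports `--aws-sigv4`.

```bash
# Hypothetical wrapper. Usage: update_session SESSION_ID JSON_BODY
update_session() {
  session_id=$1
  body=$2

  # Collect the arguments that every request needs.
  set -- \
    -H 'Content-Type: application/json' \
    -H 'anthropic-version: 2026-10-21' \
    -H 'anthropic-beta: managed-agents-2026-04-01' \
    --aws-sigv4 "aws:amz:$AWS_REGION:bedrock" \
    --user "$AWS_ACCESS_KEY_ID:$AWS_SECRET_ACCESS_KEY"

  # Add the token header only when a session token is present.
  if [ -n "${AWS_SESSION_TOKEN:-}" ]; then
    set -- "$@" -H "x-amz-security-token: $AWS_SESSION_TOKEN"
  fi

  curl "https://bedrock.$AWS_REGION.amazonaws.com/anthropic/v1/sessions/$session_id" \
    "$@" -d "$body"
}
```

With the credentials exported, `update_session "$SESSION_ID" '{"title": "Claim 2291"}'` sends the same update.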

### Response (200)

```json
{
  "id": "sesn_011CZkZAtmR3yMPDzynEDxu7",
  "agent": {
    "id": "agent_011CZkYpogX7uDKUyvBTophP",
    "description": "A general-purpose starter agent.",
    "mcp_servers": [],
    "model": {
      "id": "us.anthropic.claude-sonnet-5-5",
      "effort": {
        "type": "low"
      },
      "inference_geo": "inference_geo",
      "speed": "standard"
    },
    "multiagent": null,
    "name": "My First Agent",
    "skills": [
      {
        "path": "/opt/company-skills",
        "type": "sandbox_path"
      }
    ],
    "system": "You are a general-purpose agent that can research, write code, run commands, and use connected tools to complete the user's task end to end.",
    "tools": [
      {
        "configs": [],
        "default_config": {
          "enabled": true,
          "permission_policy": {
            "type": "always_ask"
          }
        },
        "type": "agent_toolset_20260401"
      }
    ],
    "type": "agent",
    "version": 1
  },
  "archived_at": null,
  "budget": null,
  "created_at": "2026-03-15T10:00:00Z",
  "created_by": {
    "arn": "arn:aws:iam::111122223333:role/ExampleRole",
    "role_id": "AROAEXAMPLEID",
    "type": "role_actor"
  },
  "environment_id": "arn:aws:bedrock-agentcore:us-east-1:111122223333:runtime/example-sandbox-a1b2c3d4e5",
  "metadata": {
    "foo": "bar"
  },
  "outcome_evaluations": [],
  "resource_arn": null,
  "resources": [
    {
      "id": "sesrsc_011CZkZB2nPq8yVxKdE4wQ1b",
      "created_at": "2026-03-15T10:00:00Z",
      "description": "The finished claim report",
      "instructions": null,
      "is_output": true,
      "mount_as": "read_write",
      "mount_path": "/mnt/outputs",
      "region": "us-east-1",
      "s3_uri": "s3://acme-agents/outputs/sesn_011CZkZAtmR3yMPDzynEDxu7/",
      "type": "s3_mount",
      "updated_at": "2026-03-15T10:00:00Z"
    }
  ],
  "stats": {
    "active_seconds": 0,
    "duration_seconds": 0
  },
  "status": "idle",
  "title": "Claim 2291",
  "type": "session",
  "updated_at": "2026-03-15T10:00:00Z",
  "usage": {
    "active_seconds": 0,
    "cache_creation": {
      "ephemeral_1h_input_tokens": 0,
      "ephemeral_5m_input_tokens": 0
    },
    "cache_read_input_tokens": 0,
    "input_tokens": 0,
    "list_cost": {
      "amount": "2500",
      "currency": "USD"
    },
    "output_tokens": 0,
    "server_tool_use": {
      "web_fetch_requests": 0,
      "web_search_requests": 3
    }
  },
  "working_directory": "/mnt/workspace",
  "execution_identity": {
    "role_arn": "arn:aws:iam::111122223333:role/ExampleRole",
    "type": "aws_role"
  }
}
```
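
Monetary values such as `usage.list_cost.amount` and `budget.max_list_cost.amount` are integer strings in minor units. The sketch below formats and compares them with string operations only, so no rounding occurs. The helpers `format_usd` and `amount_at_least` are hypothetical and assume `USD` amounts that match the documented pattern (digits only, no leading zeros).

```bash
# Hypothetical helper: print a minor-unit USD amount as dollars and cents.
format_usd() {
  amount=$1
  # Left-pad to three digits so there is always a dollar digit.
  while [ ${#amount} -lt 3 ]; do amount="0$amount"; done
  dollars=${amount%??}          # everything except the last two digits
  cents=${amount#"$dollars"}    # the last two digits
  printf '$%s.%s\n' "$dollars" "$cents"
}

# Hypothetical helper: succeeds when amount $1 >= amount $2.
# Assumes no leading zeros, so a longer string is a larger number.
amount_at_least() {
  if [ ${#1} -ne ${#2} ]; then
    [ ${#1} -gt ${#2} ]
  else
    [ "$1" = "$2" ] || [ "$1" \> "$2" ]
  fi
}

format_usd 2500  # $25.00
format_usd 50    # $0.50
```

String comparison is used because a 19-digit amount can exceed the largest signed 64-bit integer (9223372036854775807), which would overflow 64-bit shell arithmetic.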
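
Every entry in `resources` uses the same `id` pattern, so a client can check the shape of an ID locally. A minimal sketch using the documented pattern follows; the function name `is_resource_id` is hypothetical, and a match says nothing about whether the resource exists.

```bash
# Hypothetical helper: succeeds when $1 matches the documented resource ID pattern.
# LC_ALL=C keeps the character ranges byte-wise; the class excludes 0, I, O, and l.
is_resource_id() {
  printf '%s\n' "$1" |
    LC_ALL=C grep -Eq '^sesrsc_(local_)?01[1-9A-HJ-NP-Za-km-z]{22}$'
}

# The resource ID from the response above.
if is_resource_id sesrsc_011CZkZB2nPq8yVxKdE4wQ1b; then
  echo "well-formed"
fi
```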