---
title: Update Session
url: https://platform.claude.com/docs/en/api/beta/sessions/update
---

# Update Session

See the [Amazon Bedrock version](/docs/en/api/http/beta/bedrock/sessions/update.md) of this page.

**POST** `/v1/sessions/{session_id}`

Updates a session's title, metadata, budget, or agent tool and MCP server configuration.

## Path parameters

- `session_id: string`

## Headers

- `"anthropic-version": optional string`

  The version of the Claude API you want to use.

  Read more about [versioning and our version history](https://platform.claude.com/docs/en/api/versioning?sdk=http).

- `"anthropic-beta": optional array of AnthropicBeta`

  This endpoint is in beta: requests must send `managed-agents-2026-04-01` in this header.

  - `string`

  - `"computer-use-2024-10-22"`

  - `"computer-use-2025-01-24"`

  - `"output-128k-2025-02-19"`

  - `"mcp-client-2025-04-04"`

  - `"mcp-client-2025-11-20"`

  - `"dev-full-thinking-2025-05-14"`

  - `"interleaved-thinking-2025-05-14"`

  - `"code-execution-2025-05-22"`

  - `"context-1m-2025-08-07"`

  - `"context-management-2025-06-27"`

  - `"model-context-window-exceeded-2025-08-26"`

  - `"fast-mode-2026-02-01"`

  - `"output-300k-2026-03-24"`

  - `"user-profiles-2026-03-24"`

  - `"user-profiles-2026-08-18"`

  - `"user-profiles-2026-09-04"`

  - `"advisor-tool-2026-03-01"`

  - `"managed-agents-2026-04-01"`

  - `"dreaming-2026-04-21"`

  - `"thinking-token-count-2026-05-13"`

  - `"server-side-fallback-2026-06-01"`

  - `"server-side-fallback-2026-07-01"`

  - `"fallback-credit-2026-06-01"`

  - `"fallback-credit-2026-07-01"`

  - `"agent-memory-2026-07-22"`

  - `"mid-conversation-tool-changes-2026-07-01"`

  - `"compact-2026-01-12"`

  - `"computer-use-2025-11-24"`

  - `"mcp-tunnels-2026-06-22"`

  - `"structured-outputs-2025-11-13"`

  - `"task-budgets-2026-03-13"`

  - `"thinking-display-updates-2026-08-18"`

  - `"mid-conversation-output-config-2026-07-01"`

  - `"thinking-binding-controls-2026-08-01"`

  - `"mid-conversation-system-clear-at-2026-08-21"`

  - `"compact-2026-09-04"`

  - `"inline-tools-2026-09-15"`

  - `"mcp-client-2026-09-15"`

  - `"ce-plugins-2026-09-01"`

  - `"spend-limit-reads-2026-09-26"`

  - `"telemetry-destinations-2026-08-11"`

  - `"webhooks-2026-10-07"`

  - `"admin-user-sign-out-2026-10-08"`

  - `"message-threads-2026-08-12"`

  - `"analytics-usage-cost-2026-08-24"`

  - `"experimental-claude-tag-2026-10-21"`

  - `"admin-ip-allowlist-2026-10-22"`

  - `"ce-claude-code-managed-settings-2026-10-06"`

  - `"ce-connectors-2026-09-16"`

  - `"ce-project-tags-2026-10-09"`

  - `"efs-2026-10-01"`

  - `"google-managed-data-controls-2026-09-01"`

  - `"mcp-client-2026-11-21"`

  - `"platform-efs-attestation-2026-11-05"`

  - `"resumption-2026-10-08"`

  - `"thinking-display-titles-2026-12-01"`

  - `"user-profiles-billing-2026-10-01"`

- `"anthropic-workspace-id": optional string`

  Optional header to select the Workspace for this request. The value is a Workspace ID (for example, `wrkspc_011CZkZaBF1tNoB5wlCeusgy`).

  Only needed for credentials that can act on more than one Workspace. A credential that belongs to a specific Workspace may omit it; if sent, it must match that Workspace.
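
The path and headers above can be combined into a request. This is a minimal sketch using only the Python standard library. `build_update_request` and the example session ID and key are hypothetical.

```python
import json
from typing import Optional
from urllib.parse import quote
from urllib.request import Request

BASE_URL = "https://api.anthropic.com"
API_VERSION = "2026-10-21"


def build_update_request(
    session_id: str, body: dict, api_key: str, workspace_id: Optional[str] = None
) -> Request:
    """Hypothetical helper: builds (but does not send) the POST request."""
    headers = {
        "content-type": "application/json",
        "x-api-key": api_key,
        "anthropic-version": API_VERSION,
        "anthropic-beta": "managed-agents-2026-04-01",  # Required for this endpoint.
    }
    # Only needed for credentials that can act on more than one Workspace.
    if workspace_id is not None:
        headers["anthropic-workspace-id"] = workspace_id
    # Percent-encode the ID so it stays a single path segment.
    url = f"{BASE_URL}/v1/sessions/{quote(session_id, safe='')}"
    data = json.dumps(body).encode("utf-8")
    return Request(url, data=data, headers=headers, method="POST")


# Hypothetical session ID and API key.
request = build_update_request("example-session-id", {"title": "Nightly run"}, "example-key")
```

Passing the result to `urllib.request.urlopen` would send it.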

## Body parameters

- `agent: optional BetaManagedAgentsSessionAgentUpdate`

  Agent configuration update. Only `tools` and `mcp_servers` can be updated mid-session. Valid only for sessions created from an agent or deployment reference, and the session must not be running.

  - `mcp_servers: optional array of BetaManagedAgentsURLMCPServerParams`

    Replacement MCP server list. Full replacement: the provided array becomes the new value. Send an empty array to clear; omit to preserve.

    - `type: "url"`

    - `name: string`

      Unique name for this server, referenced by `mcp_toolset` configurations. 1-255 characters.

      minLength: 1, maxLength: 255

    - `url: string`

      Endpoint URL for the MCP server.

      maxLength: 2048

  - `tools: optional array of BetaManagedAgentsAgentToolset20260401Params or BetaManagedAgentsMCPToolsetParams or BetaManagedAgentsCustomToolParams`

    Replacement tool list. Full replacement: the provided array becomes the new value. Send an empty array to clear; omit to preserve.

    - `BetaManagedAgentsAgentToolset20260401Params object`

      Configuration for built-in agent tools. Use this to enable or disable groups of tools available to the agent.

      - `type: "agent_toolset_20260401"`

      - `configs: optional array of BetaManagedAgentsAgentToolConfigParams`

        Per-tool configuration overrides.

        - `BetaManagedAgentsBashToolConfigParams object`

          Configuration override for the bash tool.

          - `type: optional "bash"`

          - `name: "bash"`

            Must be "bash".

          - `enabled: optional boolean or null`

            Whether this tool is enabled and available to Claude. Overrides the `default_config` setting.

          - `permission_policy: optional BetaManagedAgentsAlwaysAllowPolicy or BetaManagedAgentsAlwaysAskPolicy or BetaManagedAgentsAutoPolicy or null`

            Permission policy for this tool. Controls whether tool calls are auto-approved or require confirmation.

            - `BetaManagedAgentsAlwaysAllowPolicy object`

              Tool calls are automatically approved without user confirmation.

              - `type: "always_allow"`

            - `BetaManagedAgentsAlwaysAskPolicy object`

              Tool calls require user confirmation before execution.

              - `type: "always_ask"`

            - `BetaManagedAgentsAutoPolicy object`

              The server decides each tool call individually. Based on the tool, its input, and the session content so far, it allows a call it judges safe and denies a call it judges high-risk. If the server cannot reach a judgment, the call evaluates to ask, or to deny for some causes, such as when the organization is out of credits or has reached a spend limit.

              - `type: "auto"`

        - `BetaManagedAgentsEditToolConfigParams object`

          Configuration override for the edit tool.

          - `type: optional "edit"`

          - `name: "edit"`

            Must be "edit".

          - `enabled: optional boolean or null`

            Whether this tool is enabled and available to Claude. Overrides the `default_config` setting.

          - `permission_policy: optional BetaManagedAgentsAlwaysAllowPolicy or BetaManagedAgentsAlwaysAskPolicy or BetaManagedAgentsAutoPolicy or null`

            Permission policy for this tool. Controls whether tool calls are auto-approved or require confirmation.

            - `BetaManagedAgentsAlwaysAllowPolicy object`

              Tool calls are automatically approved without user confirmation.

            - `BetaManagedAgentsAlwaysAskPolicy object`

              Tool calls require user confirmation before execution.

            - `BetaManagedAgentsAutoPolicy object`

              The server decides each tool call individually. Based on the tool, its input, and the session content so far, it allows a call it judges safe and denies a call it judges high-risk. If the server cannot reach a judgment, the call evaluates to ask, or to deny for some causes, such as when the organization is out of credits or has reached a spend limit.

        - `BetaManagedAgentsReadToolConfigParams object`

          Configuration override for the read tool.

          - `type: optional "read"`

          - `name: "read"`

            Must be "read".

          - `enabled: optional boolean or null`

            Whether this tool is enabled and available to Claude. Overrides the `default_config` setting.

          - `permission_policy: optional BetaManagedAgentsAlwaysAllowPolicy or BetaManagedAgentsAlwaysAskPolicy or BetaManagedAgentsAutoPolicy or null`

            Permission policy for this tool. Controls whether tool calls are auto-approved or require confirmation.

            - `BetaManagedAgentsAlwaysAllowPolicy object`

              Tool calls are automatically approved without user confirmation.

            - `BetaManagedAgentsAlwaysAskPolicy object`

              Tool calls require user confirmation before execution.

            - `BetaManagedAgentsAutoPolicy object`

              The server decides each tool call individually. Based on the tool, its input, and the session content so far, it allows a call it judges safe and denies a call it judges high-risk. If the server cannot reach a judgment, the call evaluates to ask, or to deny for some causes, such as when the organization is out of credits or has reached a spend limit.

        - `BetaManagedAgentsWriteToolConfigParams object`

          Configuration override for the write tool.

          - `type: optional "write"`

          - `name: "write"`

            Must be "write".

          - `enabled: optional boolean or null`

            Whether this tool is enabled and available to Claude. Overrides the `default_config` setting.

          - `permission_policy: optional BetaManagedAgentsAlwaysAllowPolicy or BetaManagedAgentsAlwaysAskPolicy or BetaManagedAgentsAutoPolicy or null`

            Permission policy for this tool. Controls whether tool calls are auto-approved or require confirmation.

            - `BetaManagedAgentsAlwaysAllowPolicy object`

              Tool calls are automatically approved without user confirmation.

            - `BetaManagedAgentsAlwaysAskPolicy object`

              Tool calls require user confirmation before execution.

            - `BetaManagedAgentsAutoPolicy object`

              The server decides each tool call individually. Based on the tool, its input, and the session content so far, it allows a call it judges safe and denies a call it judges high-risk. If the server cannot reach a judgment, the call evaluates to ask, or to deny for some causes, such as when the organization is out of credits or has reached a spend limit.

        - `BetaManagedAgentsGlobToolConfigParams object`

          Configuration override for the glob tool.

          - `type: optional "glob"`

          - `name: "glob"`

            Must be "glob".

          - `enabled: optional boolean or null`

            Whether this tool is enabled and available to Claude. Overrides the `default_config` setting.

          - `permission_policy: optional BetaManagedAgentsAlwaysAllowPolicy or BetaManagedAgentsAlwaysAskPolicy or BetaManagedAgentsAutoPolicy or null`

            Permission policy for this tool. Controls whether tool calls are auto-approved or require confirmation.

            - `BetaManagedAgentsAlwaysAllowPolicy object`

              Tool calls are automatically approved without user confirmation.

            - `BetaManagedAgentsAlwaysAskPolicy object`

              Tool calls require user confirmation before execution.

            - `BetaManagedAgentsAutoPolicy object`

              The server decides each tool call individually. Based on the tool, its input, and the session content so far, it allows a call it judges safe and denies a call it judges high-risk. If the server cannot reach a judgment, the call evaluates to ask, or to deny for some causes, such as when the organization is out of credits or has reached a spend limit.

        - `BetaManagedAgentsGrepToolConfigParams object`

          Configuration override for the grep tool.

          - `type: optional "grep"`

          - `name: "grep"`

            Must be "grep".

          - `enabled: optional boolean or null`

            Whether this tool is enabled and available to Claude. Overrides the `default_config` setting.

          - `permission_policy: optional BetaManagedAgentsAlwaysAllowPolicy or BetaManagedAgentsAlwaysAskPolicy or BetaManagedAgentsAutoPolicy or null`

            Permission policy for this tool. Controls whether tool calls are auto-approved or require confirmation.

            - `BetaManagedAgentsAlwaysAllowPolicy object`

              Tool calls are automatically approved without user confirmation.

            - `BetaManagedAgentsAlwaysAskPolicy object`

              Tool calls require user confirmation before execution.

            - `BetaManagedAgentsAutoPolicy object`

              The server decides each tool call individually. Based on the tool, its input, and the session content so far, it allows a call it judges safe and denies a call it judges high-risk. If the server cannot reach a judgment, the call evaluates to ask, or to deny for some causes, such as when the organization is out of credits or has reached a spend limit.

        - `BetaManagedAgentsWebFetchToolConfigParams object`

          Configuration override for the `web_fetch` tool.

          - `type: optional "web_fetch"`

          - `name: "web_fetch"`

            Must be "web_fetch".

          - `allowed_domains: optional array of string`

            Only fetch URLs whose host is one of these domains or a subdomain of one. Each entry is a plain hostname like "docs.example.com" (no scheme, port, or path). At most 64 entries; an empty list is rejected (omit the field instead). Cannot be combined with `blocked_domains`.

          - `blocked_domains: optional array of string`

            Never fetch URLs whose host is one of these domains or a subdomain of one. Each entry is a plain hostname like "ads.example.com" (no scheme, port, or path). At most 64 entries; an empty list is rejected (omit the field instead). Cannot be combined with `allowed_domains`.

          - `enabled: optional boolean or null`

            Whether this tool is enabled and available to Claude. Overrides the `default_config` setting.

          - `max_content_tokens: optional number or null`

            Maximum number of tokens of fetched text content to include in context per call. Does not apply to binary content such as PDFs.

            format: int32

          - `permission_policy: optional BetaManagedAgentsAlwaysAllowPolicy or BetaManagedAgentsAlwaysAskPolicy or BetaManagedAgentsAutoPolicy or null`

            Permission policy for this tool. Controls whether tool calls are auto-approved or require confirmation.

            - `BetaManagedAgentsAlwaysAllowPolicy object`

              Tool calls are automatically approved without user confirmation.

            - `BetaManagedAgentsAlwaysAskPolicy object`

              Tool calls require user confirmation before execution.

            - `BetaManagedAgentsAutoPolicy object`

              The server decides each tool call individually. Based on the tool, its input, and the session content so far, it allows a call it judges safe and denies a call it judges high-risk. If the server cannot reach a judgment, the call evaluates to ask, or to deny for some causes, such as when the organization is out of credits or has reached a spend limit.

          - `url_sources: optional BetaManagedAgentsWebFetchURLSourcesParams or null`

            Which sources contribute URLs the tool may fetch. Omit to allow every source.

            - `client_tool_results: optional BetaManagedAgentsWebFetchURLSourceToolFilterParams or null`

              Which custom tools' results contribute URLs that may be fetched: "all" (the default), "none", or an `only` or `except` list of tool names. Each name in a list must be a custom tool in the same `tools` array.

              - `BetaManagedAgentsWebFetchURLSourceShorthand = "all" or "none"`

                String form of a `url_sources` value that has no field other than its type: "all" means `{"type": "all"}` and "none" means `{"type": "none"}`.

                - `"all"`

                - `"none"`

              - `BetaManagedAgentsWebFetchURLSourceToolFilter = BetaManagedAgentsWebFetchURLSourceAll or BetaManagedAgentsWebFetchURLSourceNone or BetaManagedAgentsWebFetchURLSourceOnly or BetaManagedAgentsWebFetchURLSourceExcept`

                Which tools' results contribute URLs that may be fetched.

                - `BetaManagedAgentsWebFetchURLSourceAll object`

                  Every URL from this source may be fetched. This is the default.

                  - `type: "all"`

                - `BetaManagedAgentsWebFetchURLSourceNone object`

                  This source contributes no URLs that may be fetched.

                  - `type: "none"`

                - `BetaManagedAgentsWebFetchURLSourceOnly object`

                  Only the named tools' results contribute URLs that may be fetched.

                  - `type: "only"`

                  - `tools: array of BetaManagedAgentsWebFetchURLSourceToolReference`

                    The tools whose results contribute. Between 1 and 128 entries, each with a different name. An empty list is rejected; use "none" to exclude every tool's results.

                    - `type: "tool_reference"`

                      Must be "tool_reference".

                    - `name: string`

                      Name of the tool. Matching is exact and case-sensitive.

                      minLength: 1, maxLength: 128

                - `BetaManagedAgentsWebFetchURLSourceExcept object`

                  Every tool's results contribute URLs that may be fetched, except the named tools' results.

                  - `type: "except"`

                  - `tools: array of BetaManagedAgentsWebFetchURLSourceToolReference`

                    The tools whose results do not contribute. Between 1 and 128 entries, each with a different name. An empty list is rejected; use "all" to include every tool's results.

                    - `type: "tool_reference"`

                      Must be "tool_reference".

                    - `name: string`

                      Name of the tool. Matching is exact and case-sensitive.

                      minLength: 1, maxLength: 128

            - `server_tool_results: optional BetaManagedAgentsWebFetchURLSourceToolFilterParams or null`

              Which of the `web_search` and `web_fetch` tools' results contribute URLs that may be fetched: "all" (the default), "none", or an `only` or `except` list of tool names. Each name in a list must be "web_search" or "web_fetch".

            - `user_input: optional BetaManagedAgentsWebFetchURLSourceUserInputParams or null`

              Whether URLs in the text of user messages may be fetched: "all" (the default) or "none".

              - `BetaManagedAgentsWebFetchURLSourceShorthand = "all" or "none"`

                String form of a `url_sources` value that has no field other than its type: "all" means `{"type": "all"}` and "none" means `{"type": "none"}`.

              - `BetaManagedAgentsWebFetchURLSourceUserInput = BetaManagedAgentsWebFetchURLSourceAll or BetaManagedAgentsWebFetchURLSourceNone`

                Whether URLs in the text of user messages may be fetched.

                - `BetaManagedAgentsWebFetchURLSourceAll object`

                  Every URL from this source may be fetched. This is the default.

                - `BetaManagedAgentsWebFetchURLSourceNone object`

                  This source contributes no URLs that may be fetched.

        - `BetaManagedAgentsWebSearchToolConfigParams object`

          Configuration override for the `web_search` tool.

          - `type: optional "web_search"`

          - `name: "web_search"`

            Must be "web_search".

          - `allowed_domains: optional array of string`

            Only return search results whose host is one of these domains or a subdomain of one. Each entry is a plain hostname like "docs.example.com" (no scheme or port; an optional path suffix is accepted). At most 64 entries; an empty list is rejected (omit the field instead). Cannot be combined with `blocked_domains`.

          - `blocked_domains: optional array of string`

            Never return search results whose host is one of these domains or a subdomain of one. Each entry is a plain hostname like "ads.example.com" (no scheme or port; an optional path suffix is accepted). At most 64 entries; an empty list is rejected (omit the field instead). Cannot be combined with `allowed_domains`.

          - `enabled: optional boolean or null`

            Whether this tool is enabled and available to Claude. Overrides the `default_config` setting.

          - `permission_policy: optional BetaManagedAgentsAlwaysAllowPolicy or BetaManagedAgentsAlwaysAskPolicy or BetaManagedAgentsAutoPolicy or null`

            Permission policy for this tool. Controls whether tool calls are auto-approved or require confirmation.

            - `BetaManagedAgentsAlwaysAllowPolicy object`

              Tool calls are automatically approved without user confirmation.

            - `BetaManagedAgentsAlwaysAskPolicy object`

              Tool calls require user confirmation before execution.

            - `BetaManagedAgentsAutoPolicy object`

              The server decides each tool call individually. Based on the tool, its input, and the session content so far, it allows a call it judges safe and denies a call it judges high-risk. If the server cannot reach a judgment, the call evaluates to ask, or to deny for some causes, such as when the organization is out of credits or has reached a spend limit.

          - `user_location: optional BetaManagedAgentsUserLocation or null`

            Approximate user location for search result localization.

            - `type: "approximate"`

              Location precision. Only "approximate" is supported.

            - `city: optional string or null`

              City name.

              minLength: 1, maxLength: 255

            - `country: optional string or null`

              Two-letter ISO 3166-1 country code, uppercase.

              pattern: `^[A-Z]{2}$`

            - `region: optional string or null`

              Region or state name.

              minLength: 1, maxLength: 255

            - `timezone: optional string or null`

              IANA timezone identifier, e.g. "America/Los_Angeles".

              minLength: 1, maxLength: 255

      - `default_config: optional BetaManagedAgentsAgentToolsetDefaultConfigParams or null`

        Default configuration applied to all tools in this set.

        - `enabled: optional boolean or null`

          Whether tools are enabled and available to Claude by default. Defaults to true if not specified.

        - `permission_policy: optional BetaManagedAgentsAlwaysAllowPolicy or BetaManagedAgentsAlwaysAskPolicy or BetaManagedAgentsAutoPolicy or null`

          Default permission policy for tools. Controls whether tool calls are auto-approved or require confirmation.

          - `BetaManagedAgentsAlwaysAllowPolicy object`

            Tool calls are automatically approved without user confirmation.

          - `BetaManagedAgentsAlwaysAskPolicy object`

            Tool calls require user confirmation before execution.

          - `BetaManagedAgentsAutoPolicy object`

            The server decides each tool call individually. Based on the tool, its input, and the session content so far, it allows a call it judges safe and denies a call it judges high-risk. If the server cannot reach a judgment, the call evaluates to ask, or to deny for some causes, such as when the organization is out of credits or has reached a spend limit.

    - `BetaManagedAgentsMCPToolsetParams object`

      Configuration for tools from an MCP server defined in `mcp_servers`.

      - `type: "mcp_toolset"`

      - `mcp_server_name: string`

        Name of the MCP server. Must match a server name from the `mcp_servers` array. 1-255 characters.

        minLength: 1, maxLength: 255

      - `configs: optional array of BetaManagedAgentsMCPToolConfigParams`

        Per-tool configuration overrides.

        - `name: string`

          Name of the MCP tool to configure. 1-128 characters.

          minLength: 1, maxLength: 128

        - `enabled: optional boolean or null`

          Whether this tool is enabled. Overrides the `default_config` setting.

        - `permission_policy: optional BetaManagedAgentsAlwaysAllowPolicy or BetaManagedAgentsAlwaysAskPolicy or BetaManagedAgentsAutoPolicy or null`

          Permission policy for this tool. Overrides the `default_config` setting.

          - `BetaManagedAgentsAlwaysAllowPolicy object`

            Tool calls are automatically approved without user confirmation.

          - `BetaManagedAgentsAlwaysAskPolicy object`

            Tool calls require user confirmation before execution.

          - `BetaManagedAgentsAutoPolicy object`

            The server decides each tool call individually. Based on the tool, its input, and the session content so far, it allows a call it judges safe and denies a call it judges high-risk. If the server cannot reach a judgment, the call evaluates to ask, or to deny for some causes, such as when the organization is out of credits or has reached a spend limit.

      - `default_config: optional BetaManagedAgentsMCPToolsetDefaultConfigParams or null`

        Default configuration for all tools from this server.

        - `enabled: optional boolean or null`

          Whether tools are enabled by default. Defaults to true if not specified.

        - `permission_policy: optional BetaManagedAgentsAlwaysAllowPolicy or BetaManagedAgentsAlwaysAskPolicy or BetaManagedAgentsAutoPolicy or null`

          Default permission policy for tools from this server.

          - `BetaManagedAgentsAlwaysAllowPolicy object`

            Tool calls are automatically approved without user confirmation.

          - `BetaManagedAgentsAlwaysAskPolicy object`

            Tool calls require user confirmation before execution.

          - `BetaManagedAgentsAutoPolicy object`

            The server decides each tool call individually. Based on the tool, its input, and the session content so far, it allows a call it judges safe and denies a call it judges high-risk. If the server cannot reach a judgment, the call evaluates to ask, or to deny for some causes, such as when the organization is out of credits or has reached a spend limit.

    - `BetaManagedAgentsCustomToolParams object`

      A custom tool that is run by the API client rather than by the agent. Calls reach the client as `agent.custom_tool_use` events, and each event says what the client does next. The tool's `permission_policy` sets how the server decides each call: it allows the call (`always_allow`), asks for a `user.tool_confirmation` first (`always_ask`), or judges each call and either allows it, asks, or denies it (`auto`).

      - `type: "custom"`

      - `description: string`

        Description of what the tool does, shown to the agent to help it decide when to use the tool.

        minLength: 1

      - `input_schema: BetaManagedAgentsCustomToolInputSchema`

        JSON Schema defining the expected input parameters for the tool.

        - `type: "object"`

        - `properties: optional map[unknown] or null`

        - `required: optional array of string or null`

      - `name: string`

        Unique name for the tool. 1-128 characters; letters, digits, underscores, and hyphens.

        minLength: 1, maxLength: 128, pattern: `^[a-zA-Z0-9_-]{1,128}$`

      - `permission_policy: optional BetaManagedAgentsAlwaysAllowPolicy or BetaManagedAgentsAlwaysAskPolicy or BetaManagedAgentsAutoPolicy or null`

        Permission policy for this tool, evaluated by the server for each call. The decision is in `evaluated_permission` on the call's `agent.custom_tool_use` event. On allow, the client runs the tool and sends `user.custom_tool_result`. On ask, the client first answers with a `user.tool_confirmation` naming the event ID and, if it allowed the call, runs the tool and sends `user.custom_tool_result` for the same ID. On deny, the client does not run the tool: the server itself closes the call with an error result, any result the client sends for that ID has no effect, and the agent continues. Defaults to `always_allow`.

        - `BetaManagedAgentsAlwaysAllowPolicy object`

          Tool calls are automatically approved without user confirmation.

        - `BetaManagedAgentsAlwaysAskPolicy object`

          Tool calls require user confirmation before execution.

        - `BetaManagedAgentsAutoPolicy object`

          The server decides each tool call individually. Based on the tool, its input, and the session content so far, it allows a call it judges safe and denies a call it judges high-risk. If the server cannot reach a judgment, the call evaluates to ask, or to deny for some causes, such as when the organization is out of credits or has reached a spend limit.

- `budget: optional BetaManagedAgentsBudgetLimit or null`

  Enforced spend ceiling for the session. Send an object to replace the budget of a session that was created with one, or `null` to remove it; omit to preserve. A budget cannot be added to a session created without one (rejected with reason `budget_create_only`), and a removed budget cannot be re-added. Allowed in any non-terminated status. Lowering `max_list_cost` to a value at or below the session's consumed list cost is rejected with reason `budget_not_raised`. Every model the session can run must have a public list price; otherwise the request is rejected with reason `model_not_budgetable`.

  - `type: "limit"`

  - `max_list_cost: BetaMonetaryAmount`

    Maximum list cost the session may accrue. List price is used regardless of any negotiated discount, so the cap fires at or before the actual charge.

    - `amount: string`

      Amount in minor units of the currency, as an integer decimal string with no leading zeros: "2500" is $25.00 and "50" is fifty cents. It is a string rather than a number so that no floating-point rounding is ever applied.

      maxLength: 19, pattern: `^(0|[1-9]\d*)$`

    - `currency: BetaCurrency`

      Uppercase ISO 4217 currency code. Only `USD` is currently supported; the accepted set is closed and grows only when a new currency is priced.

- `metadata: optional map[string] or null`

  Metadata patch. Set a key to a string to upsert it, or to `null` to delete it. Omit the field to preserve.

- `title: optional string or null`

  Human-readable session title.

  minLength: 1, maxLength: 500

- `vault_ids: optional array of string`

  Vault IDs (`vlt_*`) to attach to the session. Not yet supported; requests setting this field are rejected. Reserved for future use.
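
`agent.tools` and `agent.mcp_servers` are full replacements, so omitting a field and sending an empty array mean different things. This minimal sketch builds the `agent` part of a body and checks locally that each `mcp_toolset` names a listed server. The helper `build_agent_update`, the server name, and the server URL are hypothetical.

```python
from typing import Optional


def build_agent_update(
    tools: Optional[list] = None, mcp_servers: Optional[list] = None
) -> dict:
    """Hypothetical helper: None omits a field (preserve), [] clears it."""
    agent = {}
    if mcp_servers is not None:
        agent["mcp_servers"] = mcp_servers
    if tools is not None:
        agent["tools"] = tools
    # The local cross-check needs both lists in the same request.
    if tools is not None and mcp_servers is not None:
        names = {server["name"] for server in mcp_servers}
        for tool in tools:
            if tool["type"] == "mcp_toolset" and tool["mcp_server_name"] not in names:
                raise ValueError(f"unknown MCP server: {tool['mcp_server_name']}")
    return {"agent": agent}


body = build_agent_update(
    # Hypothetical server name and URL.
    mcp_servers=[{"type": "url", "name": "docs", "url": "https://mcp.example.com/mcp"}],
    tools=[
        {
            "type": "agent_toolset_20260401",
            "configs": [{"name": "bash", "permission_policy": {"type": "always_ask"}}],
        },
        {"type": "mcp_toolset", "mcp_server_name": "docs"},
    ],
)
```

Because the array replaces the old value, any existing tool that should remain has to be included again.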
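
A per-tool `enabled` value in `configs` overrides `default_config`, which itself defaults to true. One way to read that precedence is sketched here. `is_tool_enabled` is a hypothetical helper.

```python
def is_tool_enabled(toolset: dict, name: str) -> bool:
    """Hypothetical helper: resolves `enabled` for one tool in a toolset."""
    for config in toolset.get("configs", []):
        if config["name"] == name and "enabled" in config:
            return config["enabled"]
    # Tools are enabled when no default is specified.
    return toolset.get("default_config", {}).get("enabled", True)


# Disable everything by default, then opt back in to two tools.
read_only = {
    "type": "agent_toolset_20260401",
    "default_config": {"enabled": False},
    "configs": [
        {"name": "read", "enabled": True},
        {"name": "grep", "enabled": True},
    ],
}
```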
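
The `web_fetch` domain lists match a host or any of its subdomains and cannot be combined. This sketch is a client-side approximation of those rules, not the server's implementation. `host_allowed` is a hypothetical helper.

```python
from urllib.parse import urlsplit


def host_allowed(url: str, config: dict) -> bool:
    """Hypothetical helper: applies allowed_domains / blocked_domains to a URL."""
    allowed = config.get("allowed_domains")
    blocked = config.get("blocked_domains")
    if allowed is not None and blocked is not None:
        raise ValueError("allowed_domains and blocked_domains cannot be combined")
    domains = allowed if allowed is not None else blocked
    if domains is None:
        return True  # Neither list is set, so no domain restriction applies.
    if not 1 <= len(domains) <= 64:
        raise ValueError("a domain list must have 1 to 64 entries")
    host = urlsplit(url).hostname or ""
    # The leading dot keeps "notexample.com" from matching "example.com".
    matched = any(host == d or host.endswith("." + d) for d in domains)
    return matched if allowed is not None else not matched


web_fetch = {"name": "web_fetch", "allowed_domains": ["example.com"]}
```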
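
The `url_sources` tool filters accept either a string shorthand or an object of type `all`, `none`, `only`, or `except`. This sketch shows how such a filter could be evaluated for one tool. `tool_results_contribute` is a hypothetical helper.

```python
from typing import Union


def tool_results_contribute(source: Union[str, dict], tool_name: str) -> bool:
    """Hypothetical helper: may URLs from this tool's results be fetched?"""
    if isinstance(source, str):
        source = {"type": source}  # Expand the string shorthand.
    kind = source["type"]
    if kind in ("all", "none"):
        return kind == "all"
    if kind not in ("only", "except"):
        raise ValueError(f"unknown filter type: {kind}")
    # Names are compared exactly, including case.
    listed = tool_name in {ref["name"] for ref in source["tools"]}
    return listed if kind == "only" else not listed


url_sources = {
    "user_input": "all",
    "client_tool_results": "none",
    "server_tool_results": {
        "type": "only",
        "tools": [{"type": "tool_reference", "name": "web_search"}],
    },
}
```

With this configuration, URLs from user messages and `web_search` results may be fetched, while URLs from `web_fetch` results and custom tool results may not.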
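
For custom tools, the client's next step depends on `evaluated_permission`. This is a minimal sketch of that flow, assuming the field holds the strings "allow", "ask", or "deny" and that the event ID is under `id`. The function and its `confirm`, `run_tool`, and `send` callbacks are hypothetical; `send` stands in for whatever builds and posts the real event payloads, whose shapes are not given on this page.

```python
from typing import Any, Callable


def handle_custom_tool_use(
    event: dict,
    confirm: Callable[[dict], bool],
    run_tool: Callable[[dict], Any],
    send: Callable[[str, str, Any], None],
) -> None:
    """Hypothetical handler for an agent.custom_tool_use event."""
    # Assumption: these are the literal field names and values.
    permission = event["evaluated_permission"]
    event_id = event["id"]
    if permission == "deny":
        return  # The server closes the call with an error result itself.
    if permission == "ask":
        allowed = confirm(event)
        send("user.tool_confirmation", event_id, allowed)
        if not allowed:
            return
    elif permission != "allow":
        raise ValueError(f"unexpected permission: {permission}")
    # Reached on allow, or on ask after the client allowed the call.
    send("user.custom_tool_result", event_id, run_tool(event))
```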
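
`budget.max_list_cost.amount` is a string in minor units, so a dollar figure has to be converted without floating-point rounding. A minimal sketch using `decimal`, where `usd_budget` is a hypothetical helper:

```python
from decimal import Decimal


def usd_budget(dollars: str) -> dict:
    """Hypothetical helper: builds a budget object from a dollar string."""
    cents = Decimal(dollars) * 100  # Decimal avoids binary float rounding.
    if cents < 0 or cents != cents.to_integral_value():
        raise ValueError("amount must be a non-negative whole number of cents")
    amount = str(int(cents))  # Integer string with no leading zeros.
    if len(amount) > 19:
        raise ValueError("amount exceeds 19 characters")
    return {"type": "limit", "max_list_cost": {"amount": amount, "currency": "USD"}}


replace_budget = {"budget": usd_budget("25.00")}  # amount is "2500"
remove_budget = {"budget": None}  # Serialized as null; cannot be re-added later.
```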
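
Unlike the replacement arrays under `agent`, `metadata` is a patch applied key by key. This sketch models that behavior locally. `apply_metadata_patch` and the example keys are hypothetical.

```python
from typing import Dict, Optional


def apply_metadata_patch(
    current: Dict[str, str], patch: Dict[str, Optional[str]]
) -> Dict[str, str]:
    """Hypothetical model of the patch: strings upsert, None deletes."""
    result = dict(current)  # Keys absent from the patch are kept.
    for key, value in patch.items():
        if value is None:
            result.pop(key, None)
        else:
            result[key] = value
    return result


# Hypothetical metadata keys.
updated = apply_metadata_patch(
    {"team": "search", "stage": "draft", "ticket": "42"},
    {"stage": "review", "ticket": None},
)
```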

## Returns

- `BetaManagedAgentsSession object`

  A Managed Agents `session`.

  - `type: "session"`

  - `id: string`

  - `agent: BetaManagedAgentsSessionAgent`

    Resolved `agent` definition for a `session`. Snapshot of the `agent` at `session` creation time.

    - `type: "agent"`

    - `id: string`

    - `description: string or null`

    - `execution_identity: BetaManagedAgentsExecutionIdentity`

      Execution principal snapshotted from the agent at session creation. Always present; `{"type": "service_account"}` when runs carry no customer-named principal.

      - `BetaManagedAgentsAWSRoleExecutionIdentity object`

        An AWS IAM role principal as returned in API responses.

        - `type: "aws_role"`

        - `role_arn: string`

          The IAM role's ARN.

      - `BetaManagedAgentsServiceAccountExecutionIdentity object`

        The Anthropic-managed service account as returned in API responses.

        - `type: "service_account"`

    - `mcp_servers: array of BetaManagedAgentsMCPServerURLDefinition`

      - `type: "url"`

      - `name: string`

      - `url: string`

    - `model: BetaManagedAgentsModelConfig`

      Model identifier and configuration.

      - `id: BetaManagedAgentsModel`

        The model that will power your agent.

        See [models](https://docs.anthropic.com/en/docs/models-overview) for additional details and options.

        - `"claude-opus-5-6"`

          Powerful intelligence for coding, knowledge work, and long-running agents

        - `"claude-sonnet-5-6"`

          Efficient model for coding and agents

        - `"claude-fable-5-2"`

          Built for the most ambitious work in coding, enterprise workflows, and the sciences

        - `"claude-haiku-5-5"`

          Fastest model for high-volume, real-time tasks

        - `"claude-sonnet-5-5"`

          Efficient model for coding and agents

        - `"claude-opus-5-5"`

          Powerful intelligence for coding, knowledge work, and long-running agents

        - `"claude-fable-5-1"`

          Frontier intelligence for ambitious tasks across coding, scientific discovery, and enterprise workflows

        - `"claude-sonnet-5"`

          Efficient model for coding and agents

        - `"claude-fable-5"`

          Next generation of intelligence for the hardest knowledge work and coding problems

        - `"claude-opus-5"`

          Powerful intelligence for long-running agents and coding

        - `"claude-opus-4-8"`

          Powerful intelligence for long-running agents and coding

        - `"claude-opus-4-7"`

          Powerful intelligence for long-running agents and coding

        - `"claude-opus-4-6"`

          Powerful intelligence for long-running agents and coding

        - `"claude-sonnet-4-6"`

          Best combination of speed and intelligence

        - `"claude-haiku-4-5"`

        - `"claude-haiku-4-5-20251001"`

        - `"claude-opus-4-5"`

          **Deprecated**: Will reach end-of-life on January 22, 2027. Please migrate to claude-opus-5-5. Visit https://docs.anthropic.com/en/docs/resources/model-deprecations for more information.

          Powerful intelligence for long-running agents and coding

        - `"claude-opus-4-5-20251101"`

          **Deprecated**: Will reach end-of-life on January 22, 2027. Please migrate to claude-opus-5-5. Visit https://docs.anthropic.com/en/docs/resources/model-deprecations for more information.

          Powerful intelligence for long-running agents and coding

        - `string`

      - `effort: optional BetaManagedAgentsEffortLow or BetaManagedAgentsEffortMedium or BetaManagedAgentsEffortHigh or 2 more`

        How hard Claude works on each inference call. One of `low`, `medium`, `high`, `xhigh`, `max`. Always present; resolved to the per-model default at save time when not supplied.

        - `BetaManagedAgentsEffortLow object`

          Low effort. Favors latency over reasoning depth.

          - `type: "low"`

        - `BetaManagedAgentsEffortMedium object`

          Medium effort. Balances latency and reasoning depth.

          - `type: "medium"`

        - `BetaManagedAgentsEffortHigh object`

          High effort. Favors reasoning depth.

          - `type: "high"`

        - `BetaManagedAgentsEffortXHigh object`

          Extra-high effort. Not all models accept this level.

          - `type: "xhigh"`

        - `BetaManagedAgentsEffortMax object`

          Maximum effort. Favors reasoning depth over latency.

          - `type: "max"`

      - `inference_geo: optional string`

        Geographic region for model inference. When unset, requests fall through to the workspace's `default_inference_geo`.

      - `speed: optional "standard" or "fast"`

        Inference speed mode. `fast` provides significantly faster output token generation at premium pricing. Defaults to `standard`. Not all models support `fast`; invalid combinations are rejected at create time.

        - `"standard"`

        - `"fast"`

    - `multiagent: BetaManagedAgentsSessionMultiagent or null`

      Resolved multiagent orchestration configuration. Null when the agent is single-threaded.

      - `BetaManagedAgentsSessionMultiagentCoordinator object`

        Resolved coordinator topology with full agent definitions for each roster member.

        - `type: "coordinator"`

        - `agents: array of BetaManagedAgentsSessionThreadAgent or BetaManagedAgentsAdvisor`

          Full `agent` definitions the coordinator may spawn as session threads.

          - `BetaManagedAgentsSessionThreadAgent object`

            Resolved `agent` definition for a single `session_thread`. Snapshot of the agent at thread creation time. The multiagent roster is not repeated here; read it from `Session.agent`.

            - `type: "agent"`

            - `id: string`

            - `description: string or null`

            - `execution_identity: BetaManagedAgentsExecutionIdentity`

              Execution principal snapshotted from the agent at session creation. Always present; `{"type": "service_account"}` when runs carry no customer-named principal.

            - `mcp_servers: array of BetaManagedAgentsMCPServerURLDefinition`

              - `type: "url"`

              - `name: string`

              - `url: string`

            - `model: BetaManagedAgentsModelConfig`

              Model identifier and configuration.

            - `name: string`

            - `skills: array of BetaManagedAgentsAnthropicSkill or BetaManagedAgentsCustomSkill`

              - `BetaManagedAgentsAnthropicSkill object`

                A resolved Anthropic-managed skill.

                - `type: "anthropic"`

                - `skill_id: string`

                - `version: string`

              - `BetaManagedAgentsCustomSkill object`

                A resolved user-created custom skill.

                - `type: "custom"`

                - `skill_id: string`

                - `version: string`

            - `system: string or null`

            - `tools: array of BetaManagedAgentsAgentToolset20260401 or BetaManagedAgentsMCPToolset or BetaManagedAgentsCustomTool`

              - `BetaManagedAgentsAgentToolset20260401 object`

                - `type: "agent_toolset_20260401"`

                - `configs: array of BetaManagedAgentsAgentToolConfig`

                  - `BetaManagedAgentsBashToolConfig object`

                    Configuration for the bash tool.

                    - `type: "bash"`

                    - `enabled: boolean`

                    - `name: "bash"`

                    - `permission_policy: BetaManagedAgentsAlwaysAllowPolicy or BetaManagedAgentsAlwaysAskPolicy or BetaManagedAgentsAutoPolicy`

                      Permission policy for tool execution.

                      - `BetaManagedAgentsAlwaysAllowPolicy object`

                        Tool calls are automatically approved without user confirmation.

                        - `type: "always_allow"`

                      - `BetaManagedAgentsAlwaysAskPolicy object`

                        Tool calls require user confirmation before execution.

                        - `type: "always_ask"`

                      - `BetaManagedAgentsAutoPolicy object`

                        The server decides each tool call individually, based on the tool, its input, and the session content so far. A call judged safe to execute evaluates to allow, and a call judged high-risk evaluates to deny. If the server cannot reach a judgment, the call evaluates to ask, or for some causes to deny, for example when the organization is out of credits or has reached a spend limit.

                        - `type: "auto"`

                  - `BetaManagedAgentsEditToolConfig object`

                    Configuration for the edit tool.

                    - `type: "edit"`

                    - `enabled: boolean`

                    - `name: "edit"`

                    - `permission_policy: BetaManagedAgentsAlwaysAllowPolicy or BetaManagedAgentsAlwaysAskPolicy or BetaManagedAgentsAutoPolicy`

                      Permission policy for tool execution.

                      - `BetaManagedAgentsAlwaysAllowPolicy object`

                        Tool calls are automatically approved without user confirmation.

                      - `BetaManagedAgentsAlwaysAskPolicy object`

                        Tool calls require user confirmation before execution.

                      - `BetaManagedAgentsAutoPolicy object`

                        The server decides each tool call individually, based on the tool, its input, and the session content so far. A call judged safe to execute evaluates to allow, and a call judged high-risk evaluates to deny. If the server cannot reach a judgment, the call evaluates to ask, or for some causes to deny, for example when the organization is out of credits or has reached a spend limit.

                  - `BetaManagedAgentsReadToolConfig object`

                    Configuration for the read tool.

                    - `type: "read"`

                    - `enabled: boolean`

                    - `name: "read"`

                    - `permission_policy: BetaManagedAgentsAlwaysAllowPolicy or BetaManagedAgentsAlwaysAskPolicy or BetaManagedAgentsAutoPolicy`

                      Permission policy for tool execution.

                      - `BetaManagedAgentsAlwaysAllowPolicy object`

                        Tool calls are automatically approved without user confirmation.

                      - `BetaManagedAgentsAlwaysAskPolicy object`

                        Tool calls require user confirmation before execution.

                      - `BetaManagedAgentsAutoPolicy object`

                        The server decides each tool call individually, based on the tool, its input, and the session content so far. A call judged safe to execute evaluates to allow, and a call judged high-risk evaluates to deny. If the server cannot reach a judgment, the call evaluates to ask, or for some causes to deny, for example when the organization is out of credits or has reached a spend limit.

                  - `BetaManagedAgentsWriteToolConfig object`

                    Configuration for the write tool.

                    - `type: "write"`

                    - `enabled: boolean`

                    - `name: "write"`

                    - `permission_policy: BetaManagedAgentsAlwaysAllowPolicy or BetaManagedAgentsAlwaysAskPolicy or BetaManagedAgentsAutoPolicy`

                      Permission policy for tool execution.

                      - `BetaManagedAgentsAlwaysAllowPolicy object`

                        Tool calls are automatically approved without user confirmation.

                      - `BetaManagedAgentsAlwaysAskPolicy object`

                        Tool calls require user confirmation before execution.

                      - `BetaManagedAgentsAutoPolicy object`

                        The server decides each tool call individually, based on the tool, its input, and the session content so far. A call judged safe to execute evaluates to allow, and a call judged high-risk evaluates to deny. If the server cannot reach a judgment, the call evaluates to ask, or for some causes to deny, for example when the organization is out of credits or has reached a spend limit.

                  - `BetaManagedAgentsGlobToolConfig object`

                    Configuration for the glob tool.

                    - `type: "glob"`

                    - `enabled: boolean`

                    - `name: "glob"`

                    - `permission_policy: BetaManagedAgentsAlwaysAllowPolicy or BetaManagedAgentsAlwaysAskPolicy or BetaManagedAgentsAutoPolicy`

                      Permission policy for tool execution.

                      - `BetaManagedAgentsAlwaysAllowPolicy object`

                        Tool calls are automatically approved without user confirmation.

                      - `BetaManagedAgentsAlwaysAskPolicy object`

                        Tool calls require user confirmation before execution.

                      - `BetaManagedAgentsAutoPolicy object`

                        The server decides each tool call individually, based on the tool, its input, and the session content so far. A call judged safe to execute evaluates to allow, and a call judged high-risk evaluates to deny. If the server cannot reach a judgment, the call evaluates to ask, or for some causes to deny, for example when the organization is out of credits or has reached a spend limit.

                  - `BetaManagedAgentsGrepToolConfig object`

                    Configuration for the grep tool.

                    - `type: "grep"`

                    - `enabled: boolean`

                    - `name: "grep"`

                    - `permission_policy: BetaManagedAgentsAlwaysAllowPolicy or BetaManagedAgentsAlwaysAskPolicy or BetaManagedAgentsAutoPolicy`

                      Permission policy for tool execution.

                      - `BetaManagedAgentsAlwaysAllowPolicy object`

                        Tool calls are automatically approved without user confirmation.

                      - `BetaManagedAgentsAlwaysAskPolicy object`

                        Tool calls require user confirmation before execution.

                      - `BetaManagedAgentsAutoPolicy object`

                        The server decides each tool call individually, based on the tool, its input, and the session content so far. A call judged safe to execute evaluates to allow, and a call judged high-risk evaluates to deny. If the server cannot reach a judgment, the call evaluates to ask, or for some causes to deny, for example when the organization is out of credits or has reached a spend limit.

                  - `BetaManagedAgentsWebFetchToolConfig object`

                    Configuration for the web_fetch tool.

                    - `type: "web_fetch"`

                    - `enabled: boolean`

                    - `name: "web_fetch"`

                    - `permission_policy: BetaManagedAgentsAlwaysAllowPolicy or BetaManagedAgentsAlwaysAskPolicy or BetaManagedAgentsAutoPolicy`

                      Permission policy for tool execution.

                      - `BetaManagedAgentsAlwaysAllowPolicy object`

                        Tool calls are automatically approved without user confirmation.

                      - `BetaManagedAgentsAlwaysAskPolicy object`

                        Tool calls require user confirmation before execution.

                      - `BetaManagedAgentsAutoPolicy object`

                        The server decides each tool call individually, based on the tool, its input, and the session content so far. A call judged safe to execute evaluates to allow, and a call judged high-risk evaluates to deny. If the server cannot reach a judgment, the call evaluates to ask, or for some causes to deny, for example when the organization is out of credits or has reached a spend limit.

                    - `url_sources: BetaManagedAgentsWebFetchURLSources or null`

                      Which sources contribute URLs the tool may fetch, always in the object form. Null when not set, which allows every source.

                      - `client_tool_results: BetaManagedAgentsWebFetchURLSourceToolFilter or null`

                        Which custom tools' results contribute URLs that may be fetched. Null when not set, which allows every custom tool's results.

                        - `BetaManagedAgentsWebFetchURLSourceAll object`

                          Every URL from this source may be fetched. This is the default.

                          - `type: "all"`

                        - `BetaManagedAgentsWebFetchURLSourceNone object`

                          This source contributes no URLs that may be fetched.

                          - `type: "none"`

                        - `BetaManagedAgentsWebFetchURLSourceOnly object`

                          Only the named tools' results contribute URLs that may be fetched.

                          - `type: "only"`

                          - `tools: array of BetaManagedAgentsWebFetchURLSourceToolReference`

                            The tools whose results contribute. Between 1 and 128 entries, each with a different name. An empty list is rejected; use "none" to allow no tool's results.

                            - `type: "tool_reference"`

                              Must be "tool_reference".

                            - `name: string`

                              Name of the tool. Matching is exact and case-sensitive.

                              minLength: 1, maxLength: 128

                        - `BetaManagedAgentsWebFetchURLSourceExcept object`

                          Every tool's results contribute URLs that may be fetched, except the named tools' results.

                          - `type: "except"`

                          - `tools: array of BetaManagedAgentsWebFetchURLSourceToolReference`

                            The tools whose results do not contribute. Between 1 and 128 entries, each with a different name. An empty list is rejected; use "all" to include every tool's results.

                            - `type: "tool_reference"`

                              Must be "tool_reference".

                            - `name: string`

                              Name of the tool. Matching is exact and case-sensitive.

                              minLength: 1, maxLength: 128

                      - `server_tool_results: BetaManagedAgentsWebFetchURLSourceToolFilter or null`

                        Which of the web_search and web_fetch tools' results contribute URLs that may be fetched. Null when not set, which allows both.

                      - `user_input: BetaManagedAgentsWebFetchURLSourceUserInput or null`

                        Whether URLs in the text of user messages may be fetched. Null when not set, which allows them.

                        - `BetaManagedAgentsWebFetchURLSourceAll object`

                          Every URL from this source may be fetched. This is the default.

                        - `BetaManagedAgentsWebFetchURLSourceNone object`

                          This source contributes no URLs that may be fetched.

                    - `allowed_domains: optional array of string`

                    - `blocked_domains: optional array of string`

                    - `max_content_tokens: optional number or null`

                      format: int32

                  - `BetaManagedAgentsWebSearchToolConfig object`

                    Configuration for the web_search tool.

                    - `type: "web_search"`

                    - `enabled: boolean`

                    - `name: "web_search"`

                    - `permission_policy: BetaManagedAgentsAlwaysAllowPolicy or BetaManagedAgentsAlwaysAskPolicy or BetaManagedAgentsAutoPolicy`

                      Permission policy for tool execution.

                      - `BetaManagedAgentsAlwaysAllowPolicy object`

                        Tool calls are automatically approved without user confirmation.

                      - `BetaManagedAgentsAlwaysAskPolicy object`

                        Tool calls require user confirmation before execution.

                      - `BetaManagedAgentsAutoPolicy object`

                        The server decides each tool call individually, based on the tool, its input, and the session content so far. A call judged safe to execute evaluates to allow, and a call judged high-risk evaluates to deny. If the server cannot reach a judgment, the call evaluates to ask, or for some causes to deny, for example when the organization is out of credits or has reached a spend limit.

                    - `allowed_domains: optional array of string`

                    - `blocked_domains: optional array of string`

                    - `user_location: optional BetaManagedAgentsUserLocation or null`

                      Approximate user location for search result localization.

                      - `type: "approximate"`

                        Location precision. Only "approximate" is supported.

                      - `city: optional string or null`

                        City name.

                        minLength: 1, maxLength: 255

                      - `country: optional string or null`

                        Two-letter ISO 3166-1 country code, uppercase.

                        pattern: ^[A-Z]{2}$

                      - `region: optional string or null`

                        Region or state name.

                        minLength: 1, maxLength: 255

                      - `timezone: optional string or null`

                        IANA timezone identifier, e.g. "America/Los_Angeles".

                        minLength: 1, maxLength: 255

                - `default_config: BetaManagedAgentsAgentToolsetDefaultConfig`

                  Resolved default configuration for agent tools.

                  - `enabled: boolean`

                  - `permission_policy: BetaManagedAgentsAlwaysAllowPolicy or BetaManagedAgentsAlwaysAskPolicy or BetaManagedAgentsAutoPolicy`

                    Permission policy for tool execution.

                    - `BetaManagedAgentsAlwaysAllowPolicy object`

                      Tool calls are automatically approved without user confirmation.

                    - `BetaManagedAgentsAlwaysAskPolicy object`

                      Tool calls require user confirmation before execution.

                    - `BetaManagedAgentsAutoPolicy object`

                      The server decides each tool call individually, based on the tool, its input, and the session content so far. A call judged safe to execute evaluates to allow, and a call judged high-risk evaluates to deny. If the server cannot reach a judgment, the call evaluates to ask, or for some causes to deny, for example when the organization is out of credits or has reached a spend limit.

              - `BetaManagedAgentsMCPToolset object`

                - `type: "mcp_toolset"`

                - `configs: array of BetaManagedAgentsMCPToolConfig`

                  - `enabled: boolean`

                  - `name: string`

                  - `permission_policy: BetaManagedAgentsAlwaysAllowPolicy or BetaManagedAgentsAlwaysAskPolicy or BetaManagedAgentsAutoPolicy`

                    Permission policy for tool execution.

                    - `BetaManagedAgentsAlwaysAllowPolicy object`

                      Tool calls are automatically approved without user confirmation.

                    - `BetaManagedAgentsAlwaysAskPolicy object`

                      Tool calls require user confirmation before execution.

                    - `BetaManagedAgentsAutoPolicy object`

                      The server decides each tool call individually, based on the tool, its input, and the session content so far. A call judged safe to execute evaluates to allow, and a call judged high-risk evaluates to deny. If the server cannot reach a judgment, the call evaluates to ask, or for some causes to deny, for example when the organization is out of credits or has reached a spend limit.

                - `default_config: BetaManagedAgentsMCPToolsetDefaultConfig`

                  Resolved default configuration for all tools from an MCP server.

                  - `enabled: boolean`

                  - `permission_policy: BetaManagedAgentsAlwaysAllowPolicy or BetaManagedAgentsAlwaysAskPolicy or BetaManagedAgentsAutoPolicy`

                    Permission policy for tool execution.

                    - `BetaManagedAgentsAlwaysAllowPolicy object`

                      Tool calls are automatically approved without user confirmation.

                    - `BetaManagedAgentsAlwaysAskPolicy object`

                      Tool calls require user confirmation before execution.

                    - `BetaManagedAgentsAutoPolicy object`

                      The server decides each tool call individually, based on the tool, its input, and the session content so far. A call judged safe to execute evaluates to allow, and a call judged high-risk evaluates to deny. If the server cannot reach a judgment, the call evaluates to ask, or for some causes to deny, for example when the organization is out of credits or has reached a spend limit.

                - `mcp_server_name: string`

              - `BetaManagedAgentsCustomTool object`

                A custom tool as returned in API responses.

                - `type: "custom"`

                - `description: string`

                - `input_schema: BetaManagedAgentsCustomToolInputSchema`

                  JSON Schema for custom tool input parameters.

                  - `type: "object"`

                  - `properties: optional map[unknown] or null`

                  - `required: optional array of string or null`

                - `name: string`

                - `permission_policy: optional BetaManagedAgentsAlwaysAllowPolicy or BetaManagedAgentsAlwaysAskPolicy or BetaManagedAgentsAutoPolicy`

                  Permission policy for this tool. Can be absent when none was set, in which case `always_allow` applies.

                  - `BetaManagedAgentsAlwaysAllowPolicy object`

                    Tool calls are automatically approved without user confirmation.

                  - `BetaManagedAgentsAlwaysAskPolicy object`

                    Tool calls require user confirmation before execution.

                  - `BetaManagedAgentsAutoPolicy object`

                    The server decides each tool call individually, based on the tool, its input, and the session content so far. A call judged safe to execute evaluates to allow, and a call judged high-risk evaluates to deny. If the server cannot reach a judgment, the call evaluates to ask, or for some causes to deny, for example when the organization is out of credits or has reached a spend limit.

            - `version: number`

              format: int32

          - `BetaManagedAgentsAdvisor object`

            Platform advisor roster entry: a model the session's primary thread may consult mid-turn.

            - `type: "advisor"`

            - `model: string`

              The advisor model ID.

      - `BetaManagedAgentsSessionMultiagent20261001 object`

        Resolved multiagent configuration with three members (`advisor`, `subagents`, and `workflows`), as copied to the `session` at creation.

        - `type: "multiagent_20261001"`

        - `advisor: BetaManagedAgentsMultiagentAdvisor`

          Whether the session's primary thread can consult an advisor model.

          - `BetaManagedAgentsMultiagentAdvisorEnabled object`

            The session's primary thread can consult `model` mid-turn.

            - `type: "enabled"`

            - `model: string`

              The advisor model ID.

          - `BetaManagedAgentsMultiagentAdvisorDisabled object`

            The agent has no advisor.

            - `type: "disabled"`

        - `subagents: BetaManagedAgentsSessionMultiagentSubagents`

          Whether the agent can spawn session threads.

          - `BetaManagedAgentsSessionMultiagentSubagentsEnabled object`

            The agent can spawn session threads.

            - `type: "enabled"`

            - `inline_agents: BetaManagedAgentsMultiagentInlineAgents`

              Whether the agent can define inline agents, which are not saved, when it spawns session threads.

              - `BetaManagedAgentsMultiagentInlineAgentsEnabled object`

                The agent can define inline agents.

                - `type: "enabled"`

              - `BetaManagedAgentsMultiagentInlineAgentsDisabled object`

                The agent cannot define inline agents.

                - `type: "disabled"`

            - `predefined_agents: array of BetaManagedAgentsSessionThreadAgent`

              Full `agent` definitions of the predefined agents, which are saved agents that this agent can spawn as session threads.

              - `type: "agent"`

              - `id: string`

              - `description: string or null`

              - `execution_identity: BetaManagedAgentsExecutionIdentity`

                Execution principal snapshotted from the agent at session creation. Always present; `{"type": "service_account"}` when runs carry no customer-named principal.

              - `mcp_servers: array of BetaManagedAgentsMCPServerURLDefinition`

              - `model: BetaManagedAgentsModelConfig`

                Model identifier and configuration.

              - `name: string`

              - `skills: array of BetaManagedAgentsAnthropicSkill or BetaManagedAgentsCustomSkill`

              - `system: string or null`

              - `tools: array of BetaManagedAgentsAgentToolset20260401 or BetaManagedAgentsMCPToolset or BetaManagedAgentsCustomTool`

              - `version: number`

                format: int32

          - `BetaManagedAgentsMultiagentSubagentsDisabled object`

            The agent cannot spawn session threads.

            - `type: "disabled"`

        - `workflows: BetaManagedAgentsSessionMultiagentWorkflows`

          Whether the agent can start workflow runs.

          - `BetaManagedAgentsSessionMultiagentWorkflowsEnabled object`

            The agent can start workflow runs.

            - `type: "enabled"`

            - `inline_agents: BetaManagedAgentsMultiagentInlineAgents`

              Whether a run's plan can define inline agents, which are not saved.

            - `predefined_agents: array of BetaManagedAgentsSessionThreadAgent`

              Full `agent` definitions of the predefined agents, which are saved agents that a run's plan can use.

              - `type: "agent"`

              - `id: string`

              - `description: string or null`

              - `execution_identity: BetaManagedAgentsExecutionIdentity`

                Execution principal snapshotted from the agent at session creation. Always present; `{"type": "service_account"}` when runs carry no customer-named principal.

              - `mcp_servers: array of BetaManagedAgentsMCPServerURLDefinition`

              - `model: BetaManagedAgentsModelConfig`

                Model identifier and configuration.

              - `name: string`

              - `skills: array of BetaManagedAgentsAnthropicSkill or BetaManagedAgentsCustomSkill`

              - `system: string or null`

              - `tools: array of BetaManagedAgentsAgentToolset20260401 or BetaManagedAgentsMCPToolset or BetaManagedAgentsCustomTool`

              - `version: number`

                format: int32

          - `BetaManagedAgentsMultiagentWorkflowsDisabled object`

            The agent cannot start workflow runs.

            - `type: "disabled"`

    - `name: string`

    - `skills: array of BetaManagedAgentsAnthropicSkill or BetaManagedAgentsCustomSkill`

      - `BetaManagedAgentsAnthropicSkill object`

        A resolved Anthropic-managed skill.

      - `BetaManagedAgentsCustomSkill object`

        A resolved user-created custom skill.

    - `system: string or null`

    - `tools: array of BetaManagedAgentsAgentToolset20260401 or BetaManagedAgentsMCPToolset or BetaManagedAgentsCustomTool`

      - `BetaManagedAgentsAgentToolset20260401 object`

      - `BetaManagedAgentsMCPToolset object`

      - `BetaManagedAgentsCustomTool object`

        A custom tool as returned in API responses.

    - `version: number`

      format: int32

  - `archived_at: string or null`

    When the session was archived. Null if not archived.

    format: date-time

  - `async_tools: BetaManagedAgentsSessionAsyncTools`

    Whether the agent can keep working and respond to messages while its tool calls run.

    - `BetaManagedAgentsSessionAsyncToolsEnabled object`

      The agent can keep working while its tool calls run.

      - `type: "enabled"`

    - `BetaManagedAgentsSessionAsyncToolsDisabled object`

      The agent waits for the results of its tool calls before resuming work.

      - `type: "disabled"`

  - `budget: BetaManagedAgentsBudgetLimit or null`

    The session's enforced spend ceiling, or null when no budget is set.

    - `type: "limit"`

    - `max_list_cost: BetaMonetaryAmount`

      Maximum list cost the session may accrue. List price is used regardless of any negotiated discount, so the cap triggers at or before the point where the actual charge reaches this amount.

      - `amount: string`

        Amount in minor units of the currency, as an integer decimal string with no leading zeros: `"2500"` is $25.00 and `"50"` is fifty cents. The value is a string rather than a number so that no floating-point rounding is ever applied.

        maxLength: 19, pattern: ^(0|[1-9]\d*)$

      - `currency: BetaCurrency`

        Uppercase ISO 4217 currency code. `USD` is currently the only supported currency; the accepted set is closed and grows only when a new currency is priced.

  - `created_at: string`

    When the session was created, as an RFC 3339 timestamp.

    format: date-time

  - `environment_id: string`

  - `metadata: map[string]`

  - `outcome_evaluations: array of BetaManagedAgentsOutcomeEvaluationResource`

    Per-outcome evaluation state. One entry per `define_outcome` event sent to the session.

    - `type: "outcome_evaluation"`

    - `completed_at: string or null`

      When the outcome reached a terminal result. Null while `pending`/`running`/`evaluating`.

      format: date-time

    - `description: string`

      What the agent should produce.

    - `explanation: string or null`

      The grader's verdict text from the most recent evaluation. For `satisfied`, it explains why the criteria are met; for `needs_revision` (an intermediate verdict), what is missing; for `failed`, why the outcome is unrecoverable.

    - `iteration: number`

      0-indexed revision cycle the outcome is currently on.

      format: int32

    - `outcome_id: string`

      Server-generated ID for this outcome, prefixed with `outc_`.

    - `result: string`

      Current evaluation state: `pending` before the agent begins work, `running` while the agent produces or revises output, and `evaluating` while the grader scores it. `satisfied`, `max_iterations_reached`, `failed`, and `interrupted` are terminal.

  - `resources: array of BetaManagedAgentsSessionResource`

    - `BetaManagedAgentsGitHubRepositoryResource object`

      - `type: "github_repository"`

      - `id: string`

      - `created_at: string`

        When the resource was created, as an RFC 3339 timestamp.

        format: date-time

      - `mount_path: string`

      - `updated_at: string`

        When the resource was last updated, as an RFC 3339 timestamp.

        format: date-time

      - `url: string`

      - `checkout: optional BetaManagedAgentsBranchCheckout or BetaManagedAgentsCommitCheckout or null`

        - `BetaManagedAgentsBranchCheckout object`

          - `type: "branch"`

          - `name: string`

            Branch name to check out.

            minLength: 1, maxLength: 255

        - `BetaManagedAgentsCommitCheckout object`

          - `type: "commit"`

          - `sha: string`

            Full commit SHA to check out.

            minLength: 7, maxLength: 64, pattern: ^[0-9a-fA-F]+$

    - `BetaManagedAgentsFileResource object`

      - `type: "file"`

      - `id: string`

      - `created_at: string`

        When the resource was created, as an RFC 3339 timestamp.

        format: date-time

      - `file_id: string`

      - `mount_path: string`

      - `updated_at: string`

        When the resource was last updated, as an RFC 3339 timestamp.

        format: date-time

    - `BetaManagedAgentsMemoryStoreResource object`

      A memory store attached to an agent session.

      - `type: "memory_store"`

      - `memory_store_id: string`

        The memory store ID (`memstore_...`). Must belong to the caller's organization and workspace.

        pattern: ^memstore_[a-zA-Z0-9_]+$

      - `access: optional "read_write" or "read_only" or null`

        Access mode for the mounted store. Defaults to `read_write`. `read_only` mounts the store as a read-only filesystem.

        - `"read_write"`

        - `"read_only"`

      - `description: optional string`

        Description of the memory store, snapshotted at attach time. Rendered into the agent's system prompt. Empty string when the store has no description.

      - `instructions: optional string or null`

        Per-attachment guidance for the agent on how to use this store. Rendered into the memory section of the system prompt. Maximum 4096 characters.

        maxLength: 4096

      - `mount_path: optional string or null`

        Filesystem path where the store is mounted in the session container, e.g. `/mnt/memory/user-preferences`. Derived from the store's name. Output-only.

      - `name: optional string or null`

        Display name of the memory store, snapshotted at attach time. Later edits to the store's name do not propagate to this resource.

  - `stats: BetaManagedAgentsSessionStats`

    Timing statistics for the session.

    - `active_seconds: optional number`

      Cumulative time in seconds the session spent in `running` status, summed over each thread's own active time. Excludes idle time.

      format: double

    - `duration_seconds: optional number`

      Elapsed time in seconds since session creation. For terminated sessions, the value is frozen at the final update.

      format: double

  - `status: "rescheduling" or "running" or "idle" or "terminated"`

    - `"rescheduling"`

      A transient error occurred and the session is retrying automatically.

    - `"running"`

      Agent is actively executing.

    - `"idle"`

      Agent is waiting for input, including user messages or tool confirmations. Sessions start in `idle`.

    - `"terminated"`

      Session has ended, either because of an error or because it completed.

  - `title: string or null`

  - `updated_at: string`

    When the session was last updated, as an RFC 3339 timestamp.

    format: date-time

  - `usage: BetaManagedAgentsSessionUsage`

    Cumulative usage for the session: tokens, active time, list cost, and server-executed tool requests.

    - `active_seconds: optional number`

      Cumulative time in seconds during which the session had at least one thread in `running` status. Overlapping activity from concurrent threads is counted once, unlike `stats.active_seconds`, which sums each thread's own active time. For example, two threads that run over the same 60 seconds add 60 here and 120 to `stats.active_seconds`. The session's runtime cost is priced on this duration.

      format: double

    - `cache_creation: optional BetaManagedAgentsCacheCreationUsage`

      Tokens used to create prompt cache entries, broken down by cache TTL.

      - `ephemeral_1h_input_tokens: optional number`

        Tokens used to create 1-hour ephemeral cache entries.

        format: int64

      - `ephemeral_5m_input_tokens: optional number`

        Tokens used to create 5-minute ephemeral cache entries.

        format: int64

    - `cache_read_input_tokens: optional number`

      Total tokens read from prompt cache.

      format: int64

    - `input_tokens: optional number`

      Total input tokens consumed across all turns.

      format: int64

    - `list_cost: optional BetaMonetaryAmount or null`

      Cumulative list cost of the session across all turns, priced at public list rates. Absent until cost tracking is available for the session.

    - `output_tokens: optional number`

      Total output tokens generated across all turns.

      format: int64

    - `server_tool_use: optional BetaManagedAgentsServerToolUsage or null`

      Cumulative server-executed tool usage across all turns. Absent until server-tool tracking is available for the session.

      - `web_fetch_requests: optional number`

        Number of server-executed web fetch requests.

        format: int32

      - `web_search_requests: optional number`

        Number of server-executed web search requests.

        format: int32

  - `vault_ids: array of string`

    Vault IDs attached to the session at creation. Empty when no vaults were supplied.

  - `deployment_id: optional string or null`

    Deployment ID when the session was created from a deployment reference. Null otherwise.
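
Monetary amounts (`budget.max_list_cost.amount` and `usage.list_cost.amount`) are integer strings in minor units. A minimal sketch of validating and displaying one is below. It assumes `USD` with two decimal places, and the helper name `format_usd` is hypothetical.

```bash
# Hypothetical helper: validate a minor-unit amount and print it as dollars.
# Assumption: the currency is USD, so the last two digits are cents.
format_usd() {
  local amount="$1" dollars cents

  # Reject empty input, non-digits, and leading zeros: ^(0|[1-9]\d*)$
  case $amount in
    '' | *[!0-9]* | 0?*) return 1 ;;
  esac
  # Enforce maxLength: 19.
  [ "${#amount}" -le 19 ] || return 1

  # Left-pad to three digits so at least one dollar digit remains.
  while [ "${#amount}" -lt 3 ]; do amount="0$amount"; done

  dollars=${amount%??}        # everything except the last two digits
  cents=${amount#"$dollars"}  # the last two digits
  printf '$%s.%s\n' "$dollars" "$cents"
}

format_usd 2500  # prints $25.00
format_usd 50    # prints $0.50
```

The helper uses string operations only. A 19-digit amount can exceed the range of a signed 64-bit integer, so avoiding arithmetic keeps the result exact.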

## Example

```bash
curl "https://api.anthropic.com/v1/sessions/$SESSION_ID" \
    -H 'Content-Type: application/json' \
    -H 'anthropic-version: 2026-10-21' \
    -H 'anthropic-beta: managed-agents-2026-04-01' \
    -H "Authorization: Bearer $ANTHROPIC_API_KEY" \
    -d '{
          "title": "Order #1234 inquiry"
        }'
```
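
When the title comes from a variable, quotes or backslashes in it would break an inline JSON body. One way to wrap the same request is sketched below. The helpers `title_body` and `update_title` are hypothetical, and the escaping assumes a single-line title with no control characters.

```bash
# Hypothetical helper: build the JSON body for a title update.
# Assumption: the title has no newlines or other control characters.
title_body() {
  local escaped
  # Escape backslashes first, then double quotes.
  escaped=$(printf '%s' "$1" | sed -e 's/\\/\\\\/g' -e 's/"/\\"/g')
  printf '{"title":"%s"}\n' "$escaped"
}

# Hypothetical helper: send the update. curl uses POST when -d is given.
update_title() {
  curl "https://api.anthropic.com/v1/sessions/$1" \
    -H 'Content-Type: application/json' \
    -H 'anthropic-version: 2026-10-21' \
    -H 'anthropic-beta: managed-agents-2026-04-01' \
    -H "Authorization: Bearer $ANTHROPIC_API_KEY" \
    -d "$(title_body "$2")"
}

title_body 'Order "rush" inquiry'  # prints {"title":"Order \"rush\" inquiry"}
```

For arbitrary input, a full JSON encoder is safer, for example `jq -n --arg title "$TITLE" '{title: $title}'`.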

### Response (200)

```json
{
  "id": "sesn_011CZkZAtmR3yMPDzynEDxu7",
  "agent": {
    "id": "agent_011CZkYpogX7uDKUyvBTophP",
    "description": "A general-purpose starter agent.",
    "execution_identity": {
      "type": "service_account"
    },
    "mcp_servers": [
      {
        "name": "example-mcp",
        "type": "url",
        "url": "https://example-server.modelcontextprotocol.io/sse"
      }
    ],
    "model": {
      "id": "claude-opus-5-5",
      "effort": {
        "type": "low"
      },
      "inference_geo": "inference_geo",
      "speed": "standard"
    },
    "multiagent": null,
    "name": "My First Agent",
    "skills": [
      {
        "skill_id": "xlsx",
        "type": "anthropic",
        "version": "1"
      },
      {
        "skill_id": "skill_011CZkZFNu9hAbo3jZPRgTmx",
        "type": "custom",
        "version": "2"
      }
    ],
    "system": "You are a general-purpose agent that can research, write code, run commands, and use connected tools to complete the user's task end to end.",
    "tools": [
      {
        "configs": [],
        "default_config": {
          "enabled": true,
          "permission_policy": {
            "type": "always_ask"
          }
        },
        "type": "agent_toolset_20260401"
      }
    ],
    "type": "agent",
    "version": 1
  },
  "archived_at": null,
  "async_tools": {
    "type": "disabled"
  },
  "budget": null,
  "created_at": "2026-03-15T10:00:00Z",
  "environment_id": "env_011CZkZ9X2dpNyB7HsEFoRfW",
  "metadata": {},
  "outcome_evaluations": [
    {
      "completed_at": "2026-03-15T10:02:31Z",
      "description": "Produce a 2-page summary as summary.md",
      "explanation": "All five sections present with inline citations.",
      "iteration": 0,
      "outcome_id": "outc_011CZkZRSw2kEfs6ncTVmjxP",
      "result": "satisfied",
      "type": "outcome_evaluation"
    }
  ],
  "resources": [
    {
      "id": "sesrsc_011CZkZBJq5dWxk9fVLNcPht",
      "created_at": "2026-03-15T10:00:00Z",
      "file_id": "file_011CNha8iCJcU1wXNR6q4V8w",
      "mount_path": "/uploads/receipt.pdf",
      "type": "file",
      "updated_at": "2026-03-15T10:00:00Z"
    },
    {
      "id": "sesrsc_011CZkZCKr6eXym1gWMPdQiu",
      "created_at": "2026-03-15T10:00:00Z",
      "mount_path": "/workspace/example-repo",
      "type": "github_repository",
      "updated_at": "2026-03-15T10:00:00Z",
      "url": "https://github.com/example-org/example-repo",
      "checkout": {
        "name": "main",
        "type": "branch"
      }
    }
  ],
  "stats": {
    "active_seconds": 0,
    "duration_seconds": 0
  },
  "status": "idle",
  "title": "Order #1234 inquiry",
  "type": "session",
  "updated_at": "2026-03-15T10:00:00Z",
  "usage": {
    "active_seconds": 0,
    "cache_creation": {
      "ephemeral_1h_input_tokens": 0,
      "ephemeral_5m_input_tokens": 0
    },
    "cache_read_input_tokens": 0,
    "input_tokens": 0,
    "list_cost": {
      "amount": "2500",
      "currency": "USD"
    },
    "output_tokens": 0,
    "server_tool_use": {
      "web_fetch_requests": 0,
      "web_search_requests": 3
    }
  },
  "vault_ids": [
    "vlt_011CZkZDLs7fYzm1hXNPeRjv"
  ],
  "deployment_id": "deployment_id"
}
```
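
A client reading this response may want to know whether every entry in `outcome_evaluations` has finished. The sketch below checks `result` values against the four terminal states listed in the schema. Both function names are hypothetical, and treating unrecognized values as unfinished is an assumption.

```bash
# Hypothetical helper: succeed if a single result value is terminal.
is_terminal_result() {
  case $1 in
    satisfied | max_iterations_reached | failed | interrupted) return 0 ;;
    # pending, running, evaluating, and (by assumption) any unknown value
    *) return 1 ;;
  esac
}

# Hypothetical helper: succeed only if every result passed in is terminal.
all_outcomes_terminal() {
  local result
  for result in "$@"; do
    is_terminal_result "$result" || return 1
  done
  return 0
}

if all_outcomes_terminal satisfied failed; then
  echo "all outcomes finished"
fi
```

If the response is saved to a file such as `session.json` (a hypothetical name), `jq -r '.outcome_evaluations[].result' session.json` prints the values to pass in. A terminal result does not imply success: only `satisfied` means the criteria were met.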

## Example (Claude Platform on AWS)

```bash
curl "https://aws-external-anthropic.$AWS_REGION.api.aws/v1/sessions/$SESSION_ID" \
    -H 'Content-Type: application/json' \
    -H 'anthropic-version: 2026-10-21' \
    -H 'anthropic-beta: managed-agents-2026-04-01' \
    --aws-sigv4 "aws:amz:$AWS_REGION:aws-external-anthropic" \
    --user "$AWS_ACCESS_KEY_ID:$AWS_SECRET_ACCESS_KEY" \
    -H "x-amz-security-token: $AWS_SESSION_TOKEN" \
    -H "anthropic-workspace-id: $ANTHROPIC_AWS_WORKSPACE_ID" \
    -d '{
          "title": "Order #1234 inquiry"
        }'
```
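
AWS issues a session token only with temporary credentials, so a script that also runs with long-term access keys may need to omit that header. A minimal sketch, assuming the endpoint follows standard SigV4 behavior here; the function name `aws_update_session` is hypothetical.

```bash
# Hypothetical helper: send the update, adding the token header only when set.
# Assumption: the endpoint accepts requests without x-amz-security-token
# when they are signed with long-term credentials.
aws_update_session() {
  local session_id="$1" body="$2"

  # Reuse the positional parameters as the list of signing arguments.
  set -- --aws-sigv4 "aws:amz:$AWS_REGION:aws-external-anthropic" \
    --user "$AWS_ACCESS_KEY_ID:$AWS_SECRET_ACCESS_KEY"
  if [ -n "${AWS_SESSION_TOKEN:-}" ]; then
    set -- "$@" -H "x-amz-security-token: $AWS_SESSION_TOKEN"
  fi

  curl "https://aws-external-anthropic.$AWS_REGION.api.aws/v1/sessions/$session_id" \
    -H 'Content-Type: application/json' \
    -H 'anthropic-version: 2026-10-21' \
    -H 'anthropic-beta: managed-agents-2026-04-01' \
    -H "anthropic-workspace-id: $ANTHROPIC_AWS_WORKSPACE_ID" \
    "$@" \
    -d "$body"
}
```

Call it as `aws_update_session "$SESSION_ID" '{"title": "Order #1234 inquiry"}'`. The `--aws-sigv4` option requires curl 7.75.0 or later.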

## Example (Google Cloud, Anthropic managed)

```bash
curl "https://claude.googleapis.com/v1/projects/$ANTHROPIC_GOOGLE_CLOUD_PROJECT/locations/global/workspaces/$ANTHROPIC_GOOGLE_CLOUD_WORKSPACE_ID/invoke/v1/sessions/$SESSION_ID" \
    -H 'Content-Type: application/json' \
    -H 'anthropic-version: 2026-10-21' \
    -H 'anthropic-beta: managed-agents-2026-04-01' \
    -H "Authorization: Bearer $(gcloud auth application-default print-access-token)" \
    -d '{
          "title": "Order #1234 inquiry"
        }'
```
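
The three curl examples share the `/v1/sessions/{session_id}` path and differ in the base URL and authentication. A script that targets more than one platform could build the URL as sketched below. The base URLs are copied from those examples; the function name `session_url` and the labels `anthropic`, `aws`, and `gcp` are hypothetical.

```bash
# Hypothetical helper: print the session URL for a platform label and session ID.
session_url() {
  local base
  case $1 in
    anthropic) base="https://api.anthropic.com" ;;
    aws) base="https://aws-external-anthropic.${AWS_REGION}.api.aws" ;;
    gcp) base="https://claude.googleapis.com/v1/projects/${ANTHROPIC_GOOGLE_CLOUD_PROJECT}/locations/global/workspaces/${ANTHROPIC_GOOGLE_CLOUD_WORKSPACE_ID}/invoke" ;;
    *) return 1 ;;  # unknown platform label
  esac
  printf '%s/v1/sessions/%s\n' "$base" "$2"
}

session_url anthropic sesn_011CZkZAtmR3yMPDzynEDxu7
```

Authentication is left out because each platform handles it differently: an API key, SigV4 signing, or a Google Cloud access token.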