---
title: Update Session Resource
url: https://platform.claude.com/docs/en/api/beta/sessions/resources/update
---

# Update Session Resource

**POST** `/v1/sessions/{session_id}/resources/{resource_id}`

Updates a resource attached to a session by rotating its authorization token.

## Path parameters

- `session_id: string`

  ID of the session the resource is attached to.

- `resource_id: string`

  ID of the session resource to update.

## Headers

- `"anthropic-version": optional string`

  The version of the Claude API you want to use.

  For details on versioning and the version history, see [API versioning](https://platform.claude.com/docs/en/api/versioning?sdk=http).

- `"anthropic-beta": optional array of AnthropicBeta`

  Although the header is typed as optional, this endpoint is in beta, so requests must include `managed-agents-2026-04-01` in it.

  - `string`

  - `"computer-use-2024-10-22"`

  - `"computer-use-2025-01-24"`

  - `"output-128k-2025-02-19"`

  - `"mcp-client-2025-04-04"`

  - `"mcp-client-2025-11-20"`

  - `"dev-full-thinking-2025-05-14"`

  - `"interleaved-thinking-2025-05-14"`

  - `"code-execution-2025-05-22"`

  - `"context-1m-2025-08-07"`

  - `"context-management-2025-06-27"`

  - `"model-context-window-exceeded-2025-08-26"`

  - `"fast-mode-2026-02-01"`

  - `"output-300k-2026-03-24"`

  - `"user-profiles-2026-03-24"`

  - `"user-profiles-2026-08-18"`

  - `"user-profiles-2026-09-04"`

  - `"advisor-tool-2026-03-01"`

  - `"managed-agents-2026-04-01"`

  - `"dreaming-2026-04-21"`

  - `"thinking-token-count-2026-05-13"`

  - `"server-side-fallback-2026-06-01"`

  - `"server-side-fallback-2026-07-01"`

  - `"fallback-credit-2026-06-01"`

  - `"fallback-credit-2026-07-01"`

  - `"agent-memory-2026-07-22"`

  - `"mid-conversation-tool-changes-2026-07-01"`

  - `"compact-2026-01-12"`

  - `"computer-use-2025-11-24"`

  - `"mcp-tunnels-2026-06-22"`

  - `"structured-outputs-2025-11-13"`

  - `"task-budgets-2026-03-13"`

  - `"thinking-display-updates-2026-08-18"`

  - `"mid-conversation-output-config-2026-07-01"`

  - `"thinking-binding-controls-2026-08-01"`

  - `"mid-conversation-system-clear-at-2026-08-21"`

  - `"compact-2026-09-04"`

  - `"inline-tools-2026-09-15"`

  - `"mcp-client-2026-09-15"`

  - `"ce-plugins-2026-09-01"`

  - `"spend-limit-reads-2026-09-26"`

  - `"telemetry-destinations-2026-08-11"`

  - `"webhooks-2026-10-07"`

  - `"admin-user-sign-out-2026-10-08"`

  - `"message-threads-2026-08-12"`

  - `"analytics-usage-cost-2026-08-24"`

  - `"experimental-claude-tag-2026-10-21"`

  - `"admin-ip-allowlist-2026-10-22"`

  - `"ce-claude-code-managed-settings-2026-10-06"`

  - `"ce-connectors-2026-09-16"`

  - `"ce-project-tags-2026-10-09"`

  - `"efs-2026-10-01"`

  - `"google-managed-data-controls-2026-09-01"`

  - `"mcp-client-2026-11-21"`

  - `"platform-efs-attestation-2026-11-05"`

  - `"resumption-2026-10-08"`

  - `"thinking-display-titles-2026-12-01"`

  - `"user-profiles-billing-2026-10-01"`

- `"anthropic-workspace-id": optional string`

  Optional header to select the Workspace for this request. The value is a Workspace ID (for example, `wrkspc_011CZkZaBF1tNoB5wlCeusgy`).

  Only needed for credentials that can act on more than one Workspace. A credential that belongs to a specific Workspace may omit it; if sent, it must match that Workspace.
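
The header rules above can be sketched as a small helper that always sends the required beta and sends the Workspace header only when one is configured. This is a minimal sketch: `build_headers` is a hypothetical name, the version value is the one used in this page's examples, and several betas are joined with commas in one header.

```bash
# Hypothetical helper: print non-auth request headers, one per line.
# Any arguments are treated as extra beta names.
build_headers() {
  local betas="managed-agents-2026-04-01"  # required for this endpoint
  local extra
  for extra in "$@"; do
    # Multiple betas are sent as one comma-separated value.
    betas="$betas,$extra"
  done

  printf 'Content-Type: application/json\n'
  printf 'anthropic-version: 2026-10-21\n'
  printf 'anthropic-beta: %s\n' "$betas"

  # Omit the header entirely when no Workspace is configured.
  if [ -n "${ANTHROPIC_WORKSPACE_ID:-}" ]; then
    printf 'anthropic-workspace-id: %s\n' "$ANTHROPIC_WORKSPACE_ID"
  fi
}
```

With curl 7.55.0 or later, the output can be piped into `curl -H @-`, which reads headers from standard input.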

## Body parameters

- `authorization_token: string`

  New authorization token for the resource. Currently, only `github_repository` resources support token rotation.

  minLength: 1, maxLength: 4096
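
One way to catch an empty or oversized token before sending the request is to check the length limits locally while building the JSON body. This is a minimal sketch: `build_token_body` is a hypothetical name, and rejecting control characters is a local choice rather than a documented rule.

```bash
# Hypothetical helper: validate a token and print the JSON request body.
build_token_body() {
  local token="$1"
  local escaped

  # Enforce minLength 1 and maxLength 4096.
  if [ "${#token}" -lt 1 ] || [ "${#token}" -gt 4096 ]; then
    echo "authorization_token must be 1 to 4096 characters" >&2
    return 1
  fi

  # Local choice: reject control characters instead of escaping them.
  case "$token" in
    *[[:cntrl:]]*)
      echo "authorization_token contains control characters" >&2
      return 1
      ;;
  esac

  # Escape backslashes first, then double quotes, so the JSON stays valid.
  escaped="$(printf '%s' "$token" | sed -e 's/\\/\\\\/g' -e 's/"/\\"/g')"
  printf '{"authorization_token": "%s"}\n' "$escaped"
}

build_token_body "ghp_exampletoken"
# prints {"authorization_token": "ghp_exampletoken"}
```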

## Returns

The updated resource, as one of the following objects, distinguished by its `type` field.

- `BetaManagedAgentsGitHubRepositoryResource object`

  - `type: "github_repository"`

  - `id: string`

  - `created_at: string`

    A timestamp in RFC 3339 format.

    format: date-time

  - `mount_path: string`

  - `updated_at: string`

    A timestamp in RFC 3339 format.

    format: date-time

  - `url: string`

  - `checkout: optional BetaManagedAgentsBranchCheckout or BetaManagedAgentsCommitCheckout or null`

    - `BetaManagedAgentsBranchCheckout object`

      - `type: "branch"`

      - `name: string`

        Branch name to check out.

        minLength: 1, maxLength: 255

    - `BetaManagedAgentsCommitCheckout object`

      - `type: "commit"`

      - `sha: string`

        Full commit SHA to check out.

        minLength: 7, maxLength: 64, pattern: `^[0-9a-fA-F]+$`

- `BetaManagedAgentsFileResource object`

  - `type: "file"`

  - `id: string`

  - `created_at: string`

    A timestamp in RFC 3339 format.

    format: date-time

  - `file_id: string`

  - `mount_path: string`

  - `updated_at: string`

    A timestamp in RFC 3339 format.

    format: date-time

- `BetaManagedAgentsMemoryStoreResource object`

  A memory store attached to an agent session.

  - `type: "memory_store"`

  - `memory_store_id: string`

    The memory store ID (`memstore_...`). Must belong to the caller's organization and workspace.

    pattern: `^memstore_[a-zA-Z0-9_]+$`

  - `access: optional "read_write" or "read_only" or null`

    Access mode for the mounted store. Defaults to `read_write`. `read_only` mounts the store as a read-only filesystem.

    - `"read_write"`

    - `"read_only"`

  - `description: optional string`

    Description of the memory store, snapshotted at attach time. Rendered into the agent's system prompt. Empty string when the store has no description.

  - `instructions: optional string or null`

    Per-attachment guidance for the agent on how to use this store. Rendered into the memory section of the system prompt. Maximum 4096 characters.

    maxLength: 4096

  - `mount_path: optional string or null`

    Filesystem path where the store is mounted in the session container, e.g. `/mnt/memory/user-preferences`. Derived from the store's name. Output-only.

  - `name: optional string or null`

    Display name of the memory store, snapshotted at attach time. Later edits to the store's name do not propagate to this resource.
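
Because the three object shapes carry different fields, a client would typically branch on `type` before reading anything else. A minimal sketch, assuming `jq` is installed; `summarize_resource` and its one-line output format are hypothetical.

```bash
# Hypothetical helper: read a resource object on stdin, print a one-line summary.
# Assumption: jq is available on PATH.
summarize_resource() {
  jq -r '
    if .type == "github_repository" then
      # checkout is optional and nullable, and has its own type field
      "\(.type) \(.url) " +
        (if .checkout == null then "no-checkout"
         elif .checkout.type == "branch" then "branch:\(.checkout.name)"
         else "commit:\(.checkout.sha)" end)
    elif .type == "file" then
      "\(.type) \(.file_id) \(.mount_path)"
    elif .type == "memory_store" then
      # access defaults to read_write when it is missing or null
      "\(.type) \(.memory_store_id) \(.access // "read_write")"
    else
      error("unknown resource type: \(.type)")
    end'
}
```

The memory store branch reads `memory_store_id` because that object lists no `id` field, and the final `else` fails loudly rather than silently misreading an unfamiliar shape.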

## Example

```bash
# Passing a body with -d makes curl send a POST request.
curl "https://api.anthropic.com/v1/sessions/$SESSION_ID/resources/$RESOURCE_ID" \
    -H 'Content-Type: application/json' \
    -H 'anthropic-version: 2026-10-21' \
    -H 'anthropic-beta: managed-agents-2026-04-01' \
    -H "Authorization: Bearer $ANTHROPIC_API_KEY" \
    -d '{
          "authorization_token": "ghp_exampletoken"
        }'
```

### Response (200)

```json
{
  "id": "sesrsc_011CZkZCKr6eXym1gWMPdQiu",
  "created_at": "2026-03-15T10:00:00Z",
  "mount_path": "/workspace/example-repo",
  "type": "github_repository",
  "updated_at": "2026-03-15T10:00:00Z",
  "url": "https://github.com/example-org/example-repo",
  "checkout": {
    "name": "main",
    "type": "branch"
  }
}
```
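
By default, curl exits with status 0 even when the server returns an HTTP error, so a script may want a non-zero exit code when rotation fails. A minimal sketch of the same request as a reusable function, assuming curl 7.76.0 or later for `--fail-with-body`; `rotate_token` and `NEW_TOKEN` are hypothetical names.

```bash
# Hypothetical wrapper: read the JSON body on stdin and POST it to the endpoint.
# Assumption: curl 7.76.0 or later (for --fail-with-body).
rotate_token() {
  local session_id="$1"
  local resource_id="$2"

  # --fail-with-body exits non-zero on HTTP 400 or above but still prints the body.
  # -d @- reads the request body from standard input.
  curl --silent --show-error --fail-with-body \
      "https://api.anthropic.com/v1/sessions/$session_id/resources/$resource_id" \
      -H 'Content-Type: application/json' \
      -H 'anthropic-version: 2026-10-21' \
      -H 'anthropic-beta: managed-agents-2026-04-01' \
      -H "Authorization: Bearer $ANTHROPIC_API_KEY" \
      -d @-
}

# Usage (NEW_TOKEN is hypothetical and assumed to need no JSON escaping):
#   printf '{"authorization_token": "%s"}' "$NEW_TOKEN" \
#     | rotate_token "$SESSION_ID" "$RESOURCE_ID"
```

Reading the body from standard input keeps the new token out of curl's command-line arguments; the API key in the `Authorization` header is still passed as an argument.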

## Example (Claude Platform on AWS)

```bash
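# Signs the request with AWS SigV4 (--aws-sigv4 requires curl 7.75.0 or later).
# The x-amz-security-token header applies to temporary AWS credentials.
curl "https://aws-external-anthropic.$AWS_REGION.api.aws/v1/sessions/$SESSION_ID/resources/$RESOURCE_ID" \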
    -H 'Content-Type: application/json' \
    -H 'anthropic-version: 2026-10-21' \
    -H 'anthropic-beta: managed-agents-2026-04-01' \
    --aws-sigv4 "aws:amz:$AWS_REGION:aws-external-anthropic" \
    --user "$AWS_ACCESS_KEY_ID:$AWS_SECRET_ACCESS_KEY" \
    -H "x-amz-security-token: $AWS_SESSION_TOKEN" \
    -H "anthropic-workspace-id: $ANTHROPIC_AWS_WORKSPACE_ID" \
    -d '{
          "authorization_token": "ghp_exampletoken"
        }'
```

## Example (Google Cloud, Anthropic managed)

```bash
# Authenticates with an access token from Application Default Credentials.
curl "https://claude.googleapis.com/v1/projects/$ANTHROPIC_GOOGLE_CLOUD_PROJECT/locations/global/workspaces/$ANTHROPIC_GOOGLE_CLOUD_WORKSPACE_ID/invoke/v1/sessions/$SESSION_ID/resources/$RESOURCE_ID" \
    -H 'Content-Type: application/json' \
    -H 'anthropic-version: 2026-10-21' \
    -H 'anthropic-beta: managed-agents-2026-04-01' \
    -H "Authorization: Bearer $(gcloud auth application-default print-access-token)" \
    -d '{
          "authorization_token": "ghp_exampletoken"
        }'
```
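
The three examples share the same `/v1/sessions/{session_id}/resources/{resource_id}` suffix, so a script targeting more than one platform could select only the URL prefix. A minimal sketch using the URLs from those examples; `resource_url` and the platform labels `anthropic`, `aws`, and `gcp` are hypothetical, and authentication still differs per platform.

```bash
# Hypothetical helper: print the endpoint URL for a platform.
# Arguments: platform label (hypothetical), session ID, resource ID.
resource_url() {
  local platform="$1"
  local suffix="v1/sessions/$2/resources/$3"

  # ${VAR:?} aborts with an error when a required variable is unset or empty.
  case "$platform" in
    anthropic)
      printf 'https://api.anthropic.com/%s\n' "$suffix"
      ;;
    aws)
      printf 'https://aws-external-anthropic.%s.api.aws/%s\n' \
        "${AWS_REGION:?}" "$suffix"
      ;;
    gcp)
      printf 'https://claude.googleapis.com/v1/projects/%s/locations/global/workspaces/%s/invoke/%s\n' \
        "${ANTHROPIC_GOOGLE_CLOUD_PROJECT:?}" \
        "${ANTHROPIC_GOOGLE_CLOUD_WORKSPACE_ID:?}" "$suffix"
      ;;
    *)
      echo "unknown platform: $platform" >&2
      return 1
      ;;
  esac
}
```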