---
title: Update Slack Channel
url: https://platform.claude.com/docs/en/api/beta/organization/claude_tag/slack_channels/update
---

# Update Slack Channel

**POST** `/v1/organizations/claude_tag/slack_channels/{id}`

Change the settings a Slack channel stores. The update is partial: a setting left out is unchanged, and a setting sent as null is cleared, so the channel inherits it. The exception is `reply_mode`, which null never clears. If any value is refused, no setting in the request is stored. A group direct message takes no settings, so a request for one returns 400.
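
A minimal sketch of a request body that uses all three cases: one setting changed, one cleared and the rest left out. The choice of settings and values is illustrative only.

```bash
# Illustrative request body for a partial update.
#   enabled: sent with a value, so the channel stores true.
#   model:   sent as null, so the stored value is cleared and the channel inherits it.
#   environment_id, guest_policy, instructions, reply_mode: left out, so unchanged.
body='{
  "settings": {
    "enabled": true,
    "model": null
  }
}'

printf '%s\n' "$body"
```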

## Path parameters

- `id: string`

  The channel's identifier, starting with `slch_`.

## Headers

- `"anthropic-version": optional string`

  The version of the Claude API you want to use.

  Read more about [versioning and our version history](https://platform.claude.com/docs/en/api/versioning?sdk=http).

- `"anthropic-beta": optional array of AnthropicBeta`

  This endpoint is in beta: requests must send `experimental-claude-tag-2026-10-21` in this header.

  - `string`

  - `"computer-use-2024-10-22"`

  - `"computer-use-2025-01-24"`

  - `"output-128k-2025-02-19"`

  - `"mcp-client-2025-04-04"`

  - `"mcp-client-2025-11-20"`

  - `"dev-full-thinking-2025-05-14"`

  - `"interleaved-thinking-2025-05-14"`

  - `"code-execution-2025-05-22"`

  - `"context-1m-2025-08-07"`

  - `"context-management-2025-06-27"`

  - `"model-context-window-exceeded-2025-08-26"`

  - `"fast-mode-2026-02-01"`

  - `"output-300k-2026-03-24"`

  - `"user-profiles-2026-03-24"`

  - `"user-profiles-2026-08-18"`

  - `"user-profiles-2026-09-04"`

  - `"advisor-tool-2026-03-01"`

  - `"managed-agents-2026-04-01"`

  - `"dreaming-2026-04-21"`

  - `"thinking-token-count-2026-05-13"`

  - `"server-side-fallback-2026-06-01"`

  - `"server-side-fallback-2026-07-01"`

  - `"fallback-credit-2026-06-01"`

  - `"fallback-credit-2026-07-01"`

  - `"agent-memory-2026-07-22"`

  - `"mid-conversation-tool-changes-2026-07-01"`

  - `"compact-2026-01-12"`

  - `"computer-use-2025-11-24"`

  - `"mcp-tunnels-2026-06-22"`

  - `"structured-outputs-2025-11-13"`

  - `"task-budgets-2026-03-13"`

  - `"thinking-display-updates-2026-08-18"`

  - `"mid-conversation-output-config-2026-07-01"`

  - `"thinking-binding-controls-2026-08-01"`

  - `"mid-conversation-system-clear-at-2026-08-21"`

  - `"compact-2026-09-04"`

  - `"inline-tools-2026-09-15"`

  - `"mcp-client-2026-09-15"`

  - `"ce-plugins-2026-09-01"`

  - `"spend-limit-reads-2026-09-26"`

  - `"telemetry-destinations-2026-08-11"`

  - `"webhooks-2026-10-07"`

  - `"admin-user-sign-out-2026-10-08"`

  - `"message-threads-2026-08-12"`

  - `"analytics-usage-cost-2026-08-24"`

  - `"experimental-claude-tag-2026-10-21"`

  - `"admin-ip-allowlist-2026-10-22"`

  - `"ce-claude-code-managed-settings-2026-10-06"`

  - `"ce-connectors-2026-09-16"`

  - `"ce-project-tags-2026-10-09"`

  - `"efs-2026-10-01"`

  - `"google-managed-data-controls-2026-09-01"`

  - `"mcp-client-2026-11-21"`

  - `"platform-efs-attestation-2026-11-05"`

  - `"resumption-2026-10-08"`

  - `"thinking-display-titles-2026-12-01"`

  - `"user-profiles-billing-2026-10-01"`
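
A small sketch of building the `anthropic-beta` header so that the required value is always present. The `beta_header` helper is hypothetical, and sending several values as one comma-separated header is an assumption, since this page only describes the header as an array.

```bash
# Hypothetical helper: prints the anthropic-beta header line.
# The beta this endpoint requires always comes first; any arguments are appended.
# Assumption: multiple values are joined with commas in a single header.
beta_header() {
  value='experimental-claude-tag-2026-10-21'
  for extra in "$@"; do
    value="$value,$extra"
  done
  printf 'anthropic-beta: %s\n' "$value"
}

beta_header
# anthropic-beta: experimental-claude-tag-2026-10-21
```

The output can be passed to curl as `-H "$(beta_header)"`.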

## Body parameters

- `settings: BetaClaudeTagSettingsUpdate`

  The settings to change.

  - `enabled: optional boolean or null`

    Whether Claude is on. `true` on a channel turns Claude on in it even when its workspace stores `false`. Null clears it.

  - `environment_id: optional string or null`

    The environment Claude's sessions run in: the identifier of an active environment of the organization, starting with `env_`, or of a self-hosted runner pool of the organization that every member may use, starting with `ccpool_`. Null clears it.

    minLength: 1, maxLength: 64

  - `guest_policy: optional BetaClaudeTagGuestPolicy or null`

    What Claude does in a channel while a Slack guest is in it. Null clears it.

    - `BetaClaudeTagGuestPolicyAllow object`

      Claude answers in the channel.

      - `type: "allow"`

    - `BetaClaudeTagGuestPolicyRestrict object`

      Claude does not answer in the channel.

      - `type: "restrict"`

    - `BetaClaudeTagGuestPolicyChannelOnly object`

      Claude answers with only the Bundles attached to the channel itself.

      - `type: "channel_only"`

  - `instructions: optional string or null`

    Instructions for Claude, up to 8,192 characters after leading and trailing white space is trimmed. Null or blank text clears them.

  - `model: optional string or null`

    The model Claude uses: the identifier of a model, or the name of a model line, that the organization is entitled to for Claude Tag. Null clears it.

    minLength: 1, maxLength: 128

  - `reply_mode: optional BetaClaudeTagReplyMode or null`

    How Claude takes part in the channel: `automatic`, `mention_only`, `always_awake` or `thread`. Only a channel takes a reply mode: a workspace update that sends a value is refused, and one that sends null changes nothing.

    A stored reply mode can be changed but never cleared. Null sent to a channel that stores no reply mode changes nothing, and null sent to a channel that stores one is refused. To get Claude's default behavior, send `automatic`.

    - `BetaClaudeTagReplyModeAutomatic object`

      Claude reads along and joins in when it can help, and pauses on its own in quiet or busy channels.

      - `type: "automatic"`

    - `BetaClaudeTagReplyModeMentionOnly object`

      Claude replies only when it is @-mentioned.

      - `type: "mention_only"`

    - `BetaClaudeTagReplyModeAlwaysAwake object`

      Like `automatic`, but Claude never pauses on its own. Available where it is enabled for the channel.

      - `type: "always_awake"`

    - `BetaClaudeTagReplyModeThread object`

      Every new top-level message in the channel gets its own reply from Claude, in a thread under it. Available where it is enabled for the channel, and only once Claude has been used in the channel.

      - `type: "thread"`
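
The `reply_mode` rules for a channel can be sketched as a local check, followed by a body that shows `guest_policy` and `reply_mode` sent as objects with a `type` field. The `reply_mode_outcome` helper and its output words are hypothetical and only model the rules above; the API makes the actual decision.

```bash
# Hypothetical helper: predicts what sending reply_mode does to a channel.
# Usage: reply_mode_outcome STORED SENT  (the word null stands for JSON null)
reply_mode_outcome() {
  stored=$1
  sent=$2
  case "$sent" in
    null)
      # Null never clears a reply mode.
      if [ "$stored" = null ]; then echo unchanged; else echo refused; fi
      ;;
    automatic|mention_only)
      echo stored
      ;;
    always_awake|thread)
      # Depends on whether the mode is available in the channel.
      echo conditional
      ;;
    *)
      echo invalid
      ;;
  esac
}

reply_mode_outcome null null               # unchanged
reply_mode_outcome mention_only null       # refused
reply_mode_outcome mention_only automatic  # stored

# Illustrative body: return to the default reply behavior by sending automatic.
body='{"settings":{"guest_policy":{"type":"channel_only"},"reply_mode":{"type":"automatic"}}}'
printf '%s\n' "$body"
```

Because one refused value means no setting in the request is stored, a null `reply_mode` sent to a channel that stores one also discards the other changes in that request.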

## Returns

- `BetaClaudeTagSlackChannel object`

  A Slack channel set up for Claude Tag, with the settings it stores or, with `include_inherited`, the settings that apply in it.

  - `type: "slack_channel"`

  - `id: string`

    The channel's identifier, starting with `slch_`. It does not change while the channel stays set up, with one exception: a channel that is not configured can get a new identifier. A channel that is removed and set up again also gets a new one. The old identifier keeps returning 404; look the channel up by its Slack identifiers to get the new one.

  - `created_at: string`

    Time the channel was set up, by whichever route. It stays the same for as long as `id` does.

    format: date-time

  - `settings: BetaClaudeTagSettings`

    What the channel itself stores or, with `include_inherited`, what applies in it. `sources` says which settings level each value comes from.

    - `enabled: boolean or null`

      Whether Claude is on. The nearest settings level that sets it decides.

    - `environment_id: string or null`

      The environment Claude's sessions run in, starting with `env_`, or the identifier of a self-hosted runner pool, starting with `ccpool_`. The nearest settings level that sets it decides.

    - `guest_policy: BetaClaudeTagGuestPolicy or null`

      What Claude does in a channel while a Slack guest is in it. The nearest settings level that sets it decides.

      - `BetaClaudeTagGuestPolicyAllow object`

        Claude answers in the channel.

        - `type: "allow"`

      - `BetaClaudeTagGuestPolicyRestrict object`

        Claude does not answer in the channel.

        - `type: "restrict"`

      - `BetaClaudeTagGuestPolicyChannelOnly object`

        Claude answers with only the Bundles attached to the channel itself.

        - `type: "channel_only"`

    - `instructions: string or null`

      Instructions for Claude. Instructions add up: the text from every settings level that sets them is joined, broadest level first.

    - `model: string or null`

      The model Claude uses: a model identifier or the name of a model line. The nearest settings level that sets it decides. When none does, Claude uses the product's default model.

    - `reply_mode: BetaClaudeTagReplyMode or null`

      How Claude takes part in the channel. Only a channel stores a reply mode, and no settings level passes one on, so it is always null on a workspace. Null on a channel means the channel stores none yet: Claude then follows the reply mode chosen in Slack, or `automatic` if none was chosen. A stored reply mode can be changed but never cleared.

      - `BetaClaudeTagReplyModeAutomatic object`

        Claude reads along and joins in when it can help, and pauses on its own in quiet or busy channels.

        - `type: "automatic"`

      - `BetaClaudeTagReplyModeMentionOnly object`

        Claude replies only when it is @-mentioned.

        - `type: "mention_only"`

      - `BetaClaudeTagReplyModeAlwaysAwake object`

        Like `automatic`, but Claude never pauses on its own. Available where it is enabled for the channel.

        - `type: "always_awake"`

      - `BetaClaudeTagReplyModeThread object`

        Every new top-level message in the channel gets its own reply from Claude, in a thread under it. Available where it is enabled for the channel, and only once Claude has been used in the channel.

        - `type: "thread"`

  - `slack: BetaClaudeTagSlackChannelIdentifiers`

    Slack's own identifiers for the channel.

    - `channel_id: string`

      Slack's identifier for the channel, starting with `C` or `G`, such as `C0456EFGH`.

      minLength: 2, maxLength: 32

    - `workspace_id: string`

      Slack's identifier for the workspace the channel is in, starting with `T`, such as `T0123ABCD`.

      minLength: 2, maxLength: 32

  - `sources: BetaClaudeTagSettingSources`

    For each setting, the settings level its value in `settings` comes from.

    - `enabled: BetaClaudeTagSettingSource or null`

      The settings level `enabled` comes from.

      - `BetaClaudeTagSlackChannelSettingSource object`

        The value comes from the addressed Slack channel itself.

        - `type: "slack_channel"`

        - `slack_channel_id: string`

          The channel's identifier, starting with `slch_`.

      - `BetaClaudeTagSlackWorkspaceSettingSource object`

        The value comes from a Slack workspace of the organization.

        - `type: "slack_workspace"`

        - `slack_workspace_id: string`

          The workspace's identifier, starting with `slws_`.

      - `BetaClaudeTagSlackParentChannelSettingSource object`

        The value comes from the channel that a code channel was started from. A parent channel contributes `instructions` and `environment_id` only.

        - `type: "slack_parent_channel"`

        - `slack_channel_id: string`

          The parent channel's identifier, starting with `slch_`.

      - `BetaClaudeTagSlackDefaultSettingSource object`

        The value comes from the organization's Slack defaults, which have no identifier.

        - `type: "slack_default"`

      - `BetaClaudeTagDefaultSettingSource object`

        No settings level sets a value, and the built-in default applies.

        - `type: "default"`

      - `BetaClaudeTagSlackGridChannelSettingSource object`

        The value comes from the addressed channel as it is set up under another workspace of its Enterprise Grid: a channel shared across the Grid keeps one Slack channel identifier in every workspace that sees it.

        - `type: "slack_grid_channel"`

        - `slack: BetaClaudeTagSlackChannelIdentifiers`

          Slack's own identifiers for the channel under that other workspace.

    - `environment_id: BetaClaudeTagSettingSource or null`

      The settings level `environment_id` comes from.

    - `guest_policy: BetaClaudeTagSettingSource or null`

      The settings level `guest_policy` comes from.

    - `instructions: array of BetaClaudeTagSettingSource`

      Every settings level that contributes text to `instructions`, broadest first, in the order their text is joined. Empty when none does.

      - `BetaClaudeTagSlackChannelSettingSource object`

        The value comes from the addressed Slack channel itself.

      - `BetaClaudeTagSlackWorkspaceSettingSource object`

        The value comes from a Slack workspace of the organization.

      - `BetaClaudeTagSlackParentChannelSettingSource object`

        The value comes from the channel that a code channel was started from. A parent channel contributes `instructions` and `environment_id` only.

      - `BetaClaudeTagSlackDefaultSettingSource object`

        The value comes from the organization's Slack defaults, which have no identifier.

      - `BetaClaudeTagDefaultSettingSource object`

        No settings level sets a value, and the built-in default applies.

      - `BetaClaudeTagSlackGridChannelSettingSource object`

        The value comes from the addressed channel as it is set up under another workspace of its Enterprise Grid: a channel shared across the Grid keeps one Slack channel identifier in every workspace that sees it.

    - `model: BetaClaudeTagSettingSource or null`

      The settings level `model` comes from.

    - `reply_mode: BetaClaudeTagSettingSource or null`

      The settings level `reply_mode` comes from: the channel, when it stores one. With `include_inherited=true` and no stored mode, the source is `default`.

  - `updated_at: string`

    Time Claude Tag's record of the channel last changed. It moves on every change to a setting, and it can also move when data that no response includes changes. A later value is therefore a signal to read the channel again, not proof that a setting changed. Attaching or detaching a Bundle does not by itself move it.

    format: date-time
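
The two ways an inherited value is resolved can be sketched as below: for `enabled`, `environment_id`, `guest_policy` and `model` the nearest level that sets a value decides, while `instructions` are joined. Both helpers are hypothetical. The sketch uses three levels (channel, workspace, Slack defaults, from nearest to broadest) and leaves out parent and Grid channels.

```bash
# Hypothetical helper: the first level that sets a value wins.
# Pass the levels nearest first; the word null means "not set at this level".
nearest_value() {
  for value in "$@"; do
    if [ "$value" != null ]; then
      printf '%s\n' "$value"
      return 0
    fi
  done
  echo default  # No level sets it, so the built-in default applies.
}

# Hypothetical helper: keeps the text of every level that sets instructions.
# Pass the levels broadest first. It lists the texts in the order they are joined.
join_instructions() {
  for text in "$@"; do
    if [ "$text" != null ]; then
      printf '%s\n' "$text"
    fi
  done
}

# Order: channel, workspace, Slack defaults.
nearest_value true false null  # true
nearest_value null false true  # false
nearest_value null null null   # default

# Order: Slack defaults, workspace, channel. The texts are illustrative.
join_instructions 'Be brief.' null 'Answer in threads.'
```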

## Errors

Any method can also return the general [HTTP errors](https://platform.claude.com/docs/en/api/errors?sdk=http).

Each code below is the value of `error.details.error_code` in the response body.

- `api_key_scope_missing` (HTTP status 403)

  The API key lacks the scope the request needs: `read:claude_tag` for a read, `write:claude_tag` for a change.

- `claude_tag_writes_not_enabled` (HTTP status 403)

  Changes through the Claude Tag API are not enabled for the organization.

- `compliance_configuration_restricted` (HTTP status 403)

  The organization's compliance configuration does not let Claude Tag store anything new.

- `organization_level_scoped_api_key_required` (HTTP status 403)

  The credential is not a scoped API key that is bound at the organization level.

- `environment_not_found` (HTTP status 404)

  `settings.environment_id` names no environment within the organization's reach.

- `slack_channel_set_up_environment_not_found` (HTTP status 404)

  `settings.environment_id` names no environment within the organization's reach, and the request had already set the channel up. The channel stays set up with every setting unset.

- `slack_channel_set_up_settings_conflict` (HTTP status 409)

  The request set the channel up, and something else then changed or removed the channel. No value in `settings` was stored.
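
One way a script might branch on these codes is sketched below. The `error_code` and `next_step` helpers are hypothetical, the suggested actions are one reading of the descriptions above, and the sample body is trimmed to the only field this page documents.

```bash
# Hypothetical helper: reads a response body on stdin and prints its error_code.
# A simple pattern match; a JSON parser is the safer choice in production.
error_code() {
  sed -n 's/.*"error_code"[[:space:]]*:[[:space:]]*"\([^"]*\)".*/\1/p'
}

# Hypothetical helper: maps a code to a suggested action.
next_step() {
  case "$1" in
    api_key_scope_missing)
      echo 'use a key with the write:claude_tag scope' ;;
    organization_level_scoped_api_key_required)
      echo 'use a scoped key bound at the organization level' ;;
    claude_tag_writes_not_enabled|compliance_configuration_restricted)
      echo 'stop: the organization does not allow this change' ;;
    environment_not_found|slack_channel_set_up_environment_not_found)
      echo 'fix environment_id and resend the settings' ;;
    slack_channel_set_up_settings_conflict)
      echo 'read the channel again before resending' ;;
    *)
      echo 'handle as a general HTTP error' ;;
  esac
}

# Illustrative body, trimmed to error.details.error_code.
body='{"error":{"details":{"error_code":"api_key_scope_missing"}}}'
next_step "$(printf '%s\n' "$body" | error_code)"
# use a key with the write:claude_tag scope
```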

## Example

```bash
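# ID is the channel's identifier, starting with slch_.
# An empty settings object leaves every stored setting unchanged.
curl "https://api.anthropic.com/v1/organizations/claude_tag/slack_channels/$ID" \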
    -H 'Content-Type: application/json' \
    -H 'anthropic-version: 2026-10-21' \
    -H 'anthropic-beta: experimental-claude-tag-2026-10-21' \
    -H "Authorization: Bearer $ANTHROPIC_API_KEY" \
    -d '{
          "settings": {}
        }'
```

### Response (200)

```json
{
  "id": "id",
  "created_at": "2019-12-27T18:11:19.117Z",
  "settings": {
    "enabled": true,
    "environment_id": "environment_id",
    "guest_policy": {
      "type": "allow"
    },
    "instructions": "instructions",
    "model": "model",
    "reply_mode": {
      "type": "automatic"
    }
  },
  "slack": {
    "channel_id": "C0456EFGH",
    "workspace_id": "T0123ABCD"
  },
  "sources": {
    "enabled": {
      "slack_channel_id": "slack_channel_id",
      "type": "slack_channel"
    },
    "environment_id": {
      "slack_channel_id": "slack_channel_id",
      "type": "slack_channel"
    },
    "guest_policy": {
      "slack_channel_id": "slack_channel_id",
      "type": "slack_channel"
    },
    "instructions": [
      {
        "slack_channel_id": "slack_channel_id",
        "type": "slack_channel"
      }
    ],
    "model": {
      "slack_channel_id": "slack_channel_id",
      "type": "slack_channel"
    },
    "reply_mode": {
      "slack_channel_id": "slack_channel_id",
      "type": "slack_channel"
    }
  },
  "type": "slack_channel",
  "updated_at": "2019-12-27T18:11:19.117Z"
}
```
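
For repeated use, the same request can be wrapped in a function that also prints the HTTP status. This is a sketch: `update_channel` and the sample settings are hypothetical, while the URL and headers are copied from the example request. It assumes `ANTHROPIC_API_KEY` is set.

```bash
# Hypothetical wrapper. Usage: update_channel CHANNEL_ID SETTINGS_JSON
# Prints the response body, then the HTTP status code on its own line.
update_channel() {
  curl -sS "https://api.anthropic.com/v1/organizations/claude_tag/slack_channels/$1" \
      -H 'Content-Type: application/json' \
      -H 'anthropic-version: 2026-10-21' \
      -H 'anthropic-beta: experimental-claude-tag-2026-10-21' \
      -H "Authorization: Bearer $ANTHROPIC_API_KEY" \
      -d "{\"settings\": $2}" \
      -w '\n%{http_code}\n'
}

# Illustrative call, assuming ID holds a channel identifier:
# update_channel "$ID" '{"reply_mode": {"type": "mention_only"}, "instructions": null}'
```

Passing `-d` makes curl send a POST, so no explicit method flag is needed.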