---
title: Update Slack Workspace
url: https://platform.claude.com/docs/en/api/beta/organization/claude_tag/slack_workspaces/update
---

# Update Slack Workspace

**POST** `/v1/organizations/claude_tag/slack_workspaces/{id}`

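Change the settings a Slack workspace stores. The update is partial: a setting left out of the request is unchanged, and a setting sent as null is cleared, so the workspace inherits its value. The exception is `reply_mode`, which a workspace never stores. The update is also all-or-nothing: if any value is refused, no setting in the request is stored.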
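
A minimal sketch of the three cases (set, clear, leave unchanged) in one request body. The `update_workspace` helper and the `BODY` variable are hypothetical names; the URL and headers are copied from this page's curl example.

```bash
# Hypothetical helper: $1 is the workspace id (slws_...), $2 is the JSON body.
# curl sends a POST because -d is present.
update_workspace() {
  curl -sS "https://api.anthropic.com/v1/organizations/claude_tag/slack_workspaces/$1" \
    -H 'Content-Type: application/json' \
    -H 'anthropic-version: 2026-10-21' \
    -H 'anthropic-beta: experimental-claude-tag-2026-10-21' \
    -H "Authorization: Bearer $ANTHROPIC_API_KEY" \
    -d "$2"
}

# enabled: sent with a value, so the workspace stores it.
# model: sent as null, so it is cleared and the workspace inherits it.
# Every other setting: left out, so it is unchanged.
BODY='{"settings": {"enabled": true, "model": null}}'
```

With `ID` and `ANTHROPIC_API_KEY` set, `update_workspace "$ID" "$BODY"` would send the request.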

## Path parameters

- `id: string`

  The workspace's identifier, starting with `slws_`.
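
The path takes the `slws_` identifier, which is different from Slack's own workspace identifier (starting with `T`). One way to catch a mix-up before sending is sketched here; `workspace_url` and `slws_example` are hypothetical names.

```bash
# Hypothetical helper: print the endpoint URL for an slws_ identifier,
# or print a message to stderr and fail for anything else.
workspace_url() {
  case "$1" in
    slws_?*)
      printf '%s\n' "https://api.anthropic.com/v1/organizations/claude_tag/slack_workspaces/$1"
      ;;
    *)
      echo "expected an identifier starting with slws_, got: $1" >&2
      return 1
      ;;
  esac
}

# slws_example is a placeholder, not a real workspace.
workspace_url slws_example
```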

## Headers

- `"anthropic-version": optional string`

  The version of the Claude API you want to use.

  Read more about [versioning and our version history](https://platform.claude.com/docs/en/api/versioning?sdk=http).

- `"anthropic-beta": optional array of AnthropicBeta`

  This endpoint is in beta: although the header is typed as optional, every request must include `experimental-claude-tag-2026-10-21` in it.

  - `string`

  - `"computer-use-2024-10-22"`

  - `"computer-use-2025-01-24"`

  - `"output-128k-2025-02-19"`

  - `"mcp-client-2025-04-04"`

  - `"mcp-client-2025-11-20"`

  - `"dev-full-thinking-2025-05-14"`

  - `"interleaved-thinking-2025-05-14"`

  - `"code-execution-2025-05-22"`

  - `"context-1m-2025-08-07"`

  - `"context-management-2025-06-27"`

  - `"model-context-window-exceeded-2025-08-26"`

  - `"fast-mode-2026-02-01"`

  - `"output-300k-2026-03-24"`

  - `"user-profiles-2026-03-24"`

  - `"user-profiles-2026-08-18"`

  - `"user-profiles-2026-09-04"`

  - `"advisor-tool-2026-03-01"`

  - `"managed-agents-2026-04-01"`

  - `"dreaming-2026-04-21"`

  - `"thinking-token-count-2026-05-13"`

  - `"server-side-fallback-2026-06-01"`

  - `"server-side-fallback-2026-07-01"`

  - `"fallback-credit-2026-06-01"`

  - `"fallback-credit-2026-07-01"`

  - `"agent-memory-2026-07-22"`

  - `"mid-conversation-tool-changes-2026-07-01"`

  - `"compact-2026-01-12"`

  - `"computer-use-2025-11-24"`

  - `"mcp-tunnels-2026-06-22"`

  - `"structured-outputs-2025-11-13"`

  - `"task-budgets-2026-03-13"`

  - `"thinking-display-updates-2026-08-18"`

  - `"mid-conversation-output-config-2026-07-01"`

  - `"thinking-binding-controls-2026-08-01"`

  - `"mid-conversation-system-clear-at-2026-08-21"`

  - `"compact-2026-09-04"`

  - `"inline-tools-2026-09-15"`

  - `"mcp-client-2026-09-15"`

  - `"ce-plugins-2026-09-01"`

  - `"spend-limit-reads-2026-09-26"`

  - `"telemetry-destinations-2026-08-11"`

  - `"webhooks-2026-10-07"`

  - `"admin-user-sign-out-2026-10-08"`

  - `"message-threads-2026-08-12"`

  - `"analytics-usage-cost-2026-08-24"`

  - `"experimental-claude-tag-2026-10-21"`

  - `"admin-ip-allowlist-2026-10-22"`

  - `"ce-claude-code-managed-settings-2026-10-06"`

  - `"ce-connectors-2026-09-16"`

  - `"ce-project-tags-2026-10-09"`

  - `"efs-2026-10-01"`

  - `"google-managed-data-controls-2026-09-01"`

  - `"mcp-client-2026-11-21"`

  - `"platform-efs-attestation-2026-11-05"`

  - `"resumption-2026-10-08"`

  - `"thinking-display-titles-2026-12-01"`

  - `"user-profiles-billing-2026-10-01"`
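
A minimal sketch that builds the `anthropic-beta` header so the required value is always present. It assumes several beta names are sent as one comma-separated header value; `beta_header` is a hypothetical name.

```bash
# Hypothetical helper: print the anthropic-beta header line.
# The required beta comes first; any arguments are extra beta names.
# Assumption: multiple names are joined with commas.
beta_header() {
  required='experimental-claude-tag-2026-10-21'
  value=$required
  for extra in "$@"; do
    # Skip the required name if the caller passed it again.
    if [ "$extra" != "$required" ]; then
      value="$value,$extra"
    fi
  done
  printf 'anthropic-beta: %s\n' "$value"
}

beta_header
# anthropic-beta: experimental-claude-tag-2026-10-21
```

The output can be passed to curl as `-H "$(beta_header)"`.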

## Body parameters

- `settings: BetaClaudeTagSettingsUpdate`

  The settings to change.

  - `enabled: optional boolean or null`

    Whether Claude is on. A channel that stores `true` has Claude on even when its workspace stores `false`. Null clears it.

  - `environment_id: optional string or null`

    The environment Claude's sessions run in. Send the identifier of either an active environment of the organization (starting with `env_`) or a self-hosted runner pool of the organization that every member may use (starting with `ccpool_`). Null clears it.

    minLength: 1, maxLength: 64

  - `guest_policy: optional BetaClaudeTagGuestPolicy or null`

    What Claude does in a channel while a Slack guest is in it. Null clears it.

    - `BetaClaudeTagGuestPolicyAllow object`

      Claude answers in the channel.

      - `type: "allow"`

    - `BetaClaudeTagGuestPolicyRestrict object`

      Claude does not answer in the channel.

      - `type: "restrict"`

    - `BetaClaudeTagGuestPolicyChannelOnly object`

      Claude answers with only the Bundles attached to the channel itself.

      - `type: "channel_only"`

  - `instructions: optional string or null`

    Instructions for Claude, up to 8,192 characters after leading and trailing white space is trimmed. Null or blank text clears them.

  - `model: optional string or null`

    The model Claude uses: the identifier of a model, or the name of a model line, that the organization is entitled to for Claude Tag. Null clears it.

    minLength: 1, maxLength: 128

  - `reply_mode: optional BetaClaudeTagReplyMode or null`

    How Claude takes part in the channel: `automatic`, `mention_only`, `always_awake` or `thread`. Only a channel accepts a reply mode: a workspace update that sends a value is refused, and one that sends null changes nothing. A stored reply mode can be changed but never cleared, so null never clears it: null sent to a channel that stores no reply mode changes nothing, and null sent to a channel that stores one is refused. To get Claude's default behavior, send `automatic`.

    - `BetaClaudeTagReplyModeAutomatic object`

      Claude reads along and joins in when it can help, and pauses on its own in quiet or busy channels.

      - `type: "automatic"`

    - `BetaClaudeTagReplyModeMentionOnly object`

      Claude replies only when it is @-mentioned.

      - `type: "mention_only"`

    - `BetaClaudeTagReplyModeAlwaysAwake object`

      Like `automatic`, but Claude never pauses on its own. Available where it is enabled for the channel.

      - `type: "always_awake"`

    - `BetaClaudeTagReplyModeThread object`

      Every new top-level message in the channel gets its own reply from Claude, in a thread under it. Available where it is enabled for the channel, and only once Claude has been used in the channel.

      - `type: "thread"`
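
Because one refused value rejects the whole request, it can help to check values locally first. This sketch applies the limits above to `instructions` and `environment_id` and shows a workspace body. The helper names are hypothetical.

```bash
# Hypothetical helper: print "clear", "ok" or "too_long" for instructions text.
check_instructions() {
  text=$1
  text=${text#"${text%%[![:space:]]*}"}   # trim leading white space
  text=${text%"${text##*[![:space:]]}"}   # trim trailing white space
  if [ -z "$text" ]; then
    echo clear                            # blank text clears the setting
  elif [ "${#text}" -le 8192 ]; then
    echo ok
  else
    echo too_long
  fi
}

# Hypothetical helper: succeed when the prefix and length look valid.
# Only the API can confirm that the environment or pool exists.
valid_environment_id() {
  case "$1" in
    env_* | ccpool_*) [ "${#1}" -le 64 ] ;;
    *) return 1 ;;
  esac
}

# guest_policy is an object with a "type" field, not a bare string.
# reply_mode is left out, since a workspace update that sends a value is refused.
BODY='{
  "settings": {
    "guest_policy": {"type": "channel_only"},
    "instructions": "Keep replies short."
  }
}'

check_instructions '  Keep replies short.  '   # ok
check_instructions '   '                       # clear
```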

## Returns

- `BetaClaudeTagSlackWorkspace object`

  A Slack workspace the organization has connected, either directly or through its Slack Enterprise Grid. The object holds the settings the workspace stores or, with `include_inherited`, the settings that apply in it.

  - `type: "slack_workspace"`

  - `id: string`

    The workspace's identifier, starting with `slws_`. It does not change while the workspace stays set up. A workspace that is removed and set up again gets a new identifier, and the old one keeps returning 404; look the workspace up by its Slack identifier to find the new one.

  - `created_at: string`

    Time the workspace was set up, regardless of how it was set up. It stays the same as long as `id` does.

    format: date-time

  - `settings: BetaClaudeTagSettings`

    What the workspace itself stores or, with `include_inherited`, what applies in it. `sources` says which.

    - `enabled: boolean or null`

      Whether Claude is on. The value comes from the nearest settings level that sets it.

    - `environment_id: string or null`

      The identifier of the environment Claude's sessions run in (starting with `env_`) or of a self-hosted runner pool (starting with `ccpool_`). The value comes from the nearest settings level that sets it.

    - `guest_policy: BetaClaudeTagGuestPolicy or null`

      What Claude does in a channel while a Slack guest is in it. The value comes from the nearest settings level that sets it.

      - `BetaClaudeTagGuestPolicyAllow object`

        Claude answers in the channel.

        - `type: "allow"`

      - `BetaClaudeTagGuestPolicyRestrict object`

        Claude does not answer in the channel.

        - `type: "restrict"`

      - `BetaClaudeTagGuestPolicyChannelOnly object`

        Claude answers with only the Bundles attached to the channel itself.

        - `type: "channel_only"`

    - `instructions: string or null`

      Instructions for Claude. Instructions add up: the text of every settings level that sets it is joined, broadest first.

    - `model: string or null`

      The model Claude uses: a model identifier or the name of a model line. The value comes from the nearest settings level that sets it. When no level sets it, Claude uses the product's default model.

    - `reply_mode: BetaClaudeTagReplyMode or null`

      How Claude takes part in the channel. Only a channel stores a reply mode, and no settings level passes one on, so it is always null on a workspace. Null on a channel means the channel stores none yet: Claude then follows the reply mode chosen in Slack, or `automatic` if none was chosen. A stored reply mode can be changed but never cleared.

      - `BetaClaudeTagReplyModeAutomatic object`

        Claude reads along and joins in when it can help, and pauses on its own in quiet or busy channels.

        - `type: "automatic"`

      - `BetaClaudeTagReplyModeMentionOnly object`

        Claude replies only when it is @-mentioned.

        - `type: "mention_only"`

      - `BetaClaudeTagReplyModeAlwaysAwake object`

        Like `automatic`, but Claude never pauses on its own. Available where it is enabled for the channel.

        - `type: "always_awake"`

      - `BetaClaudeTagReplyModeThread object`

        Every new top-level message in the channel gets its own reply from Claude, in a thread under it. Available where it is enabled for the channel, and only once Claude has been used in the channel.

        - `type: "thread"`

  - `slack: BetaClaudeTagSlackWorkspaceIdentifiers`

    Slack's own identifier for the workspace.

    - `workspace_id: string`

      Slack's identifier for the workspace, starting with `T`, such as `T0123ABCD`.

  - `sources: BetaClaudeTagSettingSources`

    For each setting, the settings level its value in `settings` comes from.

    - `enabled: BetaClaudeTagSettingSource or null`

      The settings level `enabled` comes from.

      - `BetaClaudeTagSlackChannelSettingSource object`

        The value comes from the addressed Slack channel itself.

        - `type: "slack_channel"`

        - `slack_channel_id: string`

          The channel's identifier, starting with `slch_`.

      - `BetaClaudeTagSlackWorkspaceSettingSource object`

        The value comes from a Slack workspace of the organization.

        - `type: "slack_workspace"`

        - `slack_workspace_id: string`

          The workspace's identifier, starting with `slws_`.

      - `BetaClaudeTagSlackParentChannelSettingSource object`

        The value comes from the channel that a code channel was started from. A parent channel contributes `instructions` and `environment_id` only.

        - `type: "slack_parent_channel"`

        - `slack_channel_id: string`

          The parent channel's identifier, starting with `slch_`.

      - `BetaClaudeTagSlackDefaultSettingSource object`

        The value comes from the organization's Slack defaults, which have no identifier.

        - `type: "slack_default"`

      - `BetaClaudeTagDefaultSettingSource object`

        No settings level sets a value, and the built-in default applies.

        - `type: "default"`

      - `BetaClaudeTagSlackGridChannelSettingSource object`

        The value comes from the addressed channel as it is set up under another workspace of its Enterprise Grid: a channel shared across the Grid keeps one Slack channel identifier in every workspace that sees it.

        - `type: "slack_grid_channel"`

        - `slack: BetaClaudeTagSlackChannelIdentifiers`

          Slack's own identifiers for the channel under that other workspace.

          - `channel_id: string`

            Slack's identifier for the channel, starting with `C` or `G`, such as `C0456EFGH`.

            minLength: 2, maxLength: 32

          - `workspace_id: string`

            Slack's identifier for the workspace the channel is in, starting with `T`, such as `T0123ABCD`.

            minLength: 2, maxLength: 32

    - `environment_id: BetaClaudeTagSettingSource or null`

      The settings level `environment_id` comes from.

    - `guest_policy: BetaClaudeTagSettingSource or null`

      The settings level `guest_policy` comes from.

    - `instructions: array of BetaClaudeTagSettingSource`

      Every settings level that contributes text to `instructions`, broadest first, in the order their text is joined. Empty when none does.

      - `BetaClaudeTagSlackChannelSettingSource object`

        The value comes from the addressed Slack channel itself.

      - `BetaClaudeTagSlackWorkspaceSettingSource object`

        The value comes from a Slack workspace of the organization.

      - `BetaClaudeTagSlackParentChannelSettingSource object`

        The value comes from the channel that a code channel was started from. A parent channel contributes `instructions` and `environment_id` only.

      - `BetaClaudeTagSlackDefaultSettingSource object`

        The value comes from the organization's Slack defaults, which have no identifier.

      - `BetaClaudeTagDefaultSettingSource object`

        No settings level sets a value, and the built-in default applies.

      - `BetaClaudeTagSlackGridChannelSettingSource object`

        The value comes from the addressed channel as it is set up under another workspace of its Enterprise Grid: a channel shared across the Grid keeps one Slack channel identifier in every workspace that sees it.

    - `model: BetaClaudeTagSettingSource or null`

      The settings level `model` comes from.

    - `reply_mode: BetaClaudeTagSettingSource or null`

      The settings level `reply_mode` comes from: the channel, when it stores one. With `include_inherited=true` and no stored mode, the source is `default`.

  - `updated_at: string`

    Time Claude Tag's record of the workspace last changed. It advances on every change to a setting, and it can also advance when data that no response exposes changes. A later value is therefore a signal to read the workspace again, not proof that a setting changed. Attaching or detaching a Bundle does not by itself advance it.

    format: date-time
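
The two inheritance rules described above (the nearest level wins for most settings, while instructions add up) can be sketched locally as follows. This is an illustration, not the service's implementation. It uses the three levels ordered broadest first (Slack defaults, workspace, channel), ignores parent and Grid channels, uses an empty string for "not set", and joins instructions with a blank line between levels. The function names and sample values are hypothetical.

```bash
# Arguments are given broadest first:
# Slack defaults, workspace, channel. An empty string means "not set".

# Hypothetical: the last non-empty argument is the nearest level that sets it.
nearest_value() {
  result=''
  for value in "$@"; do
    if [ -n "$value" ]; then result=$value; fi
  done
  printf '%s\n' "$result"
}

# Hypothetical: print every level's text, broadest first,
# with a blank line between levels.
joined_instructions() {
  first=1
  for text in "$@"; do
    if [ -n "$text" ]; then
      if [ -z "$first" ]; then printf '\n'; fi
      printf '%s\n' "$text"
      first=''
    fi
  done
}

nearest_value '' false true   # true: the channel overrides the workspace
nearest_value true false ''   # false: the channel inherits from the workspace

joined_instructions 'Be polite.' 'Keep replies short.' ''
# Be polite.
#
# Keep replies short.
```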

## Errors

In addition to the codes listed here, any method can return the general [HTTP errors](https://platform.claude.com/docs/en/api/errors?sdk=http).

Each code below is the value of `error.details.error_code` in the response body.

- `api_key_scope_missing` (HTTP status 403)

  The API key lacks the scope the request needs: `read:claude_tag` for a read, `write:claude_tag` for a change.

- `claude_tag_writes_not_enabled` (HTTP status 403)

  Changes through the Claude Tag API are not enabled for the organization.

- `compliance_configuration_restricted` (HTTP status 403)

  The organization's compliance configuration does not let Claude Tag store anything new.

- `organization_level_scoped_api_key_required` (HTTP status 403)

  The credential is not a scoped API key that is bound at the organization level.

- `environment_not_found` (HTTP status 404)

  `settings.environment_id` does not name an environment the organization can reach.

- `slack_channel_set_up_environment_not_found` (HTTP status 404)

  `settings.environment_id` does not name an environment the organization can reach, and the request had already set the channel up. The channel stays set up with every setting unset.

- `slack_channel_set_up_settings_conflict` (HTTP status 409)

  The request set the channel up, and something else then changed or removed the channel. None of the values in `settings` were stored.
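
A minimal sketch of branching on these codes. The helper names, the suggested next steps and the sample body are hypothetical; only the `error.details.error_code` path and the codes come from this page. It assumes `error_code` appears once in the body, and a JSON parser would be more robust than `sed`.

```bash
# Hypothetical helper: read a response body on stdin and print its error_code.
# Assumption: the "error_code" key appears only once in the body.
error_code() {
  sed -n 's/.*"error_code"[[:space:]]*:[[:space:]]*"\([^"]*\)".*/\1/p'
}

# Hypothetical helper: map a code to a suggested next step.
next_step() {
  case "$1" in
    api_key_scope_missing)
      echo 'use a key with the write:claude_tag scope' ;;
    organization_level_scoped_api_key_required)
      echo 'use a scoped API key bound at the organization level' ;;
    claude_tag_writes_not_enabled | compliance_configuration_restricted)
      echo 'blocked by organization configuration' ;;
    environment_not_found | slack_channel_set_up_environment_not_found)
      echo 'check settings.environment_id' ;;
    slack_channel_set_up_settings_conflict)
      echo 'nothing was stored; read the current state before retrying' ;;
    *)
      echo 'see the general HTTP errors' ;;
  esac
}

# Hypothetical body, reduced to the documented path.
RESPONSE='{"error": {"details": {"error_code": "environment_not_found"}}}'
next_step "$(printf '%s\n' "$RESPONSE" | error_code)"
# check settings.environment_id
```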

## Example

```bash
curl "https://api.anthropic.com/v1/organizations/claude_tag/slack_workspaces/$ID" \
    -H 'Content-Type: application/json' \
    -H 'anthropic-version: 2026-10-21' \
    -H 'anthropic-beta: experimental-claude-tag-2026-10-21' \
    -H "Authorization: Bearer $ANTHROPIC_API_KEY" \
    -d '{
          "settings": {
            "enabled": true,
            "instructions": "Keep replies short."
          }
        }'
```

### Response (200)

```json
{
  "id": "id",
  "created_at": "2019-12-27T18:11:19.117Z",
  "settings": {
    "enabled": true,
    "environment_id": "environment_id",
    "guest_policy": {
      "type": "allow"
    },
    "instructions": "instructions",
    "model": "model",
    "reply_mode": {
      "type": "automatic"
    }
  },
  "slack": {
    "workspace_id": "workspace_id"
  },
  "sources": {
    "enabled": {
      "slack_channel_id": "slack_channel_id",
      "type": "slack_channel"
    },
    "environment_id": {
      "slack_channel_id": "slack_channel_id",
      "type": "slack_channel"
    },
    "guest_policy": {
      "slack_channel_id": "slack_channel_id",
      "type": "slack_channel"
    },
    "instructions": [
      {
        "slack_channel_id": "slack_channel_id",
        "type": "slack_channel"
      }
    ],
    "model": {
      "slack_channel_id": "slack_channel_id",
      "type": "slack_channel"
    },
    "reply_mode": {
      "slack_channel_id": "slack_channel_id",
      "type": "slack_channel"
    }
  },
  "type": "slack_workspace",
  "updated_at": "2019-12-27T18:11:19.117Z"
}
```