---
title: Update User
url: https://platform.claude.com/docs/en/api/beta/organization/users/update
---

# Update User

**POST** `/v1/organizations/users/{user_id}`

Update a member's organization role.

## Path parameters

- `user_id: string`

  ID of the User.

## Headers

- `"anthropic-version": optional string`

  The version of the Claude API you want to use.

  For details and the version history, see [API versioning](https://platform.claude.com/docs/en/api/versioning?sdk=http).

## Body parameters

- `role: "billing" or "claude_code_user" or "developer" or 2 more`

  New role for the User.

  The accepted values depend on the organization type.

  Console and API organizations accept `user`, `developer`, `billing`, and `claude_code_user`; `admin` cannot be assigned through the API.

  Claude Enterprise organizations accept `user` and `managed`; changing a User's role to `managed` requires the `write:rbac_groups` scope in addition to `write:members`.

  - `"billing"`

  - `"claude_code_user"`

  - `"developer"`

  - `"managed"`

  - `"user"`
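
The role rules above can be checked on the client before sending a request. This is a minimal sketch: the function names and the `console` and `enterprise` labels are hypothetical (they are not API values).

```bash
# Hypothetical helper: succeeds when the role can be assigned in this organization type.
# "console" (Console and API organizations) and "enterprise" (Claude Enterprise
# organizations) are illustrative labels, not values defined by the API.
role_allowed() {
  case "$1:$2" in
    console:user | console:developer | console:billing | console:claude_code_user) return 0 ;;
    enterprise:user | enterprise:managed) return 0 ;;
    *) return 1 ;;
  esac
}

# Hypothetical helper: prints the scopes needed to assign the managed role.
# Prints nothing for other roles.
required_scopes() {
  if [ "$1" = "managed" ]; then
    echo "write:members write:rbac_groups"
  fi
}

role_allowed console developer && echo "allowed"  # prints "allowed"
role_allowed console admin || echo "rejected"     # prints "rejected"
required_scopes managed                           # prints "write:members write:rbac_groups"
```

A local check like this only catches obvious mistakes early; the server still decides whether the change is permitted.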

## Returns

- `BetaOrganizationUser object`

  - `type: "user"`

    Object type.

    For Users, this is always `"user"`.

    default: user

  - `id: string`

    ID of the User.

  - `added_at: string`

    RFC 3339 datetime string indicating when the User joined the Organization.

    format: date-time

  - `email: string`

    Email of the User.

  - `name: string`

    Name of the User.

  - `role: BetaOrganizationRole`

    Organization role of the User.

    - `"admin"`

    - `"billing"`

    - `"claude_code_user"`

    - `"developer"`

    - `"managed"`

    - `"membership_admin"`

    - `"owner"`

    - `"primary_owner"`

    - `"user"`
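
`BetaOrganizationRole` lists nine values, while the request's `role` parameter accepts five, so a role read from a User object cannot always be sent back to this endpoint. The sketch below separates the two sets; the function name and its three output labels are hypothetical.

```bash
# Hypothetical helper: classifies a role value read from a User object.
# The output labels are illustrative, not API values.
classify_role() {
  case "$1" in
    # Listed for the request body (still subject to the organization type).
    billing | claude_code_user | developer | managed | user) echo "request-value" ;;
    # Listed only for the returned object.
    admin | membership_admin | owner | primary_owner) echo "response-only" ;;
    # Anything not listed on this page.
    *) echo "unknown" ;;
  esac
}

classify_role developer      # prints "request-value"
classify_role primary_owner  # prints "response-only"
```

The `unknown` branch lets a script report a value it does not recognize instead of treating it as assignable.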

## Errors

Like any method, this one can return the general [HTTP errors](https://platform.claude.com/docs/en/api/errors?sdk=http).

Each method-specific code below is the value of `error.details.error_code` in the response body.

- `sandbox_egress_restricted` (HTTP status 403)

  The request came from a Claude sandbox with restricted network access, and such a sandbox is not allowed to make this request. Send it from outside the sandbox, or from a sandbox with unrestricted network access.
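
A caller can tell this error apart from other failures by checking both the HTTP status and the error code. In this minimal sketch, the function names and messages are hypothetical, and the sample body is trimmed to the one documented path rather than copied from a real response.

```bash
# Hypothetical helper: prints the first "error_code" string value found on stdin.
# Assumption: the key and its value appear on the same line.
extract_error_code() {
  sed -n 's/.*"error_code"[[:space:]]*:[[:space:]]*"\([^"]*\)".*/\1/p' | head -n 1
}

# Hypothetical helper: takes an HTTP status and a response body, prints a short hint.
explain_error() {
  local status="$1" code
  code=$(printf '%s\n' "$2" | extract_error_code)
  if [ "$status" = "403" ] && [ "$code" = "sandbox_egress_restricted" ]; then
    echo "resend from outside the restricted sandbox"
  else
    echo "general HTTP error $status"
  fi
}

# Illustrative body containing only error.details.error_code.
body='{"error": {"details": {"error_code": "sandbox_egress_restricted"}}}'
explain_error 403 "$body"  # prints "resend from outside the restricted sandbox"
```

The `sed` match avoids extra dependencies but ignores nesting; where `jq` is available, `jq -r '.error.details.error_code // empty'` reads the exact path.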

## Example

```bash
# Requires USER_ID and ANTHROPIC_API_KEY to be set.
# Passing -d makes curl send a POST request.
curl "https://api.anthropic.com/v1/organizations/users/$USER_ID" \
    -H 'Content-Type: application/json' \
    -H 'anthropic-version: 2026-10-21' \
    -H "Authorization: Bearer $ANTHROPIC_API_KEY" \
    -d '{
          "role": "user"
        }'
```

### Response (200)

```json
{
  "id": "user_01WxYzAbCdEfGhJkMnPqRsTu",
  "added_at": "2024-10-30T23:58:27.427722Z",
  "email": "user@example.com",
  "name": "Jane Doe",
  "role": "admin",
  "type": "user"
}
```
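
In a script, the same request can be wrapped so that it checks the HTTP status and prints the returned role. This is a sketch: the `update_user_role` name is hypothetical.

```bash
# Hypothetical wrapper: update_user_role USER_ID ROLE
# Prints the returned role on success; returns 1 on any failure.
update_user_role() {
  local user_id="$1" role="$2" response status body returned

  # -w appends the HTTP status code on its own line after the body.
  response=$(curl -sS -w '\n%{http_code}' \
    "https://api.anthropic.com/v1/organizations/users/$user_id" \
    -H 'Content-Type: application/json' \
    -H 'anthropic-version: 2026-10-21' \
    -H "Authorization: Bearer $ANTHROPIC_API_KEY" \
    -d "{\"role\": \"$role\"}") || return 1

  # Split the last line (status) from everything before it (body).
  status=$(printf '%s\n' "$response" | tail -n 1)
  body=$(printf '%s\n' "$response" | sed '$d')

  if [ "$status" != "200" ]; then
    printf 'update failed with HTTP %s: %s\n' "$status" "$body" >&2
    return 1
  fi

  returned=$(printf '%s\n' "$body" |
    sed -n 's/.*"role"[[:space:]]*:[[:space:]]*"\([^"]*\)".*/\1/p')
  printf '%s\n' "$returned"
}

# Usage: update_user_role "$USER_ID" developer
```

The role is placed into the JSON body without escaping, which is safe only for the fixed role values listed on this page.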