---
title: Update Work Item
url: https://platform.claude.com/docs/en/api/beta/environments/work/update
---

# Update Work Item

**POST** `/v1/environments/{environment_id}/work/{work_id}`

Update a work item's metadata with merge semantics: the request is applied as a patch to the existing metadata rather than replacing it.

This endpoint accepts a Claude API key. It rejects the environment key and the work item's `secret`. On [Claude Platform on AWS](https://platform.claude.com/docs/en/build-with-claude/claude-platform-on-aws?sdk=http) or [Claude Models on Google Cloud (Anthropic managed)](https://platform.claude.com/docs/en/build-with-claude/claude-models-on-google-cloud/anthropic-managed?sdk=http), use that platform's credentials instead.

## Path parameters

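- `environment_id: string`

  Identifier of the environment the work item belongs to (e.g., `env_...`).

- `work_id: string`

  Identifier of the work item to update (e.g., `work_...`).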

## Headers

- `"anthropic-version": optional string`

  The version of the Claude API you want to use.

  Read more about [versioning and our version history](https://platform.claude.com/docs/en/api/versioning?sdk=http).

- `"anthropic-beta": optional array of AnthropicBeta`

  Optional header to specify the beta version(s) you want to use.

  - `string`

  - `"computer-use-2024-10-22"`

  - `"computer-use-2025-01-24"`

  - `"output-128k-2025-02-19"`

  - `"mcp-client-2025-04-04"`

  - `"mcp-client-2025-11-20"`

  - `"dev-full-thinking-2025-05-14"`

  - `"interleaved-thinking-2025-05-14"`

  - `"code-execution-2025-05-22"`

  - `"context-1m-2025-08-07"`

  - `"context-management-2025-06-27"`

  - `"model-context-window-exceeded-2025-08-26"`

  - `"fast-mode-2026-02-01"`

  - `"output-300k-2026-03-24"`

  - `"user-profiles-2026-03-24"`

  - `"user-profiles-2026-08-18"`

  - `"user-profiles-2026-09-04"`

  - `"advisor-tool-2026-03-01"`

  - `"managed-agents-2026-04-01"`

  - `"dreaming-2026-04-21"`

  - `"thinking-token-count-2026-05-13"`

  - `"server-side-fallback-2026-06-01"`

  - `"server-side-fallback-2026-07-01"`

  - `"fallback-credit-2026-06-01"`

  - `"fallback-credit-2026-07-01"`

  - `"agent-memory-2026-07-22"`

  - `"mid-conversation-tool-changes-2026-07-01"`

  - `"compact-2026-01-12"`

  - `"computer-use-2025-11-24"`

  - `"mcp-tunnels-2026-06-22"`

  - `"structured-outputs-2025-11-13"`

  - `"task-budgets-2026-03-13"`

  - `"thinking-display-updates-2026-08-18"`

  - `"mid-conversation-output-config-2026-07-01"`

  - `"thinking-binding-controls-2026-08-01"`

  - `"mid-conversation-system-clear-at-2026-08-21"`

  - `"compact-2026-09-04"`

  - `"inline-tools-2026-09-15"`

  - `"mcp-client-2026-09-15"`

  - `"ce-plugins-2026-09-01"`

  - `"spend-limit-reads-2026-09-26"`

  - `"telemetry-destinations-2026-08-11"`

  - `"webhooks-2026-10-07"`

  - `"admin-user-sign-out-2026-10-08"`

  - `"message-threads-2026-08-12"`

  - `"analytics-usage-cost-2026-08-24"`

  - `"experimental-claude-tag-2026-10-21"`

  - `"admin-ip-allowlist-2026-10-22"`

  - `"ce-claude-code-managed-settings-2026-10-06"`

  - `"ce-connectors-2026-09-16"`

  - `"ce-project-tags-2026-10-09"`

  - `"efs-2026-10-01"`

  - `"google-managed-data-controls-2026-09-01"`

  - `"mcp-client-2026-11-21"`

  - `"platform-efs-attestation-2026-11-05"`

  - `"resumption-2026-10-08"`

  - `"thinking-display-titles-2026-12-01"`

  - `"user-profiles-billing-2026-10-01"`

- `"anthropic-workspace-id": optional string`

  Optional header to select the Workspace for this request. The value is a Workspace ID (for example, `wrkspc_011CZkZaBF1tNoB5wlCeusgy`).

  Only needed for credentials that can act on more than one Workspace. A credential that belongs to a specific Workspace may omit it; if sent, it must match that Workspace.
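
Because `anthropic-workspace-id` is needed only for some credentials, a script may want to send it conditionally. The following is a minimal sketch, assuming a hypothetical helper named `update_work_item` and a hypothetical `ANTHROPIC_WORKSPACE_ID` variable that is set only for multi-Workspace credentials. The URL and the other headers match this page's Claude API example.

```bash
# Hypothetical helper: POST the JSON body in $1 to the work item.
update_work_item() {
  local body="$1"

  # Collect the always-present headers in the positional parameters.
  set -- \
    -H 'Content-Type: application/json' \
    -H 'anthropic-version: 2026-10-21' \
    -H 'anthropic-beta: managed-agents-2026-04-01' \
    -H "Authorization: Bearer $ANTHROPIC_API_KEY"

  # Add the Workspace header only when the (assumed) variable is non-empty.
  if [ -n "${ANTHROPIC_WORKSPACE_ID:-}" ]; then
    set -- "$@" -H "anthropic-workspace-id: $ANTHROPIC_WORKSPACE_ID"
  fi

  # curl sends a POST request when -d is given.
  curl "https://api.anthropic.com/v1/environments/$ENVIRONMENT_ID/work/$WORK_ID" \
    "$@" -d "$body"
}
```

For example, `update_work_item '{"metadata": {"foo": "string"}}'` omits the header when `ANTHROPIC_WORKSPACE_ID` is unset, which suits a credential that belongs to a single Workspace.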

## Body parameters

- `metadata: map[string]`

  Metadata patch. Set a key to a string to upsert it (insert it or overwrite its value), or to `null` to delete it. Omit the field to preserve existing metadata.
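
The merge rules can be modeled locally to predict the result of a patch. This is a minimal sketch, not the server's implementation. It assumes a hypothetical `merge_metadata` helper and made-up keys, uses `key=value` lines in place of JSON, treats the literal value `null` as a stand-in for JSON `null`, and assumes that keys absent from the patch keep their values.

```bash
# Hypothetical model of the merge: $1 = existing metadata, $2 = patch.
# Both are newline-separated key=value lines (a simplification of JSON).
merge_metadata() {
  printf '%s\n%s\n' "$1" "$2" | awk -F= '
    NF == 0 { next }                        # skip blank lines
    {
      key = $1
      value = substr($0, length(key) + 2)   # everything after the first "="
      if (value == "null") { delete meta[key] }  # null deletes the key
      else { meta[key] = value }                 # a string upserts the key
    }
    END { for (k in meta) print k "=" meta[k] }
  ' | sort
}

# Made-up data: overwrite "stage", delete "owner", leave "team" alone.
existing=$(printf 'owner=alice\nstage=build\nteam=infra')
patch=$(printf 'stage=deploy\nowner=null')
merge_metadata "$existing" "$patch"
# stage=deploy
# team=infra
```

The equivalent request body would be `{"metadata": {"stage": "deploy", "owner": null}}`.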

## Returns

- `BetaSelfHostedWork object`

  A unit of work in a self-hosted environment.

  Work items are queued when a session is created or when a long-dormant session receives new messages. The environment worker polls for work to execute in a self-hosted sandbox.

  - `type: "work"`

    The type of object (always `work`)

    default: `work`

  - `id: string`

    Work identifier (e.g., `work_...`)

  - `acknowledged_at: string or null`

    RFC 3339 timestamp when the work item was acknowledged and assigned to a self-hosted sandbox

  - `created_at: string`

    RFC 3339 timestamp when the work item was created

  - `data: BetaSessionWorkData`

    The work to be performed

    - `type: "session"`

      Type of work data

    - `id: string`

      Session identifier (e.g., `session_...`)

  - `environment_id: string`

    Identifier of the environment this work item belongs to (e.g., `env_...`)

  - `latest_heartbeat_at: string or null`

    RFC 3339 timestamp of the most recent heartbeat

  - `metadata: map[string]`

    User-provided metadata key-value pairs associated with this work item

  - `secret: string or null`

    Credential payload used by the environment worker to execute this work item. May be populated when polling for work; `null` on all other retrieval paths.

  - `started_at: string or null`

    RFC 3339 timestamp when work execution started

  - `state: "queued" or "starting" or "active" or 2 more`

    Current state of the work item

    - `"queued"`

    - `"starting"`

    - `"active"`

    - `"stopping"`

    - `"stopped"`

  - `stop_requested_at: string or null`

    RFC 3339 timestamp when a stop was requested

  - `stopped_at: string or null`

    RFC 3339 timestamp when work execution stopped
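
A caller can branch on the returned `state` field. The sketch below covers the five listed values; the helper name `describe_work_state` and the coarse labels it prints are assumptions for illustration, not part of the API.

```bash
# Hypothetical helper: map a work item `state` ($1) to a coarse label.
# The grouping and labels are assumptions, not API-defined categories.
describe_work_state() {
  case "$1" in
    queued | starting) echo "pending" ;;
    active)            echo "running" ;;
    stopping)          echo "shutting down" ;;
    stopped)           echo "finished" ;;
    *)
      # Fail loudly on any value not listed in this reference.
      echo "unknown state: $1" >&2
      return 1
      ;;
  esac
}

describe_work_state queued   # prints "pending"
```

If `jq` is installed and the response is saved in a (hypothetical) `response.json`, `describe_work_state "$(jq -r '.state' response.json)"` reads the top-level field directly.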

## Errors

In addition to the codes below, this method, like any other, can return the general [HTTP errors](https://platform.claude.com/docs/en/api/errors?sdk=http).

Each code below is the value of `error.details.error_code` in the response body.

- `claude_code_key_creator_not_member` (HTTP status 400)

  The API key belongs to the Claude Code workspace, and the user who created it is no longer a member of the organization or of that workspace.

- `invalid_metadata` (HTTP status 400)

  `metadata` has too many keys, a key or value that is too long, or a reserved key. The message names each problem.

- `organization_on_hold` (HTTP status 400)

  Anthropic has disabled the organization for trust and safety reasons. An organization disabled for any other reason, such as billing, does not get this code. `appeal_url`, when present, is where the organization can appeal.
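
All three codes share HTTP status 400, so a client has to read `error.details.error_code` to tell them apart. One possible approach is sketched below. The helper name `explain_update_error` and its messages are hypothetical, and the `sed` match assumes that `error_code` appears once in the body.

```bash
# Hypothetical helper: read an error response body on stdin and print a hint.
explain_update_error() {
  local code
  # Assumption: "error_code" occurs once, with a plain string value.
  code=$(sed -n 's/.*"error_code"[[:space:]]*:[[:space:]]*"\([^"]*\)".*/\1/p')

  case "$code" in
    claude_code_key_creator_not_member)
      echo "key creator is no longer a member" ;;
    invalid_metadata)
      echo "fix the metadata problems named in the message" ;;
    organization_on_hold)
      echo "organization disabled; see appeal_url if present" ;;
    *)
      # No endpoint-specific code: fall back to the general HTTP errors.
      echo "general HTTP error" ;;
  esac
}

# Minimal made-up body containing only the field this helper reads.
printf '%s\n' '{"error": {"details": {"error_code": "invalid_metadata"}}}' | explain_update_error
# fix the metadata problems named in the message
```

Where `jq` is available, `jq -r '.error.details.error_code // empty'` is a more robust way to extract the code than `sed`.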

## Example

```bash
# Upsert the metadata key "foo"; -d makes curl send a POST request.
curl "https://api.anthropic.com/v1/environments/$ENVIRONMENT_ID/work/$WORK_ID" \
    -H 'Content-Type: application/json' \
    -H 'anthropic-version: 2026-10-21' \
    -H 'anthropic-beta: managed-agents-2026-04-01' \
    -H "Authorization: Bearer $ANTHROPIC_API_KEY" \
    -d '{
          "metadata": {
            "foo": "string"
          }
        }'
```

### Response (200)

```json
{
  "id": "id",
  "acknowledged_at": "acknowledged_at",
  "created_at": "created_at",
  "data": {
    "id": "id",
    "type": "session"
  },
  "environment_id": "environment_id",
  "latest_heartbeat_at": "latest_heartbeat_at",
  "metadata": {
    "foo": "string"
  },
  "secret": "secret",
  "started_at": "started_at",
  "state": "queued",
  "stop_requested_at": "stop_requested_at",
  "stopped_at": "stopped_at",
  "type": "work"
}
```
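
The request above upserts a key. Deleting one uses the same request with a `null` value. The following is a minimal sketch, assuming a hypothetical helper named `delete_metadata_key` and a key that contains no quotes or backslashes (it is placed into the JSON without escaping).

```bash
# Hypothetical helper: delete the metadata key given in $1.
# Assumption: the key needs no JSON escaping.
delete_metadata_key() {
  curl "https://api.anthropic.com/v1/environments/$ENVIRONMENT_ID/work/$WORK_ID" \
    -H 'Content-Type: application/json' \
    -H 'anthropic-version: 2026-10-21' \
    -H 'anthropic-beta: managed-agents-2026-04-01' \
    -H "Authorization: Bearer $ANTHROPIC_API_KEY" \
    -d "{\"metadata\": {\"$1\": null}}"
}
```

For example, `delete_metadata_key foo` sends the body `{"metadata": {"foo": null}}`.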

## Example (Claude Platform on AWS)

```bash
# Upsert the metadata key "foo", signing the request with AWS SigV4.
curl "https://aws-external-anthropic.$AWS_REGION.api.aws/v1/environments/$ENVIRONMENT_ID/work/$WORK_ID" \
    -H 'Content-Type: application/json' \
    -H 'anthropic-version: 2026-10-21' \
    -H 'anthropic-beta: managed-agents-2026-04-01' \
    --aws-sigv4 "aws:amz:$AWS_REGION:aws-external-anthropic" \
    --user "$AWS_ACCESS_KEY_ID:$AWS_SECRET_ACCESS_KEY" \
    -H "x-amz-security-token: $AWS_SESSION_TOKEN" \
    -H "anthropic-workspace-id: $ANTHROPIC_AWS_WORKSPACE_ID" \
    -d '{
          "metadata": {
            "foo": "string"
          }
        }'
```

## Example (Google Cloud, Anthropic managed)

```bash
# Upsert the metadata key "foo", using a gcloud application-default access token.
curl "https://claude.googleapis.com/v1/projects/$ANTHROPIC_GOOGLE_CLOUD_PROJECT/locations/global/workspaces/$ANTHROPIC_GOOGLE_CLOUD_WORKSPACE_ID/invoke/v1/environments/$ENVIRONMENT_ID/work/$WORK_ID" \
    -H 'Content-Type: application/json' \
    -H 'anthropic-version: 2026-10-21' \
    -H 'anthropic-beta: managed-agents-2026-04-01' \
    -H "Authorization: Bearer $(gcloud auth application-default print-access-token)" \
    -d '{
          "metadata": {
            "foo": "string"
          }
        }'
```
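
The three examples share the same `/v1/environments/{environment_id}/work/{work_id}` path and differ in URL prefix and credentials. A script that targets more than one platform could build the URL as sketched below. The helper name `work_item_url` and the labels `anthropic`, `aws`, and `gcloud` are hypothetical; the prefixes are copied from the examples above.

```bash
# Hypothetical helper: print the work item URL for the platform label in $1.
work_item_url() {
  local prefix
  case "$1" in
    anthropic)
      prefix="https://api.anthropic.com" ;;
    aws)
      prefix="https://aws-external-anthropic.$AWS_REGION.api.aws" ;;
    gcloud)
      prefix="https://claude.googleapis.com/v1/projects/$ANTHROPIC_GOOGLE_CLOUD_PROJECT/locations/global/workspaces/$ANTHROPIC_GOOGLE_CLOUD_WORKSPACE_ID/invoke" ;;
    *)
      echo "unknown platform: $1" >&2
      return 1 ;;
  esac
  # The path after the prefix is identical on every platform.
  printf '%s/v1/environments/%s/work/%s\n' "$prefix" "$ENVIRONMENT_ID" "$WORK_ID"
}
```

The helper covers only the URL; each platform still needs its own authentication options from the matching example.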