---
title: Update Workspace
url: https://platform.claude.com/docs/en/api/beta/organization/workspaces/update
---

# Update Workspace

**POST** `/v1/organizations/workspaces/{workspace_id}`

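Updates a Workspace's name, display color, tags, data residency, encryption key, inference data privacy settings, or user profile.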

## Path parameters

- `workspace_id: string`

  ID of the Workspace to update.

## Headers

- `"anthropic-version": optional string`

  The version of the Claude API you want to use.

  Read more about [versioning and our version history](https://platform.claude.com/docs/en/api/versioning?sdk=http).

- `"anthropic-beta": optional array of AnthropicBeta`

  Optional. Send `efs-2026-10-01` in this header to use this endpoint's beta features: additional parameters, accepted values and response fields.

  - `string`

  - `"computer-use-2024-10-22"`

  - `"computer-use-2025-01-24"`

  - `"output-128k-2025-02-19"`

  - `"mcp-client-2025-04-04"`

  - `"mcp-client-2025-11-20"`

  - `"dev-full-thinking-2025-05-14"`

  - `"interleaved-thinking-2025-05-14"`

  - `"code-execution-2025-05-22"`

  - `"context-1m-2025-08-07"`

  - `"context-management-2025-06-27"`

  - `"model-context-window-exceeded-2025-08-26"`

  - `"fast-mode-2026-02-01"`

  - `"output-300k-2026-03-24"`

  - `"user-profiles-2026-03-24"`

  - `"user-profiles-2026-08-18"`

  - `"user-profiles-2026-09-04"`

  - `"advisor-tool-2026-03-01"`

  - `"managed-agents-2026-04-01"`

  - `"dreaming-2026-04-21"`

  - `"thinking-token-count-2026-05-13"`

  - `"server-side-fallback-2026-06-01"`

  - `"server-side-fallback-2026-07-01"`

  - `"fallback-credit-2026-06-01"`

  - `"fallback-credit-2026-07-01"`

  - `"agent-memory-2026-07-22"`

  - `"mid-conversation-tool-changes-2026-07-01"`

  - `"compact-2026-01-12"`

  - `"computer-use-2025-11-24"`

  - `"mcp-tunnels-2026-06-22"`

  - `"structured-outputs-2025-11-13"`

  - `"task-budgets-2026-03-13"`

  - `"thinking-display-updates-2026-08-18"`

  - `"mid-conversation-output-config-2026-07-01"`

  - `"thinking-binding-controls-2026-08-01"`

  - `"mid-conversation-system-clear-at-2026-08-21"`

  - `"compact-2026-09-04"`

  - `"inline-tools-2026-09-15"`

  - `"mcp-client-2026-09-15"`

  - `"ce-plugins-2026-09-01"`

  - `"spend-limit-reads-2026-09-26"`

  - `"telemetry-destinations-2026-08-11"`

  - `"webhooks-2026-10-07"`

  - `"admin-user-sign-out-2026-10-08"`

  - `"message-threads-2026-08-12"`

  - `"analytics-usage-cost-2026-08-24"`

  - `"experimental-claude-tag-2026-10-21"`

  - `"admin-ip-allowlist-2026-10-22"`

  - `"ce-claude-code-managed-settings-2026-10-06"`

  - `"ce-connectors-2026-09-16"`

  - `"ce-project-tags-2026-10-09"`

  - `"efs-2026-10-01"`

  - `"google-managed-data-controls-2026-09-01"`

  - `"mcp-client-2026-11-21"`

  - `"platform-efs-attestation-2026-11-05"`

  - `"resumption-2026-10-08"`

  - `"thinking-display-titles-2026-12-01"`

  - `"user-profiles-billing-2026-10-01"`
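
Because `anthropic-beta` takes an array, a request may need to carry more than one value. The following is a minimal sketch, assuming the values can be sent as one comma-separated header; this page does not state the wire format, and `beta_header` is a hypothetical helper.

```bash
# Hypothetical helper: join one or more beta names into a single header line.
# Assumption: the API accepts multiple values separated by commas.
beta_header() {
  printf 'anthropic-beta: %s' "$1"
  shift
  for name in "$@"; do
    printf ',%s' "$name"
  done
  printf '\n'
}

beta_header efs-2026-10-01
# prints: anthropic-beta: efs-2026-10-01
```

The result can be passed to curl as `-H "$(beta_header efs-2026-10-01)"`.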

## Body parameters

- `data_residency: optional BetaDataResidencyUpdateConfig or null`

  Data residency configuration for the Workspace.

  - `allowed_inference_geos: optional array of BetaAllowedInferenceGeo or "unrestricted" or null`

    Permitted inference geo values. Use `"unrestricted"` to allow all geos, or pass a list to allow only those geos.

    - `Geos = array of BetaAllowedInferenceGeo`

      - `"global"`

      - `"us"`

    - `"unrestricted"`

  - `default_inference_geo: optional "global" or "us" or null`

    Default inference geo applied when requests omit the parameter. Must be a member of `allowed_inference_geos` unless `allowed_inference_geos` is `"unrestricted"`.

    - `"global"`

    - `"us"`

- `display_color: optional string`

  Hex color code representing the Workspace in the Anthropic Console.

  maxLength: 7, pattern: `^#[0-9A-Fa-f]{6}$`

- `external_key_id: optional string`

  ID of the customer-managed encryption key (CMEK) configuration to use for this
  Workspace. Setting this field requires CMEK to be enabled for your
  organization. When set, data stored for this Workspace is encrypted with the
  referenced key. Create key configurations with the External Keys API.

  On Claude Platform on AWS, the value for an AWS KMS key is the key's ARN, and
  your organization's own key must be a single-Region key in the same Region as
  the Workspace. If that key is outside the Workspace's AWS account, it can be
  attached only by updating an active Workspace. On that platform the key is
  validated against this Workspace when it is attached, so a key-policy problem
  is reported as an error on this request.

  This field is write-once: once a key is attached to a Workspace, it cannot be
  detached or replaced. To rotate key material, rotate the underlying key on your
  cloud KMS; the `external_key_id` stays the same.

- `inference_data_privacy: optional BetaInferenceDataPrivacyUpdateParam`

  Changes where the Workspace's retained inference data and transcript copies go, and whether Anthropic's human review applies. Requires `efs-2026-10-01` in the `anthropic-beta` header. Omitted members are left unchanged. Cannot be null.

  To set this field, use an OAuth token or an API key that belongs to a user or a service account. An Admin API key can only set `safeguards_storage` to `none`, and only if the organization is on zero data retention and the change doesn't detach storage.

  - `human_review: optional BetaAnthropicHumanReviewParam`

    Whether Anthropic's human review applies to the Workspace from now on. `disabled` needs Anthropic's approval. When omitted, unchanged. Cannot be null.

    - `type: "disabled" or "enabled"`

      - `"disabled"`

      - `"enabled"`

  - `safeguards_storage: optional BetaStorageMemberParam`

    Where the data Anthropic's safeguards systems retain for the Workspace goes once the change takes effect. `external` sends it to the External Storage that `external_storage_id` names. `internal` means no External Storage: it goes to Anthropic's storage or, on a cloud provider's platform, to that provider's storage.

    Organizations with zero data retention must use the Console to change to `internal`. For these organizations, `none` turns retention off and detaches this field's External Storage, while changing to `external` turns retention on.

    If an existing Workspace can't change to `external`, create a new one with that storage. When omitted, unchanged. Cannot be null.

    - `BetaInternalStorageParam object`

      No External Storage for this purpose.

      - `type: "internal"`

    - `BetaExternalStorageMemberParam object`

      The organization's External Storage that `external_storage_id` names.

      - `type: "external"`

      - `external_storage_id: string`

        The External Storage ID, which starts with `estrg_`. Through Claude Platform on AWS, storage whose `provider_config.type` is `aws` has its bucket ARN as its ID instead: `arn:<partition>:s3:::<bucket_name>`, where `<partition>` is the partition of the bucket's region.

    - `BetaNoStorageParam object`

      The organization's zero data retention applies. For `safeguards_storage` only.

      - `type: "none"`

  - `transcripts_storage: optional BetaStorageMemberParam`

    Where copies of the Workspace's transcripts and its cases (Anthropic's safety findings about those transcripts) go once the change takes effect. `external` sends them to the External Storage that `external_storage_id` names. `internal` means no External Storage, so no more copies are made. `none` applies to `safeguards_storage` only. When omitted, unchanged. Cannot be null.

- `name: optional string`

  Name of the Workspace.

  minLength: 1, maxLength: 255

- `tags: optional map[string] or null`

  User-defined tags as string key-value pairs. Keys may not begin with `anthropic`.

- `user_profile_id: optional string`

  ID of a user profile to attach to the Workspace. Every inference request through the Workspace must then name this user profile; the API rejects a request that names none or a different one. Once set, it can't be replaced or removed (sending the same ID again changes nothing), and the user profile can't be deleted until every Workspace that has it is archived. It can't be set on a Workspace whose External Key isn't bound to this user profile. The default Workspace can't have a user profile.
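
Several of the constraints above can be checked before a request is sent. The following is a minimal sketch of such checks for `display_color`, `name`, `tags`, and `data_residency`. The function names are hypothetical. The API remains the authority on what it accepts.

```bash
# Hypothetical helpers: each returns 0 when the value passes the check.

# display_color must match ^#[0-9A-Fa-f]{6}$.
valid_color() {
  printf '%s\n' "$1" | LC_ALL=C grep -Eq '^#[0-9A-Fa-f]{6}$'
}

# name must be 1 to 255 long (some shells count bytes, not characters).
valid_name() {
  [ "${#1}" -ge 1 ] && [ "${#1}" -le 255 ]
}

# Tag keys may not begin with "anthropic".
valid_tag_key() {
  case "$1" in
    anthropic*) return 1 ;;
    *) return 0 ;;
  esac
}

# Usage: valid_default_geo DEFAULT ALLOWED...
# The default must be in the allowed list unless the list is "unrestricted".
valid_default_geo() {
  default_geo=$1
  shift
  for geo in "$@"; do
    if [ "$geo" = "unrestricted" ] || [ "$geo" = "$default_geo" ]; then
      return 0
    fi
  done
  return 1
}

# Build a US-only residency body only if the default is an allowed geo.
if valid_default_geo us us; then
  BODY='{"data_residency":{"allowed_inference_geos":["us"],"default_inference_geo":"us"}}'
  printf '%s\n' "$BODY"
fi
```

Sending both residency fields together avoids narrowing `allowed_inference_geos` to a list that excludes the current default.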

## Returns

- `BetaWorkspace object`

  - `type: "workspace"`

    Object type.

    For Workspaces, this is always `"workspace"`.

    default: workspace

  - `id: string`

    ID of the Workspace.

  - `archived_at: string or null`

    RFC 3339 datetime string indicating when the Workspace was archived, or `null` if the Workspace is not archived.

    format: date-time

  - `compartment_id: string`

    Identifier for this Workspace's encryption compartment. When you configure an
    AWS KMS customer-managed encryption key (CMEK) that isn't bound to a user
    profile, reference this value in your KMS key-policy condition so the key is
    scoped to this compartment. On GCP and Azure, Anthropic enforces the compartment
    binding automatically; you do not need to reference this value in your key
    configuration.

    See the CMEK integration guide for the required key configuration; unless your
    organization is on Claude Platform on AWS, it includes a separate value used
    during key validation. On Claude Platform on AWS there is no separate
    validation value: your organization's own key is validated against this
    Workspace's own value when it is attached, so if its key policy uses the
    compartment condition, add this value to it before attaching the key.

  - `created_at: string`

    RFC 3339 datetime string indicating when the Workspace was created.

    format: date-time

  - `data_residency: BetaDataResidency`

    Data residency configuration.

    - `allowed_inference_geos: array of BetaAllowedInferenceGeo or "unrestricted"`

      Permitted inference geo values. `"unrestricted"` means all geos are allowed.

      - `Geos = array of BetaAllowedInferenceGeo`

        - `"global"`

        - `"us"`

      - `"unrestricted"`

    - `default_inference_geo: "global" or "us"`

      Default inference geo applied when requests omit the parameter.

      - `"global"`

      - `"us"`

    - `workspace_geo: "us"`

      Geographic region for Workspace data storage. Immutable after creation.

  - `display_color: string`

    Hex color code representing the Workspace in the Anthropic Console.

  - `external_key_id: string or null`

    ID of the customer-managed encryption key (CMEK) configuration to use for this
    Workspace. Setting this field requires CMEK to be enabled for your
    organization. When set, data stored for this Workspace is encrypted with the
    referenced key. Create key configurations with the External Keys API.

    On Claude Platform on AWS, the value for an AWS KMS key is the key's ARN, and
    your organization's own key must be a single-Region key in the same Region as
    the Workspace. If that key is outside the Workspace's AWS account, it can be
    attached only by updating an active Workspace. On that platform the key is
    validated against this Workspace when it is attached, so a key-policy problem
    is reported as an error on this request.

    This field is write-once: once a key is attached to a Workspace, it cannot be
    detached or replaced. To rotate key material, rotate the underlying key on your
    cloud KMS; the `external_key_id` stays the same.

  - `name: string`

    Name of the Workspace.

  - `tags: map[string]`

    User-defined tags as string key-value pairs. Keys may not begin with `anthropic`.

  - `user_profile_id: string or null`

    ID of the user profile attached to the Workspace, or `null` if it has none. Every inference request through a Workspace that has a user profile must name that profile.

  - `inference_data_privacy: optional BetaInferenceDataPrivacy`

    Where the Workspace's retained inference data and transcript copies go, and whether Anthropic's human review applies. The API returns this object only if you send `efs-2026-10-01` in the `anthropic-beta` header. The object includes `safeguards_storage` even if your organization doesn't have External Storage enabled. Each of the object's other fields appears only if the corresponding feature is enabled.

    - `human_review: optional BetaAnthropicHumanReview`

      The Workspace's human review setting. Human review is off only while this is `disabled` and Anthropic's approval stands.

      - `type: "disabled" or "enabled"`

        - `"disabled"`

        - `"enabled"`

    - `safeguards_storage: optional BetaStorageMember`

      Where the data Anthropic's safeguards systems retain for the Workspace goes. `external` sends it to the External Storage that `external_storage_id` names. `internal` means no External Storage: it goes to Anthropic's storage or, on a cloud provider's platform, to that provider's storage. `none` means that the organization's zero data retention applies, even if External Storage is still attached. A recent change may not have taken effect yet.

      - `BetaInternalStorage object`

        No External Storage for this purpose.

        - `type: "internal"`

          default: internal

      - `BetaExternalStorageMember object`

        The organization's External Storage that `external_storage_id` names.

        - `type: "external"`

          default: external

        - `external_storage_id: string`

          The External Storage ID, which starts with `estrg_`. Through Claude Platform on AWS, storage whose `provider_config.type` is `aws` has its bucket ARN as its ID instead: `arn:<partition>:s3:::<bucket_name>`, where `<partition>` is the partition of the bucket's region.

      - `BetaNoStorage object`

        The organization's zero data retention applies. For `safeguards_storage` only.

        - `type: "none"`

          default: none

    - `transcripts_storage: optional BetaStorageMember`

      Where copies of the Workspace's transcripts and its cases (Anthropic's safety findings about those transcripts) go. `external` sends them to the External Storage that `external_storage_id` names. `internal` means no External Storage, so no copies are made. A recent change may not have taken effect yet.
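
Since `inference_data_privacy` and its members are optional, a client should not assume they are present. The following is a minimal sketch that reads each member's `type` from a response, assuming `jq` is installed. The `privacy_summary` helper and the `absent` label are hypothetical, not part of the API.

```bash
# Hypothetical helper: read a Workspace object on stdin and print one
# "member=type" line per privacy member. Assumes jq is installed.
# "absent" is a local label for a member the response did not include.
privacy_summary() {
  jq -r '.inference_data_privacy as $p
    | ["human_review", "safeguards_storage", "transcripts_storage"][]
    | "\(.)=\($p[.].type // "absent")"'
}
```

With a response saved to a file, run `privacy_summary < response.json`. If all three members show `absent`, the request probably did not send `efs-2026-10-01`.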

## Errors

Like any method, this endpoint can also return the general [HTTP errors](https://platform.claude.com/docs/en/api/errors?sdk=http).

Each code below is the value of `error.details.error_code` in the response body.

- `access_transparency_required` (HTTP status 400)

  The request needs Access Transparency, which is off, and the request can't turn it on. The error's `message` says what to do next.

- `approval_required` (HTTP status 400)

  Turning human review off needs Anthropic's approval for the organization, and the organization doesn't have it. Contact Anthropic support to request approval.

- `baa_confirmation_required` (HTTP status 400)

  The organization has a Business Associate Agreement (BAA), which does not cover Enterprise Frontier Safeguards, so the request changed nothing. Make the change in the Claude Console and confirm that no protected health information (PHI) will be sent to the Workspace.

- `external_key_validation_failed` (HTTP status 400)

  The External Key failed Anthropic's validation, so the request was refused. The error's `message` gives the reason, if there is one.

- `external_key_validation_timed_out` (HTTP status 400)

  Anthropic's validation of the External Key did not finish in time, so the request was refused. Wait a moment, then send the request again.

- `external_storage_not_available` (HTTP status 400)

  External Storage isn't available for this Workspace, so only `internal` storage is accepted. The error's `message` says why.

- `grant_required` (HTTP status 400)

  Anthropic has not approved External Storage for the organization, for the Workspace, or, when the storage is bound to a user profile, for that user profile. Contact your Anthropic account team.

- `human_review_not_available` (HTTP status 400)

  Human review can't be set as requested on this Workspace, so the request changed nothing. The error's `message` says what to do instead.

- `human_review_on_with_external_storage` (HTTP status 400)

  The request would leave the Workspace with `inference_data_privacy.safeguards_storage` set to External Storage and `inference_data_privacy.human_review` enabled. Anthropic doesn't offer human review of data in a customer's own storage. Set `human_review` to `disabled`, or `safeguards_storage` to `internal`.

- `invalid_storage_arn` (HTTP status 400)

  On Claude Platform on AWS, the External Storage ID in the request is neither a bucket ARN nor an `estrg_` ID, or is the `estrg_` ID of AWS storage. Name AWS storage by its bucket ARN, `arn:<partition>:s3:::<bucket_name>`, which responses return as its `id`.

- `key_profile_mismatch` (HTTP status 400)

  After this request, the External Key and the Workspace would not have the same user profile. A key and its Workspace must have the same user profile, or both have none.

- `organization_not_eligible` (HTTP status 400)

  The feature isn't offered to this organization. The error's `message` names the kind of organization or, when it names none, says to contact your Anthropic account team.

- `storage_attach_limit_reached` (HTTP status 400)

  The Workspace has reached its limit of 100 different External Storage resources attached over its lifetime. Detached storage counts toward the limit until it is deleted.

- `storage_capacity_reached` (HTTP status 400)

  Anthropic has no room for this External Storage at the moment. Contact your Anthropic account team.

- `storage_not_attachable` (HTTP status 400)

  This External Storage can't be attached to the setting named in `field`. The error's `message` says why.

- `storage_profile_mismatch` (HTTP status 400)

  The Workspace's storage and its user profile don't match: the Workspace and its storage must have the same user profile, or both have none.

- `storage_profile_still_required` (HTTP status 400)

  This storage is bound to a different user profile from storage the Workspace has attached, or from active or draining storage it once had for safeguards data. Detaching storage the Workspace uses only for transcripts clears this. Detaching safeguards storage doesn't, so use a new Workspace instead.

- `storage_verification_failed` (HTTP status 400)

  The External Storage failed verification, so the request changed nothing. `failed_checks` lists what to fix.

- `transcripts_storage_required` (HTTP status 400)

  The request would leave the Workspace with `inference_data_privacy.human_review` disabled and `inference_data_privacy.transcripts_storage` not set to External Storage. With human review disabled, the organization reviews its own flagged requests, and for this Workspace it can receive them only in that storage.

- `user_profile_cleared` (HTTP status 400)

  The Workspace's user profile was removed from it when that profile was deleted, and a user profile can't be attached to that Workspace again. Create a new Workspace for the user profile.

- `user_profile_not_found` (HTTP status 400)

  The request depends on a user profile that does not exist in the organization or is no longer active. The request either names this user profile by ID, or names a resource, such as an External Key, that is bound to it.

- `workspace_policy_violation` (HTTP status 400)

  The request breaks the organization's Workspace Policy. The error's `message` says which rule it broke; an organization admin can see and change the policy in the Console.

- `sandbox_egress_restricted` (HTTP status 403)

  The request came from a Claude sandbox with restricted network access, which is not allowed to make this request. Send it from outside the sandbox, or from a sandbox with unrestricted network access.

- `external_key_changed` (HTTP status 409)

  The External Key changed while the request was validating it. Send the request again.

- `storage_changed_concurrently` (HTTP status 409)

  Another request changed this storage setting while this one was running, so this request left it as it is. Read the Workspace and send the request again if you still want the change.

- `workspace_changed_concurrently` (HTTP status 409)

  Another request changed the Workspace, so this request left the setting named in `field` as it is. The error's `message` says which of this request's other changes are in place. Read the Workspace and send the request again if you still want the change.

- `authorization_check_unavailable` (HTTP status 503)

  One of the organization's approvals from Anthropic could not be read, so the request changed nothing. Send the request again, waiting for the `Retry-After` delay if the response gives one.

- `change_outcome_unknown` (HTTP status 503)

  Some of the request's changes may have been saved and others not. Send the same request again to finish it; changes already saved aren't repeated.
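
Only some of these codes call for sending the request again. The following is a minimal sketch that groups them by the guidance above. The `next_step` helper and its labels are hypothetical.

```bash
# Hypothetical helper: map error.details.error_code to a local action label.
next_step() {
  case "$1" in
    # Wait briefly (or for Retry-After, if given), then send the request again.
    external_key_validation_timed_out|authorization_check_unavailable)
      echo "wait-then-resend" ;;
    # Send the same request again.
    external_key_changed|change_outcome_unknown)
      echo "resend" ;;
    # Read the Workspace first, then resend only if the change is still wanted.
    storage_changed_concurrently|workspace_changed_concurrently)
      echo "reread-then-decide" ;;
    # Other codes: see the description of that code above.
    *)
      echo "see-code-description" ;;
  esac
}

next_step change_outcome_unknown
# prints: resend
```

If `jq` is installed, `jq -r '.error.details.error_code // empty'` extracts the code from a response body. Branching on the code rather than the HTTP status matters here: `external_key_validation_timed_out` is a 400 that can be resent.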

## Example

```bash
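# external_key_id and user_profile_id can't be replaced or removed once set.
# The anthropic-beta header makes the response include inference_data_privacy.
curl "https://api.anthropic.com/v1/organizations/workspaces/$WORKSPACE_ID" \
    -H 'Content-Type: application/json' \
    -H 'anthropic-version: 2026-10-21' \
    -H 'anthropic-beta: efs-2026-10-01' \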
    -H "Authorization: Bearer $ANTHROPIC_API_KEY" \
    -d '{
          "display_color": "#6C5BB9",
          "external_key_id": "ekey_01SDCCSbTxrXDpWc1phhtcfK",
          "name": "Workspace Name",
          "tags": {
            "env": "prod",
            "team": "platform"
          },
          "user_profile_id": "uprof_01SDCCSbTxrXDpWc1phhtcfK"
        }'
```

### Response (200)

```json
{
  "id": "wrkspc_01AbCdEfGhJkLmNpQrStUvWx",
  "archived_at": "2024-11-01T23:59:27.427722Z",
  "compartment_id": "f8a7b6c5-4d3e-4f1a-8b9c-0d1e2f3a4b5c",
  "created_at": "2024-10-30T23:58:27.427722Z",
  "data_residency": {
    "allowed_inference_geos": "unrestricted",
    "default_inference_geo": "global",
    "workspace_geo": "us"
  },
  "display_color": "#6C5BB9",
  "external_key_id": "ekey_01SDCCSbTxrXDpWc1phhtcfK",
  "name": "Workspace Name",
  "tags": {
    "env": "prod",
    "team": "platform"
  },
  "type": "workspace",
  "user_profile_id": "uprof_01SDCCSbTxrXDpWc1phhtcfK",
  "inference_data_privacy": {
    "human_review": {
      "type": "disabled"
    },
    "safeguards_storage": {
      "type": "internal"
    },
    "transcripts_storage": {
      "type": "internal"
    }
  }
}
```
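
The members of `inference_data_privacy` constrain each other, so it can be simpler to change them in one request. The following is a minimal sketch that disables human review and points both storage members at External Storage, a combination that should avoid `human_review_on_with_external_storage` and `transcripts_storage_required`. It assumes Anthropic has approved both External Storage and disabling human review, and that `ANTHROPIC_API_KEY` is not an Admin API key. The two function names are hypothetical.

```bash
# Hypothetical helper. Usage: privacy_body SAFEGUARDS_ID TRANSCRIPTS_ID
privacy_body() {
  cat <<JSON
{
  "inference_data_privacy": {
    "human_review": { "type": "disabled" },
    "safeguards_storage": { "type": "external", "external_storage_id": "$1" },
    "transcripts_storage": { "type": "external", "external_storage_id": "$2" }
  }
}
JSON
}

# Hypothetical helper: send that body with the beta header the field requires.
# Assumes WORKSPACE_ID is set and ANTHROPIC_API_KEY belongs to a user or a
# service account.
update_privacy() {
  curl "https://api.anthropic.com/v1/organizations/workspaces/$WORKSPACE_ID" \
      -H 'Content-Type: application/json' \
      -H 'anthropic-version: 2026-10-21' \
      -H 'anthropic-beta: efs-2026-10-01' \
      -H "Authorization: Bearer $ANTHROPIC_API_KEY" \
      -d "$(privacy_body "$1" "$2")"
}
```

Call `update_privacy` with your two `estrg_` IDs as arguments.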

## Example (Claude Platform on AWS)

```bash
curl https://aws-external-anthropic.$AWS_REGION.api.aws/v1/organizations/workspaces/$WORKSPACE_ID \
    -H 'Content-Type: application/json' \
    -H 'anthropic-version: 2026-10-21' \
    --aws-sigv4 "aws:amz:$AWS_REGION:aws-external-anthropic" \
    --user "$AWS_ACCESS_KEY_ID:$AWS_SECRET_ACCESS_KEY" \
    -H "x-amz-security-token: $AWS_SESSION_TOKEN" \
    -H "anthropic-workspace-id: $ANTHROPIC_AWS_WORKSPACE_ID" \
    -d '{
          "display_color": "#6C5BB9",
          "external_key_id": "ekey_01SDCCSbTxrXDpWc1phhtcfK",
          "name": "Workspace Name",
          "tags": {
            "env": "prod",
            "team": "platform"
          },
          "user_profile_id": "uprof_01SDCCSbTxrXDpWc1phhtcfK"
        }'
```
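
On this platform, AWS storage is named by its bucket ARN rather than its `estrg_` ID. The following is a minimal sketch of building a storage member in that form. The helper names and `example-bucket` are hypothetical, and it assumes the bucket's region is in the standard `aws` partition.

```bash
# Hypothetical helper. Usage: bucket_arn PARTITION BUCKET_NAME
bucket_arn() {
  printf 'arn:%s:s3:::%s\n' "$1" "$2"
}

# Hypothetical helper: wrap a storage ID in an "external" storage member.
storage_member() {
  printf '{"type":"external","external_storage_id":"%s"}\n' "$1"
}

# Assumption: "example-bucket" is a placeholder in the "aws" partition.
storage_member "$(bucket_arn aws example-bucket)"
# prints: {"type":"external","external_storage_id":"arn:aws:s3:::example-bucket"}
```

The printed object is the value for `safeguards_storage` or `transcripts_storage`. Sending the `estrg_` ID of AWS storage instead returns `invalid_storage_arn`.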

## Example (Google Cloud, Anthropic managed)

```bash
# Authenticates with an Application Default Credentials access token from gcloud.
curl "https://claude.googleapis.com/v1/projects/$ANTHROPIC_GOOGLE_CLOUD_PROJECT/locations/global/claudeOrganization/invoke/v1/organizations/workspaces/$WORKSPACE_ID" \
    -H 'Content-Type: application/json' \
    -H 'anthropic-version: 2026-10-21' \
    -H "Authorization: Bearer $(gcloud auth application-default print-access-token)" \
    -d '{
          "display_color": "#6C5BB9",
          "external_key_id": "ekey_01SDCCSbTxrXDpWc1phhtcfK",
          "name": "Workspace Name",
          "tags": {
            "env": "prod",
            "team": "platform"
          },
          "user_profile_id": "uprof_01SDCCSbTxrXDpWc1phhtcfK"
        }'
```