---
title: Update Workspace Member
url: https://platform.claude.com/docs/en/api/beta/organization/workspaces/members/update
---

# Update Workspace Member

**POST** `/v1/organizations/workspaces/{workspace_id}/members/{user_id}`

Update the role of a User in a Workspace.

## Path parameters

- `workspace_id: string`

  ID of the Workspace.

- `user_id: string`

  ID of the User.
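
A minimal sketch of how the two path parameters slot into the request URL. The helper name `member_url` and the empty-value check are illustrative assumptions; the base URL and sample IDs come from the example request and response on this page.

```bash
# Hypothetical helper: print the endpoint URL for a Workspace/User pair.
member_url() {
  local workspace_id="${1:-}" user_id="${2:-}"

  # Assumption: reject empty IDs locally instead of sending a malformed path.
  if [ -z "$workspace_id" ] || [ -z "$user_id" ]; then
    echo "workspace_id and user_id are required" >&2
    return 1
  fi

  printf 'https://api.anthropic.com/v1/organizations/workspaces/%s/members/%s\n' \
    "$workspace_id" "$user_id"
}

member_url "wrkspc_01AbCdEfGhJkLmNpQrStUvWx" "user_01WxYzAbCdEfGhJkMnPqRsTu"
```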

## Headers

- `"anthropic-version": optional string`

  The version of the Claude API you want to use.

  Read more about [versioning and our version history](https://platform.claude.com/docs/en/api/versioning?sdk=http).

## Body parameters

- `workspace_role: BetaWorkspaceRole`

  New workspace role for the User.

  - `"workspace_admin"`

  - `"workspace_billing"`

  - `"workspace_developer"`

  - `"workspace_restricted_developer"`

  - `"workspace_user"`
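
One way to build the request body is to check the role against the five values listed above before sending it. This is a sketch: the helper name `role_body` is hypothetical, and the client-side check is an assumed convenience, not something the API requires.

```bash
# Hypothetical helper: print the JSON request body for a known role.
role_body() {
  case "${1:-}" in
    workspace_admin | workspace_billing | workspace_developer | \
    workspace_restricted_developer | workspace_user)
      printf '{"workspace_role": "%s"}\n' "$1"
      ;;
    *)
      # Assumption: fail locally on any value outside the documented list.
      echo "unknown workspace role: ${1:-}" >&2
      return 1
      ;;
  esac
}

role_body workspace_developer
# {"workspace_role": "workspace_developer"}
```

Because only the listed literals reach `printf`, the role never needs JSON escaping.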

## Returns

- `BetaWorkspaceMember object`

  - `type: "workspace_member"`

    Object type.

    For Workspace Members, this is always `"workspace_member"`.

    Default: `"workspace_member"`

  - `user_id: string`

    ID of the User.

  - `workspace_id: string`

    ID of the Workspace.

  - `workspace_role: BetaWorkspaceRole`

    Role of the Workspace Member.

    - `"workspace_admin"`

    - `"workspace_billing"`

    - `"workspace_developer"`

    - `"workspace_restricted_developer"`

    - `"workspace_user"`
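
A caller can compare the returned `workspace_role` with the role it requested. The sketch below uses a hypothetical `has_role` helper and a plain `grep` pattern match rather than a JSON parser, assuming each key and its value appear on the same line. The sample body reuses the example response on this page.

```bash
# Hypothetical helper: succeed if the response body reports the expected role.
# Assumption: the key and its value share a line, so a regex match suffices.
has_role() {
  local response="$1" expected="$2"
  printf '%s\n' "$response" |
    grep -Eq "\"workspace_role\"[[:space:]]*:[[:space:]]*\"${expected}\""
}

response='{
  "type": "workspace_member",
  "user_id": "user_01WxYzAbCdEfGhJkMnPqRsTu",
  "workspace_id": "wrkspc_01AbCdEfGhJkLmNpQrStUvWx",
  "workspace_role": "workspace_admin"
}'

if has_role "$response" workspace_admin; then
  echo "role updated"
fi
```

A dedicated JSON tool such as `jq` is likely more robust outside a quick script.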

## Errors

In addition to the general [HTTP errors](https://platform.claude.com/docs/en/api/errors?sdk=http) that any method can return, this method can return the codes below.

Each code is the value of `error.details.error_code` in the response body.

- `workspace_member_limit_exceeded` (HTTP status 400)

  The workspace has reached the member limit that Anthropic set for it.

- `sandbox_egress_restricted` (HTTP status 403)

  The request came from a Claude sandbox with restricted network access, and such sandboxes are not allowed to make this request. Send it from outside the sandbox, or from a sandbox with unrestricted network access.
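
A minimal sketch of branching on these two codes. The helper name `explain_error` and its messages are hypothetical, the `sed` pattern stands in for a JSON parser, and the sample body is trimmed to the `error.details.error_code` path, so a real error response may carry more fields.

```bash
# Hypothetical helper: map an error response body to a short hint.
explain_error() {
  local code
  # Assumption: "error_code" and its value appear on the same line.
  code=$(printf '%s\n' "$1" |
    sed -n 's/.*"error_code"[[:space:]]*:[[:space:]]*"\([^"]*\)".*/\1/p' |
    head -n 1)

  case "$code" in
    workspace_member_limit_exceeded)
      echo "workspace is at its member limit" ;;
    sandbox_egress_restricted)
      echo "retry from outside the restricted sandbox" ;;
    *)
      # No code, or one not listed here: treat it as a general HTTP error.
      echo "see the general HTTP errors" ;;
  esac
}

# Illustrative body containing only the documented path.
explain_error '{"error": {"details": {"error_code": "sandbox_egress_restricted"}}}'
# retry from outside the restricted sandbox
```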

## Example

```bash
# Requires WORKSPACE_ID, USER_ID, and ANTHROPIC_API_KEY; -d makes curl send a POST.
curl "https://api.anthropic.com/v1/organizations/workspaces/$WORKSPACE_ID/members/$USER_ID" \
    -H 'Content-Type: application/json' \
    -H 'anthropic-version: 2026-10-21' \
    -H "Authorization: Bearer $ANTHROPIC_API_KEY" \
    -d '{
          "workspace_role": "workspace_admin"
        }'
```

### Response (200)

```json
{
  "type": "workspace_member",
  "user_id": "user_01WxYzAbCdEfGhJkMnPqRsTu",
  "workspace_id": "wrkspc_01AbCdEfGhJkLmNpQrStUvWx",
  "workspace_role": "workspace_admin"
}
```
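
In a script, it can help to separate the HTTP status from the body so that a 200 response and an error take different paths. This sketch wraps the example request in a hypothetical `update_member_role` function and assumes that any status other than 200 counts as a failure.

```bash
# Hypothetical wrapper around the example request.
# Usage: update_member_role "$WORKSPACE_ID" "$USER_ID" workspace_admin
update_member_role() {
  local workspace_id="$1" user_id="$2" role="$3"
  local output status body

  # -w appends a newline and the HTTP status code after the response body.
  output=$(curl -sS -w '\n%{http_code}' \
    "https://api.anthropic.com/v1/organizations/workspaces/${workspace_id}/members/${user_id}" \
    -H 'Content-Type: application/json' \
    -H 'anthropic-version: 2026-10-21' \
    -H "Authorization: Bearer $ANTHROPIC_API_KEY" \
    -d "{\"workspace_role\": \"${role}\"}") || return 1

  status=$(printf '%s\n' "$output" | tail -n 1) # last line: status code
  body=$(printf '%s\n' "$output" | sed '$d')    # everything else: body

  if [ "$status" = "200" ]; then
    printf '%s\n' "$body"
  else
    # Assumption: report any non-200 status on stderr and fail.
    printf 'HTTP %s: %s\n' "$status" "$body" >&2
    return 1
  fi
}
```

Sending failures to stderr keeps stdout limited to the `BetaWorkspaceMember` object, so the output can be piped to another command.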