---
title: Upload File
url: https://platform.claude.com/docs/en/api/beta/files/upload
---

# Upload File

**POST** `/v1/files`

Uploads a file as `multipart/form-data` and returns its metadata.

## Headers

- `"anthropic-version": optional string`

  The version of the Claude API you want to use.

  For details, see [versioning and version history](https://platform.claude.com/docs/en/api/versioning?sdk=http).

- `"anthropic-beta": optional array of AnthropicBeta`

  Optional header that specifies one or more beta versions to use. Each entry is a string, such as one of the values listed here.

  - `string`

  - `"computer-use-2024-10-22"`

  - `"computer-use-2025-01-24"`

  - `"output-128k-2025-02-19"`

  - `"mcp-client-2025-04-04"`

  - `"mcp-client-2025-11-20"`

  - `"dev-full-thinking-2025-05-14"`

  - `"interleaved-thinking-2025-05-14"`

  - `"code-execution-2025-05-22"`

  - `"context-1m-2025-08-07"`

  - `"context-management-2025-06-27"`

  - `"model-context-window-exceeded-2025-08-26"`

  - `"fast-mode-2026-02-01"`

  - `"output-300k-2026-03-24"`

  - `"user-profiles-2026-03-24"`

  - `"user-profiles-2026-08-18"`

  - `"user-profiles-2026-09-04"`

  - `"advisor-tool-2026-03-01"`

  - `"managed-agents-2026-04-01"`

  - `"dreaming-2026-04-21"`

  - `"thinking-token-count-2026-05-13"`

  - `"server-side-fallback-2026-06-01"`

  - `"server-side-fallback-2026-07-01"`

  - `"fallback-credit-2026-06-01"`

  - `"fallback-credit-2026-07-01"`

  - `"agent-memory-2026-07-22"`

  - `"mid-conversation-tool-changes-2026-07-01"`

  - `"compact-2026-01-12"`

  - `"computer-use-2025-11-24"`

  - `"mcp-tunnels-2026-06-22"`

  - `"structured-outputs-2025-11-13"`

  - `"task-budgets-2026-03-13"`

  - `"thinking-display-updates-2026-08-18"`

  - `"mid-conversation-output-config-2026-07-01"`

  - `"thinking-binding-controls-2026-08-01"`

  - `"mid-conversation-system-clear-at-2026-08-21"`

  - `"compact-2026-09-04"`

  - `"inline-tools-2026-09-15"`

  - `"mcp-client-2026-09-15"`

  - `"ce-plugins-2026-09-01"`

  - `"spend-limit-reads-2026-09-26"`

  - `"telemetry-destinations-2026-08-11"`

  - `"webhooks-2026-10-07"`

  - `"admin-user-sign-out-2026-10-08"`

  - `"message-threads-2026-08-12"`

  - `"analytics-usage-cost-2026-08-24"`

  - `"experimental-claude-tag-2026-10-21"`

  - `"admin-ip-allowlist-2026-10-22"`

  - `"ce-claude-code-managed-settings-2026-10-06"`

  - `"ce-connectors-2026-09-16"`

  - `"ce-project-tags-2026-10-09"`

  - `"efs-2026-10-01"`

  - `"google-managed-data-controls-2026-09-01"`

  - `"mcp-client-2026-11-21"`

  - `"platform-efs-attestation-2026-11-05"`

  - `"resumption-2026-10-08"`

  - `"thinking-display-titles-2026-12-01"`

  - `"user-profiles-billing-2026-10-01"`

- `"anthropic-workspace-id": optional string`

  Optional header to select the Workspace for this request. The value is a Workspace ID (for example, `wrkspc_011CZkZaBF1tNoB5wlCeusgy`).

  Required only for credentials that can act on more than one Workspace. A credential that belongs to a specific Workspace may omit the header; if the header is sent, its value must match that Workspace.
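
The headers above can be combined as in this minimal sketch, which sends the optional headers only when they have a value. The `upload_with_headers` helper and the `ANTHROPIC_WORKSPACE_ID` variable are hypothetical names, and joining several betas into one comma-separated header value is an assumption. The URL, version, and authorization header are taken from the example on this page.

```bash
# upload_with_headers is a hypothetical helper, not part of the API.
# Usage: upload_with_headers PATH [BETA...]
upload_with_headers() {
  local file="$1"
  shift

  # Assumption: several beta names are sent as one comma-separated value.
  local betas
  betas=$(IFS=,; printf '%s' "$*")

  # Reuse the positional parameters as the list of curl header arguments.
  set -- -H 'anthropic-version: 2026-10-21' \
         -H "Authorization: Bearer $ANTHROPIC_API_KEY"
  if [ -n "$betas" ]; then
    set -- "$@" -H "anthropic-beta: $betas"
  fi

  # ANTHROPIC_WORKSPACE_ID is a hypothetical variable name; the header is
  # skipped when the variable is unset or empty.
  if [ -n "${ANTHROPIC_WORKSPACE_ID:-}" ]; then
    set -- "$@" -H "anthropic-workspace-id: $ANTHROPIC_WORKSPACE_ID"
  fi

  curl https://api.anthropic.com/v1/files "$@" -F "file=@$file"
}
```

With a credential that belongs to a single Workspace, leave `ANTHROPIC_WORKSPACE_ID` unset and call `upload_with_headers /path/to/file`.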

## Body parameters (form-data)

- `file: file`

  The file to upload. Only the final path component of the multipart part's `filename` is kept. If `filename` is absent or empty, it is replaced with `unnamed`, followed by the extension for the file's stored `mime_type` when that extension is known.

  format: binary

- `expires_in_seconds: optional number`

  Seconds from upload until the file expires and its bytes become permanently unavailable. Must be between 3600 (one hour) and 7776000 (ninety days).

  minimum: 3600, maximum: 7776000
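
A minimal sketch that sends both body parameters, sets the part's `filename` explicitly with curl's `;filename=` option, and rejects an out-of-range `expires_in_seconds` before making the request. The `upload_expiring` helper is hypothetical, and accepting only whole seconds is an assumption of this sketch.

```bash
# upload_expiring is a hypothetical helper, not part of the API.
# Usage: upload_expiring PATH FILENAME SECONDS
upload_expiring() {
  local file="$1" name="$2" ttl="$3"

  # Assumption: only whole seconds are accepted here.
  case "$ttl" in
    '' | *[!0-9]*)
      echo 'expires_in_seconds must be a whole number' >&2
      return 2
      ;;
  esac

  # Documented range: 3600 (one hour) to 7776000 (90 * 86400, ninety days).
  if [ "$ttl" -lt 3600 ] || [ "$ttl" -gt 7776000 ]; then
    echo 'expires_in_seconds must be between 3600 and 7776000' >&2
    return 2
  fi

  # ";filename=" sets the filename curl puts on the multipart part.
  curl https://api.anthropic.com/v1/files \
      -H 'anthropic-version: 2026-10-21' \
      -H "Authorization: Bearer $ANTHROPIC_API_KEY" \
      -F "file=@$file;filename=$name" \
      -F "expires_in_seconds=$ttl"
}
```

For example, `upload_expiring /path/to/file document.pdf 86400` requests a one-day lifetime. The sketch assumes the path and name contain no `;` or `,`, which curl treats as separators in `-F` values unless they are quoted.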

## Returns

- `BetaFileMetadata object`

  - `type: "file"`

    Object type.

    For files, this is always `"file"`.

  - `id: string`

    Unique object identifier.

    The format and length of IDs may change over time.

  - `created_at: string`

    RFC 3339 timestamp of when the file was created.

    format: date-time

  - `filename: string`

    Filename of the uploaded file, derived from the part's `filename` as described for the `file` body parameter.

    minLength: 1, maxLength: 500

  - `mime_type: string`

    MIME type of the file.

    minLength: 1, maxLength: 255

  - `size_bytes: number`

    Size of the file in bytes.

    minimum: 0

  - `downloadable: optional boolean`

    Whether the file can be downloaded.

    default: false

  - `expires_at: optional string or null`

    RFC 3339 timestamp of when the file expires and becomes unavailable for download, or `null` if the file does not expire. For files uploaded with `expires_in_seconds`, this is the upload time plus that value.

    format: date-time

  - `scope: optional BetaFileScope or null`

    The context in which the file was created (e.g., a session).

    - `type: "session"`

      The type of scope (e.g., `"session"`).

    - `id: string`

      The ID of the scoping resource (e.g., the session ID).
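
For files uploaded with `expires_in_seconds`, `expires_at` is the upload time plus that value. Subtracting the two returned timestamps gives the time from the file's creation to its expiry. This is a minimal sketch, assuming GNU `date`; `lifetime_seconds` is a hypothetical helper, and the timestamps are the ones in the example response on this page.

```bash
# lifetime_seconds is a hypothetical helper, not part of the API.
# Usage: lifetime_seconds CREATED_AT [EXPIRES_AT]
# Assumption: GNU date (for -d).
lifetime_seconds() {
  local created="$1" expires="${2:-null}"

  # A missing or null expires_at is treated as "does not expire".
  if [ "$expires" = null ]; then
    echo 'never expires'
    return 0
  fi

  # Convert both timestamps to Unix seconds and subtract.
  echo $(( $(date -u -d "$expires" +%s) - $(date -u -d "$created" +%s) ))
}

# April 15 to May 15 is 30 days, so this prints 2592000 (30 * 86400).
lifetime_seconds 2025-04-15T18:37:24.100435Z 2025-05-15T18:37:24.100435Z
```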

## Errors

Each code below is the value of `error.details.error_code` in the response body.

Like any method, this one can also return the general [HTTP errors](https://platform.claude.com/docs/en/api/errors?sdk=http).

- `claude_code_key_creator_not_member` (HTTP status 400)

  The API key belongs to the Claude Code workspace, and the user who created it is no longer a member of the organization or of that workspace.

- `cmek_key_disabled` (HTTP status 400)

  The workspace's customer-managed encryption key is disabled or revoked. Re-enable the key, then retry.

- `cmek_key_network_blocked` (HTTP status 400)

  The key management service's network access controls blocked the request to the workspace's customer-managed encryption key. The key itself may be healthy.

- `organization_on_hold` (HTTP status 400)

  Anthropic has disabled the organization for trust and safety reasons. An organization disabled for any other reason, such as billing, does not receive this code. When present, `appeal_url` is the URL where the organization can appeal.

- `storage_quota_exceeded` (HTTP status 400)

  The organization's file storage quota is exhausted. Delete files to free up space, then retry the upload.
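
All five codes share HTTP status 400, so a client has to branch on `error.details.error_code` to tell them apart. The sketch below maps each code to a next step. The `upload_error_hint` helper is hypothetical.

```bash
# upload_error_hint is a hypothetical helper, not part of the API.
# Usage: upload_error_hint ERROR_CODE
upload_error_hint() {
  case "${1:-}" in
    claude_code_key_creator_not_member)
      # The key's creator is no longer a member of the organization or of the Claude Code workspace.
      echo 'use an API key created by a current member' ;;
    cmek_key_disabled)
      echo 're-enable the encryption key, then retry' ;;
    cmek_key_network_blocked)
      # Network access controls blocked the request; the key itself may be healthy.
      echo 'review the key management service network access controls' ;;
    organization_on_hold)
      echo 'appeal at appeal_url, if present' ;;
    storage_quota_exceeded)
      echo 'delete files to free up space, then retry' ;;
    *)
      # Empty or unlisted codes fall back to general HTTP error handling.
      echo 'see the general HTTP errors' ;;
  esac
}
```

Assuming `jq` is installed and the response body was saved to a hypothetical `response.json`, the call is `upload_error_hint "$(jq -r '.error.details.error_code // empty' response.json)"`.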

## Example

```bash
# The @ prefix tells curl to send the contents of the file as the `file` part.
curl https://api.anthropic.com/v1/files \
    -H 'Content-Type: multipart/form-data' \
    -H 'anthropic-version: 2026-10-21' \
    -H "Authorization: Bearer $ANTHROPIC_API_KEY" \
    -F 'file=@/path/to/file'
```

### Response (200)

```json
{
  "id": "file_011CNha8iCJcU1wXNR6q4V8w",
  "created_at": "2025-04-15T18:37:24.100435Z",
  "filename": "document.pdf",
  "mime_type": "application/pdf",
  "size_bytes": 102400,
  "type": "file",
  "downloadable": false,
  "expires_at": "2025-05-15T18:37:24.100435Z",
  "scope": {
    "id": "id",
    "type": "session"
  }
}
```
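
The response has two `id` fields (the file's and the scope's), and both `expires_at` and `scope` may be missing or `null`. A minimal sketch of reading it, assuming `jq` is installed; `summarize_upload` and the `never` and `none` placeholders are hypothetical.

```bash
# summarize_upload is a hypothetical helper; it assumes jq is installed.
# Reads a BetaFileMetadata object on stdin and prints one tab-separated line:
# file id, filename, size in bytes, expiry, scope type.
summarize_upload() {
  # ".id" selects the top-level file ID, not ".scope.id".
  # "//" substitutes a placeholder when the field is missing or null.
  jq -r '[.id, .filename, .size_bytes,
          (.expires_at // "never"),
          (.scope.type // "none")] | @tsv'
}
```

Pipe the output of the upload command into `summarize_upload`. Treat the returned `id` as an opaque string, since the format and length of IDs may change.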

## Example (Claude Platform on AWS)

```bash
# Requires AWS_REGION, ANTHROPIC_AWS_API_KEY, and ANTHROPIC_AWS_WORKSPACE_ID.
curl "https://aws-external-anthropic.$AWS_REGION.api.aws/v1/files" \
    -H 'Content-Type: multipart/form-data' \
    -H 'anthropic-version: 2026-10-21' \
    -H "Authorization: Bearer $ANTHROPIC_AWS_API_KEY" \
    -H "anthropic-workspace-id: $ANTHROPIC_AWS_WORKSPACE_ID" \
    -F 'file=@/path/to/file'
```

## Example (Google Cloud, Anthropic managed)

```bash
# The project and Workspace are part of the URL; gcloud supplies the access token.
curl "https://claude.googleapis.com/v1/projects/$ANTHROPIC_GOOGLE_CLOUD_PROJECT/locations/global/workspaces/$ANTHROPIC_GOOGLE_CLOUD_WORKSPACE_ID/invoke/v1/files" \
    -H 'Content-Type: multipart/form-data' \
    -H 'anthropic-version: 2026-10-21' \
    -H "Authorization: Bearer $(gcloud auth application-default print-access-token)" \
    -F 'file=@/path/to/file'
```

## Example (Microsoft Foundry)

```bash
# This example authenticates with the api-key header instead of a bearer token.
curl "https://$ANTHROPIC_FOUNDRY_RESOURCE.services.ai.azure.com/anthropic/v1/files" \
    -H 'Content-Type: multipart/form-data' \
    -H 'anthropic-version: 2026-10-21' \
    -H "api-key: $ANTHROPIC_FOUNDRY_API_KEY" \
    -F 'file=@/path/to/file'
```
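
The four examples above differ only in the URL and in the authentication and Workspace headers. A minimal sketch that selects them by platform follows; `upload_on` and its platform labels (`anthropic`, `aws`, `gcp`, `foundry`) are hypothetical, while the URLs, headers, and environment variables are copied from those examples.

```bash
# upload_on and its platform labels are hypothetical, not part of the API.
# Usage: upload_on anthropic|aws|gcp|foundry PATH
upload_on() {
  local platform="$1" file="$2" url

  # Pick the URL and store the platform-specific headers in "$@".
  case "$platform" in
    anthropic)
      url='https://api.anthropic.com/v1/files'
      set -- -H "Authorization: Bearer $ANTHROPIC_API_KEY" ;;
    aws)
      url="https://aws-external-anthropic.$AWS_REGION.api.aws/v1/files"
      set -- -H "Authorization: Bearer $ANTHROPIC_AWS_API_KEY" \
             -H "anthropic-workspace-id: $ANTHROPIC_AWS_WORKSPACE_ID" ;;
    gcp)
      url="https://claude.googleapis.com/v1/projects/$ANTHROPIC_GOOGLE_CLOUD_PROJECT/locations/global/workspaces/$ANTHROPIC_GOOGLE_CLOUD_WORKSPACE_ID/invoke/v1/files"
      set -- -H "Authorization: Bearer $(gcloud auth application-default print-access-token)" ;;
    foundry)
      url="https://$ANTHROPIC_FOUNDRY_RESOURCE.services.ai.azure.com/anthropic/v1/files"
      set -- -H "api-key: $ANTHROPIC_FOUNDRY_API_KEY" ;;
    *)
      echo "unknown platform: $platform" >&2
      return 2 ;;
  esac

  # The version header and the file part are the same on every platform;
  # curl -F sets the multipart/form-data content type itself.
  curl "$url" -H 'anthropic-version: 2026-10-21' "$@" -F "file=@$file"
}
```

For example, `upload_on foundry /path/to/file` sends the Microsoft Foundry request.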