---
title: Usage
url: https://platform.claude.com/docs/en/api/beta/organization/analytics/usage
---

# Usage

## Get Token Usage By Dimension

**GET** `/v1/organizations/analytics/usage`

Get token usage across a date range, broken out by dimension.

Returns one row for each combination of the requested `group_by[]`
dimensions (and time bucket, when `time_bucket_width` is set) that has
usage in the range. Rows are ranked by the `order_by` metric or ordered by
time bucket, and every combination is returned across pages. With no
`group_by[]` and no `time_bucket_width`, a single row aggregates the whole
range. The report includes all usage, whether or not it is attributable to
a seat user.

Requires an API key with the `read:analytics` scope, or an Admin API key.

This endpoint is in beta and is not available to organizations with HIPAA
readiness enabled: their API requests return a 400 error. A parent
organization's report across its child organizations leaves out the child
organizations that have HIPAA readiness enabled. If the parent has child
organizations and all of them have HIPAA readiness enabled, the request
returns a 400 error.
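
As a minimal sketch of how `group_by[]` and `time_bucket_width` combine, the request below asks for one row per model per day. The function name `usage_by_model_daily` is hypothetical, the headers are copied from the Example section, and the sketch assumes `ANTHROPIC_API_KEY` holds a key with the `read:analytics` scope.

```bash
# Hypothetical helper: one row per (model, day) that has usage in [$1, $2).
# Assumption: ANTHROPIC_API_KEY is set and has the read:analytics scope.
usage_by_model_daily() {
  curl -sS -G https://api.anthropic.com/v1/organizations/analytics/usage \
    -H 'anthropic-version: 2026-10-21' \
    -H 'anthropic-beta: analytics-usage-cost-2026-08-24' \
    -H "Authorization: Bearer $ANTHROPIC_API_KEY" \
    --data-urlencode "starting_at=$1" \
    --data-urlencode "ending_at=$2" \
    --data-urlencode 'group_by[]=model' \
    --data-urlencode 'time_bucket_width=1d' \
    --data-urlencode 'order_by=time' \
    --data-urlencode 'order=asc'
}

# Example call (needs network access and a valid key):
# usage_by_model_daily 2026-09-01T00:00:00Z 2026-09-08T00:00:00Z
```

`--data-urlencode` is used instead of `-d` so that a timestamp with a `+` offset, such as `+02:00`, is percent-encoded in the query string.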

### Query parameters

- `starting_at: string`

  Start of range, inclusive, as an RFC 3339 timestamp with a time zone. Must be no earlier than 2026-01-01T00:00:00Z and, on the first page, on a UTC day no more than 456 days before the current UTC day.

  format: date-time

- `"actor_ids[]": optional array of string`

  Filter to usage attributed to specific identities, by tagged ID: a `user_...`, `svac_...` (service account), or `apikey_...` ID. An `apikey_` entry matches only usage attributed to the key itself, not usage on that key attributed to a user or service account (use `api_key_ids[]` for every request a key authenticated). Federated identities have no tagged ID; select them with `actor_types[]`. Use `group_by[]=actor` to break out per-identity values.

  maxItems: 100

- `"actor_types[]": optional array of BetaAnalyticsActorType`

  Filter to usage attributed to specific kinds of identity. Use `group_by[]=actor_type` to break out per-kind values.

  maxItems: 100

  - `"api_actor"`

  - `"federated_actor"`

  - `"service_account_actor"`

  - `"user_actor"`

- `"agent_ids[]": optional array of string`

  Filter to usage incurred by sessions of specific Claude Managed Agents agents. Use `group_by[]=agent_id` to break out per-agent values.

  maxItems: 100

- `"api_key_ids[]": optional array of string`

  Filter to usage authenticated by specific API keys, by tagged API key ID (`apikey_...`), whichever identity the usage is attributed to. Include an empty entry (`api_key_ids[]=`) to also match usage that no API key authenticated. Use `group_by[]=api_key_id` to break out per-key values; usage without a key has a null `api_key_id`.

  maxItems: 100

- `"claude_project_ids[]": optional array of string`

  Filter to usage in specific claude.ai Projects, by Project ID (for example `claude_proj_...` or `chan_...`), matched exactly. Usage outside a Project never matches. Use `group_by[]=claude_project_id` to break out per-Project values.

  maxItems: 100

- `"claude_tag_categories[]": optional array of BetaAnalyticsClaudeTagCategory`

  Filter to Claude Tag (Claude in Slack) usage in specific spend categories. Usage with no category never matches. Use `group_by[]=claude_tag_category` to break out per-category values.

  maxItems: 100

  - `"dm"`

  - `"engaged"`

  - `"monitoring"`

  - `"proactive"`

  - `"scheduled"`

- `"claude_tag_user_ids[]": optional array of string`

  Filter to Claude Tag (Claude in Slack) usage attributed to specific Slack users, by Slack user ID (for example `U0123ABCDEF`), not claude.ai user ID. Usage that is not Claude Tag, and Claude Tag usage not attributed to a single user, never matches. Use `group_by[]=claude_tag_user_id` to break out per-user values.

  maxItems: 100

- `"context_windows[]": optional array of BetaAnalyticsContextWindow`

  Filter to specific context-window pricing tiers. Use `group_by[]=context_window` to break out per-tier values.

  maxItems: 100

  - `"0-200k"`

  - `"200k-1M"`

- `"deployment_ids[]": optional array of string`

  Filter to usage incurred by Claude Managed Agents sessions that specific deployments started. Use `group_by[]=deployment_id` to break out per-deployment values.

  maxItems: 100

- `ending_at: optional string`

  End of range, exclusive. Required when `time_bucket_width` is set. Without `time_bucket_width`, defaults to the earlier of now and `starting_at` plus 31 days.

  The range may span at most 31 days. With `claude_project_id` or a tag in `group_by[]`, the limit can be lower and `ending_at` can be required: see the `claude_project_id` row field and `group_by[]`.

  A `starting_at` or `ending_at` in the last second of a minute, such as 23:59:59, counts as the start of the next minute.

  format: date-time

- `"environment_ids[]": optional array of string`

  Filter to usage incurred by Claude Managed Agents sessions that ran in specific environments. Use `group_by[]=environment_id` to break out per-environment values.

  maxItems: 100

- `exclude_deleted_users: optional boolean`

  If true, omit rows whose `actor` is a `user_actor` with `deleted: true`. Requires `group_by[]=actor`. Rows for other actor types, and rows whose `actor` is null, are always kept. A page may contain fewer than `limit` rows; use `has_more` and `next_page` to paginate as usual.

  default: false

- `"group_by[]": optional array of BetaAnalyticsUsageGroupBy or string`

  Dimensions to break usage out by (at most 5). Returns one row per combination of their values with usage in the range (and per time bucket, when `time_bucket_width` is set). Every combination is returned across pages rather than a capped top set. When omitted, a single row aggregates the whole range.

  Also accepts up to 5 claude.ai Project tags, written as `tags.claude_project[<key>]` (for example `tags.claude_project[cost_code]`); these don't count toward the 5 dimensions. `tags.claude_apps[<key>]` tags work the same way, and the two kinds share the limit of 5 tags. With `time_bucket_width` set to `1h` or `1m`, `group_by[]` accepts only 1 tag.

  A `tags.claude_apps[<key>]` tag shows the chat's or session's value for usage with no `claude_project_id`, and otherwise the Project's value. If the Project has no value for the key, the tag is null. A value set on a chat or session while it's in that Project may or may not count.

  Grouping by a tag has the date-range limits given on the `claude_project_id` row field, and cannot be combined with `group_by[]=rbac_group_id` or the `rbac_group_ids[]` filter. For those date-range limits, one `tags.claude_apps[<key>]` key counts as grouping by Project. Combined with `claude_project_id`, it needs daily buckets or none. Combined with a Project tag or another `tags.claude_apps[<key>]` key, it counts as another dimension for those limits, though not toward the 5 dimensions.

  For a parent organization's API key, or where the organization can't use these tags, a request that groups by one returns a 400 error.

  maxItems: 100

  - `BetaAnalyticsUsageGroupBy = "actor" or "actor_type" or "agent_id" or 18 more`

    - `"actor"`

    - `"actor_type"`

    - `"agent_id"`

    - `"api_key_id"`

    - `"claude_project_id"`

    - `"claude_tag_category"`

    - `"claude_tag_user_id"`

    - `"context_window"`

    - `"deployment_id"`

    - `"environment_id"`

    - `"inference_geo"`

    - `"model"`

    - `"organization_id"`

    - `"product"`

    - `"rbac_group_id"`

    - `"service_tier"`

    - `"session_id"`

    - `"slack_channel_id"`

    - `"speed"`

    - `"user_profile_id"`

    - `"workspace_id"`

  - `string`

- `"inference_geos[]": optional array of BetaAnalyticsInferenceGeoFilter`

  Filter to specific inference regions. `not_available` matches rows where the region is unset. Use `group_by[]=inference_geo` to break out per-region values.

  maxItems: 100

  - `"global"`

  - `"not_available"`

  - `"us"`

- `limit: optional number`

  Number of rows per page (1-1000, default 20). On the cost endpoint only, `cost_type`/`token_type` fan-out rows do not count toward this limit, so `data` there can exceed it.

  default: 20, minimum: 1, maximum: 1000

- `"models[]": optional array of string`

  Models to include. Defaults to all models. Use `group_by[]=model` to break out per-model values.

  maxItems: 100

- `order: optional BetaAnalyticsUsageCostSortOrder`

  Sort direction of the `order_by` metric, or of the time buckets when `order_by` is `time` and `time_bucket_width` is set. Defaults to `desc`.

  - `"asc"`

  - `"desc"`

- `order_by: optional BetaAnalyticsUsageOrderBy`

  Row order. A metric ranks rows by that metric in the `order` direction. `time` orders rows by time bucket in the `order` direction (newest first by default) and, within a bucket, by `total_tokens`, highest first. `time` takes effect only with `time_bucket_width`; without it, `time` is the same as `total_tokens`. Defaults to `total_tokens`.

  - `"output_tokens"`

  - `"requests"`

  - `"time"`

  - `"total_tokens"`

  - `"uncached_input_tokens"`

- `"organization_ids[]": optional array of string`

  Filter a parent organization's report to specific child organizations, by organization UUID or `org_` ID; an ID that is not one of its child organizations matches nothing. The report leaves out child organizations with HIPAA readiness enabled, and naming one returns a 400 error. Requires an API key created at the parent organization level. Use `group_by[]=organization_id` to break out per-organization values.

  maxItems: 100

- `page: optional string`

  Opaque cursor from a previous response's `next_page` field.

- `"products[]": optional array of BetaAnalyticsUsageCostProductFilter`

  Product surfaces to include. Defaults to all products.

  maxItems: 100

  - `"chat"`

  - `"chat_cowork_unified"`

  - `"claude_code"`

  - `"claude_console"`

  - `"claude_design"`

  - `"claude_in_chrome"`

  - `"claude_meetings"`

  - `"claude_tag"`

  - `"cowork"`

  - `"managed_agents_api"`

  - `"message_batches_api"`

  - `"messages_api"`

  - `"office_agent"`

  - `"science"`

- `"rbac_group_ids[]": optional array of string`

  Filter to usage attributed to specific RBAC groups. Accepts tagged RBAC group IDs (`rbac_group_...`) or bare group UUIDs. A row matches when the user belonged to any of the listed groups on the (UTC) day the usage occurred; usage with no group attribution never matches.

  maxItems: 100

- `"service_tiers[]": optional array of BetaAnalyticsServiceTier`

  Filter to specific service tiers. Use `group_by[]=service_tier` to break out per-tier values.

  maxItems: 100

  - `"batch"`

  - `"flex"`

  - `"flex_discount"`

  - `"priority"`

  - `"priority_on_demand"`

  - `"standard"`

- `"session_ids[]": optional array of string`

  Filter to usage incurred by specific Claude Managed Agents sessions, by tagged session ID (`sesn_...`). Use `group_by[]=session_id` to break out per-session values.

  maxItems: 100

- `"slack_channel_ids[]": optional array of string`

  Filter to usage originating from specific Slack channels. Use `group_by[]=slack_channel_id` to break out per-channel values.

  maxItems: 100

- `"speeds[]": optional array of BetaAnalyticsSpeed`

  Filter to fast or standard inference mode. Use `group_by[]=speed` to break out per-mode values.

  maxItems: 100

  - `"fast"`

  - `"standard"`

- `tags: optional object`

  Filter by tag value. `tags[claude_project][cost_code][]=CC4410` matches the tags of the claude.ai Project the usage ran in. `tags[claude_apps][cost_code][]=CC4410` matches the value that `tags.claude_apps[cost_code]` shows in `group_by[]`.

  Values for one key combine with OR, and different keys combine with AND. An empty value matches usage with no value for that key. A request may hold at most 20 values across all keys.

  A filter's keys and values are part of the URL, so they can appear in request logs. For a parent organization's API key, or where the organization can't use these tags, a request with this filter returns a 400 error.

  - `claude_apps: optional map[array of string]`

  - `claude_project: optional map[array of string]`

- `time_bucket_width: optional BetaAnalyticsTimeBucketWidth`

  Time-bucket granularity. When set, rows are returned per time bucket (one per bucket and dimension combination with usage) and each row's `starting_at` and `ending_at` are that bucket's bounds; the time bucket counts toward `limit`.

  `ending_at` is required when `time_bucket_width` is set, and with `time_bucket_width="1m"` the range may span at most 24 hours, or 6 hours when `group_by[]` has `claude_project_id` or a tag.

  When omitted, each row aggregates the requested range with `starting_at` and `ending_at` each rounded down to the hour.

  - `"1d"`

  - `"1h"`

  - `"1m"`

- `"user_profile_ids[]": optional array of string`

  Filter to usage attributed to specific user profiles, by tagged user profile ID (`uprof_...`). Use `group_by[]=user_profile_id` to break out per-profile values.

  maxItems: 100

- `"workspace_ids[]": optional array of string`

  Filter to usage in specific workspaces, by tagged workspace ID (`wrkspc_...`). Use `group_by[]=workspace_id` to break out per-workspace values.

  maxItems: 100
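
The date-range limits are spread across `ending_at`, `time_bucket_width`, `group_by[]`, and the `claude_project_id` row field. The sketch below collects them into one lookup for a client-side pre-check. The function name and the grouping labels `plain`, `project`, and `mixed` are hypothetical. It assumes the general 31-day limit applies wherever no lower one is stated, and it leaves out the extra rules for parent organization keys and `tags.claude_apps[<key>]` tags.

```bash
# Hypothetical helper: print the longest allowed range, in hours.
#   $1: time_bucket_width (1d, 1h, 1m, or none)
#   $2: grouping kind (hypothetical labels)
#       plain   = no claude_project_id and no tag in group_by[]
#       project = only claude_project_id, Project tags, or both
#       mixed   = claude_project_id or a Project tag plus another dimension
max_range_hours() {
  case "$2:$1" in
    plain:1m)              echo 24 ;;
    plain:*)               echo 744 ;;  # 31 days
    project:1m)            echo 6 ;;
    project:1h)            echo 72 ;;   # 3 days
    project:*)             echo 744 ;;  # assumption: general 31-day limit
    mixed:1d | mixed:none) echo 72 ;;   # 3 days; ending_at is also required
    *) echo "unsupported combination: $1 with $2" >&2; return 1 ;;
  esac
}

max_range_hours 1h project  # prints 72
```

The server remains the authority on these limits; a check like this only catches obvious mistakes before a request is sent.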
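
Tag grouping and tag filtering use different bracket syntax, which is easiest to see side by side. This minimal sketch groups by the `cost_code` Project tag and keeps usage tagged `CC4410` or carrying no `cost_code` value. The function name `usage_by_cost_code` is hypothetical, and the sketch assumes the organization can use Project tags and that `ANTHROPIC_API_KEY` is not a parent organization's key.

```bash
# Hypothetical helper: usage in [$1, $2) broken out by the cost_code tag.
# Assumption: the organization can use Project tags and the key is not
# a parent organization's key (otherwise the API returns a 400 error).
usage_by_cost_code() {
  # Two values for the same key combine with OR; the empty value
  # matches usage that has no cost_code value.
  curl -sS -G https://api.anthropic.com/v1/organizations/analytics/usage \
    -H 'anthropic-version: 2026-10-21' \
    -H 'anthropic-beta: analytics-usage-cost-2026-08-24' \
    -H "Authorization: Bearer $ANTHROPIC_API_KEY" \
    --data-urlencode "starting_at=$1" \
    --data-urlencode "ending_at=$2" \
    --data-urlencode 'group_by[]=tags.claude_project[cost_code]' \
    --data-urlencode 'tags[claude_project][cost_code][]=CC4410' \
    --data-urlencode 'tags[claude_project][cost_code][]='
}

# Example call (needs network access and a valid key):
# usage_by_cost_code 2026-09-01T00:00:00Z 2026-10-01T00:00:00Z
```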

### Headers

- `"anthropic-version": optional string`

  The version of the Claude API you want to use.

  Read more about [versioning and our version history](https://platform.claude.com/docs/en/api/versioning?sdk=http).

- `"anthropic-beta": array of AnthropicBeta`

  This endpoint is in beta: requests must send `analytics-usage-cost-2026-08-24` in this header.

  - `string`

  - `"computer-use-2024-10-22"`

  - `"computer-use-2025-01-24"`

  - `"output-128k-2025-02-19"`

  - `"mcp-client-2025-04-04"`

  - `"mcp-client-2025-11-20"`

  - `"dev-full-thinking-2025-05-14"`

  - `"interleaved-thinking-2025-05-14"`

  - `"code-execution-2025-05-22"`

  - `"context-1m-2025-08-07"`

  - `"context-management-2025-06-27"`

  - `"model-context-window-exceeded-2025-08-26"`

  - `"fast-mode-2026-02-01"`

  - `"output-300k-2026-03-24"`

  - `"user-profiles-2026-03-24"`

  - `"user-profiles-2026-08-18"`

  - `"user-profiles-2026-09-04"`

  - `"advisor-tool-2026-03-01"`

  - `"managed-agents-2026-04-01"`

  - `"dreaming-2026-04-21"`

  - `"thinking-token-count-2026-05-13"`

  - `"server-side-fallback-2026-06-01"`

  - `"server-side-fallback-2026-07-01"`

  - `"fallback-credit-2026-06-01"`

  - `"fallback-credit-2026-07-01"`

  - `"agent-memory-2026-07-22"`

  - `"mid-conversation-tool-changes-2026-07-01"`

  - `"compact-2026-01-12"`

  - `"computer-use-2025-11-24"`

  - `"mcp-tunnels-2026-06-22"`

  - `"structured-outputs-2025-11-13"`

  - `"task-budgets-2026-03-13"`

  - `"thinking-display-updates-2026-08-18"`

  - `"mid-conversation-output-config-2026-07-01"`

  - `"thinking-binding-controls-2026-08-01"`

  - `"mid-conversation-system-clear-at-2026-08-21"`

  - `"compact-2026-09-04"`

  - `"inline-tools-2026-09-15"`

  - `"mcp-client-2026-09-15"`

  - `"ce-plugins-2026-09-01"`

  - `"spend-limit-reads-2026-09-26"`

  - `"telemetry-destinations-2026-08-11"`

  - `"webhooks-2026-10-07"`

  - `"admin-user-sign-out-2026-10-08"`

  - `"message-threads-2026-08-12"`

  - `"analytics-usage-cost-2026-08-24"`

  - `"experimental-claude-tag-2026-10-21"`

  - `"admin-ip-allowlist-2026-10-22"`

  - `"ce-claude-code-managed-settings-2026-10-06"`

  - `"ce-connectors-2026-09-16"`

  - `"ce-project-tags-2026-10-09"`

  - `"efs-2026-10-01"`

  - `"google-managed-data-controls-2026-09-01"`

  - `"mcp-client-2026-11-21"`

  - `"platform-efs-attestation-2026-11-05"`

  - `"resumption-2026-10-08"`

  - `"thinking-display-titles-2026-12-01"`

  - `"user-profiles-billing-2026-10-01"`
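
Because `anthropic-beta` is an array and this endpoint requires one specific entry, a small helper can keep that entry from being dropped. This is a sketch assuming multiple values are sent comma-separated in a single header. The function name `beta_header` is hypothetical, and the extra beta name in the second call only illustrates the joining.

```bash
# Hypothetical helper: build the anthropic-beta header line, always
# starting with the value this endpoint requires.
# Assumption: several values are joined with commas in one header.
beta_header() {
  local IFS=,
  set -- analytics-usage-cost-2026-08-24 "$@"
  printf 'anthropic-beta: %s\n' "$*"
}

beta_header
# anthropic-beta: analytics-usage-cost-2026-08-24

beta_header ce-project-tags-2026-10-09
# anthropic-beta: analytics-usage-cost-2026-08-24,ce-project-tags-2026-10-09
```

The output can be passed to curl as `-H "$(beta_header)"`.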

### Returns

- `data: array of BetaAnalyticsUsageItem`

  Rows for this page, in the order set by `order_by` and `order`: one per combination of the `group_by[]` dimensions (and per time bucket, when `time_bucket_width` is set) with usage or cost in the range, or a single row when neither is set. Rows split out by `cost_type` or `token_type` (cost endpoint only) stay adjacent and are ranked as one unit.

  - `ending_at: string`

    End of the period this row covers (exclusive), as an RFC 3339 UTC timestamp: the end of the row's time bucket when a time-bucket width is set; otherwise the requested `ending_at` (or, when omitted, the earlier of now and `starting_at` plus 31 days) rounded down to the hour, because without a time bucket the report covers whole hours.

    format: date-time

  - `group: BetaAnalyticsUsageGroup`

    The dimension values this row's usage is broken out by.

    - `actor: BetaAnalyticsActor or null`

      The identity the usage is attributed to: the user if one is attributed, else the service account, else the federated (cloud-platform) identity, else the API key. Populated only when `actor` is in `group_by[]`; null for usage with no attributable identity, and for users' and federated identities' usage when the reader is a member who can see only some workspaces. Distinct identities the server cannot render also appear as null, each in its own row.

      - `BetaAnalyticsReportUserActor object`

        - `type: "user_actor"`

          Actor type. Always `"user_actor"`.

        - `deleted: boolean`

          True when the account has been deleted, or when the user is no longer a member of the organization or its associated organizations (for example, their membership was removed or they were deprovisioned via your identity provider). `email_address` and `name` follow the rules described on those fields. The `user_id` is still populated for reconciliation.

        - `email_address: string or null`

          The user's current email address, including for most users who are no longer members of the organization. Null when the account has been deleted and for system-minted service accounts. Can also be withheld (null) for a user who is no longer a member.

        - `name: string or null`

          The user's current full name. `"Deleted User"` when the account has been deleted, or when the user is no longer a member and the organization hides removed users' names. Otherwise null when the user has not set one, or when `email_address` is withheld.

        - `user_id: string`

          Tagged user ID.

      - `BetaAnalyticsServiceAccountActor object`

        - `type: "service_account_actor"`

        - `service_account_id: string`

          Tagged service account ID.

      - `BetaAnalyticsFederatedActor object`

        - `type: "federated_actor"`

        - `provider: BetaAnalyticsFederatedActorProvider`

          The trusted provider that asserted the caller's identity.

          - `BetaAnalyticsFederatedActorAWSProvider object`

            - `type: "aws"`

            - `account_id: string`

              The AWS account the organization is bound to.

            - `signed_principal: string`

              The AWS-signed ARN of the IAM principal that made the requests.

          - `BetaAnalyticsFederatedActorAzureProvider object`

            - `type: "azure"`

            - `subscription_id: string`

              The Azure subscription the organization is bound to.

          - `BetaAnalyticsFederatedActorGCPProvider object`

            - `type: "gcp"`

            - `project_number: string`

              The Google Cloud project the organization is bound to.

          - `BetaAnalyticsFederatedActorOIDCProvider object`

            - `type: "oidc"`

            - `issuer: string or null`

              The federation issuer's URL.

        - `subject: string or null`

          The provider's identifier for the caller: on `aws`, the IAM principal ARN (one role is one actor across its sessions); on `gcp`, the caller's IAM principal identifier as Google Cloud reports it, such as `serviceAccount:<email>`, `user:<email>`, or a `principal://...` URI.

      - `BetaAnalyticsAPIActor object`

        - `type: "api_actor"`

        - `api_key_id: string`

          Tagged API key ID.

    - `actor_type: BetaAnalyticsActorType or null`

      Kind of identity the usage is attributed to; matches `actor.type` when `actor` is set. Populated only when `actor_type` is in `group_by[]`.

      - `"api_actor"`

      - `"federated_actor"`

      - `"service_account_actor"`

      - `"user_actor"`

    - `agent_id: string or null`

      Claude Managed Agents agent whose session incurred the usage. Populated only when `agent_id` is in `group_by[]`; null for usage outside a managed session.

    - `api_key_id: string or null`

      API key that authenticated the requests, as a tagged API key ID, whichever identity `actor` resolves to. Populated only when `api_key_id` is in `group_by[]`; null for usage not authenticated by an API key.

    - `claude_project_id: string or null`

      claude.ai Project the usage ran in, as its Project ID (for example `claude_proj_...` or `chan_...`), never the Project name. Claude Enterprise organizations only: where the organization can't use this dimension, a request that groups or filters by it returns a 400 error.

      Null unless `claude_project_id` is in `group_by[]`; also null for usage outside a Project, for products that do not record a Project, for most usage from before Project IDs were captured, and for some usage that had no Project assigned when it ran.

      Grouping by it cannot be combined with `group_by[]=rbac_group_id` or the `rbac_group_ids[]` filter.

      When a request groups only by it, by Project tags, or by both (on `/cost`, `cost_type` and `token_type` don't count as other dimensions), the date range may span at most 3 days with `time_bucket_width` set to `1h` and at most 6 hours with `1m`. A parent organization's API key can group by it only with daily buckets or none, and can't group by a Project tag.

      Grouping by it or a Project tag together with any other dimension requires daily buckets or none, an `ending_at`, and a date range of at most 3 days. A parent organization's API key can't group that way.

    - `claude_tag_category: BetaAnalyticsClaudeTagCategory or null`

      Claude Tag (Claude in Slack) spend category: `engaged` (a person addressed Claude in a channel or thread), `proactive` (Claude responded without being addressed), `scheduled` (a scheduled routine ran), `monitoring` (Claude watched a channel it was asked to monitor), or `dm` (direct messages with Claude). Populated only when `claude_tag_category` is in `group_by[]`; null for usage that is not Claude Tag. New categories may be added over time.

      - `"dm"`

      - `"engaged"`

      - `"monitoring"`

      - `"proactive"`

      - `"scheduled"`

    - `claude_tag_user_id: string or null`

      Slack user ID (for example `U0123ABCDEF`) of the member the Claude Tag (Claude in Slack) usage is attributed to, not a claude.ai user ID. Populated only when `claude_tag_user_id` is in `group_by[]`; null for usage that is not Claude Tag and for Claude Tag usage that is not attributed to a single user (for example `monitoring`, and `proactive` usage Claude initiated), so per-user rows can sum to less than the Claude Tag total. Cannot be combined with `group_by[]=rbac_group_id` or the `rbac_group_ids[]` filter.

    - `context_window: BetaAnalyticsContextWindow or null`

      Context-window pricing tier of the usage or cost. Null unless `context_window` is in `group_by[]`; it can also be null on grouped rows with no context-window tier, such as code execution.

      - `"0-200k"`

      - `"200k-1M"`

    - `deployment_id: string or null`

      Deployment that started the Claude Managed Agents session. Populated only when `deployment_id` is in `group_by[]`; null for usage outside a managed session and for sessions no deployment started.

    - `environment_id: string or null`

      Claude Managed Agents environment the session ran in. Populated only when `environment_id` is in `group_by[]`; null for usage outside a managed session.

    - `inference_geo: BetaAnalyticsUsageCostInferenceGeo or null`

      Inference region of the usage or cost. Null unless `inference_geo` is in `group_by[]`; it can also be null on grouped rows where the region is not set (the rows that `inference_geos[]=not_available` matches).

      - `"global"`

      - `"us"`

    - `model: string or null`

      Model that produced the usage or cost, as a model name in the form the `models[]` filter accepts (for example, `claude-opus-5-5`). Null unless `model` is in `group_by[]`; it can also be null on grouped rows whose usage or cost is not attributed to a specific model, such as code execution or some flat fees.

    - `organization_id: string or null`

      UUID of the child organization the usage belongs to, on a parent organization's report across its children. Null unless `organization_id` is in `group_by[]`.

    - `product: string or null`

      Product surface that produced the usage or cost. Null unless `product` is in `group_by[]`; it can also be null on grouped rows whose usage cannot be attributed to a known surface. Values include `chat`, `claude_code`, `cowork`, `office_agent`, `claude_in_chrome`, `claude_design`, `claude_tag`, `chat_cowork_unified`, `claude_meetings`, and `science`.

      `claude_tag` is Claude Tag, the Claude product in Slack.

      `chat_cowork_unified` is Chat and Cowork unified, which puts Cowork's features inside claude.ai chat. Chat and Cowork usage by a member who has it turned on is reported under this value instead of `chat` or `cowork`. It is accepted as a filter only where Chat and Cowork unified is available.

      `claude_meetings` is work that Claude Meetings runs for the organization rather than for a user account. Some of that work is reported under `claude_code` instead, including work from before the organization's reports began to show `claude_meetings`. Other Claude Meetings usage, such as Claude using a member's connectors in a meeting, is reported as a member's own usage and not under `claude_meetings`.

      `science` is Claude Science. Use of the Claude Science plugin in chat and Cowork can be reported under `chat`, `cowork`, or `chat_cowork_unified` instead.

      `cc_security_autopatch` is work that Claude Security runs for the organization. Some unattributed usage is reported as `other`.

    - `rbac_group_id: string or null`

      RBAC group (team) the usage is attributed to, as a public tagged `rbac_group_...` ID. The activity resources use the same form for this key, so a team has one ID across resources and the value round-trips as an `rbac_group_ids[]` filter value. Populated only when `rbac_group_id` is in `group_by[]`.

      Attribution uses any-membership semantics: a user in several groups contributes their full usage to each of those groups' rows, so the named-group rows overlap and their sum can exceed the organization total. A null value is the single unassigned row: users in no group on that (UTC) day. For the true organization total, run the same query without `group_by[]`.

    - `service_tier: BetaAnalyticsServiceTier or null`

      Service tier the usage was served at. Populated only when `service_tier` is in `group_by[]`; null for usage with no service tier (for example, code execution).

      - `"batch"`

      - `"flex"`

      - `"flex_discount"`

      - `"priority"`

      - `"priority_on_demand"`

      - `"standard"`

    - `session_id: string or null`

      Claude Managed Agents session that incurred the usage. Populated only when `session_id` is in `group_by[]`; null for usage outside a managed session.

    - `slack_channel_id: string or null`

      Slack channel the usage originated from. Populated only when `slack_channel_id` is in `group_by[]`; null for usage outside Slack, for some Claude Tag usage that has no channel recorded, and for usage recorded before channel attribution was enabled.

    - `speed: BetaAnalyticsSpeed or null`

      Inference speed mode of the usage or cost: `fast` or `standard`. Null unless `speed` is in `group_by[]`.

      - `"fast"`

      - `"standard"`

    - `tags: map[map[string]] or null`

      The row's value for each tag in `group_by[]`, under its namespace, as in `{"claude_project": {"cost_code": "CC4410"}}`. A value is null for usage with no value for that key. Keys match ignoring case, so a row's key can differ in case from the key you sent. Under `claude_apps`, a value that isn't one of the key's values shows as `anthropic:unknown:<id>`, where `<id>` is the value's ID, or as `anthropic:unknown` if it has no ID. You can filter on these labels. Null unless a tag is in `group_by[]`.

    - `user_profile_id: string or null`

      User profile the usage was attributed to, as a tagged `uprof_` ID. Populated only when `user_profile_id` is in `group_by[]`; null for usage that named no profile.

    - `workspace_id: string or null`

      Workspace the usage occurred in, as a tagged workspace ID, including a Claude Platform organization's default workspace. Populated only when `workspace_id` is in `group_by[]`; null for usage in a Claude Enterprise organization's default workspace, which is its only workspace.

  - `starting_at: string`

    Start of the period this row covers (inclusive), as an RFC 3339 UTC timestamp: the start of the row's time bucket when a time-bucket width is set, otherwise the requested `starting_at` rounded down to the hour.

    format: date-time

  - `usage: BetaAnalyticsUsageMetrics`

    Token usage for this row.

    - `cache_creation: BetaCacheCreation`

      Input tokens used for cache creation, broken out by cache lifetime.

      - `ephemeral_1h_input_tokens: number`

        The number of input tokens used to create the 1-hour cache entry.

        default: 0, minimum: 0

      - `ephemeral_5m_input_tokens: number`

        The number of input tokens used to create the 5-minute cache entry.

        default: 0, minimum: 0

    - `cache_read_input_tokens: number`

      The number of input tokens read from the cache.

    - `output_tokens: number`

      The number of output tokens generated.

    - `requests: number or null`

      Number of API requests in this row's scope. For sandbox and code-execution events, this counts execution spans rather than HTTP requests (these rows have `product: null`).

    - `server_tool_use: BetaAnalyticsServerToolUse`

      Server-side tool usage metrics.

      - `web_search_requests: number`

        The number of web search requests made.

    - `total_tokens: number`

      Total token count across all token types. This is the value the default `order_by` (`total_tokens`) sorts on.

    - `uncached_input_tokens: number`

      The number of uncached input tokens processed.

- `data_refreshed_at: string or null`

  RFC 3339 timestamp of the export this response was served from. Null when no export yet covers any part of the requested range, in which case `data` is empty. Data beyond this watermark is incomplete; for stable results, set `ending_at` to this value or earlier.

  Data is typically refreshed every 4 hours. Values can be revised as late events arrive and reconciliation runs, until about 7 days after the end of the calendar month the usage falls in; for example, values for October 1 can change until about November 7.

  format: date-time

- `has_more: boolean`

  Whether another page is available. When true, pass `next_page` as the `page` parameter to fetch it.

- `next_page: string or null`

  Opaque cursor for the next page, or null when `has_more` is false. Pass it as the `page` parameter, keeping the other parameters unchanged. A cursor can expire after the underlying data refreshes; the request then returns HTTP 410 and pagination must restart from the first page.
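
The pagination rules above can be sketched as a loop that follows `next_page` and restarts from the first page on HTTP 410. The function name `fetch_all_usage` and the cap of 3 restarts are hypothetical choices. To avoid dependencies, the sketch reads the cursor with `sed` and assumes it contains no escaped quotes; a JSON parser such as `jq` is more robust.

```bash
# Hypothetical helper: print every page of a usage query.
# Extra arguments are passed to curl unchanged on every page.
fetch_all_usage() {
  local page="" pages="" restarts=0 resp code body
  while :; do
    # -w appends the HTTP status code on its own final line.
    resp=$(curl -sS -G https://api.anthropic.com/v1/organizations/analytics/usage \
      -w '\n%{http_code}' \
      -H 'anthropic-version: 2026-10-21' \
      -H 'anthropic-beta: analytics-usage-cost-2026-08-24' \
      -H "Authorization: Bearer $ANTHROPIC_API_KEY" \
      "$@" ${page:+--data-urlencode "page=$page"}) || return 1
    code=$(printf '%s\n' "$resp" | tail -n 1)
    body=$(printf '%s\n' "$resp" | sed '$d')

    # Expired cursor: discard buffered pages and start over
    # (assumption: at most 3 restarts before giving up).
    if [ "$code" = 410 ] && [ "$restarts" -lt 3 ]; then
      page="" pages="" restarts=$((restarts + 1))
      continue
    fi
    if [ "$code" != 200 ]; then
      printf '%s\n' "$body" >&2
      return 1
    fi

    # Buffer this page, followed by a newline.
    pages="${pages}${body}
"
    # A null next_page does not match, which leaves page empty.
    page=$(printf '%s\n' "$body" | sed -n 's/.*"next_page": *"\([^"]*\)".*/\1/p')
    [ -n "$page" ] || break
  done
  printf '%s' "$pages"
}

# Example call (needs network access and a valid key):
# fetch_all_usage --data-urlencode 'starting_at=2026-09-01T00:00:00Z' \
#   --data-urlencode 'group_by[]=model'
```

Pages are buffered rather than printed as they arrive, so a restart does not emit the same rows twice.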
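
To show how the `usage` fields relate, this sketch recomputes `total_tokens` from the values in the example response on this page. It assumes "all token types" means the five token counts summed here, which agrees with those example values. The variable names and the cache-read share are illustrative and not part of the API.

```bash
# Values from the example response's usage object.
uncached=1284500    # uncached_input_tokens
cache_read=3200000  # cache_read_input_tokens
cache_1h=0          # cache_creation.ephemeral_1h_input_tokens
cache_5m=0          # cache_creation.ephemeral_5m_input_tokens
output=891000       # output_tokens

# Assumption: total_tokens is the sum of these five counts.
input=$((uncached + cache_read + cache_1h + cache_5m))
total=$((input + output))

# Illustrative metric: whole percent of input tokens read from the cache.
share=$((100 * cache_read / input))

echo "total_tokens=$total"      # total_tokens=5375500
echo "cache_read_share=$share%" # cache_read_share=71%
```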

### Errors

Any method can also return the general [HTTP errors](https://platform.claude.com/docs/en/api/errors?sdk=http).

Each code below is the value of `error.details.error_code` in the response body.

- `cmek_key_disabled` (HTTP status 400)

  The workspace's customer-managed encryption key is disabled or revoked. Re-enable the key, then retry.
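
A client can branch on the HTTP status together with `error.details.error_code`. In this minimal sketch, the function name `next_step` and its messages are hypothetical, the sample body is trimmed to the one path named above, and `sed` stands in for a real JSON parser.

```bash
# Hypothetical helper: suggest a next step for a failed request.
#   $1: HTTP status code
#   $2: response body
next_step() {
  local code
  # Assumption: the body contains at most one "error_code" key.
  code=$(printf '%s\n' "$2" | sed -n 's/.*"error_code": *"\([^"]*\)".*/\1/p')
  case "$1:$code" in
    400:cmek_key_disabled) echo "re-enable the encryption key, then retry" ;;
    410:*)                 echo "restart pagination from the first page" ;;
    *)                     echo "see the general HTTP errors" ;;
  esac
}

next_step 400 '{"error":{"details":{"error_code":"cmek_key_disabled"}}}'
# re-enable the encryption key, then retry
```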

### Example

```bash
curl -G https://api.anthropic.com/v1/organizations/analytics/usage \
    -H 'anthropic-version: 2026-10-21' \
    -H 'anthropic-beta: analytics-usage-cost-2026-08-24' \
    -H "Authorization: Bearer $ANTHROPIC_API_KEY" \
    -d 'starting_at=2026-09-01T00:00:00Z'
```

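#### Response (200)

This sample fills in every `group` field to show its shape. In a real response, each field is null unless its dimension is in `group_by[]`.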

```json
{
  "data": [
    {
      "ending_at": "2026-10-01T00:00:00Z",
      "group": {
        "actor": {
          "deleted": false,
          "email_address": "user@example.com",
          "name": "Jane Doe",
          "type": "user_actor",
          "user_id": "user_01WxYzAbCdEfGhJkMnPqRsTu"
        },
        "actor_type": "user_actor",
        "agent_id": "agent_01VHd3EAGJ6PLkP9LM7DDu3f",
        "api_key_id": "apikey_01BcDeFgHjKmNpQrStUvWxYz",
        "claude_project_id": "claude_proj_01Nm7PqRsTuVwXyZaBcDeFgH",
        "claude_tag_category": "dm",
        "claude_tag_user_id": "U0123ABCDEF",
        "context_window": "0-200k",
        "deployment_id": "depl_01JFC6ihzZHtAuyHsaENdJhY",
        "environment_id": "env_017oTjuGedHtjhJauVC5xGJD",
        "inference_geo": "global",
        "model": "claude-opus-5-5",
        "organization_id": "12345678-1234-5678-1234-567812345678",
        "product": "chat",
        "rbac_group_id": "rbac_group_012rppKaSVsmTo6NqRDXQXNF",
        "service_tier": "standard",
        "session_id": "sesn_0187kPDyNCwibNNvfaPEApCJ",
        "slack_channel_id": "C0123ABCDEF",
        "speed": "fast",
        "tags": {
          "foo": {
            "foo": "string"
          }
        },
        "user_profile_id": "uprof_01M33NeYUQK2WV9PpYcsPHLi",
        "workspace_id": "wrkspc_01AbCdEfGhJkLmNpQrStUvWx"
      },
      "starting_at": "2026-09-01T00:00:00Z",
      "usage": {
        "cache_creation": {
          "ephemeral_1h_input_tokens": 0,
          "ephemeral_5m_input_tokens": 0
        },
        "cache_read_input_tokens": 3200000,
        "output_tokens": 891000,
        "requests": 128,
        "server_tool_use": {
          "web_search_requests": 10
        },
        "total_tokens": 5375500,
        "uncached_input_tokens": 1284500
      }
    }
  ],
  "data_refreshed_at": "2026-10-01T04:02:11Z",
  "has_more": true,
  "next_page": "next_page"
}
```
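
To keep a query within complete data, you can cap `ending_at` at the `data_refreshed_at` watermark from an earlier response. The sketch below uses a hypothetical `stable_end` helper and assumes both timestamps share the same UTC `YYYY-MM-DDThh:mm:ssZ` form, so that text order matches time order.

```bash
# Hypothetical helper: print the earlier of the desired end ($1) and the watermark ($2).
# Fails when the watermark is null, meaning no export covers the range yet.
stable_end() {
  local wanted=$1 watermark=$2
  if [ -z "$watermark" ] || [ "$watermark" = null ]; then
    return 1
  fi
  # Assumption: identical UTC formats, so a byte-wise sort is a chronological sort.
  printf '%s\n%s\n' "$wanted" "$watermark" | LC_ALL=C sort | head -n 1
}

stable_end 2026-10-02T00:00:00Z 2026-10-01T04:02:11Z  # prints 2026-10-01T04:02:11Z
```

Capping at the watermark avoids incomplete data, but values can still be revised until about 7 days after the end of the calendar month.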

### Example (Claude Platform on AWS)

```bash
curl -G "https://aws-external-anthropic.$AWS_REGION.api.aws/v1/organizations/analytics/usage" \
    -H 'anthropic-version: 2026-10-21' \
    -H 'anthropic-beta: analytics-usage-cost-2026-08-24' \
    --aws-sigv4 "aws:amz:$AWS_REGION:aws-external-anthropic" \
    --user "$AWS_ACCESS_KEY_ID:$AWS_SECRET_ACCESS_KEY" \
    -H "x-amz-security-token: $AWS_SESSION_TOKEN" \
    -H "anthropic-workspace-id: $ANTHROPIC_AWS_WORKSPACE_ID" \
    -d 'starting_at=2026-09-01T00:00:00Z'
```

### Example (Google Cloud, Anthropic managed)

```bash
curl -G "https://claude.googleapis.com/v1/projects/$ANTHROPIC_GOOGLE_CLOUD_PROJECT/locations/global/claudeOrganization/invoke/v1/organizations/analytics/usage" \
    -H 'anthropic-version: 2026-10-21' \
    -H 'anthropic-beta: analytics-usage-cost-2026-08-24' \
    -H "Authorization: Bearer $(gcloud auth application-default print-access-token)" \
    -d 'starting_at=2026-09-01T00:00:00Z'
```

## Domain types

### Beta Analytics Usage Group

- `BetaAnalyticsUsageGroup object`

  The dimension values one usage row is broken out by; each is null
  unless its dimension is in `group_by[]`.

  - `actor: BetaAnalyticsActor or null`

    The identity the usage is attributed to: the user if one is attributed, else the service account, else the federated (cloud-platform) identity, else the API key. Populated only when `actor` is in `group_by[]`. Null for usage with no attributable identity, and for users' and federated identities' usage when the reader is a member who can see only some workspaces. Also null for identities the server cannot render; each distinct such identity still gets its own row.

    - `BetaAnalyticsReportUserActor object`

      - `type: "user_actor"`

        Actor type. Always `"user_actor"`.

      - `deleted: boolean`

        True when the account has been deleted, or when the user is no longer a member of the organization or its associated organizations (for example, their membership was removed or they were deprovisioned via your identity provider). `email_address` and `name` follow the rules described on those fields. The `user_id` is still populated for reconciliation.

      - `email_address: string or null`

        The user's current email address, including for most users who are no longer members of the organization. Null when the account has been deleted and for system-minted service accounts. Can also be withheld (null) for a user who is no longer a member.

      - `name: string or null`

        The user's current full name. `"Deleted User"` when the account has been deleted, or when the user is no longer a member and the organization hides removed users' names. Otherwise null when the user has not set one, or when `email_address` is withheld.

      - `user_id: string`

        Tagged user ID.

    - `BetaAnalyticsServiceAccountActor object`

      - `type: "service_account_actor"`

      - `service_account_id: string`

        Tagged service account ID.

    - `BetaAnalyticsFederatedActor object`

      - `type: "federated_actor"`

      - `provider: BetaAnalyticsFederatedActorProvider`

        The trusted provider that asserted the caller's identity.

        - `BetaAnalyticsFederatedActorAWSProvider object`

          - `type: "aws"`

          - `account_id: string`

            The AWS account the organization is bound to.

          - `signed_principal: string`

            The AWS-signed ARN of the IAM principal that made the requests.

        - `BetaAnalyticsFederatedActorAzureProvider object`

          - `type: "azure"`

          - `subscription_id: string`

            The Azure subscription the organization is bound to.

        - `BetaAnalyticsFederatedActorGCPProvider object`

          - `type: "gcp"`

          - `project_number: string`

            The Google Cloud project the organization is bound to.

        - `BetaAnalyticsFederatedActorOIDCProvider object`

          - `type: "oidc"`

          - `issuer: string or null`

            The federation issuer's URL.

      - `subject: string or null`

        The provider's identifier for the caller: on `aws`, the IAM principal ARN (one role is one actor across its sessions); on `gcp`, the caller's IAM principal identifier as Google Cloud reports it, such as `serviceAccount:<email>`, `user:<email>`, or a `principal://...` URI.

    - `BetaAnalyticsAPIActor object`

      - `type: "api_actor"`

      - `api_key_id: string`

        Tagged API key ID.

  - `actor_type: BetaAnalyticsActorType or null`

    Kind of identity the usage is attributed to; matches `actor.type` when `actor` is set. Populated only when `actor_type` is in `group_by[]`.

    - `"api_actor"`

    - `"federated_actor"`

    - `"service_account_actor"`

    - `"user_actor"`

  - `agent_id: string or null`

    Claude Managed Agents agent whose session incurred the usage. Populated only when `agent_id` is in `group_by[]`; null for usage outside a managed session.

  - `api_key_id: string or null`

    API key that authenticated the requests, as a tagged API key ID, regardless of which identity `actor` resolves to. Populated only when `api_key_id` is in `group_by[]`; null for usage not authenticated by an API key.

  - `claude_project_id: string or null`

    claude.ai Project the usage ran in, as its Project ID (for example `claude_proj_...` or `chan_...`), never the Project name. Claude Enterprise organizations only: where the organization can't use this dimension, a request that groups or filters by it returns a 400 error. Null unless `claude_project_id` is in `group_by[]`; also null for usage outside a Project, for products that do not record a Project, for most usage from before Project IDs were captured, and for some usage that had no Project assigned when it ran. Grouping by it cannot be combined with `group_by[]=rbac_group_id` or the `rbac_group_ids[]` filter.

    When you group only by it, by Project tags, or by both (on `/cost`, `cost_type` and `token_type` don't count as other dimensions), the date range may span at most 3 days with `time_bucket_width` set to `1h` and at most 6 hours with `1m`. A parent organization's API key can group by it only with daily buckets or no buckets, and can't group by a Project tag.

    Grouping by it or a Project tag together with any other dimension requires daily buckets or no buckets, an `ending_at`, and a date range of at most 3 days; a parent organization's API key can't group that way.

  - `claude_tag_category: BetaAnalyticsClaudeTagCategory or null`

    Claude Tag (Claude in Slack) spend category: `engaged` (a person addressed Claude in a channel or thread), `proactive` (Claude responded without being addressed), `scheduled` (a scheduled routine ran), `monitoring` (Claude watched a channel it was asked to monitor), or `dm` (direct messages with Claude). Populated only when `claude_tag_category` is in `group_by[]`; null for usage that is not Claude Tag. New categories may be added over time.

    - `"dm"`

    - `"engaged"`

    - `"monitoring"`

    - `"proactive"`

    - `"scheduled"`

  - `claude_tag_user_id: string or null`

    Slack user ID (for example `U0123ABCDEF`) of the member the Claude Tag (Claude in Slack) usage is attributed to, not a claude.ai user ID. Populated only when `claude_tag_user_id` is in `group_by[]`; null for usage that is not Claude Tag and for Claude Tag usage that is not attributed to a single user (for example `monitoring`, and `proactive` usage Claude initiated), so per-user rows can sum to less than the Claude Tag total. Cannot be combined with `group_by[]=rbac_group_id` or the `rbac_group_ids[]` filter.

  - `context_window: BetaAnalyticsContextWindow or null`

    Context-window pricing tier of the usage or cost. Null unless `context_window` is in `group_by[]`; it can also be null on grouped rows with no context-window tier, such as code execution.

    - `"0-200k"`

    - `"200k-1M"`

  - `deployment_id: string or null`

    Deployment that started the Claude Managed Agents session. Populated only when `deployment_id` is in `group_by[]`; null for usage outside a managed session and for sessions no deployment started.

  - `environment_id: string or null`

    Claude Managed Agents environment the session ran in. Populated only when `environment_id` is in `group_by[]`; null for usage outside a managed session.

  - `inference_geo: BetaAnalyticsUsageCostInferenceGeo or null`

    Inference region of the usage or cost. Null unless `inference_geo` is in `group_by[]`; it can also be null on grouped rows where the region is not set (the rows that `inference_geos[]=not_available` matches).

    - `"global"`

    - `"us"`

  - `model: string or null`

    Model that produced the usage or cost, as a model name in the form the `models[]` filter accepts (for example, `claude-opus-5-5`). Null unless `model` is in `group_by[]`; it can also be null on grouped rows whose usage or cost is not attributed to a specific model, such as code execution or some flat fees.

  - `organization_id: string or null`

    UUID of the child organization the usage belongs to, on a parent organization's report across its children. Null unless `organization_id` is in `group_by[]`.

  - `product: string or null`

    Product surface that produced the usage or cost. Null unless `product` is in `group_by[]`; it can also be null on grouped rows whose usage cannot be attributed to a known surface. Values include `chat`, `claude_code`, `cowork`, `office_agent`, `claude_in_chrome`, `claude_design`, `claude_tag`, `chat_cowork_unified`, `claude_meetings`, `science`, and `cc_security_autopatch`. Some unattributed usage is reported as `other`.

    `claude_tag` is Claude Tag, the Claude product in Slack. `chat_cowork_unified` is Chat and Cowork unified, Cowork's features inside claude.ai chat: chat and Cowork usage by a member who has it turned on is reported under this value instead of `chat` or `cowork`. It is accepted as a filter only where Chat and Cowork unified is available.

    `claude_meetings` is work that Claude Meetings runs for the organization rather than for a user account. Some of that work is reported under `claude_code` instead, including work from before the organization's reports began to show `claude_meetings`. Other Claude Meetings usage, such as Claude using a member's connectors in a meeting, is reported as that member's own usage and not under `claude_meetings`.

    `science` is Claude Science. Use of the Claude Science plugin in chat and Cowork can be reported under `chat`, `cowork`, or `chat_cowork_unified` instead. `cc_security_autopatch` is work that Claude Security runs for the organization.

  - `rbac_group_id: string or null`

    RBAC group (team) the usage is attributed to, as a tagged `rbac_group_...` ID. The activity resources use the same form for this key, so a team has one ID across resources, and the value can be passed back as an `rbac_group_ids[]` filter. Populated only when `rbac_group_id` is in `group_by[]`. Attribution uses any-membership semantics: a user in several groups contributes their full usage to each of those groups' rows, so the named-group rows overlap and their sum can exceed the organization total. A null value marks the single unassigned row: users in no group on that (UTC) day. For the true organization total, run the same query without `group_by[]`.

  - `service_tier: BetaAnalyticsServiceTier or null`

    Service tier the usage was served at. Populated only when `service_tier` is in `group_by[]`; null for usage with no service tier (for example, code execution).

    - `"batch"`

    - `"flex"`

    - `"flex_discount"`

    - `"priority"`

    - `"priority_on_demand"`

    - `"standard"`

  - `session_id: string or null`

    Claude Managed Agents session that incurred the usage. Populated only when `session_id` is in `group_by[]`; null for usage outside a managed session.

  - `slack_channel_id: string or null`

    Slack channel the usage originated from. Populated only when `slack_channel_id` is in `group_by[]`; null for usage outside Slack, for some Claude Tag usage that has no channel recorded, and for usage recorded before channel attribution was enabled.

  - `speed: BetaAnalyticsSpeed or null`

    Inference speed mode of the usage or cost: `fast` or `standard`. Null unless `speed` is in `group_by[]`.

    - `"fast"`

    - `"standard"`

  - `tags: map[map[string]] or null`

    The row's value for each tag in `group_by[]`, under its namespace, as in `{"claude_project": {"cost_code": "CC4410"}}`. A value is null for usage with no value for that key. Keys match case-insensitively, so a row's key can differ in case from the key you sent. Under `claude_apps`, a value that isn't one of the key's values appears as `anthropic:unknown:<id>`, where `<id>` is the value's ID, or as `anthropic:unknown` if it has no ID. You can filter on these labels. Null unless a tag is in `group_by[]`.

  - `user_profile_id: string or null`

    User profile the usage was attributed to, as a tagged `uprof_` ID. Populated only when `user_profile_id` is in `group_by[]`; null for usage that named no profile.

  - `workspace_id: string or null`

    Workspace the usage occurred in, as a tagged workspace ID, including a Claude Platform organization's default workspace. Populated only when `workspace_id` is in `group_by[]`; null for usage in a Claude Enterprise organization's default workspace, which is its only workspace.
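
The any-membership rule for `rbac_group_id` is easier to see with numbers. The following local sketch uses invented users, token counts, and group names (all hypothetical) to show why per-group rows should not be summed to get the organization total.

```bash
# Hypothetical input: user, tokens, comma-separated groups ("null" = no group).
usage='alice 100 eng,ml
bob 50 eng
carol 30 null'

# Credit each user's full usage to every group they belong to.
group_rows() {
  printf '%s\n' "$usage" |
    awk '{ n = split($3, g, ","); for (i = 1; i <= n; i++) t[g[i]] += $2 }
         END { for (k in t) print k, t[k] }' |
    LC_ALL=C sort
}

# Add up the second column of the input.
sum_tokens() { awk '{ s += $2 } END { print s }'; }

group_rows                              # eng 150, ml 100, null 30 (one per line)
group_rows | sum_tokens                 # prints 280: alice is counted twice
printf '%s\n' "$usage" | sum_tokens     # prints 180: the ungrouped total
```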

### Beta Analytics Usage Group By

- `BetaAnalyticsUsageGroupBy = "actor" or "actor_type" or "agent_id" or 18 more`

  - `"actor"`

  - `"actor_type"`

  - `"agent_id"`

  - `"api_key_id"`

  - `"claude_project_id"`

  - `"claude_tag_category"`

  - `"claude_tag_user_id"`

  - `"context_window"`

  - `"deployment_id"`

  - `"environment_id"`

  - `"inference_geo"`

  - `"model"`

  - `"organization_id"`

  - `"product"`

  - `"rbac_group_id"`

  - `"service_tier"`

  - `"session_id"`

  - `"slack_channel_id"`

  - `"speed"`

  - `"user_profile_id"`

  - `"workspace_id"`
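
These values can be assembled into a query string before the request is sent. The sketch below assumes each dimension is passed as a repeated `group_by[]` parameter; `group_by_query` is a hypothetical helper that checks only the documented conflict between `rbac_group_id` and `claude_project_id` or `claude_tag_user_id`, not every server-side rule.

```bash
# Hypothetical helper: print a group_by[] query string for the given dimensions.
group_by_query() {
  local query='' dim
  # Reject the two documented combinations with rbac_group_id.
  case " $* " in
    *" rbac_group_id "*)
      case " $* " in
        *" claude_project_id "* | *" claude_tag_user_id "*)
          echo 'dimension cannot be combined with rbac_group_id' >&2
          return 1
          ;;
      esac
      ;;
  esac
  # Assumption: one group_by[] pair per dimension, joined with "&".
  for dim in "$@"; do
    query="${query:+$query&}group_by[]=$dim"
  done
  printf '%s\n' "$query"
}

group_by_query model product  # prints group_by[]=model&group_by[]=product
```

The output can be passed to `curl -G` as `-d "$(group_by_query model product)"`.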

### Beta Analytics Usage Item

- `BetaAnalyticsUsageItem object`

  - `ending_at: string`

    End of the period this row covers (exclusive), as an RFC 3339 UTC timestamp: the end of the row's time bucket when a time-bucket width is set; otherwise the requested `ending_at` (or, when omitted, the earlier of now and `starting_at` plus 31 days) rounded down to the hour, because without a time bucket the report covers whole hours.

    format: date-time

  - `group: BetaAnalyticsUsageGroup`

    The dimension values this row's usage is broken out by.

    - `actor: BetaAnalyticsActor or null`

      The identity the usage is attributed to: the user if one is attributed, else the service account, else the federated (cloud-platform) identity, else the API key. Populated only when `actor` is in `group_by[]`. Null for usage with no attributable identity, and for users' and federated identities' usage when the reader is a member who can see only some workspaces. Also null for identities the server cannot render; each distinct such identity still gets its own row.

      - `BetaAnalyticsReportUserActor object`

        - `type: "user_actor"`

          Actor type. Always `"user_actor"`.

        - `deleted: boolean`

          True when the account has been deleted, or when the user is no longer a member of the organization or its associated organizations (for example, their membership was removed or they were deprovisioned via your identity provider). `email_address` and `name` follow the rules described on those fields. The `user_id` is still populated for reconciliation.

        - `email_address: string or null`

          The user's current email address, including for most users who are no longer members of the organization. Null when the account has been deleted and for system-minted service accounts. Can also be withheld (null) for a user who is no longer a member.

        - `name: string or null`

          The user's current full name. `"Deleted User"` when the account has been deleted, or when the user is no longer a member and the organization hides removed users' names. Otherwise null when the user has not set one, or when `email_address` is withheld.

        - `user_id: string`

          Tagged user ID.

      - `BetaAnalyticsServiceAccountActor object`

        - `type: "service_account_actor"`

        - `service_account_id: string`

          Tagged service account ID.

      - `BetaAnalyticsFederatedActor object`

        - `type: "federated_actor"`

        - `provider: BetaAnalyticsFederatedActorProvider`

          The trusted provider that asserted the caller's identity.

          - `BetaAnalyticsFederatedActorAWSProvider object`

            - `type: "aws"`

            - `account_id: string`

              The AWS account the organization is bound to.

            - `signed_principal: string`

              The AWS-signed ARN of the IAM principal that made the requests.

          - `BetaAnalyticsFederatedActorAzureProvider object`

            - `type: "azure"`

            - `subscription_id: string`

              The Azure subscription the organization is bound to.

          - `BetaAnalyticsFederatedActorGCPProvider object`

            - `type: "gcp"`

            - `project_number: string`

              The Google Cloud project the organization is bound to.

          - `BetaAnalyticsFederatedActorOIDCProvider object`

            - `type: "oidc"`

            - `issuer: string or null`

              The federation issuer's URL.

        - `subject: string or null`

          The provider's identifier for the caller: on `aws`, the IAM principal ARN (one role is one actor across its sessions); on `gcp`, the caller's IAM principal identifier as Google Cloud reports it, such as `serviceAccount:<email>`, `user:<email>`, or a `principal://...` URI.

      - `BetaAnalyticsAPIActor object`

        - `type: "api_actor"`

        - `api_key_id: string`

          Tagged API key ID.

    - `actor_type: BetaAnalyticsActorType or null`

      Kind of identity the usage is attributed to; matches `actor.type` when `actor` is set. Populated only when `actor_type` is in `group_by[]`.

      - `"api_actor"`

      - `"federated_actor"`

      - `"service_account_actor"`

      - `"user_actor"`

    - `agent_id: string or null`

      Claude Managed Agents agent whose session incurred the usage. Populated only when `agent_id` is in `group_by[]`; null for usage outside a managed session.

    - `api_key_id: string or null`

      API key that authenticated the requests, as a tagged API key ID, regardless of which identity `actor` resolves to. Populated only when `api_key_id` is in `group_by[]`; null for usage not authenticated by an API key.

    - `claude_project_id: string or null`

      claude.ai Project the usage ran in, as its Project ID (for example `claude_proj_...` or `chan_...`), never the Project name. Claude Enterprise organizations only: where the organization can't use this dimension, a request that groups or filters by it returns a 400 error. Null unless `claude_project_id` is in `group_by[]`; also null for usage outside a Project, for products that do not record a Project, for most usage from before Project IDs were captured, and for some usage that had no Project assigned when it ran. Grouping by it cannot be combined with `group_by[]=rbac_group_id` or the `rbac_group_ids[]` filter.

      When you group only by it, by Project tags, or by both (on `/cost`, `cost_type` and `token_type` don't count as other dimensions), the date range may span at most 3 days with `time_bucket_width` set to `1h` and at most 6 hours with `1m`. A parent organization's API key can group by it only with daily buckets or no buckets, and can't group by a Project tag.

      Grouping by it or a Project tag together with any other dimension requires daily buckets or no buckets, an `ending_at`, and a date range of at most 3 days; a parent organization's API key can't group that way.

    - `claude_tag_category: BetaAnalyticsClaudeTagCategory or null`

      Claude Tag (Claude in Slack) spend category: `engaged` (a person addressed Claude in a channel or thread), `proactive` (Claude responded without being addressed), `scheduled` (a scheduled routine ran), `monitoring` (Claude watched a channel it was asked to monitor), or `dm` (direct messages with Claude). Populated only when `claude_tag_category` is in `group_by[]`; null for usage that is not Claude Tag. New categories may be added over time.

      - `"dm"`

      - `"engaged"`

      - `"monitoring"`

      - `"proactive"`

      - `"scheduled"`

    - `claude_tag_user_id: string or null`

      Slack user ID (for example `U0123ABCDEF`) of the member the Claude Tag (Claude in Slack) usage is attributed to, not a claude.ai user ID. Populated only when `claude_tag_user_id` is in `group_by[]`; null for usage that is not Claude Tag and for Claude Tag usage that is not attributed to a single user (for example `monitoring`, and `proactive` usage Claude initiated), so per-user rows can sum to less than the Claude Tag total. Cannot be combined with `group_by[]=rbac_group_id` or the `rbac_group_ids[]` filter.

    - `context_window: BetaAnalyticsContextWindow or null`

      Context-window pricing tier of the usage or cost. Null unless `context_window` is in `group_by[]`; it can also be null on grouped rows with no context-window tier, such as code execution.

      - `"0-200k"`

      - `"200k-1M"`

    - `deployment_id: string or null`

      Deployment that started the Claude Managed Agents session. Populated only when `deployment_id` is in `group_by[]`; null for usage outside a managed session and for sessions no deployment started.

    - `environment_id: string or null`

      Claude Managed Agents environment the session ran in. Populated only when `environment_id` is in `group_by[]`; null for usage outside a managed session.

    - `inference_geo: BetaAnalyticsUsageCostInferenceGeo or null`

      Inference region of the usage or cost. Null unless `inference_geo` is in `group_by[]`; it can also be null on grouped rows where the region is not set (the rows that `inference_geos[]=not_available` matches).

      - `"global"`

      - `"us"`

    - `model: string or null`

      Model that produced the usage or cost, as a model name in the form the `models[]` filter accepts (for example, `claude-opus-5-5`). Null unless `model` is in `group_by[]`; it can also be null on grouped rows whose usage or cost is not attributed to a specific model, such as code execution or some flat fees.

    - `organization_id: string or null`

      UUID of the child organization the usage belongs to, on a parent organization's report across its children. Null unless `organization_id` is in `group_by[]`.

    - `product: string or null`

      Product surface that produced the usage or cost. Null unless `product` is in `group_by[]`; it can also be null on grouped rows whose usage cannot be attributed to a known surface. Values include `chat`, `claude_code`, `cowork`, `office_agent`, `claude_in_chrome`, `claude_design`, `claude_tag`, `chat_cowork_unified`, `claude_meetings`, `science`, and `cc_security_autopatch`. Some unattributed usage is reported as `other`.

      `claude_tag` is Claude Tag, the Claude product in Slack. `chat_cowork_unified` is Chat and Cowork unified, Cowork's features inside claude.ai chat: chat and Cowork usage by a member who has it turned on is reported under this value instead of `chat` or `cowork`. It is accepted as a filter only where Chat and Cowork unified is available.

      `claude_meetings` is work that Claude Meetings runs for the organization rather than for a user account. Some of that work is reported under `claude_code` instead, including work from before the organization's reports began to show `claude_meetings`. Other Claude Meetings usage, such as Claude using a member's connectors in a meeting, is reported as that member's own usage and not under `claude_meetings`.

      `science` is Claude Science. Use of the Claude Science plugin in chat and Cowork can be reported under `chat`, `cowork`, or `chat_cowork_unified` instead. `cc_security_autopatch` is work that Claude Security runs for the organization.

    - `rbac_group_id: string or null`

      RBAC group (team) the usage is attributed to, as a tagged `rbac_group_...` ID. The activity resources use the same form for this key, so a team has one ID across resources, and the value can be passed back as an `rbac_group_ids[]` filter. Populated only when `rbac_group_id` is in `group_by[]`. Attribution uses any-membership semantics: a user in several groups contributes their full usage to each of those groups' rows, so the named-group rows overlap and their sum can exceed the organization total. A null value marks the single unassigned row: users in no group on that (UTC) day. For the true organization total, run the same query without `group_by[]`.

    - `service_tier: BetaAnalyticsServiceTier or null`

      Service tier the usage was served at. Populated only when `service_tier` is in `group_by[]`; null for usage with no service tier (for example, code execution).

      - `"batch"`

      - `"flex"`

      - `"flex_discount"`

      - `"priority"`

      - `"priority_on_demand"`

      - `"standard"`

    - `session_id: string or null`

      Claude Managed Agents session that incurred the usage. Populated only when `session_id` is in `group_by[]`; null for usage outside a managed session.

    - `slack_channel_id: string or null`

      Slack channel the usage originated from. Populated only when `slack_channel_id` is in `group_by[]`; null for usage outside Slack, for some Claude Tag usage that has no channel recorded, and for usage recorded before channel attribution was enabled.

    - `speed: BetaAnalyticsSpeed or null`

      Inference speed mode of the usage or cost: `fast` or `standard`. Null unless `speed` is in `group_by[]`.

      - `"fast"`

      - `"standard"`

    - `tags: map[map[string]] or null`

      The row's value for each tag in `group_by[]`, under its namespace, as in `{"claude_project": {"cost_code": "CC4410"}}`. A value is null for usage with no value for that key. Keys match case-insensitively, so a row's key can differ in case from the key you sent. Under `claude_apps`, a value that isn't one of the key's values appears as `anthropic:unknown:<id>`, where `<id>` is the value's ID, or as `anthropic:unknown` if it has no ID. You can filter on these labels. Null unless a tag is in `group_by[]`.

    - `user_profile_id: string or null`

      User profile the usage was attributed to, as a tagged `uprof_` ID. Populated only when `user_profile_id` is in `group_by[]`; null for usage that named no profile.

    - `workspace_id: string or null`

      Workspace the usage occurred in, as a tagged workspace ID, including a Claude Platform organization's default workspace. Populated only when `workspace_id` is in `group_by[]`; null for usage in a Claude Enterprise organization's default workspace, which is its only workspace.

  - `starting_at: string`

    Start of the period this row covers (inclusive), as an RFC 3339 UTC timestamp: the start of the row's time bucket when a time-bucket width is set, otherwise the requested `starting_at` rounded down to the hour.

    format: date-time

  - `usage: BetaAnalyticsUsageMetrics`

    Token usage for this row.

    - `cache_creation: BetaCacheCreation`

      The number of input tokens for cache creation.

      - `ephemeral_1h_input_tokens: number`

        The number of input tokens used to create the 1-hour cache entry.

        default: 0, minimum: 0

      - `ephemeral_5m_input_tokens: number`

        The number of input tokens used to create the 5-minute cache entry.

        default: 0, minimum: 0

    - `cache_read_input_tokens: number`

      The number of input tokens read from the cache.

    - `output_tokens: number`

      The number of output tokens generated.

    - `requests: number or null`

      Number of API requests in this row's scope. For sandbox and code-execution events, this counts execution spans rather than HTTP requests (these rows have `product: null`).

    - `server_tool_use: BetaAnalyticsServerToolUse`

      Server-side tool usage metrics.

      - `web_search_requests: number`

        The number of web search requests made.

    - `total_tokens: number`

      Total token count across all token types. This is the value the default `order_by` (`total_tokens`) sorts on.

    - `uncached_input_tokens: number`

      The number of uncached input tokens processed.
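
The default `ending_at` for a row with no time bucket can be reproduced with Unix-time arithmetic. This is a sketch of the rule as described above, not the server's code; `floor_hour` and `default_end` are hypothetical names, and the "now" value is an assumed example.

```bash
# Hypothetical helper: round a Unix time in seconds down to the hour.
floor_hour() { echo $(( $1 - $1 % 3600 )); }

# Hypothetical helper: earlier of now ($2) and starting_at ($1) plus 31 days,
# rounded down to the hour.
default_end() {
  local limit=$(( $1 + 31 * 86400 ))
  if [ "$2" -lt "$limit" ]; then
    floor_hour "$2"
  else
    floor_hour "$limit"
  fi
}

# starting_at = 2026-09-01T00:00:00Z; assumed now = 2026-10-01T04:02:11Z
default_end 1788220800 1790827331  # prints 1790827200 (2026-10-01T04:00:00Z)
```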

### Beta Analytics Usage Metrics

- `BetaAnalyticsUsageMetrics object`

  The token usage of one row.

  - `cache_creation: BetaCacheCreation`

    The number of input tokens for cache creation.

    - `ephemeral_1h_input_tokens: number`

      The number of input tokens used to create the 1-hour cache entry.

      default: 0, minimum: 0

    - `ephemeral_5m_input_tokens: number`

      The number of input tokens used to create the 5-minute cache entry.

      default: 0, minimum: 0

  - `cache_read_input_tokens: number`

    The number of input tokens read from the cache.

  - `output_tokens: number`

    The number of output tokens generated.

  - `requests: number or null`

    Number of API requests in this row's scope. For sandbox and code-execution events, this counts execution spans rather than HTTP requests (these rows have `product: null`).

  - `server_tool_use: BetaAnalyticsServerToolUse`

    Server-side tool usage metrics.

    - `web_search_requests: number`

      The number of web search requests made.

  - `total_tokens: number`

    Total token count across all token types. This is the value the default `order_by` (`total_tokens`) sorts on.

  - `uncached_input_tokens: number`

    The number of uncached input tokens processed.
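
As a sanity check, `total_tokens` can be recomputed from the individual counters. This sketch assumes "all token types" means the five token fields listed above, which matches the figures in the example response; `sum_token_types` is a hypothetical helper.

```bash
# Hypothetical helper. Assumption: total_tokens is the sum of these five fields.
# Arguments: ephemeral_1h, ephemeral_5m, cache_read, output, uncached_input.
sum_token_types() {
  echo $(( $1 + $2 + $3 + $4 + $5 ))
}

# Values from the example response.
sum_token_types 0 0 3200000 891000 1284500  # prints 5375500
```

`requests` and `web_search_requests` are left out because they count requests, not tokens.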

### Beta Analytics Usage Order By

- `BetaAnalyticsUsageOrderBy = "output_tokens" or "requests" or "time" or 2 more`

  - `"output_tokens"`

  - `"requests"`

  - `"time"`

  - `"total_tokens"`

  - `"uncached_input_tokens"`
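
For a time series, `time` can be paired with a bucket width so rows are ordered by bucket instead of ranked by a metric. The sketch below wraps such a request in a hypothetical `hourly_usage` function; the `1h` width and the `model` grouping are illustrative choices.

```bash
# Hypothetical helper: hourly usage per model between $1 and $2 (RFC 3339 timestamps).
hourly_usage() {
  curl -sS -G https://api.anthropic.com/v1/organizations/analytics/usage \
    -H 'anthropic-version: 2026-10-21' \
    -H 'anthropic-beta: analytics-usage-cost-2026-08-24' \
    -H "Authorization: Bearer $ANTHROPIC_API_KEY" \
    --data-urlencode "starting_at=$1" \
    --data-urlencode "ending_at=$2" \
    -d 'time_bucket_width=1h' \
    -d 'group_by[]=model' \
    -d 'order_by=time'
}

# Example call (requires a valid API key):
# hourly_usage 2026-09-01T00:00:00Z 2026-09-02T00:00:00Z
```

`--data-urlencode` keeps timestamps with a `+hh:mm` offset intact, since an unencoded `+` in a query string is commonly decoded as a space.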