---
title: Usage Report
url: https://platform.claude.com/docs/en/api/beta/organization/usage_report
---

# Usage Report

## Get Messages Usage Report

**GET** `/v1/organizations/usage_report/messages`

[Legacy] Get a report of your organization's Messages API usage, aggregated into time buckets.

This endpoint is part of the legacy Usage and Cost API. For new integrations, use [`GET /v1/organizations/analytics/usage`](https://platform.claude.com/docs/en/api/beta/organization/analytics/usage/list?sdk=http) in the Usage and Cost Analytics API instead. To move an existing integration, see [Migrate from the Usage and Cost API](https://platform.claude.com/docs/en/manage-claude/usage-cost-analytics-api?sdk=http#migrate-from-usage-cost-api).

### Query parameters

- `starting_at: string`

  Returns time buckets that start on or after this RFC 3339 timestamp.
  Each time bucket is snapped to the start of the minute, hour, or day in UTC, depending on `bucket_width`.

  format: date-time

- `"account_ids[]": optional array of string`

  Restrict usage returned to the specified user account ID(s).

- `"api_key_ids[]": optional array of string`

  Restrict usage returned to the specified API key ID(s).

- `bucket_width: optional "1d" or "1h" or "1m"`

  Time granularity of the response data.

  default: 1d

  - `"1d"`

  - `"1h"`

  - `"1m"`

- `"context_window[]": optional array of BetaAnalyticsContextWindow`

  Restrict usage returned to the specified context window(s). See the `context_window` response field for how a request is classified.

  - `"0-200k"`

  - `"200k-1M"`

- `ending_at: optional string`

  Returns time buckets that end before this RFC 3339 timestamp.

  format: date-time

- `"group_by[]": optional array of "account_id" or "api_key_id" or "context_window" or 6 more`

  Group by any subset of the available options.

  - `"account_id"`

  - `"api_key_id"`

  - `"context_window"`

  - `"inference_geo"`

  - `"model"`

  - `"service_account_id"`

  - `"service_tier"`

  - `"speed"`

  - `"workspace_id"`

- `"inference_geos[]": optional array of BetaAnalyticsInferenceGeoFilter`

  Restrict usage returned to the specified inference geo(s). Use `not_available` for models that do not support specifying `inference_geo`.

  - `"global"`

  - `"not_available"`

  - `"us"`

- `limit: optional number`

  Maximum number of time buckets to return in the response.

  The default and maximum limits depend on `bucket_width`:

  - `"1d"`: Default of 7 days, maximum of 31 days

  - `"1h"`: Default of 24 hours, maximum of 168 hours

  - `"1m"`: Default of 60 minutes, maximum of 1440 minutes

- `"models[]": optional array of string`

  Restrict usage returned to the specified model(s).

- `page: optional string`

  Optionally set to the `next_page` token from the previous response.

- `"service_account_ids[]": optional array of string`

  Restrict usage returned to the specified service account ID(s).

- `"service_tiers[]": optional array of BetaAnalyticsServiceTier`

  Restrict usage returned to the specified service tier(s).

  - `"batch"`

  - `"flex"`

  - `"flex_discount"`

  - `"priority"`

  - `"priority_on_demand"`

  - `"standard"`

- `"speeds[]": optional array of "standard" or "fast"`

  Restrict usage returned to the specified speed(s).

  - `"standard"`

  - `"fast"`

- `"workspace_ids[]": optional array of string`

  Restrict usage returned to the specified workspace ID(s).
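
The parameters above interact: `bucket_width` sets both the snapping of bucket starts and the maximum `limit`. The following is a minimal sketch of assembling a query string under those rules. The helpers `snap_start`, `max_limit`, and `build_query` are hypothetical, the timestamp is assumed to be in UTC (ending in `Z`), and array parameters are assumed to be sent by repeating the `[]` key.

```bash
# Hypothetical helper: truncate a UTC RFC 3339 timestamp to its bucket start.
snap_start() {
  case "$2" in
    1d) printf '%sT00:00:00Z\n' "$(printf '%s' "$1" | cut -c1-10)" ;;
    1h) printf '%s:00:00Z\n' "$(printf '%s' "$1" | cut -c1-13)" ;;
    1m) printf '%s:00Z\n' "$(printf '%s' "$1" | cut -c1-16)" ;;
    *) return 1 ;;
  esac
}

# Hypothetical helper: maximum `limit` for each bucket width.
max_limit() {
  case "$1" in
    1d) echo 31 ;;
    1h) echo 168 ;;
    1m) echo 1440 ;;
    *) return 1 ;;
  esac
}

# Hypothetical helper: build_query START WIDTH LIMIT [GROUP_BY...]
# Fails if WIDTH is unknown or LIMIT exceeds the maximum for WIDTH.
build_query() {
  start=$1
  width=$2
  limit=$3
  shift 3
  max=$(max_limit "$width") || return 1
  [ "$limit" -le "$max" ] || return 1
  query="starting_at=$(snap_start "$start" "$width")&bucket_width=$width&limit=$limit"
  # Assumption: array parameters repeat the key once per value.
  for field in "$@"; do
    query="$query&group_by[]=$field"
  done
  printf '%s\n' "$query"
}

build_query 2024-10-30T23:58:27.427722Z 1h 48 model workspace_id
# starting_at=2024-10-30T23:00:00Z&bucket_width=1h&limit=48&group_by[]=model&group_by[]=workspace_id
```

The result could be passed to `curl -G` with `-d`. Snapping `starting_at` on the client is a design choice here: it makes the first requested bucket boundary explicit.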

### Headers

- `"anthropic-version": optional string`

  The version of the Claude API you want to use.

  Read more about [versioning and our version history](https://platform.claude.com/docs/en/api/versioning?sdk=http).

- `"anthropic-beta": optional array of AnthropicBeta`

  Optional header to specify the beta version(s) you want to use.

  - `string`

  - `"computer-use-2024-10-22"`

  - `"computer-use-2025-01-24"`

  - `"output-128k-2025-02-19"`

  - `"mcp-client-2025-04-04"`

  - `"mcp-client-2025-11-20"`

  - `"dev-full-thinking-2025-05-14"`

  - `"interleaved-thinking-2025-05-14"`

  - `"code-execution-2025-05-22"`

  - `"context-1m-2025-08-07"`

  - `"context-management-2025-06-27"`

  - `"model-context-window-exceeded-2025-08-26"`

  - `"fast-mode-2026-02-01"`

  - `"output-300k-2026-03-24"`

  - `"user-profiles-2026-03-24"`

  - `"user-profiles-2026-08-18"`

  - `"user-profiles-2026-09-04"`

  - `"advisor-tool-2026-03-01"`

  - `"managed-agents-2026-04-01"`

  - `"dreaming-2026-04-21"`

  - `"thinking-token-count-2026-05-13"`

  - `"server-side-fallback-2026-06-01"`

  - `"server-side-fallback-2026-07-01"`

  - `"fallback-credit-2026-06-01"`

  - `"fallback-credit-2026-07-01"`

  - `"agent-memory-2026-07-22"`

  - `"mid-conversation-tool-changes-2026-07-01"`

  - `"compact-2026-01-12"`

  - `"computer-use-2025-11-24"`

  - `"mcp-tunnels-2026-06-22"`

  - `"structured-outputs-2025-11-13"`

  - `"task-budgets-2026-03-13"`

  - `"thinking-display-updates-2026-08-18"`

  - `"mid-conversation-output-config-2026-07-01"`

  - `"thinking-binding-controls-2026-08-01"`

  - `"mid-conversation-system-clear-at-2026-08-21"`

  - `"compact-2026-09-04"`

  - `"inline-tools-2026-09-15"`

  - `"mcp-client-2026-09-15"`

  - `"ce-plugins-2026-09-01"`

  - `"spend-limit-reads-2026-09-26"`

  - `"telemetry-destinations-2026-08-11"`

  - `"webhooks-2026-10-07"`

  - `"admin-user-sign-out-2026-10-08"`

  - `"message-threads-2026-08-12"`

  - `"analytics-usage-cost-2026-08-24"`

  - `"experimental-claude-tag-2026-10-21"`

  - `"admin-ip-allowlist-2026-10-22"`

  - `"ce-claude-code-managed-settings-2026-10-06"`

  - `"ce-connectors-2026-09-16"`

  - `"ce-project-tags-2026-10-09"`

  - `"efs-2026-10-01"`

  - `"google-managed-data-controls-2026-09-01"`

  - `"mcp-client-2026-11-21"`

  - `"platform-efs-attestation-2026-11-05"`

  - `"resumption-2026-10-08"`

  - `"thinking-display-titles-2026-12-01"`

  - `"user-profiles-billing-2026-10-01"`

### Returns

- `BetaMessagesUsageReport object`

  - `data: array of object`

    List of time buckets for this page, oldest first: one per `bucket_width` interval, including intervals with no usage (their `results` list is empty). A page holds at most `limit` buckets.

    - `ending_at: string`

      End of the time bucket (exclusive) in RFC 3339 format.

      format: date-time

    - `results: array of object`

      List of usage items for this time bucket. There may be multiple items if one or more `group_by[]` parameters are specified.

      - `account_id: string or null`

        ID of the user account that made the request. `null` if not grouping by account or if no user account made the request.

      - `api_key_id: string or null`

        ID of the API key used. `null` if not grouping by API key or if the request did not use an API key, as with usage in the Claude Console or from most Claude Managed Agents sessions.

      - `cache_creation: BetaCacheCreation`

        The number of input tokens for cache creation.

        - `ephemeral_1h_input_tokens: number`

          The number of input tokens used to create the 1-hour cache entry.

          default: 0, minimum: 0

        - `ephemeral_5m_input_tokens: number`

          The number of input tokens used to create the 5-minute cache entry.

          default: 0, minimum: 0

      - `cache_read_input_tokens: number`

        The number of input tokens read from the cache.

      - `context_window: BetaAnalyticsContextWindow or null`

        Context window used. `null` if not grouping by context window.

        A request is classified by comparing its prompt size with its model's own long-context boundary, the same boundary that billing uses. The two values are labels for the two classes, not literal ranges: where a model's boundary is below 200k, a request whose prompt exceeds that boundary is reported under `200k-1M`, and a `0-200k` filter does not return it. Where the report cannot determine a model's boundary, it uses 200k instead. Usage stored before this classification took effect may still be reported under its earlier value, at any `bucket_width`, until it expires. Billed amounts are not affected.

        - `"0-200k"`

        - `"200k-1M"`

      - `inference_geo: BetaAnalyticsInferenceGeoFilter or null`

        Inference geo used: the request's `inference_geo` parameter if set, otherwise the workspace's `default_inference_geo`.
        For models that do not support specifying `inference_geo`, the value is `"not_available"`. Always `null` if not grouping by inference geo.

        - `"global"`

        - `"not_available"`

        - `"us"`

      - `model: string or null`

        Model used. `null` if not grouping by model.

      - `output_tokens: number`

        The number of output tokens generated.

      - `server_tool_use: BetaAnalyticsServerToolUse`

        Server-side tool usage metrics.

        - `web_search_requests: number`

          The number of web search requests made.

      - `service_account_id: string or null`

        ID of the service account that made the request. `null` if not grouping by service account or if no service account made the request. This can be the ID of an Anthropic-managed service account, such as one that runs Claude Managed Agents sessions, which the Service Accounts endpoints do not return.

      - `service_tier: BetaAnalyticsServiceTier or null`

        Service tier used. `null` if not grouping by service tier.

        - `"batch"`

        - `"flex"`

        - `"flex_discount"`

        - `"priority"`

        - `"priority_on_demand"`

        - `"standard"`

      - `speed: "standard" or "fast" or null`

        Speed of the usage. `null` if not grouping by speed.

        - `"standard"`

        - `"fast"`

      - `uncached_input_tokens: number`

        The number of uncached input tokens processed.

      - `workspace_id: string or null`

        ID of the workspace used. `null` if not grouping by workspace or if the usage belongs to the default workspace.

    - `starting_at: string`

      Start of the time bucket (inclusive) in RFC 3339 format.

      format: date-time

  - `has_more: boolean`

    Indicates whether more results are available beyond this page.

  - `next_page: string or null`

    Opaque cursor for the next page, or `null` when `has_more` is false. Pass it as the `page` parameter in the next request.
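
The cursor fields above suggest a simple loop: request a page, then resend with `page` set to `next_page` until it is `null`. This is a minimal sketch; `fetch_page` is a hypothetical stub with canned responses standing in for the HTTP call, the cursor `page_A` is made up, and the `sed` extraction is a shortcut in place of a real JSON parser.

```bash
# Hypothetical stub standing in for the HTTP request (canned responses).
fetch_page() {
  case "$1" in
    "") echo '{"data":[],"has_more":true,"next_page":"page_A"}' ;;
    page_A) echo '{"data":[],"has_more":false,"next_page":null}' ;;
    *) return 1 ;;
  esac
}

# Hypothetical helper: print the next_page string, or nothing when it is null.
next_cursor() {
  sed -n 's/.*"next_page": *"\([^"]*\)".*/\1/p'
}

# Hypothetical helper: print every page body, following cursors to the end.
fetch_all() {
  page=""
  while :; do
    body=$(fetch_page "$page") || return 1
    printf '%s\n' "$body"
    page=$(printf '%s\n' "$body" | next_cursor)
    [ -n "$page" ] || break
  done
}

fetch_all
```

Because the cursor is opaque and may contain characters such as `=`, a real request would likely send it with `--data-urlencode "page=$page"` rather than `-d`.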

### Example

```bash
curl -G https://api.anthropic.com/v1/organizations/usage_report/messages \
    -H 'anthropic-version: 2026-10-21' \
    -H "Authorization: Bearer $ANTHROPIC_API_KEY" \
    -d 'starting_at=2024-10-30T23:58:27.427722Z'
```

#### Response (200)

```json
{
  "data": [
    {
      "ending_at": "2025-08-02T00:00:00Z",
      "results": [
        {
          "account_id": "user_01WxYzAbCdEfGhJkMnPqRsTu",
          "api_key_id": "apikey_01BcDeFgHjKmNpQrStUvWxYz",
          "cache_creation": {
            "ephemeral_1h_input_tokens": 0,
            "ephemeral_5m_input_tokens": 0
          },
          "cache_read_input_tokens": 200,
          "context_window": "0-200k",
          "inference_geo": "global",
          "model": "claude-opus-5-5",
          "output_tokens": 500,
          "server_tool_use": {
            "web_search_requests": 10
          },
          "service_account_id": "svac_01Hk3R9TWxq7CfQak00OiVw4",
          "service_tier": "standard",
          "speed": "standard",
          "uncached_input_tokens": 1500,
          "workspace_id": "wrkspc_01AbCdEfGhJkLmNpQrStUvWx"
        }
      ],
      "starting_at": "2025-08-01T00:00:00Z"
    }
  ],
  "has_more": true,
  "next_page": "page_MjAyNS0wNS0xNFQwMDowMDowMFo="
}
```
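
A usage item reports input tokens in several fields rather than as one total. A minimal sketch of combining them, assuming the uncached, cache-read, and cache-creation counts do not overlap, is shown here with the values from the response above. `field` and `total_input` are hypothetical helpers, and the `sed` match is a shortcut for a single-line item, not a JSON parser.

```bash
# Input-token fields copied from the sample usage item.
item='{"cache_creation":{"ephemeral_1h_input_tokens":0,"ephemeral_5m_input_tokens":0},"cache_read_input_tokens":200,"uncached_input_tokens":1500}'

# Hypothetical helper: print the integer value of key $2 in JSON text $1.
field() {
  printf '%s\n' "$1" | sed -n "s/.*\"$2\": *\([0-9][0-9]*\).*/\1/p"
}

# Hypothetical helper. Assumption: the four counts are disjoint, so they add up.
total_input() {
  uncached=$(field "$1" uncached_input_tokens)
  cached=$(field "$1" cache_read_input_tokens)
  write_1h=$(field "$1" ephemeral_1h_input_tokens)
  write_5m=$(field "$1" ephemeral_5m_input_tokens)
  echo $((uncached + cached + write_1h + write_5m))
}

total_input "$item"  # 1700
```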

### Example (Google Cloud, Anthropic managed)

```bash
curl -G "https://claude.googleapis.com/v1/projects/$ANTHROPIC_GOOGLE_CLOUD_PROJECT/locations/global/claudeOrganization/invoke/v1/organizations/usage_report/messages" \
    -H 'anthropic-version: 2026-10-21' \
    -H "Authorization: Bearer $(gcloud auth application-default print-access-token)" \
    -d 'starting_at=2024-10-30T23:58:27.427722Z'
```

## Get Claude Code Usage Report

**GET** `/v1/organizations/usage_report/claude_code`

Retrieve daily aggregated usage metrics for Claude Code users.
Organizations can use these metrics to analyze developer productivity and build custom dashboards.

### Query parameters

- `starting_at: string`

  UTC date in YYYY-MM-DD format. Returns metrics for this single day only.

  format: date, pattern: ^\d{4}-\d{2}-\d{2}$

- `limit: optional number`

  Number of records per page (default: 20, max: 1000).

  default: 20, minimum: 1, maximum: 1000

- `page: optional string`

  Opaque cursor token from the previous response's `next_page` field.
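
Since `starting_at` selects a single day, covering a date range takes one request per day (plus any pagination). The following minimal sketch lists the query strings for a range. `list_days` is a hypothetical helper, the dates are arbitrary, and it assumes a `date` command that accepts `-d`, as GNU `date` does.

```bash
# Hypothetical helper: print each UTC date from $1 to $2, inclusive.
# Assumption: `date` supports -d (for example, GNU coreutils).
list_days() {
  t=$(date -u -d "$1" +%s) || return 1
  end=$(date -u -d "$2" +%s) || return 1
  while [ "$t" -le "$end" ]; do
    date -u -d "@$t" +%Y-%m-%d
    t=$((t + 86400))  # advance one UTC day
  done
}

# One query string per day, using the maximum page size.
for day in $(list_days 2025-08-30 2025-09-01); do
  echo "starting_at=$day&limit=1000"
done
```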

### Headers

- `"anthropic-version": optional string`

  The version of the Claude API you want to use.

  Read more about [versioning and our version history](https://platform.claude.com/docs/en/api/versioning?sdk=http).

### Returns

- `BetaClaudeCodeUsageReport object`

  - `data: array of object`

    List of Claude Code usage records for the requested date.

    - `actor: UserActor or APIActor`

      The user or API key that performed the Claude Code actions.

      - `UserActor object`

        - `type: "user_actor"`

          Actor type. Always `"user_actor"` for a user.

        - `email_address: string`

          Email address of the user who performed Claude Code actions.

      - `APIActor object`

        - `type: "api_actor"`

          Actor type. Always `"api_actor"` for an API key.

        - `api_key_name: string`

          Name of the API key used to perform Claude Code actions.

    - `core_metrics: object`

      Core productivity metrics measuring Claude Code usage and impact.

      - `commits_by_claude_code: number`

        Number of git commits created through Claude Code's commit functionality.

      - `lines_of_code: object`

        Statistics on code changes made through Claude Code.

        - `added: number`

          Total number of lines of code added across all files by Claude Code.

        - `removed: number`

          Total number of lines of code removed across all files by Claude Code.

      - `num_sessions: number`

        Number of distinct Claude Code sessions initiated by this actor.

      - `pull_requests_by_claude_code: number`

        Number of pull requests created through Claude Code's PR functionality.

    - `customer_type: "api" or "subscription"`

      Type of customer account (`api` for API customers, `subscription` for Pro/Team customers).

      - `"api"`

      - `"subscription"`

    - `date: string`

      UTC day the usage metrics cover, as an RFC 3339 timestamp at midnight UTC
      (for example `2025-08-08T00:00:00Z`).

      format: date-time

    - `is_remote: boolean`

      Whether the usage came from remote Claude Code sessions, such as Claude Code
      on the web. Remote and local usage are reported as separate rows.

    - `model_breakdown: array of object`

      Token usage and cost breakdown by AI model used.

      - `estimated_cost: object`

        Estimated cost for using this model.

        - `amount: number`

          Estimated cost amount in minor currency units (e.g., cents for USD).

        - `currency: string`

          Currency code for the estimated cost (e.g., `USD`).

      - `model: string`

        Name of the AI model used for Claude Code interactions.

      - `tokens: object`

        Token usage breakdown for this model.

        - `cache_creation: number`

          Number of cache creation tokens consumed by this model.

        - `cache_read: number`

          Number of cache read tokens consumed by this model.

        - `input: number`

          Number of input tokens consumed by this model.

        - `output: number`

          Number of output tokens generated by this model.

    - `organization_id: string`

      ID of the organization that owns the Claude Code usage.

    - `terminal_type: string`

      Type of terminal or environment where Claude Code was used.

    - `tool_actions: map[object]`

      Breakdown of accepted and rejected tool action counts by tool type.

      - `accepted: number`

        Number of tool action proposals that the user accepted.

      - `rejected: number`

        Number of tool action proposals that the user rejected.

    - `subscription_type: optional "enterprise" or "team" or null`

      Subscription tier for subscription customers. `null` for API customers.

      - `"enterprise"`

      - `"team"`

  - `has_more: boolean`

    `true` if there are more records available beyond the current page.

  - `next_page: string or null`

    Opaque cursor token for fetching the next page of results, or `null` if no more pages are available.
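
Each `tool_actions` entry holds `accepted` and `rejected` counts, so a percentage has to be derived by the client. One reasonable definition, assumed here, is accepted divided by accepted plus rejected; `acceptance_pct` is a hypothetical helper.

```bash
# Hypothetical helper: acceptance_pct ACCEPTED REJECTED
# Assumption: rate = accepted / (accepted + rejected), as a percentage.
acceptance_pct() {
  total=$(($1 + $2))
  if [ "$total" -eq 0 ]; then
    echo "n/a"  # no proposals, so the rate is undefined
    return 0
  fi
  awk -v a="$1" -v t="$total" 'BEGIN { printf "%.1f\n", 100 * a / t }'
}

acceptance_pct 25 3  # 89.3
acceptance_pct 0 0   # n/a
```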

### Example

```bash
curl -G https://api.anthropic.com/v1/organizations/usage_report/claude_code \
    -H 'anthropic-version: 2026-10-21' \
    -H "Authorization: Bearer $ANTHROPIC_API_KEY" \
    -d 'starting_at=2026-07-01'
```

#### Response (200)

```json
{
  "data": [
    {
      "actor": {
        "email_address": "user@example.com",
        "type": "user_actor"
      },
      "core_metrics": {
        "commits_by_claude_code": 8,
        "lines_of_code": {
          "added": 342,
          "removed": 128
        },
        "num_sessions": 15,
        "pull_requests_by_claude_code": 2
      },
      "customer_type": "api",
      "date": "2025-08-08T00:00:00Z",
      "is_remote": false,
      "model_breakdown": [
        {
          "estimated_cost": {
            "amount": 186,
            "currency": "USD"
          },
          "model": "claude-opus-5-5",
          "tokens": {
            "cache_creation": 2340,
            "cache_read": 8790,
            "input": 45230,
            "output": 12450
          }
        },
        {
          "estimated_cost": {
            "amount": 42,
            "currency": "USD"
          },
          "model": "claude-sonnet-5-5",
          "tokens": {
            "cache_creation": 890,
            "cache_read": 3420,
            "input": 23100,
            "output": 5680
          }
        }
      ],
      "organization_id": "12345678-1234-5678-1234-567812345678",
      "terminal_type": "iTerm.app",
      "tool_actions": {
        "edit_tool": {
          "accepted": 25,
          "rejected": 3
        },
        "multi_edit_tool": {
          "accepted": 12,
          "rejected": 1
        },
        "notebook_edit_tool": {
          "accepted": 5,
          "rejected": 2
        },
        "write_tool": {
          "accepted": 8,
          "rejected": 0
        }
      },
      "subscription_type": "enterprise"
    }
  ],
  "has_more": true,
  "next_page": "page_MjAyNS0wNS0xNFQwMDowMDowMFo="
}
```
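
Because `estimated_cost.amount` is in minor currency units, the two models in the response above cost an estimated 186 and 42 cents. A minimal sketch of totaling them, assuming whole-number amounts that are all in USD (`sum_usd` is a hypothetical helper):

```bash
# Hypothetical helper: sum amounts given in cents and format as dollars.
# Assumption: every amount is a non-negative integer in USD cents.
sum_usd() {
  cents=0
  for amount in "$@"; do
    cents=$((cents + amount))
  done
  printf '%d.%02d USD\n' $((cents / 100)) $((cents % 100))
}

sum_usd 186 42  # 2.28 USD
```

Summing in integer cents before formatting avoids floating-point rounding.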

## Domain types

### Beta Claude Code Usage Report

- `BetaClaudeCodeUsageReport object`

  - `data: array of object`

    List of Claude Code usage records for the requested date.

    - `actor: UserActor or APIActor`

      The user or API key that performed the Claude Code actions.

      - `UserActor object`

        - `type: "user_actor"`

          Actor type. Always `"user_actor"` for a user.

        - `email_address: string`

          Email address of the user who performed Claude Code actions.

      - `APIActor object`

        - `type: "api_actor"`

          Actor type. Always `"api_actor"` for an API key.

        - `api_key_name: string`

          Name of the API key used to perform Claude Code actions.

    - `core_metrics: object`

      Core productivity metrics measuring Claude Code usage and impact.

      - `commits_by_claude_code: number`

        Number of git commits created through Claude Code's commit functionality.

      - `lines_of_code: object`

        Statistics on code changes made through Claude Code.

        - `added: number`

          Total number of lines of code added across all files by Claude Code.

        - `removed: number`

          Total number of lines of code removed across all files by Claude Code.

      - `num_sessions: number`

        Number of distinct Claude Code sessions initiated by this actor.

      - `pull_requests_by_claude_code: number`

        Number of pull requests created through Claude Code's PR functionality.

    - `customer_type: "api" or "subscription"`

      Type of customer account (`api` for API customers, `subscription` for Pro/Team customers).

      - `"api"`

      - `"subscription"`

    - `date: string`

      UTC day the usage metrics cover, as an RFC 3339 timestamp at midnight UTC
      (for example `2025-08-08T00:00:00Z`).

      format: date-time

    - `is_remote: boolean`

      Whether the usage came from remote Claude Code sessions, such as Claude Code
      on the web. Remote and local usage are reported as separate rows.

    - `model_breakdown: array of object`

      Token usage and cost breakdown by AI model used.

      - `estimated_cost: object`

        Estimated cost for using this model.

        - `amount: number`

          Estimated cost amount in minor currency units (e.g., cents for USD).

        - `currency: string`

          Currency code for the estimated cost (e.g., `USD`).

      - `model: string`

        Name of the AI model used for Claude Code interactions.

      - `tokens: object`

        Token usage breakdown for this model.

        - `cache_creation: number`

          Number of cache creation tokens consumed by this model.

        - `cache_read: number`

          Number of cache read tokens consumed by this model.

        - `input: number`

          Number of input tokens consumed by this model.

        - `output: number`

          Number of output tokens generated by this model.

    - `organization_id: string`

      ID of the organization that owns the Claude Code usage.

    - `terminal_type: string`

      Type of terminal or environment where Claude Code was used.

    - `tool_actions: map[object]`

      Breakdown of accepted and rejected tool action counts by tool type.

      - `accepted: number`

        Number of tool action proposals that the user accepted.

      - `rejected: number`

        Number of tool action proposals that the user rejected.

    - `subscription_type: optional "enterprise" or "team" or null`

      Subscription tier for subscription customers. `null` for API customers.

      - `"enterprise"`

      - `"team"`

  - `has_more: boolean`

    `true` if there are more records available beyond the current page.

  - `next_page: string or null`

    Opaque cursor token for fetching the next page of results, or `null` if no more pages are available.
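
Remote and local usage arrive as separate rows (see `is_remote`), so a per-actor total needs those rows merged. This minimal sketch assumes each record has already been flattened to an `actor is_remote num_sessions` line; `merge_rows` and the input values are hypothetical.

```bash
# Hypothetical helper: read "actor is_remote num_sessions" lines on stdin
# and print one "actor total_sessions" line per actor, sorted.
merge_rows() {
  awk '{ sessions[$1] += $3 } END { for (a in sessions) print a, sessions[a] }' | sort
}

# Made-up rows: one local and one remote record for the same user.
printf '%s\n' 'user@example.com false 15' 'user@example.com true 4' | merge_rows
# user@example.com 19
```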

### Beta Messages Usage Report

- `BetaMessagesUsageReport object`

  - `data: array of object`

    List of time buckets for this page, oldest first: one per `bucket_width` interval, including intervals with no usage (their `results` list is empty). A page holds at most `limit` buckets.

    - `ending_at: string`

      End of the time bucket (exclusive) in RFC 3339 format.

      format: date-time

    - `results: array of object`

      List of usage items for this time bucket. There may be multiple items if one or more `group_by[]` parameters are specified.

      - `account_id: string or null`

        ID of the user account that made the request. `null` if not grouping by account or if no user account made the request.

      - `api_key_id: string or null`

        ID of the API key used. `null` if not grouping by API key or if the request did not use an API key, as with usage in the Claude Console or from most Claude Managed Agents sessions.

      - `cache_creation: BetaCacheCreation`

        The number of input tokens for cache creation.

        - `ephemeral_1h_input_tokens: number`

          The number of input tokens used to create the 1-hour cache entry.

          default: 0, minimum: 0

        - `ephemeral_5m_input_tokens: number`

          The number of input tokens used to create the 5-minute cache entry.

          default: 0, minimum: 0

      - `cache_read_input_tokens: number`

        The number of input tokens read from the cache.

      - `context_window: BetaAnalyticsContextWindow or null`

        Context window used. `null` if not grouping by context window.

        A request is classified by comparing its prompt size with its model's own long-context boundary, the same boundary that billing uses. The two values are labels for the two classes, not literal ranges: where a model's boundary is below 200k, a request whose prompt exceeds that boundary is reported under `200k-1M`, and a `0-200k` filter does not return it. Where the report cannot determine a model's boundary, it uses 200k instead. Usage stored before this classification took effect may still be reported under its earlier value, at any `bucket_width`, until it expires. Billed amounts are not affected.

        - `"0-200k"`

        - `"200k-1M"`

      - `inference_geo: BetaAnalyticsInferenceGeoFilter or null`

        Inference geo used: the request's `inference_geo` parameter if set, otherwise the workspace's `default_inference_geo`.
        For models that do not support specifying `inference_geo`, the value is `"not_available"`. Always `null` if not grouping by inference geo.

        - `"global"`

        - `"not_available"`

        - `"us"`

      - `model: string or null`

        Model used. `null` if not grouping by model.

      - `output_tokens: number`

        The number of output tokens generated.

      - `server_tool_use: BetaAnalyticsServerToolUse`

        Server-side tool usage metrics.

        - `web_search_requests: number`

          The number of web search requests made.

      - `service_account_id: string or null`

        ID of the service account that made the request. `null` if not grouping by service account or if no service account made the request. This can be the ID of an Anthropic-managed service account, such as one that runs Claude Managed Agents sessions, which the Service Accounts endpoints do not return.

      - `service_tier: BetaAnalyticsServiceTier or null`

        Service tier used. `null` if not grouping by service tier.

        - `"batch"`

        - `"flex"`

        - `"flex_discount"`

        - `"priority"`

        - `"priority_on_demand"`

        - `"standard"`

      - `speed: "standard" or "fast" or null`

        Speed of the usage. `null` if not grouping by speed.

        - `"standard"`

        - `"fast"`

      - `uncached_input_tokens: number`

        The number of uncached input tokens processed.

      - `workspace_id: string or null`

        ID of the workspace used. `null` if not grouping by workspace or if the usage belongs to the default workspace.

    - `starting_at: string`

      Start of the time bucket (inclusive) in RFC 3339 format.

      format: date-time

  - `has_more: boolean`

    Indicates whether more results are available beyond this page.

  - `next_page: string or null`

    Opaque cursor for the next page, or `null` when `has_more` is false. Pass it as the `page` parameter in the next request.
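
The `context_window` rule described above can be sketched as a single comparison against the model's boundary. This is an illustration rather than the server's implementation: `classify_window` is a hypothetical helper, the 100000-token boundary is the one that pricing lists for Claude Haiku 5.5, and 200k is assumed to mean 200000 tokens.

```bash
# Hypothetical helper: classify_window PROMPT_TOKENS [MODEL_BOUNDARY]
classify_window() {
  # Fall back to 200k (assumed 200000) when the boundary is unknown.
  boundary=${2:-200000}
  if [ "$1" -gt "$boundary" ]; then
    echo "200k-1M"
  else
    echo "0-200k"
  fi
}

classify_window 150000 100000  # 200k-1M (Claude Haiku 5.5 boundary, below 200k)
classify_window 150000         # 0-200k
```

The same 150000-token prompt lands in different classes depending on the boundary, which is why the values work as labels rather than literal ranges.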