---
title: Usage Report
url: https://platform.claude.com/docs/en/api/beta/organization/analytics/usage_report
---

# Usage Report

## Get Token Usage Over Time

**GET** `/v1/organizations/analytics/usage_report`

[Legacy] Get token usage over time across a date range.

Returns token usage bucketed by minute, hour, or day, optionally broken down by one or more `group_by[]` dimensions, such as product or model. Available to organizations on a Claude Enterprise plan. Requires an API key with the `read:analytics` scope.

This endpoint is one of the legacy Claude Enterprise usage and cost reports. For new integrations, use [`GET /v1/organizations/analytics/usage`](https://platform.claude.com/docs/en/api/beta/organization/analytics/usage/list?sdk=http) in the Usage and Cost Analytics API instead. To move an existing integration, see [Migrate from the Claude Enterprise usage and cost reports](https://platform.claude.com/docs/en/manage-claude/usage-cost-analytics-api?sdk=http#migrate-from-enterprise-analytics-reports).

### Query parameters

- `starting_at: string`

  Start of range, inclusive, as an RFC 3339 timestamp with a time zone. Must be no earlier than 2026-01-01T00:00:00Z and, on the first page, must fall on a UTC day no more than 456 days before the current UTC day.

  format: date-time

- `bucket_width: optional "1d" or "1h" or "1m"`

  Time bucket granularity.

  default: 1d

  - `"1d"`

  - `"1h"`

  - `"1m"`

- `"claude_tag_categories[]": optional array of BetaAnalyticsClaudeTagCategory`

  Filter to Claude Tag (Claude in Slack) usage in specific spend categories. Usage with no category never matches. Use `group_by[]=claude_tag_category` to break out per-category values.

  maxItems: 100

  - `"dm"`

  - `"engaged"`

  - `"monitoring"`

  - `"proactive"`

  - `"scheduled"`

- `"claude_tag_user_ids[]": optional array of string`

  Filter to Claude Tag (Claude in Slack) usage attributed to specific Slack users. Values are Slack user IDs (for example `U0123ABCDEF`), not claude.ai user IDs. Usage that is not Claude Tag never matches, nor does Claude Tag usage that is not attributed to a single user. Use `group_by[]=claude_tag_user_id` to break out per-user values.

  maxItems: 100

- `"context_windows[]": optional array of BetaAnalyticsContextWindow`

  Filter to specific context-window pricing tiers. Use `group_by[]=context_window` to break out per-tier values.

  maxItems: 100

  - `"0-200k"`

  - `"200k-1M"`

- `ending_at: optional string`

  End of range, exclusive. When omitted, defaults to the earlier of now and `starting_at` + 31 days. The range may span at most 31 days. A `starting_at` or `ending_at` in the last second of a minute, such as 23:59:59, counts as the start of the next minute.

  format: date-time

- `"group_by[]": optional array of "claude_tag_category" or "claude_tag_user_id" or "context_window" or 6 more`

  Dimensions by which to break out each time bucket. Defaults to no grouping (one total per bucket). Each bucket reports at most its top 100 groups. A group beyond that cap has no row in that bucket, and there is no remainder row, so grouped buckets are not exhaustive when a dimension has more than 100 distinct values.

  maxItems: 100

  - `"claude_tag_category"`

  - `"claude_tag_user_id"`

  - `"context_window"`

  - `"inference_geo"`

  - `"model"`

  - `"product"`

  - `"rbac_group_id"`

  - `"slack_channel_id"`

  - `"speed"`

- `"inference_geos[]": optional array of BetaAnalyticsInferenceGeoFilter`

  Filter to specific inference regions. `not_available` matches rows where the region is unset. Use `group_by[]=inference_geo` to break out per-region values.

  maxItems: 100

  - `"global"`

  - `"not_available"`

  - `"us"`

- `limit: optional number`

  Maximum number of time buckets per page. Defaults and caps vary by `bucket_width` (`1d`: default 7, max 31; `1h`: default 24, max 168; `1m`: default 60, max 256).

  minimum: 1

- `"models[]": optional array of string`

  Models to include. Defaults to all models. Use `group_by[]=model` to break out per-model values.

  maxItems: 100

- `page: optional string`

  Opaque cursor from a previous response's `next_page` field.

- `"products[]": optional array of BetaAnalyticsProductFilter`

  Product surfaces to include. Defaults to all products. Use `group_by[]=product` to break out per-product values.

  maxItems: 100

  - `"chat"`

  - `"chat_cowork_unified"`

  - `"claude-tag"`

  - `"claude_code"`

  - `"claude_design"`

  - `"claude_in_chrome"`

  - `"claude_meetings"`

  - `"cowork"`

  - `"office_agent"`

  - `"science"`

- `"rbac_group_ids[]": optional array of string`

  Filter to usage attributed to specific RBAC groups. Accepts tagged RBAC group IDs (`rbac_group_...`) or bare group UUIDs. A row matches when the user belonged to any of the listed groups on the (UTC) day the usage occurred; usage with no group attribution never matches.

  maxItems: 100

- `"slack_channel_ids[]": optional array of string`

  Filter to usage originating from specific Slack channels. Use `group_by[]=slack_channel_id` to break out per-channel values.

  maxItems: 100

- `"speeds[]": optional array of "fast" or "standard"`

  Filter to fast or standard inference mode. Use `group_by[]=speed` to break out per-mode values.

  maxItems: 100

  - `"fast"`

  - `"standard"`

- `"user_ids[]": optional array of string`

  Filter to specific users by tagged user ID.

  maxItems: 100
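
The filter and grouping parameters above can be combined in one request. The following is a minimal sketch that asks for hourly usage of two products, broken out by model and product. The function name `usage_by_model_and_product` is hypothetical, and sending an array parameter by repeating its name once per value is an assumption based on the `group_by[]=model` form.

```bash
# Hypothetical helper: fetch hourly buckets with one row per model and product pair.
# Assumption: array parameters are sent by repeating the name once per value.
# Timestamps use --data-urlencode so that an offset such as +02:00 keeps its "+".
usage_by_model_and_product() {
  local starting_at="$1" ending_at="$2"
  curl -sS -G https://api.anthropic.com/v1/organizations/analytics/usage_report \
      -H 'anthropic-version: 2026-10-21' \
      -H "Authorization: Bearer $ANTHROPIC_API_KEY" \
      --data-urlencode "starting_at=$starting_at" \
      --data-urlencode "ending_at=$ending_at" \
      -d 'bucket_width=1h' \
      -d 'limit=168' \
      -d 'group_by[]=model' \
      -d 'group_by[]=product' \
      -d 'products[]=chat' \
      -d 'products[]=claude_code'
}
```

For example, `usage_by_model_and_product 2026-09-01T00:00:00Z 2026-09-08T00:00:00Z` spans 7 × 24 = 168 hourly buckets, which is the largest `limit` allowed for `1h`.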

### Headers

- `"anthropic-version": optional string`

  The version of the Claude API you want to use.

  Read more about [versioning and our version history](https://platform.claude.com/docs/en/api/versioning?sdk=http).

### Returns

- `data: array of BetaAnalyticsUsageReportTimeBucket`

  Time buckets for this page, oldest first: one per `bucket_width` interval, including intervals with no data (their `results` list is empty). A page holds at most `limit` buckets.

  - `ending_at: string`

    End of the time bucket (exclusive) in RFC 3339 format.

    format: date-time

  - `results: array of BetaAnalyticsUsageBucketedResult`

    Rows for this time bucket. Empty when the bucket has no data; otherwise a single combined row when `group_by[]` is omitted, or one row per group (subject to the per-bucket group cap described on the `group_by[]` parameter).

    - `cache_creation: BetaCacheCreation`

      Input tokens used for cache creation, split by cache entry duration.

      - `ephemeral_1h_input_tokens: number`

        The number of input tokens used to create the 1-hour cache entry.

        default: 0, minimum: 0

      - `ephemeral_5m_input_tokens: number`

        The number of input tokens used to create the 5-minute cache entry.

        default: 0, minimum: 0

    - `cache_read_input_tokens: number`

      The number of input tokens read from the cache.

    - `claude_tag_category: BetaAnalyticsClaudeTagCategory or null`

      Claude Tag (Claude in Slack) spend category: `engaged` (a person addressed Claude in a channel or thread), `proactive` (Claude responded without being addressed), `scheduled` (a scheduled routine ran), `monitoring` (Claude watched a channel it was asked to monitor), or `dm` (direct messages with Claude). Populated only when `claude_tag_category` is in `group_by[]`; null for usage that is not Claude Tag. New categories may be added over time.

      - `"dm"`

      - `"engaged"`

      - `"monitoring"`

      - `"proactive"`

      - `"scheduled"`

    - `claude_tag_user_id: string or null`

      Slack user ID (for example `U0123ABCDEF`) of the member to whom the Claude Tag (Claude in Slack) usage is attributed. This is not a claude.ai user ID. Populated only when `claude_tag_user_id` is in `group_by[]`. Null for usage that is not Claude Tag and for Claude Tag usage that is not attributed to a single user (for example `monitoring` usage, and `proactive` usage that Claude initiated), so per-user rows can sum to less than the Claude Tag total. Grouping by `claude_tag_user_id` cannot be combined with `group_by[]=rbac_group_id` or the `rbac_group_ids[]` filter.

    - `context_window: BetaAnalyticsContextWindow or null`

      Context-window pricing tier of the usage or cost. Null unless `context_window` is in `group_by[]`; it can also be null on grouped rows with no context-window tier, such as code execution.

      - `"0-200k"`

      - `"200k-1M"`

    - `inference_geo: "global" or "us" or null`

      Inference region of the usage or cost. Null unless `inference_geo` is in `group_by[]`; it can also be null on grouped rows where the region is not set (the rows that `inference_geos[]=not_available` matches).

      - `"global"`

      - `"us"`

    - `model: string or null`

      Model that produced the usage or cost, as a model name in the form the `models[]` filter accepts (for example, `claude-opus-5-5`). Null unless `model` is in `group_by[]`; it can also be null on grouped rows whose usage or cost is not attributed to a specific model, such as code execution or some flat fees.

    - `output_tokens: number`

      The number of output tokens generated.

    - `product: string or null`

      Product surface that produced the usage or cost. Null unless `product` is in `group_by[]`; it can also be null on grouped rows whose usage cannot be attributed to a known surface. Values include `chat`, `claude_code`, `cowork`, `office_agent`, `claude_in_chrome`, `claude_design`, `claude-tag`, `chat_cowork_unified`, `claude_meetings`, `science`, and `cc_security_autopatch`. Some unattributed usage is reported as `other`.

      `claude-tag` is Claude Tag, the Claude product in Slack.

      `chat_cowork_unified` is Chat and Cowork unified, which provides Cowork's features inside claude.ai chat. When a member has it turned on, their chat and Cowork usage is reported under this value instead of `chat` or `cowork`. It is accepted as a filter only where Chat and Cowork unified is available.

      `claude_meetings` is work that Claude Meetings runs for the organization rather than for a user account. Some of that work is reported under `claude_code` instead, including work from before the organization's reports began to show `claude_meetings`. Other Claude Meetings usage, such as Claude using a member's connectors in a meeting, is reported as that member's own usage and not under `claude_meetings`.

      `science` is Claude Science. Use of the Claude Science plugin in chat and Cowork can be reported under `chat`, `cowork`, or `chat_cowork_unified` instead.

      `cc_security_autopatch` is work that Claude Security runs for the organization.

    - `rbac_group_id: string or null`

      RBAC group (team) the usage is attributed to, in the public tagged `rbac_group_...` form. The activity resources use the same form for this key, so a team has one ID across resources, and the value can be passed back as an `rbac_group_ids[]` filter value. Populated only when `rbac_group_id` is in `group_by[]`. Attribution follows any-membership semantics: a user in several groups contributes their full usage to each of those groups' rows, so the named-group rows overlap and their sum can exceed the organization total. A null value marks the single unassigned row, which covers users in no group on that (UTC) day. For the true organization total, run the same query without `group_by[]`.

    - `requests: number or null`

      Number of API requests in this row's scope. For sandbox and code-execution events, this counts execution spans rather than HTTP requests (these rows appear with `product: null`).

    - `server_tool_use: BetaAnalyticsServerToolUse`

      Server-side tool usage metrics.

      - `web_search_requests: number`

        The number of web search requests made.

    - `slack_channel_id: string or null`

      Slack channel the usage originated from. Populated only when `slack_channel_id` is in `group_by[]`; null for usage outside Slack, for some Claude Tag usage that has no channel recorded, and for usage recorded before channel attribution was enabled.

    - `speed: "fast" or "standard" or null`

      Inference speed mode of the usage or cost: `fast` or `standard`. Null unless `speed` is in `group_by[]`.

      - `"fast"`

      - `"standard"`

    - `uncached_input_tokens: number`

      The number of uncached input tokens processed.

  - `starting_at: string`

    Start of the time bucket (inclusive) in RFC 3339 format.

    format: date-time

- `data_refreshed_at: string or null`

  RFC 3339 timestamp of the newest data refresh this request reads, determined when the first page is served. Later pages return the same value unless the first page returned null. Null when no export yet covers any part of the requested range, in which case every bucket's `results` list is empty.

  Buckets beyond this watermark are incomplete; for stable results, set `ending_at` to this value or earlier. Data is typically refreshed every 4 hours. Values can be revised as late events arrive and reconciliation runs, until about 7 days after the end of the calendar month the usage falls in; for example, values for October 1 can change until about November 7.

  format: date-time

- `has_more: boolean`

  Whether another page is available. When true, pass `next_page` as the `page` parameter to fetch it.

- `next_page: string or null`

  Opaque cursor for the next page, or null when `has_more` is false. Pass it as the `page` parameter, keeping the other parameters unchanged. A cursor can expire after the underlying data refreshes; the request then returns HTTP 410 and pagination must restart from the first page.

- `organization_id: string`

  ID of the organization.
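
The `has_more` and `next_page` fields drive pagination, and an expired cursor (HTTP 410) requires a restart from the first page. One way to handle both is sketched here. The function name `fetch_all_buckets` is hypothetical, the cap of three restarts is an arbitrary choice, and `jq` is assumed to be installed.

```bash
# Hypothetical helper: print every time bucket in a range, one JSON object per line.
# Arguments are forwarded to curl unchanged on every page. Assumption: jq is installed.
fetch_all_buckets() {
  local page='' pages='' restarts=0 response code body
  while :; do
    # -w appends the HTTP status code on its own line after the body.
    # The page parameter is added only when a cursor is set.
    response=$(curl -sS -G -w '\n%{http_code}' \
        https://api.anthropic.com/v1/organizations/analytics/usage_report \
        -H 'anthropic-version: 2026-10-21' \
        -H "Authorization: Bearer $ANTHROPIC_API_KEY" \
        "$@" ${page:+--data-urlencode "page=$page"}) || return 1
    code=$(printf '%s\n' "$response" | tail -n 1)
    body=$(printf '%s\n' "$response" | sed '$d')

    if [ "$code" = 410 ] && [ "$restarts" -lt 3 ]; then
      # The cursor expired: drop the collected pages and start over.
      # Assumption: three restarts is a reasonable cap.
      page=''
      pages=''
      restarts=$((restarts + 1))
      continue
    elif [ "$code" != 200 ]; then
      echo "request failed with HTTP $code" >&2
      return 1
    fi

    pages="$pages $body"
    [ "$(printf '%s' "$body" | jq -r '.has_more')" = true ] || break
    page=$(printf '%s' "$body" | jq -r '.next_page')
  done
  # jq reads the concatenated pages as a stream of JSON documents.
  printf '%s' "$pages" | jq -c '.data[]'
}
```

Call it with the query parameters as curl arguments, for example `fetch_all_buckets -d 'starting_at=2026-09-01T00:00:00Z' -d 'limit=31'`. Pages are held until the loop finishes so that a restart does not print the same bucket twice.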

### Example

```bash
# -G sends the -d value as a query parameter; omitted parameters use their defaults.
curl -G https://api.anthropic.com/v1/organizations/analytics/usage_report \
    -H 'anthropic-version: 2026-10-21' \
    -H "Authorization: Bearer $ANTHROPIC_API_KEY" \
    -d 'starting_at=2026-09-01T00:00:00Z'
```
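
The request above omits `ending_at`, so it covers at most 31 days. A longer period needs one request per window, and the sketch here shows one way to compute those windows. The function name `split_range` is hypothetical, and GNU `date` is assumed (the BSD `date` on macOS uses different flags).

```bash
# Hypothetical helper: split [start, end) into consecutive windows of at most 31 days.
# Assumption: GNU date, for -d and the @epoch syntax.
split_range() {
  local max=$((31 * 24 * 60 * 60)) from to next
  from=$(date -u -d "$1" +%s) || return 1
  to=$(date -u -d "$2" +%s) || return 1
  while [ "$from" -lt "$to" ]; do
    # The last window stops at the requested end of the range.
    next=$((from + max < to ? from + max : to))
    printf '%s %s\n' \
        "$(date -u -d "@$from" +%Y-%m-%dT%H:%M:%SZ)" \
        "$(date -u -d "@$next" +%Y-%m-%dT%H:%M:%SZ)"
    from=$next
  done
}

split_range 2026-07-01T00:00:00Z 2026-10-01T00:00:00Z
# 2026-07-01T00:00:00Z 2026-08-01T00:00:00Z
# 2026-08-01T00:00:00Z 2026-09-01T00:00:00Z
# 2026-09-01T00:00:00Z 2026-10-01T00:00:00Z
```

Each output line is a `starting_at` and `ending_at` pair. Because the start is inclusive and the end is exclusive, adjacent windows can share a boundary without overlapping.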

#### Response (200)

```json
{
  "data": [
    {
      "ending_at": "2019-12-27T18:11:19.117Z",
      "results": [
        {
          "cache_creation": {
            "ephemeral_1h_input_tokens": 0,
            "ephemeral_5m_input_tokens": 0
          },
          "cache_read_input_tokens": 0,
          "claude_tag_category": "dm",
          "claude_tag_user_id": "U0123ABCDEF",
          "context_window": "0-200k",
          "inference_geo": "global",
          "model": "claude-opus-5-5",
          "output_tokens": 0,
          "product": "chat",
          "rbac_group_id": "rbac_group_012rppKaSVsmTo6NqRDXQXNF",
          "requests": 0,
          "server_tool_use": {
            "web_search_requests": 10
          },
          "slack_channel_id": "C0123ABCDEF",
          "speed": "fast",
          "uncached_input_tokens": 0
        }
      ],
      "starting_at": "2019-12-27T18:11:19.117Z"
    }
  ],
  "data_refreshed_at": "2019-12-27T18:11:19.117Z",
  "has_more": true,
  "next_page": "next_page",
  "organization_id": "org_013FP9SaFPBg7Kw7fetjn6cF"
}
```
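
Token counts in this response are spread across several fields per row. The following sketch totals them per model across all buckets on a page. It assumes the request used `group_by[]=model`, that `jq` is installed, and that the four input-token fields do not overlap, so their sum is the total input. The function name `tokens_by_model` and the label `unattributed` are hypothetical.

```bash
# Hypothetical helper: read one response page on stdin and print
# tab-separated columns: model, input tokens, output tokens.
# Assumptions: jq is installed, and the four input-token fields do not overlap.
tokens_by_model() {
  jq -r '
    [.data[].results[]]                     # flatten rows from every bucket
    | group_by(.model)[]                    # one array of rows per model
    | [ (.[0].model // "unattributed"),     # hypothetical label for a null model
        (map(.uncached_input_tokens
             + .cache_read_input_tokens
             + .cache_creation.ephemeral_5m_input_tokens
             + .cache_creation.ephemeral_1h_input_tokens) | add),
        (map(.output_tokens) | add) ]
    | @tsv'
}
```

Pipe a response into it, for example `tokens_by_model < response.json` (a hypothetical file name). These totals would overcount if the request also grouped by `rbac_group_id`, because named-group rows overlap, and would undercount if a bucket hit the 100-group cap.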