---
title: User Cost Report
url: https://platform.claude.com/docs/en/api/beta/organization/analytics/user_cost_report
---

# User Cost Report

## Get Per-User Cost

**GET** `/v1/organizations/analytics/user_cost_report`

[Legacy] Get per-user cost in USD across a date range.

Returns cost per user, ranked by spend, so you can see which users account for the most cost. Each user gets one row unless `group_by[]` or `bucket_width` splits that user across several rows.

Only cost attributed to a user account is included. Cost with no user account, such as Code Review usage and Claude Tag usage in Slack channels, is left out. Claude Tag one-to-one direct messages are included, with product `claude-tag`, only for members who have connected a Claude account. To see all cost by product, call `GET /v1/organizations/analytics/cost_report` with `group_by[]=product`.

Available to organizations on a Claude Enterprise plan. Requires an API key with the `read:analytics` scope.

This endpoint is one of the legacy Claude Enterprise usage and cost reports. For new integrations, use [`GET /v1/organizations/analytics/cost`](https://platform.claude.com/docs/en/api/beta/organization/analytics/cost/list?sdk=http) in the Usage and Cost Analytics API instead. To move an existing integration, see [Migrate from the Claude Enterprise usage and cost reports](https://platform.claude.com/docs/en/manage-claude/usage-cost-analytics-api?sdk=http#migrate-from-enterprise-analytics-reports).
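
Because cost with no user account is left out of this report, its totals can be lower than those from `cost_report`. A minimal sketch for pulling both by product is shown here. The function names are hypothetical, the headers are copied from this page's curl example, and it assumes `cost_report` accepts `starting_at` in the same form as this endpoint.

```bash
# Hypothetical helper: GET an analytics report, forwarding any extra curl arguments.
analytics_get() {
  report=$1
  shift
  curl -sS -G "https://api.anthropic.com/v1/organizations/analytics/$report" \
      -H 'anthropic-version: 2026-10-21' \
      -H "Authorization: Bearer $ANTHROPIC_API_KEY" \
      "$@"
}

# Hypothetical helper: cost attributed to user accounts only, split by product.
user_cost_by_product() {
  analytics_get user_cost_report \
      --data-urlencode "starting_at=$1" -d 'group_by[]=product'
}

# Hypothetical helper: all cost by product, including cost with no user account.
# Assumption: cost_report takes starting_at in the same form.
all_cost_by_product() {
  analytics_get cost_report \
      --data-urlencode "starting_at=$1" -d 'group_by[]=product'
}
```

Call either function with a timestamp, for example `user_cost_by_product 2026-09-01T00:00:00Z`. `--data-urlencode` keeps the `+` in an offset such as `+02:00` from being read as a space.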

### Query parameters

- `starting_at: string`

  Start of range, inclusive, as a time-zone-aware RFC 3339 timestamp. Must be no earlier than 2026-01-01T00:00:00Z and, on the first page, must fall on a UTC day no more than 456 days before the current UTC day.

  format: date-time

- `bucket_width: optional "1d" or "1h" or "1m"`

  Time-bucket granularity. When set, each row's `starting_at` and `ending_at` are populated, and one actor may span several rows (one per time bucket with usage). The time bucket counts toward `limit`, so one page can return multiple rows for the same actor. The `ending_at` parameter is required when `bucket_width` is set, and with `bucket_width="1m"` the range may span at most 24 hours. When `bucket_width` is omitted, each row aggregates the whole requested range, with the requested `starting_at` and `ending_at` each rounded down to the hour.

  - `"1d"`

  - `"1h"`

  - `"1m"`

- `"claude_tag_categories[]": optional array of BetaAnalyticsClaudeTagCategory`

  Filter to Claude Tag (Claude in Slack) usage in specific spend categories. Usage with no category never matches. Use `group_by[]=claude_tag_category` to break out per-category values.

  maxItems: 100

  - `"dm"`

  - `"engaged"`

  - `"monitoring"`

  - `"proactive"`

  - `"scheduled"`

- `"claude_tag_user_ids[]": optional array of string`

  Filter to Claude Tag (Claude in Slack) usage attributed to specific Slack users, by Slack user ID (for example `U0123ABCDEF`), not claude.ai user ID. Usage that is not Claude Tag, and Claude Tag usage not attributed to a single user, never matches. Use `group_by[]=claude_tag_user_id` to break out per-user values.

  maxItems: 100

- `"context_windows[]": optional array of BetaAnalyticsContextWindow`

  Filter to specific context-window pricing tiers. Use `group_by[]=context_window` to break out per-tier values.

  maxItems: 100

  - `"0-200k"`

  - `"200k-1M"`

- `ending_at: optional string`

  End of range, exclusive. When omitted, defaults to the earlier of now and `starting_at` + 31 days. The range may span at most 31 days. A `starting_at` or `ending_at` in the last second of a minute, such as 23:59:59, counts as the start of the next minute.

  format: date-time

- `exclude_deleted_users: optional boolean`

  If true, omit rows for users who are deleted (`deleted: true`). A page may contain fewer than `limit` rows; use `has_more` and `next_page` to paginate as usual.

  default: false

- `"group_by[]": optional array of "claude_tag_category" or "claude_tag_user_id" or "context_window" or 8 more`

  Split each actor's row by the given dimensions. Accepts the same values as the bucketed `/cost_report` endpoint. The `product`, `model`, `context_window`, `inference_geo`, and `speed` dimensions count toward `limit`, as does the time bucket when `bucket_width` is set.

  `cost_type` and `token_type` do not count toward `limit`. `cost_type` returns one row per cost component (tokens, web search, code execution). `token_type` returns one row per token type, each with `cost_type: "tokens"`. Combining both returns the per-token-type rows plus the web-search and code-execution rows. A page can therefore contain more rows than `limit` when `cost_type` or `token_type` is requested.

  maxItems: 100

  - `"claude_tag_category"`

  - `"claude_tag_user_id"`

  - `"context_window"`

  - `"cost_type"`

  - `"inference_geo"`

  - `"model"`

  - `"product"`

  - `"rbac_group_id"`

  - `"slack_channel_id"`

  - `"speed"`

  - `"token_type"`

- `"inference_geos[]": optional array of BetaAnalyticsInferenceGeoFilter`

  Filter to specific inference regions. `not_available` matches rows where the region is unset. Use `group_by[]=inference_geo` to break out per-region values.

  maxItems: 100

  - `"global"`

  - `"not_available"`

  - `"us"`

- `limit: optional number`

  Number of rows per page (1-1000, default 20). Each actor takes one row unless `group_by[]` or `bucket_width` splits it across several. Rows fanned out by `cost_type` or `token_type` (cost endpoint only) do not count toward this limit, so `data` can exceed it.

  default: 20, minimum: 1, maximum: 1000

- `"models[]": optional array of string`

  Models to include. Defaults to all models. Use `group_by[]=model` to break out per-model values.

  maxItems: 100

- `order: optional "asc" or "desc"`

  Sort direction. Defaults to `desc`.

  default: desc

  - `"asc"`

  - `"desc"`

- `order_by: optional "amount" or "list_amount"`

  Metric to rank actors by. Defaults to `amount`.

  default: amount

  - `"amount"`

  - `"list_amount"`

- `page: optional string`

  Opaque cursor from a previous response's `next_page` field.

- `"products[]": optional array of BetaAnalyticsProductFilter`

  Product surfaces to include. Defaults to all products. Use `group_by[]=product` to break out per-product values.

  maxItems: 100

  - `"chat"`

  - `"chat_cowork_unified"`

  - `"claude-tag"`

  - `"claude_code"`

  - `"claude_design"`

  - `"claude_in_chrome"`

  - `"claude_meetings"`

  - `"cowork"`

  - `"office_agent"`

  - `"science"`

- `"rbac_group_ids[]": optional array of string`

  Filter to usage attributed to specific RBAC groups. Accepts tagged RBAC group IDs (`rbac_group_...`) or bare group UUIDs. A row matches when the user belonged to any of the listed groups on the (UTC) day the usage occurred; usage with no group attribution never matches.

  maxItems: 100

- `"slack_channel_ids[]": optional array of string`

  Filter to usage originating from specific Slack channels. Use `group_by[]=slack_channel_id` to break out per-channel values.

  maxItems: 100

- `"speeds[]": optional array of "fast" or "standard"`

  Filter to fast or standard inference mode. Use `group_by[]=speed` to break out per-mode values.

  maxItems: 100

  - `"fast"`

  - `"standard"`

- `"user_ids[]": optional array of string`

  Filter to specific users by tagged user ID.

  maxItems: 100
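
The range rules on `starting_at`, `ending_at`, and `bucket_width` can be checked locally before sending a request. The sketch below uses hypothetical function names and assumes GNU `date`. It leaves the last-second rounding and the 456-day lookback to the server.

```bash
# Hypothetical helper: RFC 3339 timestamp to epoch seconds (assumes GNU date -d).
to_epoch() {
  date -u -d "$1" +%s
}

# Hypothetical helper: check_range STARTING_AT [ENDING_AT] [BUCKET_WIDTH]
check_range() {
  start=$(to_epoch "$1") || return 1
  if [ "$start" -lt "$(to_epoch 2026-01-01T00:00:00Z)" ]; then
    echo 'starting_at is earlier than 2026-01-01T00:00:00Z' >&2
    return 1
  fi

  if [ -z "${2:-}" ]; then
    if [ -n "${3:-}" ]; then
      echo 'ending_at is required when bucket_width is set' >&2
      return 1
    fi
    return 0  # The default ending_at is at most 31 days after starting_at.
  fi

  end=$(to_epoch "$2") || return 1
  max_span=$((31 * 86400))  # 31 days, in seconds
  if [ "${3:-}" = 1m ]; then
    max_span=86400          # 24 hours for minute buckets
  fi
  if [ $((end - start)) -gt "$max_span" ]; then
    echo "range exceeds $max_span seconds" >&2
    return 1
  fi
}
```

For example, `check_range 2026-09-01T00:00:00Z 2026-10-02T00:00:00Z 1d` passes because the range is exactly 31 days, while the same range with `1m` fails.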

### Headers

- `"anthropic-version": optional string`

  The version of the Claude API you want to use.

  Read more about [versioning and our version history](https://platform.claude.com/docs/en/api/versioning?sdk=http).

### Returns

- `data: array of BetaAnalyticsCostUsersItem`

  Rows for this page, ranked by `order_by` in the `order` direction. One row per user, or several per user when `group_by[]` or `bucket_width` breaks that user's usage or cost out across rows. Rows split out by `cost_type` or `token_type` (cost endpoint only) stay adjacent and are ranked as one unit.

  - `actor: BetaAnalyticsUserActor`

    The user this row's usage or cost is attributed to. Always a `user_actor`.

    - `BetaAnalyticsUserActor object`

      - `type: "user_actor"`

        Actor type. Always `"user_actor"`.

      - `deleted: boolean`

        True when the account has been deleted, or when the user is no longer a member of the organization or its associated organizations (for example, their membership was removed or they were deprovisioned via your identity provider). `email_address` and `name` follow the rules described on those fields. The `user_id` is still populated for reconciliation.

      - `email_address: string or null`

        The user's email address, including for most users who are no longer members of the organization or its associated organizations. Null when the account has been deleted and for system-minted service accounts, which have no person's mailbox behind them (check `name`). Can also be withheld (null) for a user who is no longer a member.

      - `name: string or null`

        The user's full name. Null when the user has not set a name. Returns `"Deleted User"` when the account itself has been deleted, or when the user is no longer a member of the organization or its associated organizations and the organization has chosen to hide the names of removed users. Otherwise, the name stays populated for removed users unless `email_address` is withheld, in which case the name is also null. Rows for system-minted service accounts show the service name (for example, `"Claude Security"`) or null.

      - `user_id: string`

        Tagged user ID.

  - `amount: string`

    Amount (post-discount, pre-credit) in fractional cents (minor units).

  - `claude_tag_category: BetaAnalyticsClaudeTagCategory or null`

    Claude Tag (Claude in Slack) spend category: `engaged` (a person addressed Claude in a channel or thread), `proactive` (Claude responded without being addressed), `scheduled` (a scheduled routine ran), `monitoring` (Claude watched a channel it was asked to monitor), or `dm` (direct messages with Claude). Populated only when `claude_tag_category` is in `group_by[]`; null for usage that is not Claude Tag. New categories may be added over time.

    - `"dm"`

    - `"engaged"`

    - `"monitoring"`

    - `"proactive"`

    - `"scheduled"`

  - `claude_tag_user_id: string or null`

    Slack user ID (for example `U0123ABCDEF`), not claude.ai user ID, of the member the Claude Tag (Claude in Slack) usage is attributed to. Populated only when `claude_tag_user_id` is in `group_by[]`. Null for usage that is not Claude Tag and for Claude Tag usage that is not attributed to a single user (for example, `monitoring` usage and `proactive` usage that Claude initiated), so per-user rows can sum to less than the Claude Tag total. This dimension cannot be combined with `group_by[]=rbac_group_id` or the `rbac_group_ids[]` filter.

  - `context_window: BetaAnalyticsContextWindow or null`

    Context-window pricing tier of the usage or cost. Null unless `context_window` is in `group_by[]`; it can also be null on grouped rows with no context-window tier, such as code execution.

    - `"0-200k"`

    - `"200k-1M"`

  - `cost_type: BetaAnalyticsCostType or null`

    Cost component this row covers; null when the row carries the combined total.

    - `"code_execution"`

    - `"tokens"`

    - `"web_search"`

  - `currency: string`

    Currency code for the cost amount. Currently always `"USD"`.

    default: USD

  - `ending_at: string or null`

    End of the row's UTC time bucket (exclusive), as an RFC 3339 timestamp; equal to `starting_at` plus one `bucket_width`. Null unless `bucket_width` is set.

    format: date-time

  - `inference_geo: "global" or "us" or null`

    Inference region of the usage or cost. Null unless `inference_geo` is in `group_by[]`; it can also be null on grouped rows where the region is not set (the rows that `inference_geos[]=not_available` matches).

    - `"global"`

    - `"us"`

  - `list_amount: string`

    List-price amount (pre-discount) in fractional cents.

  - `model: string or null`

    Model that produced the usage or cost, as a model name in the form the `models[]` filter accepts (for example, `claude-opus-5-5`). Null unless `model` is in `group_by[]`; it can also be null on grouped rows whose usage or cost is not attributed to a specific model, such as code execution or some flat fees.

  - `product: string or null`

    Product surface that produced the usage or cost. Null unless `product` is in `group_by[]`; it can also be null on grouped rows whose usage cannot be attributed to a known surface. Values include `chat`, `claude_code`, `cowork`, `office_agent`, `claude_in_chrome`, `claude_design`, `claude-tag`, `chat_cowork_unified`, `claude_meetings`, `science`, and `cc_security_autopatch`. Some unattributed usage is reported as `other`.

    `claude-tag` is Claude Tag, the Claude product in Slack.

    `chat_cowork_unified` is Chat and Cowork unified, which puts Cowork's features inside claude.ai chat. Chat and Cowork usage by a member who has it turned on is reported under this value instead of `chat` or `cowork`. It is accepted as a filter only where Chat and Cowork unified is available.

    `claude_meetings` is work that Claude Meetings runs for the organization rather than for a user account. Some of that work is reported under `claude_code` instead, including work from before the organization's reports began to show `claude_meetings`. Other Claude Meetings usage, such as Claude using a member's connectors in a meeting, is reported as the member's own usage and not under `claude_meetings`.

    `science` is Claude Science. Use of the Claude Science plugin in chat and Cowork can be reported under `chat`, `cowork`, or `chat_cowork_unified` instead.

    `cc_security_autopatch` is work that Claude Security runs for the organization.

  - `rbac_group_id: string or null`

    RBAC group (team) the usage is attributed to, as a tagged `rbac_group_...` ID. The activity resources use the same form for this key, so a team has one ID across resources and the value round-trips as an `rbac_group_ids[]` filter value. Populated only when `rbac_group_id` is in `group_by[]`. Attribution uses any-membership semantics: a user in several groups contributes their full usage to each of those groups' rows, so the named-group rows overlap and their sum can exceed the organization total. A null value marks the single unassigned row: users in no group on that (UTC) day. For the true organization total, run the same query without `group_by[]`.

  - `requests: number or null`

    Number of API requests in this row's scope. Null when `group_by[]` includes `cost_type` or `token_type`, because the count has no per-component attribution; read it from the ungrouped response instead. For sandbox and code-execution events, this counts execution spans rather than HTTP requests (these rows surface with `product: null`).

  - `slack_channel_id: string or null`

    Slack channel the usage originated from. Populated only when `slack_channel_id` is in `group_by[]`; null for usage outside Slack, for some Claude Tag usage that has no channel recorded, and for usage recorded before channel attribution was enabled.

  - `speed: "fast" or "standard" or null`

    Inference speed mode of the usage or cost: `fast` or `standard`. Null unless `speed` is in `group_by[]`.

    - `"fast"`

    - `"standard"`

  - `starting_at: string or null`

    Start of the row's UTC time bucket (inclusive), as an RFC 3339 timestamp. Null unless `bucket_width` is set; without `bucket_width`, each row aggregates the whole requested range, with the requested `starting_at` and `ending_at` each rounded down to the hour.

    format: date-time

  - `token_type: BetaAnalyticsTokenType or null`

    Token type when `cost_type` is `tokens`; null otherwise.

    - `"cache_creation.ephemeral_1h_input_tokens"`

    - `"cache_creation.ephemeral_5m_input_tokens"`

    - `"cache_read_input_tokens"`

    - `"output_tokens"`

    - `"uncached_input_tokens"`

- `data_refreshed_at: string or null`

  RFC 3339 timestamp of the export this response was served from. Null when no export yet covers any part of the requested range, in which case `data` is empty. Data beyond this watermark is incomplete; for stable results, set `ending_at` to this value or earlier. Data is typically refreshed every 4 hours. Values can be revised as late events arrive and reconciliation runs, until about 7 days after the end of the calendar month the usage falls in; for example, values for October 1 can change until about November 7.

  format: date-time

- `has_more: boolean`

  Whether another page is available. When true, pass `next_page` as the `page` parameter to fetch it.

- `next_page: string or null`

  Opaque cursor for the next page, or null when `has_more` is false. Pass it as the `page` parameter, keeping the other parameters unchanged. A cursor can expire after the underlying data refreshes; the request then returns HTTP 410 and pagination must restart from the first page.

- `organization_id: string`

  ID of the organization.
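
The `next_page` cursor and the HTTP 410 restart rule can be sketched as a loop that saves each page to a file. The function name, the file layout, and the cap of three restarts are hypothetical choices. The sketch reads the cursor with `jq`.

```bash
# Hypothetical helper: fetch_all_pages STARTING_AT ENDING_AT OUT_DIR
fetch_all_pages() {
  cursor='' n=0 restarts=0
  while :; do
    n=$((n + 1))
    file="$3/page-$n.json"

    # Only the page parameter changes between requests; it is omitted at first.
    code=$(curl -sS -G https://api.anthropic.com/v1/organizations/analytics/user_cost_report \
        -H 'anthropic-version: 2026-10-21' \
        -H "Authorization: Bearer $ANTHROPIC_API_KEY" \
        --data-urlencode "starting_at=$1" \
        --data-urlencode "ending_at=$2" \
        -d 'limit=1000' \
        ${cursor:+--data-urlencode "page=$cursor"} \
        -o "$file" -w '%{http_code}') || return 1

    if [ "$code" = 410 ]; then
      # The cursor expired: discard the saved pages and start over.
      restarts=$((restarts + 1))
      [ "$restarts" -le 3 ] || return 1  # Assumption: arbitrary restart cap.
      rm -f "$3"/page-*.json
      cursor='' n=0
      continue
    fi
    if [ "$code" != 200 ]; then
      echo "request failed with HTTP $code" >&2
      return 1
    fi

    # A null next_page produces no output, so cursor ends up empty.
    cursor=$(jq -r '.next_page // empty' "$file") || return 1
    [ -n "$cursor" ] || return 0
  done
}
```

Discarding earlier pages on a 410 keeps rows from before and after a data refresh out of the same result set.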
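
The any-membership rule for `rbac_group_id` is easy to misread when summing rows. This small sketch models it locally, adding up each group's rows into one line per group; the function name, users, group names, and amounts are all made up for illustration and are not API output.

```bash
# Hypothetical model of any-membership attribution.
# Input lines: USER AMOUNT_IN_CENTS GROUPS (comma-separated, or "-" for none).
sum_by_group() {
  awk '
    {
      total += $2
      if ($3 == "-") {
        rows["null"] += $2  # the unassigned row
      } else {
        n = split($3, groups, ",")
        # Each group receives the full amount, not a share of it.
        for (i = 1; i <= n; i++) rows[groups[i]] += $2
      }
    }
    END {
      for (g in rows) {
        printf "row %s %d\n", g, rows[g]
        sum += rows[g]
      }
      printf "sum_of_rows %d\n", sum
      printf "ungrouped_total %d\n", total
    }
  ' | LC_ALL=C sort
}

# Made-up sample data.
sum_by_group <<'EOF'
user_a 1000 eng,design
user_b 500 eng
user_c 200 -
EOF
```

Here the grouped rows sum to 2700 while the ungrouped total is 1700, because `user_a` is counted in both `eng` and `design`.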

### Example

```bash
curl -G https://api.anthropic.com/v1/organizations/analytics/user_cost_report \
    -H 'anthropic-version: 2026-10-21' \
    -H "Authorization: Bearer $ANTHROPIC_API_KEY" \
    -d 'starting_at=2026-09-01T00:00:00Z'
```
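
A request that combines a filter, grouping, and time buckets might look like the sketch below. The function name is hypothetical, and it assumes that multiple values for an array parameter such as `group_by[]` are sent by repeating the key.

```bash
# Hypothetical helper: daily Claude Code cost per user, split by model and cost component.
# Usage: daily_claude_code_cost STARTING_AT ENDING_AT
# ending_at is required here because bucket_width is set.
# Assumption: array parameters take multiple values by repeating the key.
daily_claude_code_cost() {
  curl -sS -G https://api.anthropic.com/v1/organizations/analytics/user_cost_report \
      -H 'anthropic-version: 2026-10-21' \
      -H "Authorization: Bearer $ANTHROPIC_API_KEY" \
      --data-urlencode "starting_at=$1" \
      --data-urlencode "ending_at=$2" \
      -d 'bucket_width=1d' \
      -d 'products[]=claude_code' \
      -d 'group_by[]=model' \
      -d 'group_by[]=cost_type' \
      -d 'limit=1000'
}
```

With these parameters, each user, day, and model combination counts toward `limit`, the `cost_type` rows do not, and `requests` comes back null.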

#### Response (200)

```json
{
  "data": [
    {
      "actor": {
        "deleted": true,
        "email_address": "jane@example.com",
        "name": "Jane Smith",
        "type": "user_actor",
        "user_id": "user_01AbCdEfGhIjKlMnOpQrSt"
      },
      "amount": "41280.000000",
      "claude_tag_category": "dm",
      "claude_tag_user_id": "U0123ABCDEF",
      "context_window": "0-200k",
      "cost_type": "code_execution",
      "currency": "USD",
      "ending_at": "2019-12-27T18:11:19.117Z",
      "inference_geo": "global",
      "list_amount": "51600.000000",
      "model": "claude-opus-5-5",
      "product": "chat",
      "rbac_group_id": "rbac_group_012rppKaSVsmTo6NqRDXQXNF",
      "requests": 128,
      "slack_channel_id": "C0123ABCDEF",
      "speed": "fast",
      "starting_at": "2019-12-27T18:11:19.117Z",
      "token_type": "cache_creation.ephemeral_1h_input_tokens"
    }
  ],
  "data_refreshed_at": "2019-12-27T18:11:19.117Z",
  "has_more": true,
  "next_page": "next_page",
  "organization_id": "org_013FP9SaFPBg7Kw7fetjn6cF"
}
```
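
`amount` and `list_amount` are strings in fractional cents, so they need dividing by 100 before they are shown as dollars. A minimal sketch with hypothetical function names, using the values from the sample response:

```bash
# Hypothetical helper: fractional cents to USD, rounded to two decimals.
cents_to_usd() {
  LC_ALL=C awk -v cents="$1" 'BEGIN { printf "%.2f\n", cents / 100 }'
}

# Hypothetical helper: discount as a percentage of the list price.
# Usage: discount_pct AMOUNT LIST_AMOUNT
discount_pct() {
  LC_ALL=C awk -v amount="$1" -v list="$2" 'BEGIN {
    if (list + 0 == 0) { print "0.0"; exit }  # avoid dividing by zero
    printf "%.1f\n", (list - amount) / list * 100
  }'
}

cents_to_usd 41280.000000               # prints 412.80
cents_to_usd 51600.000000               # prints 516.00
discount_pct 41280.000000 51600.000000  # prints 20.0
```

When totaling many rows, add the fractional-cent values first and round once at the end. `awk` uses floating-point arithmetic, so prefer a decimal type when reconciling against invoices.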