---
title: User Usage Report
url: https://platform.claude.com/docs/en/api/beta/organization/analytics/user_usage_report
---

# User Usage Report

## Get Per-User Token Usage

**GET** `/v1/organizations/analytics/user_usage_report`

[Legacy] Get per-user token usage across a date range.

Returns usage per user, ranked by the metric chosen in `order_by`; `group_by[]` or `bucket_width` splits a user across several rows. Use this endpoint to see which users consume the most tokens.

Only usage attributed to a user account is included. Usage with no user account, such as Code Review usage and Claude Tag usage in Slack channels, is left out. Claude Tag one-to-one direct messages are included, with product `claude-tag`, only for members who have connected a Claude account. To see all usage by product, call `GET /v1/organizations/analytics/usage_report` with `group_by[]=product`.

Available to organizations on a Claude Enterprise plan. Requires an API key with the `read:analytics` scope.

This endpoint is one of the legacy Claude Enterprise usage and cost reports. For new integrations, use [`GET /v1/organizations/analytics/usage`](https://platform.claude.com/docs/en/api/beta/organization/analytics/usage/list?sdk=http) in the Usage and Cost Analytics API instead. To move an existing integration, see [Migrate from the Claude Enterprise usage and cost reports](https://platform.claude.com/docs/en/manage-claude/usage-cost-analytics-api?sdk=http#migrate-from-enterprise-analytics-reports).
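
As a minimal sketch of the difference between the per-user report and the all-usage report, the functions below issue both requests. The function names are hypothetical, the headers are copied from this page's example request, and it is an assumption that `usage_report` accepts `starting_at` in the same form as this endpoint.

```bash
# Hypothetical helper: GET one analytics report, forwarding extra curl arguments.
analytics_get() {
  report="$1"
  shift
  curl -sS -G "https://api.anthropic.com/v1/organizations/analytics/$report" \
    -H 'anthropic-version: 2026-10-21' \
    -H "Authorization: Bearer $ANTHROPIC_API_KEY" \
    "$@"
}

# Hypothetical wrapper: usage attributed to user accounts only.
usage_by_user() {
  analytics_get user_usage_report --data-urlencode "starting_at=$1"
}

# Hypothetical wrapper: all usage, broken out by product.
# Assumption: usage_report takes starting_at in the same form.
usage_by_product() {
  analytics_get usage_report --data-urlencode "starting_at=$1" -d 'group_by[]=product'
}
```

For the same range, `usage_by_product 2026-09-01T00:00:00Z` can report more tokens than the summed rows of `usage_by_user 2026-09-01T00:00:00Z`, because only the former covers usage with no user account.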

### Query parameters

- `starting_at: string`

  Start of range, inclusive, as a timezone-aware RFC 3339 timestamp. Must be no earlier than 2026-01-01T00:00:00Z and, on the first page, must fall on a UTC day no more than 456 days before the current UTC day.

  format: date-time

- `bucket_width: optional "1d" or "1h" or "1m"`

  Time-bucket granularity. When set, each row's `starting_at` and `ending_at` are populated and one actor may span several rows (one per time bucket with usage). Each of those rows counts toward `limit`, so one page can return multiple rows for the same actor. `ending_at` is required when `bucket_width` is set, and with `bucket_width="1m"` the range may span at most 24 hours. When omitted, each row aggregates the requested range, with `starting_at` and `ending_at` each rounded down to the hour.

  - `"1d"`

  - `"1h"`

  - `"1m"`

- `"claude_tag_categories[]": optional array of BetaAnalyticsClaudeTagCategory`

  Filter to Claude Tag (Claude in Slack) usage in specific spend categories. Usage with no category never matches. Use `group_by[]=claude_tag_category` to break out per-category values.

  maxItems: 100

  - `"dm"`

  - `"engaged"`

  - `"monitoring"`

  - `"proactive"`

  - `"scheduled"`

- `"claude_tag_user_ids[]": optional array of string`

  Filter to Claude Tag (Claude in Slack) usage attributed to specific Slack users, by Slack user ID (for example `U0123ABCDEF`), not claude.ai user ID. Usage that is not Claude Tag, and Claude Tag usage not attributed to a single user, never matches. Use `group_by[]=claude_tag_user_id` to break out per-user values.

  maxItems: 100

- `"context_windows[]": optional array of BetaAnalyticsContextWindow`

  Filter to specific context-window pricing tiers. Use `group_by[]=context_window` to break out per-tier values.

  maxItems: 100

  - `"0-200k"`

  - `"200k-1M"`

- `ending_at: optional string`

  End of range, exclusive. When omitted, defaults to the earlier of now and `starting_at` + 31 days. The range may span at most 31 days. A `starting_at` or `ending_at` in the last second of a minute, such as 23:59:59, counts as the start of the next minute.

  format: date-time

- `exclude_deleted_users: optional boolean`

  If true, omit rows for users who are deleted (`deleted: true`). A page may contain fewer than `limit` rows; use `has_more` and `next_page` to paginate as usual.

  default: false

- `"group_by[]": optional array of "claude_tag_category" or "claude_tag_user_id" or "context_window" or 6 more`

  Break out each actor's row by the given dimensions. Accepts the same values as the bucketed `/usage_report` endpoint. `limit` bounds (actor × time bucket × dimension) rows, so one actor may span several rows when dimensions or `bucket_width` are present.

  maxItems: 100

  - `"claude_tag_category"`

  - `"claude_tag_user_id"`

  - `"context_window"`

  - `"inference_geo"`

  - `"model"`

  - `"product"`

  - `"rbac_group_id"`

  - `"slack_channel_id"`

  - `"speed"`

- `"inference_geos[]": optional array of BetaAnalyticsInferenceGeoFilter`

  Filter to specific inference regions. `not_available` matches rows where the region is unset. Use `group_by[]=inference_geo` to break out per-region values.

  maxItems: 100

  - `"global"`

  - `"not_available"`

  - `"us"`

- `limit: optional number`

  Number of rows per page (1-1000, default 20). One row per actor unless `group_by[]` or `bucket_width` splits an actor across rows. The exception is `cost_type`/`token_type` fan-out rows (cost endpoint only): they do not count toward this limit, so `data` can exceed it.

  default: 20, minimum: 1, maximum: 1000

- `"models[]": optional array of string`

  Models to include. Defaults to all models. Use `group_by[]=model` to break out per-model values.

  maxItems: 100

- `order: optional "asc" or "desc"`

  Sort direction. Defaults to `desc`.

  default: desc

  - `"asc"`

  - `"desc"`

- `order_by: optional "output_tokens" or "requests" or "total_tokens" or "uncached_input_tokens"`

  Metric to rank actors by. Defaults to `total_tokens`.

  default: total_tokens

  - `"output_tokens"`

  - `"requests"`

  - `"total_tokens"`

  - `"uncached_input_tokens"`

- `page: optional string`

  Opaque cursor from a previous response's `next_page` field.

- `"products[]": optional array of BetaAnalyticsProductFilter`

  Product surfaces to include. Defaults to all products. Use `group_by[]=product` to break out per-product values.

  maxItems: 100

  - `"chat"`

  - `"chat_cowork_unified"`

  - `"claude-tag"`

  - `"claude_code"`

  - `"claude_design"`

  - `"claude_in_chrome"`

  - `"claude_meetings"`

  - `"cowork"`

  - `"office_agent"`

  - `"science"`

- `"rbac_group_ids[]": optional array of string`

  Filter to usage attributed to specific RBAC groups. Accepts tagged RBAC group IDs (`rbac_group_...`) or bare group UUIDs. A row matches when the user belonged to any of the listed groups on the (UTC) day the usage occurred; usage with no group attribution never matches.

  maxItems: 100

- `"slack_channel_ids[]": optional array of string`

  Filter to usage originating from specific Slack channels. Use `group_by[]=slack_channel_id` to break out per-channel values.

  maxItems: 100

- `"speeds[]": optional array of "fast" or "standard"`

  Filter to fast or standard inference mode. Use `group_by[]=speed` to break out per-mode values.

  maxItems: 100

  - `"fast"`

  - `"standard"`

- `"user_ids[]": optional array of string`

  Filter to specific users by tagged user ID.

  maxItems: 100
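
The parameters above can be combined as in this minimal sketch, which checks the documented range limits locally and then requests Claude Code usage per user, time bucket, and model. Both function names are hypothetical. The sketch assumes GNU `date`, treats an empty range as invalid (an assumption), and does not model the last-second rounding rule or the earliest allowed `starting_at`.

```bash
# Hypothetical helper: check_range STARTING_AT ENDING_AT BUCKET_WIDTH
# Assumes GNU date for parsing RFC 3339 timestamps.
check_range() {
  span=$(( $(date -u -d "$2" +%s) - $(date -u -d "$1" +%s) ))
  max=$(( 31 * 86400 ))                   # any range: at most 31 days
  if [ "$3" = "1m" ]; then max=86400; fi  # 1m buckets: at most 24 hours
  # Assumption: an empty or reversed range is not a useful request.
  [ "$span" -gt 0 ] && [ "$span" -le "$max" ]
}

# Hypothetical wrapper: one row per user, time bucket, and model.
claude_code_usage_by_model() {
  check_range "$1" "$2" "$3" || { echo 'invalid range' >&2; return 1; }
  curl -sS -G https://api.anthropic.com/v1/organizations/analytics/user_usage_report \
    -H 'anthropic-version: 2026-10-21' \
    -H "Authorization: Bearer $ANTHROPIC_API_KEY" \
    --data-urlencode "starting_at=$1" \
    --data-urlencode "ending_at=$2" \
    -d "bucket_width=$3" \
    -d 'group_by[]=model' \
    -d 'products[]=claude_code' \
    -d 'order_by=output_tokens' \
    -d 'limit=100'
}
```

For example, `claude_code_usage_by_model 2026-09-01T00:00:00Z 2026-09-08T00:00:00Z 1d` requests one week of daily rows. The timestamps go through `--data-urlencode` so that an offset such as `+02:00` keeps its plus sign.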

### Headers

- `"anthropic-version": optional string`

  The version of the Claude API you want to use.

  Read more about [versioning and our version history](https://platform.claude.com/docs/en/api/versioning?sdk=http).

### Returns

- `data: array of BetaAnalyticsUsageUsersItem`

  Rows for this page, ranked by `order_by` in the `order` direction. One row per user, or several per user when `group_by[]` or `bucket_width` breaks that user's usage or cost out across rows. Rows split out by `cost_type` or `token_type` (cost endpoint only) stay adjacent and are ranked as one unit.

  - `actor: BetaAnalyticsUserActor`

    The user this row's usage or cost is attributed to. Always a `user_actor`.

    - `BetaAnalyticsUserActor object`

      - `type: "user_actor"`

        Actor type. Always `"user_actor"`.

      - `deleted: boolean`

        True when the account has been deleted, or when the user is no longer a member of the organization or its associated organizations (for example, their membership was removed or they were deprovisioned via your identity provider). `email_address` and `name` follow the rules described on those fields. The `user_id` is still populated for reconciliation.

      - `email_address: string or null`

        The user's email address, including for most users who are no longer members of the organization or its associated organizations. Null when the account has been deleted and for system-minted service accounts, which have no person's mailbox behind them (check `name`). Can also be withheld (null) for a user who is no longer a member.

      - `name: string or null`

        The user's full name. Null when the user has not set a name. Returns `"Deleted User"` when the account itself has been deleted, or when the user is no longer a member of the organization or its associated organizations and the organization has chosen to hide the names of removed users. Otherwise, the name stays populated for removed users unless `email_address` is withheld, in which case the name is also null. Rows for system-minted service accounts show the service name (for example, `"Claude Security"`) or null.

      - `user_id: string`

        Tagged user ID.

  - `cache_creation: BetaCacheCreation`

    The number of input tokens used for cache creation, split by cache lifetime.

    - `ephemeral_1h_input_tokens: number`

      The number of input tokens used to create the 1-hour cache entry.

      default: 0, minimum: 0

    - `ephemeral_5m_input_tokens: number`

      The number of input tokens used to create the 5-minute cache entry.

      default: 0, minimum: 0

  - `cache_read_input_tokens: number`

    The number of input tokens read from the cache.

  - `claude_tag_category: BetaAnalyticsClaudeTagCategory or null`

    Claude Tag (Claude in Slack) spend category: `engaged` (a person addressed Claude in a channel or thread), `proactive` (Claude responded without being addressed), `scheduled` (a scheduled routine ran), `monitoring` (Claude watched a channel it was asked to monitor), or `dm` (direct messages with Claude). Populated only when `claude_tag_category` is in `group_by[]`; null for usage that is not Claude Tag. New categories may be added over time.

    - `"dm"`

    - `"engaged"`

    - `"monitoring"`

    - `"proactive"`

    - `"scheduled"`

  - `claude_tag_user_id: string or null`

    Slack user ID (for example `U0123ABCDEF`), not a claude.ai user ID, of the member the Claude Tag (Claude in Slack) usage is attributed to. Populated only when `claude_tag_user_id` is in `group_by[]`. Null for usage that is not Claude Tag and for Claude Tag usage that is not attributed to a single user (for example, `monitoring` usage and `proactive` usage that Claude initiated), so per-user rows can sum to less than the Claude Tag total. Cannot be combined with `group_by[]=rbac_group_id` or the `rbac_group_ids[]` filter.

  - `context_window: BetaAnalyticsContextWindow or null`

    Context-window pricing tier of the usage or cost. Null unless `context_window` is in `group_by[]`; it can also be null on grouped rows with no context-window tier, such as code execution.

    - `"0-200k"`

    - `"200k-1M"`

  - `ending_at: string or null`

    End of the row's UTC time bucket (exclusive), as an RFC 3339 timestamp; equal to `starting_at` plus one `bucket_width`. Null unless `bucket_width` is set.

    format: date-time

  - `inference_geo: "global" or "us" or null`

    Inference region of the usage or cost. Null unless `inference_geo` is in `group_by[]`; it can also be null on grouped rows where the region is not set (the rows that `inference_geos[]=not_available` matches).

    - `"global"`

    - `"us"`

  - `model: string or null`

    Model that produced the usage or cost, as a model name in the form the `models[]` filter accepts (for example, `claude-opus-5-5`). Null unless `model` is in `group_by[]`; it can also be null on grouped rows whose usage or cost is not attributed to a specific model, such as code execution or some flat fees.

  - `output_tokens: number`

    The number of output tokens generated.

  - `product: string or null`

    Product surface that produced the usage or cost. Null unless `product` is in `group_by[]`; it can also be null on grouped rows whose usage cannot be attributed to a known surface. Values include `chat`, `claude_code`, `cowork`, `office_agent`, `claude_in_chrome`, `claude_design`, `claude-tag`, `chat_cowork_unified`, `claude_meetings`, and `science`.

    `claude-tag` is Claude Tag, the Claude product in Slack.

    `chat_cowork_unified` is Chat and Cowork unified, which brings Cowork's features inside claude.ai chat. Chat and Cowork usage by a member who has it turned on is reported under this value instead of `chat` or `cowork`. It is accepted as a filter only where Chat and Cowork unified is available.

    `claude_meetings` is work that Claude Meetings runs for the organization rather than for a user account. Some of that work is reported under `claude_code` instead, including work from before the organization's reports began to show `claude_meetings`. Other Claude Meetings usage, such as Claude using a member's connectors in a meeting, is reported as that member's own usage and not under `claude_meetings`.

    `science` is Claude Science. Use of the Claude Science plugin in chat and Cowork can be reported under `chat`, `cowork`, or `chat_cowork_unified` instead.

    `cc_security_autopatch` is work that Claude Security runs for the organization. Some unattributed usage is reported as `other`.

  - `rbac_group_id: string or null`

    RBAC group (team) the usage is attributed to, in the public tagged `rbac_group_...` spelling. The activity resources use the same spelling for this key, so a team has one ID across resources and that ID round-trips as an `rbac_group_ids[]` filter value. Populated only when `rbac_group_id` is in `group_by[]`. Attribution uses any-membership semantics: a user in several groups contributes their full usage to each of those groups' rows, so the named-group rows overlap and their sum can exceed the organization total. A null value marks the single unassigned row: users in no group on that (UTC) day. For the true organization total, run the same query without `group_by[]`.

  - `requests: number or null`

    Number of API requests in this row's scope. For sandbox / code-execution events, this counts execution spans rather than HTTP requests (these rows surface with `product: null`).

  - `server_tool_use: BetaAnalyticsServerToolUse`

    Server-side tool usage metrics.

    - `web_search_requests: number`

      The number of web search requests made.

  - `slack_channel_id: string or null`

    Slack channel the usage originated from. Populated only when `slack_channel_id` is in `group_by[]`; null for usage outside Slack, for some Claude Tag usage that has no channel recorded, and for usage recorded before channel attribution was enabled.

  - `speed: "fast" or "standard" or null`

    Inference speed mode of the usage or cost: `fast` or `standard`. Null unless `speed` is in `group_by[]`.

    - `"fast"`

    - `"standard"`

  - `starting_at: string or null`

    Start of the row's UTC time bucket (inclusive), as an RFC 3339 timestamp. Null unless `bucket_width` is set; without `bucket_width`, each row aggregates the requested range with `starting_at` and `ending_at` each rounded down to the hour.

    format: date-time

  - `total_tokens: number`

    Total token count across all token types. This is the value the default `order_by` (`total_tokens`) sorts on.

  - `uncached_input_tokens: number`

    The number of uncached input tokens processed.

- `data_refreshed_at: string or null`

  RFC 3339 timestamp of the export this response was served from. Null when no export yet covers any part of the requested range, in which case `data` is empty. Data beyond this watermark is incomplete; for stable results, set `ending_at` to this value or earlier.

  Data is typically refreshed every 4 hours. Values can be revised as late events arrive and reconciliation runs, until about 7 days after the end of the calendar month the usage falls in; for example, values for October 1 can change until about November 7.

  format: date-time

- `has_more: boolean`

  Whether another page is available. When true, pass `next_page` as the `page` parameter to fetch it.

- `next_page: string or null`

  Opaque cursor for the next page, or null when `has_more` is false. Pass it as the `page` parameter, keeping the other parameters unchanged. A cursor can expire after the underlying data refreshes; the request then returns HTTP 410 and pagination must restart from the first page.

- `organization_id: string`

  ID of the organization.
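
The `next_page` rules above can be sketched as a loop that saves each page to a file and restarts from the first page on HTTP 410. The function name, the file layout, and the cap of three restarts are hypothetical choices. The `sed` extraction assumes the cursor contains no escaped characters; with `jq` installed, `jq -r '.next_page // empty'` is a sturdier substitute.

```bash
# Hypothetical helper: fetch_all_pages STARTING_AT ENDING_AT OUTPUT_DIR
fetch_all_pages() {
  start="$1" end="$2" dir="$3"
  page='' n=1 restarts=0
  mkdir -p "$dir" || return 1
  while :; do
    out="$dir/page-$n.json"
    # Every parameter except page stays unchanged between requests.
    code=$(curl -sS -G https://api.anthropic.com/v1/organizations/analytics/user_usage_report \
      -H 'anthropic-version: 2026-10-21' \
      -H "Authorization: Bearer $ANTHROPIC_API_KEY" \
      --data-urlencode "starting_at=$start" \
      --data-urlencode "ending_at=$end" \
      ${page:+--data-urlencode "page=$page"} \
      -o "$out" -w '%{http_code}') || return 1

    # Expired cursor: discard saved pages and restart (hypothetical cap of 3 restarts).
    if [ "$code" = 410 ] && [ "$restarts" -lt 3 ]; then
      rm -f "$dir"/page-*.json
      page='' n=1 restarts=$((restarts + 1))
      continue
    fi
    [ "$code" = 200 ] || { echo "HTTP $code" >&2; return 1; }

    # next_page is null on the last page, so the pattern yields an empty string there.
    # Assumption: the cursor contains no escaped characters.
    page=$(sed -n 's/.*"next_page"[[:space:]]*:[[:space:]]*"\([^"]*\)".*/\1/p' "$out")
    [ -n "$page" ] || return 0
    n=$((n + 1))
  done
}
```

A call such as `fetch_all_pages 2026-09-01T00:00:00Z 2026-10-01T00:00:00Z ./usage` writes `page-1.json`, `page-2.json`, and so on. Earlier pages are discarded on restart because a refresh can change values and therefore the ranking.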

### Example

```bash
curl -G https://api.anthropic.com/v1/organizations/analytics/user_usage_report \
    -H 'anthropic-version: 2026-10-21' \
    -H "Authorization: Bearer $ANTHROPIC_API_KEY" \
    -d 'starting_at=2026-09-01T00:00:00Z'
```
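
The request above omits `ending_at`, so it covers at most 31 days. One way to cover a longer period is to split it into consecutive windows and send one request per window. This minimal sketch assumes GNU `date`; `split_range` is a hypothetical helper.

```bash
# Hypothetical helper: print "starting_at ending_at" pairs of at most 31 days each.
# Assumes GNU date for parsing and formatting timestamps.
split_range() {
  cur=$(date -u -d "$1" +%s)
  end=$(date -u -d "$2" +%s)
  while [ "$cur" -lt "$end" ]; do
    next=$((cur + 31 * 86400))
    if [ "$next" -gt "$end" ]; then next=$end; fi  # clip the last window
    echo "$(date -u -d "@$cur" +%Y-%m-%dT%H:%M:%SZ) $(date -u -d "@$next" +%Y-%m-%dT%H:%M:%SZ)"
    cur=$next  # ending_at is exclusive, so adjacent windows do not overlap
  done
}

split_range 2026-07-01T00:00:00Z 2026-09-15T00:00:00Z
# 2026-07-01T00:00:00Z 2026-08-01T00:00:00Z
# 2026-08-01T00:00:00Z 2026-09-01T00:00:00Z
# 2026-09-01T00:00:00Z 2026-09-15T00:00:00Z
```

Each window is ranked separately, so sum the rows by `actor.user_id` across windows before ranking the full period.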

#### Response (200)

```json
{
  "data": [
    {
      "actor": {
        "deleted": true,
        "email_address": "jane@example.com",
        "name": "Jane Smith",
        "type": "user_actor",
        "user_id": "user_01AbCdEfGhIjKlMnOpQrSt"
      },
      "cache_creation": {
        "ephemeral_1h_input_tokens": 0,
        "ephemeral_5m_input_tokens": 0
      },
      "cache_read_input_tokens": 3200000,
      "claude_tag_category": "dm",
      "claude_tag_user_id": "U0123ABCDEF",
      "context_window": "0-200k",
      "ending_at": "2019-12-27T18:11:19.117Z",
      "inference_geo": "global",
      "model": "claude-opus-5-5",
      "output_tokens": 891000,
      "product": "chat",
      "rbac_group_id": "rbac_group_012rppKaSVsmTo6NqRDXQXNF",
      "requests": 128,
      "server_tool_use": {
        "web_search_requests": 10
      },
      "slack_channel_id": "C0123ABCDEF",
      "speed": "fast",
      "starting_at": "2019-12-27T18:11:19.117Z",
      "total_tokens": 5377000,
      "uncached_input_tokens": 1284500
    }
  ],
  "data_refreshed_at": "2019-12-27T18:11:19.117Z",
  "has_more": true,
  "next_page": "next_page",
  "organization_id": "org_013FP9SaFPBg7Kw7fetjn6cF"
}
```
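
As a rough cross-check on a row, the individual token counters can be added up and compared with `total_tokens`, the total token count "across all token types"; `sum_tokens` is a hypothetical helper, and its arguments are taken from the sample row.

```bash
# Hypothetical helper: sum_tokens UNCACHED_INPUT CACHE_READ CACHE_1H CACHE_5M OUTPUT
sum_tokens() {
  echo $(( $1 + $2 + $3 + $4 + $5 ))
}

sum_tokens 1284500 3200000 0 0 891000  # prints 5375500
```

If a row's `total_tokens` differs from this sum, as the sample row's `5377000` does, prefer the reported value, since it is the one the default `order_by` sorts on.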