---
title: Users
url: https://platform.claude.com/docs/en/api/beta/organization/users
---

# Users

## List Users

**GET** `/v1/organizations/users`

List the organization's members.

### Query parameters

- `after_id: optional string`

  ID of the object to use as a cursor for pagination. When provided, returns the page of results immediately after this object.

- `before_id: optional string`

  ID of the object to use as a cursor for pagination. When provided, returns the page of results immediately before this object.

- `email: optional string`

  Filter by user email.

  format: email

- `limit: optional number`

  Number of items to return per page.

  Defaults to `20`. Ranges from `1` to `1000`.

  default: 20, minimum: 1, maximum: 1000

- `"roles[]": optional array of string`

  Return only users whose `role` equals one of the supplied values. Repeat the parameter to supply several values; they are combined with OR.

  Accepted values depend on the organization type: Console and API organizations accept `user`, `developer`, `billing`, `admin`, and `claude_code_user`; Claude Enterprise organizations accept `user`, `owner`, `primary_owner`, `membership_admin`, and `managed`.
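
A minimal sketch of the repeatable `roles[]` filter, sending one query pair per role. The helper name `list_users_by_role` is hypothetical.

```bash
# Hypothetical helper: list users who hold any of the given roles.
# Usage: list_users_by_role ROLE [ROLE...]
list_users_by_role() {
  local args=() role
  for role in "$@"; do
    args+=(--data-urlencode "roles[]=$role")
  done
  # -G appends the data pairs to the URL and sends a GET request.
  curl -sS -G https://api.anthropic.com/v1/organizations/users \
      "${args[@]}" \
      -H 'anthropic-version: 2026-10-21' \
      -H "Authorization: Bearer $ANTHROPIC_API_KEY"
}
```

In a Console or API organization, `list_users_by_role admin developer` would request users whose role is either `admin` or `developer`.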

### Headers

- `"anthropic-version": optional string`

  The version of the Claude API you want to use.

  Read more about [versioning and version history](https://platform.claude.com/docs/en/api/versioning?sdk=http).

### Returns

- `data: array of BetaOrganizationUser`

  - `type: "user"`

    Object type.

    For Users, this is always `"user"`.

    default: user

  - `id: string`

    ID of the User.

  - `added_at: string`

    RFC 3339 datetime string indicating when the User joined the Organization.

    format: date-time

  - `email: string`

    Email of the User.

  - `name: string`

    Name of the User.

  - `role: BetaOrganizationRole`

    Organization role of the User.

    - `"admin"`

    - `"billing"`

    - `"claude_code_user"`

    - `"developer"`

    - `"managed"`

    - `"membership_admin"`

    - `"owner"`

    - `"primary_owner"`

    - `"user"`

- `first_id: string or null`

  First ID in the `data` list. Can be used as the `before_id` for the previous page.

- `has_more: boolean`

  Indicates whether more results exist in the requested page direction.

- `last_id: string or null`

  Last ID in the `data` list. Can be used as the `after_id` for the next page.

### Example

```bash
curl https://api.anthropic.com/v1/organizations/users \
    -H 'anthropic-version: 2026-10-21' \
    -H "Authorization: Bearer $ANTHROPIC_API_KEY"
```

#### Response (200)

```json
{
  "data": [
    {
      "id": "user_01WxYzAbCdEfGhJkMnPqRsTu",
      "added_at": "2024-10-30T23:58:27.427722Z",
      "email": "user@example.com",
      "name": "Jane Doe",
      "role": "admin",
      "type": "user"
    }
  ],
  "first_id": "first_id",
  "has_more": true,
  "last_id": "last_id"
}
```
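
One way to page forward through every member is to pass each response's `last_id` as the next request's `after_id` until `has_more` is `false`. In this sketch the helper name `list_all_users` is hypothetical, and the two cursor fields are read with Bash regular expressions to avoid extra dependencies.

```bash
# Hypothetical helper: print every page of users, one JSON document per page.
list_all_users() {
  local after="" page query
  local more_re='"has_more"[[:space:]]*:[[:space:]]*true'
  local last_re='"last_id"[[:space:]]*:[[:space:]]*"([^"]+)"'
  while :; do
    # Request the largest page size; add the cursor after the first page.
    query=(-d limit=1000)
    if [[ -n $after ]]; then
      query+=(-d "after_id=$after")
    fi
    # --fail makes curl exit non-zero on HTTP errors, which stops the loop.
    page=$(curl -sS --fail -G https://api.anthropic.com/v1/organizations/users \
        "${query[@]}" \
        -H 'anthropic-version: 2026-10-21' \
        -H "Authorization: Bearer $ANTHROPIC_API_KEY") || return 1
    printf '%s\n' "$page"
    # Stop when there are no more results or last_id is null.
    [[ $page =~ $more_re ]] || break
    [[ $page =~ $last_re ]] || break
    after=${BASH_REMATCH[1]}
  done
}
```

Paging backward works the same way with `first_id` and `before_id`. A JSON parser such as `jq` is a sturdier choice than regular expressions for anything beyond these two fields.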

## Get User

**GET** `/v1/organizations/users/{user_id}`

Retrieve a member of the organization by user ID.

### Path parameters

- `user_id: string`

  ID of the User.

### Headers

- `"anthropic-version": optional string`

  The version of the Claude API you want to use.

  Read more about [versioning and version history](https://platform.claude.com/docs/en/api/versioning?sdk=http).

### Returns

- `BetaOrganizationUser object`

  - `type: "user"`

    Object type.

    For Users, this is always `"user"`.

    default: user

  - `id: string`

    ID of the User.

  - `added_at: string`

    RFC 3339 datetime string indicating when the User joined the Organization.

    format: date-time

  - `email: string`

    Email of the User.

  - `name: string`

    Name of the User.

  - `role: BetaOrganizationRole`

    Organization role of the User.

    - `"admin"`

    - `"billing"`

    - `"claude_code_user"`

    - `"developer"`

    - `"managed"`

    - `"membership_admin"`

    - `"owner"`

    - `"primary_owner"`

    - `"user"`

### Example

```bash
curl "https://api.anthropic.com/v1/organizations/users/$USER_ID" \
    -H 'anthropic-version: 2026-10-21' \
    -H "Authorization: Bearer $ANTHROPIC_API_KEY"
```

#### Response (200)

```json
{
  "id": "user_01WxYzAbCdEfGhJkMnPqRsTu",
  "added_at": "2024-10-30T23:58:27.427722Z",
  "email": "user@example.com",
  "name": "Jane Doe",
  "role": "admin",
  "type": "user"
}
```

## Update User

**POST** `/v1/organizations/users/{user_id}`

Update a member's organization role.

### Path parameters

- `user_id: string`

  ID of the User.

### Headers

- `"anthropic-version": optional string`

  The version of the Claude API you want to use.

  Read more about [versioning and version history](https://platform.claude.com/docs/en/api/versioning?sdk=http).

### Body parameters

- `role: "billing" or "claude_code_user" or "developer" or 2 more`

  New role for the User.

  The accepted values depend on the organization type. Console and API organizations accept `user`, `developer`, `billing`, and `claude_code_user`; `admin` cannot be assigned through the API. Claude Enterprise organizations accept `user` and `managed`; changing a User's role to `managed` requires the `write:rbac_groups` scope in addition to `write:members`.

  - `"billing"`

  - `"claude_code_user"`

  - `"developer"`

  - `"managed"`

  - `"user"`
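
The role rules above can be checked locally before a request is sent. In this sketch the helper name `set_user_role` and the labels `console` and `enterprise` are hypothetical; the caller is assumed to know its organization type, and the API still performs its own validation.

```bash
# Hypothetical helper: update a role after a local check of the accepted values.
# Usage: set_user_role ORG_TYPE USER_ID ROLE
# ORG_TYPE is a local label (console or enterprise), not an API parameter.
set_user_role() {
  local org_type=$1 user_id=$2 role=$3
  case "$org_type:$role" in
    # Console and API organizations; admin cannot be assigned through the API.
    console:user | console:developer | console:billing | console:claude_code_user) ;;
    # Claude Enterprise; managed also needs the write:rbac_groups scope.
    enterprise:user | enterprise:managed) ;;
    *)
      echo "role '$role' is not assignable for org type '$org_type'" >&2
      return 2
      ;;
  esac
  # -d makes curl send a POST request with this JSON body.
  curl -sS "https://api.anthropic.com/v1/organizations/users/$user_id" \
      -H 'Content-Type: application/json' \
      -H 'anthropic-version: 2026-10-21' \
      -H "Authorization: Bearer $ANTHROPIC_API_KEY" \
      -d "{\"role\": \"$role\"}"
}
```

For example, `set_user_role console "$USER_ID" developer` sends the update, while `set_user_role console "$USER_ID" admin` stops before making a request.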

### Returns

- `BetaOrganizationUser object`

  - `type: "user"`

    Object type.

    For Users, this is always `"user"`.

    default: user

  - `id: string`

    ID of the User.

  - `added_at: string`

    RFC 3339 datetime string indicating when the User joined the Organization.

    format: date-time

  - `email: string`

    Email of the User.

  - `name: string`

    Name of the User.

  - `role: BetaOrganizationRole`

    Organization role of the User.

    - `"admin"`

    - `"billing"`

    - `"claude_code_user"`

    - `"developer"`

    - `"managed"`

    - `"membership_admin"`

    - `"owner"`

    - `"primary_owner"`

    - `"user"`

### Errors

Any method can also return the general [HTTP errors](https://platform.claude.com/docs/en/api/errors?sdk=http).

Each code below is the value of `error.details.error_code` in the response body.

- `sandbox_egress_restricted` (HTTP status 403)

  The request came from a Claude sandbox with restricted network access, and such sandboxes cannot make this request. Send it from outside the sandbox or from a sandbox with unrestricted network access.

### Example

```bash
curl "https://api.anthropic.com/v1/organizations/users/$USER_ID" \
    -H 'Content-Type: application/json' \
    -H 'anthropic-version: 2026-10-21' \
    -H "Authorization: Bearer $ANTHROPIC_API_KEY" \
    -d '{
          "role": "user"
        }'
```

#### Response (200)

```json
{
  "id": "user_01WxYzAbCdEfGhJkMnPqRsTu",
  "added_at": "2024-10-30T23:58:27.427722Z",
  "email": "user@example.com",
  "name": "Jane Doe",
  "role": "admin",
  "type": "user"
}
```

## Remove User

**DELETE** `/v1/organizations/users/{user_id}`

Remove a member from the organization.

### Path parameters

- `user_id: string`

  ID of the User.

### Headers

- `"anthropic-version": optional string`

  The version of the Claude API you want to use.

  Read more about [versioning and version history](https://platform.claude.com/docs/en/api/versioning?sdk=http).

### Returns

- `type: "user_deleted"`

  Deleted object type.

  For Users, this is always `"user_deleted"`.

  default: user_deleted

- `user_id: string`

  ID of the User.

- `id: string`

  **Deprecated**: Use `user_id` instead; `id` always has the same value.

  ID of the User.

### Errors

Any method can also return the general [HTTP errors](https://platform.claude.com/docs/en/api/errors?sdk=http).

Each code below is the value of `error.details.error_code` in the response body.

- `cannot_remove_last_member` (HTTP status 400)

  The user is the organization's only member. Add another member before removing this one.

- `api_key_requester_unconfirmed` (HTTP status 403)

  The API could not confirm that this request came from your organization, so it refused a change to an API key. The resulting state depends on the operation:

  - If you were updating an API key, the key did not change.

  - If you were archiving a service account, it is archived, but some of its API keys are not.

  - If you were removing a user, they are still a member, but they may be signed out and some of their API keys may be turned off.

  It is safe to send the same request again. If the error continues, contact Anthropic support and include the `request_id` from this response.

- `sandbox_egress_restricted` (HTTP status 403)

  The request came from a Claude sandbox with restricted network access, and such sandboxes cannot make this request. Send it from outside the sandbox or from a sandbox with unrestricted network access.

- `concurrent_membership_change` (HTTP status 409)

  Another change to the organization's members is in progress. Retry the request once it completes.
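
Two of these codes, `concurrent_membership_change` and `api_key_requester_unconfirmed`, can be retried. A minimal sketch follows; the helper name `remove_user`, the limit of five attempts, and the exponential backoff are assumptions chosen for illustration.

```bash
# Hypothetical helper: remove a user, retrying only the retryable error codes.
remove_user() {
  local user_id=$1 attempt response http_status body code
  local code_re='"error_code"[[:space:]]*:[[:space:]]*"([^"]+)"'
  for attempt in 1 2 3 4 5; do # assumed retry limit
    # -w appends the HTTP status on its own line after the response body.
    response=$(curl -sS -w '\n%{http_code}' -X DELETE \
        "https://api.anthropic.com/v1/organizations/users/$user_id" \
        -H 'anthropic-version: 2026-10-21' \
        -H "Authorization: Bearer $ANTHROPIC_API_KEY") || return 1
    http_status=${response##*$'\n'}
    body=${response%$'\n'*}
    if [[ $http_status == 200 ]]; then
      printf '%s\n' "$body"
      return 0
    fi
    # Read error.details.error_code, if present.
    code=""
    if [[ $body =~ $code_re ]]; then
      code=${BASH_REMATCH[1]}
    fi
    case $code in
      concurrent_membership_change | api_key_requester_unconfirmed) ;;
      *) break ;; # any other error is not retried
    esac
    if ((attempt < 5)); then
      sleep $((2 ** attempt)) # assumed backoff: 2, 4, 8, 16 seconds
    fi
  done
  printf '%s\n' "$body" >&2
  return 1
}
```

The sketch branches on `error_code` rather than on the HTTP status because `403` covers both a retryable code and `sandbox_egress_restricted`, which a retry from the same sandbox would not fix.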

### Example

```bash
curl "https://api.anthropic.com/v1/organizations/users/$USER_ID" \
    -X DELETE \
    -H 'anthropic-version: 2026-10-21' \
    -H "Authorization: Bearer $ANTHROPIC_API_KEY"
```

#### Response (200)

```json
{
  "id": "user_01WxYzAbCdEfGhJkMnPqRsTu",
  "type": "user_deleted",
  "user_id": "user_01WxYzAbCdEfGhJkMnPqRsTu"
}
```

## Sign Out User

**POST** `/v1/organizations/users/{user_id}/sign_out`

Sign a member out of Claude everywhere without removing them from the organization. This ends their sign-in sessions and removes their trusted devices wherever they use Claude, including in other organizations and on individual plans. It also ends the OAuth tokens issued to them for this organization, so apps such as Claude Code must sign in again.

A token almost always stops working immediately, but it can take up to an hour. The member keeps their role and can sign in again right away. To keep them out, remove them from the organization or, if your organization uses single sign-on, block them in your identity provider.

Signing out does not end the member's API keys, OAuth tokens that were not issued for this organization, or Claude Code cloud sessions and routines.

You cannot sign out the organization's primary owner or the person your API key or token acts for. A request to sign out another owner, a member with owner permissions, or a membership admin may also be refused. A refused request returns a `400` or `403` error that says why. If the request returns `503`, send it again to finish the sign-out; anything already ended stays ended.

Sign-out is in beta for Claude Enterprise organizations. Every request must include the beta header `anthropic-beta: admin-user-sign-out-2026-10-08`; a request without it returns `400`. In an organization where the beta is not enabled, a request returns `400` with `error_code` `organization_not_enrolled_in_beta`. In a Claude Enterprise organization, an API key needs the `write:members` scope; a request from a key without it returns `403`.
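
A minimal sketch of these rules: send the beta header, resend on `503`, and treat any other error as final. The helper name `sign_out_user`, the limit of three attempts, and the five-second pause are assumptions.

```bash
# Hypothetical helper: sign a member out, resending only on HTTP 503.
sign_out_user() {
  local user_id=$1 attempt response http_status body
  for attempt in 1 2 3; do # assumed retry limit
    # -w appends the HTTP status on its own line after the response body.
    response=$(curl -sS -w '\n%{http_code}' -X POST \
        "https://api.anthropic.com/v1/organizations/users/$user_id/sign_out" \
        -H 'Content-Length: 0' \
        -H 'anthropic-version: 2026-10-21' \
        -H 'anthropic-beta: admin-user-sign-out-2026-10-08' \
        -H "Authorization: Bearer $ANTHROPIC_API_KEY") || return 1
    http_status=${response##*$'\n'}
    body=${response%$'\n'*}
    if [[ $http_status == 200 ]]; then
      printf '%s\n' "$body"
      return 0
    fi
    # A 400 or 403 refusal is final, so only 503 is resent.
    [[ $http_status == 503 ]] || break
    if ((attempt < 3)); then
      sleep 5 # assumed pause between attempts
    fi
  done
  printf '%s\n' "$body" >&2
  return 1
}
```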

### Path parameters

- `user_id: string`

  ID of the User.

### Headers

- `"anthropic-version": optional string`

  The version of the Claude API you want to use.

  Read more about [versioning and version history](https://platform.claude.com/docs/en/api/versioning?sdk=http).

- `"anthropic-beta": array of AnthropicBeta`

  This endpoint is in beta: requests must send `admin-user-sign-out-2026-10-08` in this header.

  - `string`

  - `"computer-use-2024-10-22"`

  - `"computer-use-2025-01-24"`

  - `"output-128k-2025-02-19"`

  - `"mcp-client-2025-04-04"`

  - `"mcp-client-2025-11-20"`

  - `"dev-full-thinking-2025-05-14"`

  - `"interleaved-thinking-2025-05-14"`

  - `"code-execution-2025-05-22"`

  - `"context-1m-2025-08-07"`

  - `"context-management-2025-06-27"`

  - `"model-context-window-exceeded-2025-08-26"`

  - `"fast-mode-2026-02-01"`

  - `"output-300k-2026-03-24"`

  - `"user-profiles-2026-03-24"`

  - `"user-profiles-2026-08-18"`

  - `"user-profiles-2026-09-04"`

  - `"advisor-tool-2026-03-01"`

  - `"managed-agents-2026-04-01"`

  - `"dreaming-2026-04-21"`

  - `"thinking-token-count-2026-05-13"`

  - `"server-side-fallback-2026-06-01"`

  - `"server-side-fallback-2026-07-01"`

  - `"fallback-credit-2026-06-01"`

  - `"fallback-credit-2026-07-01"`

  - `"agent-memory-2026-07-22"`

  - `"mid-conversation-tool-changes-2026-07-01"`

  - `"compact-2026-01-12"`

  - `"computer-use-2025-11-24"`

  - `"mcp-tunnels-2026-06-22"`

  - `"structured-outputs-2025-11-13"`

  - `"task-budgets-2026-03-13"`

  - `"thinking-display-updates-2026-08-18"`

  - `"mid-conversation-output-config-2026-07-01"`

  - `"thinking-binding-controls-2026-08-01"`

  - `"mid-conversation-system-clear-at-2026-08-21"`

  - `"compact-2026-09-04"`

  - `"inline-tools-2026-09-15"`

  - `"mcp-client-2026-09-15"`

  - `"ce-plugins-2026-09-01"`

  - `"spend-limit-reads-2026-09-26"`

  - `"telemetry-destinations-2026-08-11"`

  - `"webhooks-2026-10-07"`

  - `"admin-user-sign-out-2026-10-08"`

  - `"message-threads-2026-08-12"`

  - `"analytics-usage-cost-2026-08-24"`

  - `"experimental-claude-tag-2026-10-21"`

  - `"admin-ip-allowlist-2026-10-22"`

  - `"ce-claude-code-managed-settings-2026-10-06"`

  - `"ce-connectors-2026-09-16"`

  - `"ce-project-tags-2026-10-09"`

  - `"efs-2026-10-01"`

  - `"google-managed-data-controls-2026-09-01"`

  - `"mcp-client-2026-11-21"`

  - `"platform-efs-attestation-2026-11-05"`

  - `"resumption-2026-10-08"`

  - `"thinking-display-titles-2026-12-01"`

  - `"user-profiles-billing-2026-10-01"`

### Returns

- `BetaOrganizationUser object`

  - `type: "user"`

    Object type.

    For Users, this is always `"user"`.

    default: user

  - `id: string`

    ID of the User.

  - `added_at: string`

    RFC 3339 datetime string indicating when the User joined the Organization.

    format: date-time

  - `email: string`

    Email of the User.

  - `name: string`

    Name of the User.

  - `role: BetaOrganizationRole`

    Organization role of the User.

    - `"admin"`

    - `"billing"`

    - `"claude_code_user"`

    - `"developer"`

    - `"managed"`

    - `"membership_admin"`

    - `"owner"`

    - `"primary_owner"`

    - `"user"`

### Errors

Any method can also return the general [HTTP errors](https://platform.claude.com/docs/en/api/errors?sdk=http).

Each code below is the value of `error.details.error_code` in the response body.

- `cannot_sign_out_primary_owner` (HTTP status 400)

  The member is the organization's primary owner, whom no API key or token can sign out.

- `cannot_sign_out_self` (HTTP status 400)

  The member is the user the API key or token belongs to.

- `organization_not_enrolled_in_beta` (HTTP status 400)

  The beta that the endpoint requires is not enabled for the organization. The message names the beta value.

- `cannot_sign_out_managed_member` (HTTP status 403)

  The member has the `managed` role, and this API key or token cannot sign them out. The error message says which keys and tokens can.

- `cannot_sign_out_membership_admin` (HTTP status 403)

  The member is a membership admin, and the person the API key or token belongs to is not allowed to sign out membership admins.

- `cannot_sign_out_owner` (HTTP status 403)

  The member is an owner or has owner permissions, and this API key or token cannot sign them out. In a Claude Enterprise organization, an API key with the `write:members` scope can.

- `cannot_sign_out_privileged_member` (HTTP status 403)

  This OAuth token cannot sign out a membership admin or a member whose roles grant owner, user management, or identity and access management permissions.

- `sandbox_egress_restricted` (HTTP status 403)

  The request came from a Claude sandbox with restricted network access, and such sandboxes cannot make this request. Send it from outside the sandbox or from a sandbox with unrestricted network access.
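
Because several codes share the same HTTP status, a client can branch on `error.details.error_code` instead. In this sketch the helper name `explain_sign_out_error` and the printed hints are hypothetical, and the body is assumed to contain at most one `error_code` field.

```bash
# Hypothetical helper: print a short hint for a refused sign-out request.
# Usage: explain_sign_out_error RESPONSE_BODY
explain_sign_out_error() {
  local body=$1 code=""
  # Assumption: the first error_code field is error.details.error_code.
  local code_re='"error_code"[[:space:]]*:[[:space:]]*"([^"]+)"'
  if [[ $body =~ $code_re ]]; then
    code=${BASH_REMATCH[1]}
  fi
  case $code in
    cannot_sign_out_primary_owner)
      echo "No API key or token can sign out the primary owner." ;;
    cannot_sign_out_self)
      echo "The target is the user this key or token belongs to." ;;
    organization_not_enrolled_in_beta)
      echo "The required beta is not enabled for this organization." ;;
    cannot_sign_out_owner)
      echo "In Claude Enterprise, use an API key with write:members." ;;
    cannot_sign_out_managed_member | cannot_sign_out_membership_admin | \
        cannot_sign_out_privileged_member)
      echo "This key or token is not allowed to sign out this member." ;;
    sandbox_egress_restricted)
      echo "Resend from outside the restricted sandbox." ;;
    *)
      # No endpoint-specific code: fall back to the general HTTP errors.
      echo "Unrecognized error; see the general HTTP errors." ;;
  esac
}
```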

### Example

```bash
curl "https://api.anthropic.com/v1/organizations/users/$USER_ID/sign_out" \
    -X POST \
    -H 'Content-Length: 0' \
    -H 'anthropic-version: 2026-10-21' \
    -H 'anthropic-beta: admin-user-sign-out-2026-10-08' \
    -H "Authorization: Bearer $ANTHROPIC_API_KEY"
```

#### Response (200)

```json
{
  "id": "user_01WxYzAbCdEfGhJkMnPqRsTu",
  "added_at": "2024-10-30T23:58:27.427722Z",
  "email": "user@example.com",
  "name": "Jane Doe",
  "role": "admin",
  "type": "user"
}
```

## Domain types

### Beta Cannot Sign Out Managed Member Error Details

- `BetaCannotSignOutManagedMemberErrorDetails object`

  - `error_code: "cannot_sign_out_managed_member"`

### Beta Cannot Sign Out Membership Admin Error Details

- `BetaCannotSignOutMembershipAdminErrorDetails object`

  - `error_code: "cannot_sign_out_membership_admin"`

### Beta Cannot Sign Out Owner Error Details

- `BetaCannotSignOutOwnerErrorDetails object`

  - `error_code: "cannot_sign_out_owner"`

### Beta Cannot Sign Out Primary Owner Error Details

- `BetaCannotSignOutPrimaryOwnerErrorDetails object`

  - `error_code: "cannot_sign_out_primary_owner"`

### Beta Cannot Sign Out Privileged Member Error Details

- `BetaCannotSignOutPrivilegedMemberErrorDetails object`

  - `error_code: "cannot_sign_out_privileged_member"`

### Beta Cannot Sign Out Self Error Details

- `BetaCannotSignOutSelfErrorDetails object`

  - `error_code: "cannot_sign_out_self"`

### Beta Organization User

- `BetaOrganizationUser object`

  - `type: "user"`

    Object type.

    For Users, this is always `"user"`.

    default: user

  - `id: string`

    ID of the User.

  - `added_at: string`

    RFC 3339 datetime string indicating when the User joined the Organization.

    format: date-time

  - `email: string`

    Email of the User.

  - `name: string`

    Name of the User.

  - `role: BetaOrganizationRole`

    Organization role of the User.

    - `"admin"`

    - `"billing"`

    - `"claude_code_user"`

    - `"developer"`

    - `"managed"`

    - `"membership_admin"`

    - `"owner"`

    - `"primary_owner"`

    - `"user"`

### User Remove Response

- `UserRemoveResponse object`

  - `type: "user_deleted"`

    Deleted object type.

    For Users, this is always `"user_deleted"`.

    default: user_deleted

  - `user_id: string`

    ID of the User.

  - `id: string`

    **Deprecated**: Use `user_id` instead; `id` always has the same value.

    ID of the User.

## Errors

### cannot_sign_out_primary_owner

HTTP status 400

- `error_code: "cannot_sign_out_primary_owner"`

  The member is the organization's primary owner, whom no API key or token can sign out.

  - `details: BetaCannotSignOutPrimaryOwnerErrorDetails`

    - `error_code: "cannot_sign_out_primary_owner"`

### cannot_sign_out_self

HTTP status 400

- `error_code: "cannot_sign_out_self"`

  The member is the user the API key or token belongs to.

  - `details: BetaCannotSignOutSelfErrorDetails`

    - `error_code: "cannot_sign_out_self"`

### cannot_sign_out_managed_member

HTTP status 403

- `error_code: "cannot_sign_out_managed_member"`

  The member has the `managed` role, and this API key or token cannot sign them out. The error message says which keys and tokens can.

  - `details: BetaCannotSignOutManagedMemberErrorDetails`

    - `error_code: "cannot_sign_out_managed_member"`

### cannot_sign_out_membership_admin

HTTP status 403

- `error_code: "cannot_sign_out_membership_admin"`

  The member is a membership admin, and the person the API key or token belongs to is not allowed to sign out membership admins.

  - `details: BetaCannotSignOutMembershipAdminErrorDetails`

    - `error_code: "cannot_sign_out_membership_admin"`

### cannot_sign_out_owner

HTTP status 403

- `error_code: "cannot_sign_out_owner"`

  The member is an owner or has owner permissions, and this API key or token cannot sign them out. In a Claude Enterprise organization, an API key with the `write:members` scope can.

  - `details: BetaCannotSignOutOwnerErrorDetails`

    - `error_code: "cannot_sign_out_owner"`

### cannot_sign_out_privileged_member

HTTP status 403

- `error_code: "cannot_sign_out_privileged_member"`

  This OAuth token cannot sign out a membership admin or a member whose roles grant owner, user management, or identity and access management permissions.

  - `details: BetaCannotSignOutPrivilegedMemberErrorDetails`

    - `error_code: "cannot_sign_out_privileged_member"`