---
title: Users
url: https://platform.claude.com/docs/en/api/beta/organization/analytics/users
---

# Users

## List User Activity

**GET** `/v1/organizations/analytics/users`

Get per-user activity for a single day or a date range, with cursor-based pagination.

Returns activity metrics for each user in the organization, sorted by email
address unless `order_by` is set. Use `group_by[]` for per-RBAC-group
aggregates, or `filter[]` to scope results to specific members, groups, or a
chat project. Available to organizations on a Claude Enterprise plan. Requires
an API key with the `read:analytics` scope.
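
As a minimal sketch, the per-member, grouped, and filtered forms differ only in their query parameters, so one wrapper can cover all three. The function name `list_user_activity` is hypothetical, the URL and headers are copied from this page's example request, and `ANTHROPIC_API_KEY` is assumed to hold a key with the required scope.

```bash
# Hypothetical helper: call the endpoint with any number of name=value query parameters.
# Assumes ANTHROPIC_API_KEY holds a key with the read:analytics scope.
list_user_activity() {
  # Replace each argument with a "--data-urlencode <argument>" pair.
  for param in "$@"; do
    set -- "$@" --data-urlencode "$param"
    shift
  done

  # -G sends the encoded pairs as a query string on a GET request.
  curl -sS -G https://api.anthropic.com/v1/organizations/analytics/users \
    -H 'anthropic-version: 2026-10-21' \
    -H "Authorization: Bearer $ANTHROPIC_API_KEY" \
    "$@"
}
```

For example, `list_user_activity date=2026-03-02` asks for one row per member, and adding `'group_by[]=rbac_group_id'` asks for one row per RBAC group instead. Quote arguments that contain `[]` so the shell does not treat them as glob patterns.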

### Query parameters

- `date: optional string`

  UTC date in YYYY-MM-DD format. The day to get user activity for. Data is typically available with a 1-day lag (varies by query; the error for a too-recent date names the latest available day) and may be revised by a few percent over the following days. No earlier than 2026-01-01.

  format: date

- `ending_date: optional string`

  UTC date in YYYY-MM-DD format. End of the date range (exclusive); only valid with `starting_date`, and at most 366 days after it. Data is typically available with a 1-day lag (varies by query; the error for a too-recent date names the latest available day), so this can be at most today. When omitted, it defaults to today; that default is resolved once, when the first page is served, and reused for the rest of the pagination sequence.

  format: date

- `"filter[]": optional array of string`

  Filters as `dimension:value`, e.g. `filter[]=rbac_group_id:{id}`. Repeat the parameter to combine filters: values within one dimension are combined with OR, and different dimensions are combined with AND. An unsupported dimension returns 400. At most 100 entries. Supported dimensions on this endpoint:

  - `project_id` takes a tagged project id (`claude_proj_...`).
  - `rbac_group_id` takes the tagged id (`rbac_group_...`, as emitted in responses and by the spend-limits API) or a bare group UUID. It matches users who held the group at any point during each covered UTC day (time-of-usage attribution).
  - `user_id` takes a tagged user id (`user_...`), as emitted in responses.

  A `project_id` filter limits each member's row to their claude.ai chat activity in that project and cannot be combined with `group_by[]` or an `rbac_group_id` filter. On these rows, every count in `chat_cowork_unified_metrics.sessions` is 0, because sessions are not measured per project. On any day a member sent a chat message in Chat and Cowork unified, all of that member's project activity for the day is counted in `chat_cowork_unified_metrics.chat` instead of `chat_metrics`.

  maxItems: 100

- `"group_by[]": optional array of BetaAnalyticsUserGroupBy`

  Dimensions to break results out by (e.g. `group_by[]=rbac_group_id`). Supported on this endpoint: `rbac_group_id`; an unsupported dimension returns 400. At most 100 entries. Rows are already per-member, so the one supported grouping aggregates them per RBAC group instead. Grouped rows carry the requested dimension values as additional fields and paginate like ungrouped responses via `next_page`.

  `rbac_group_id` attributes a user to every group they held at any point during each covered UTC day. A user can therefore appear in several grouped rows, so the rows are not an exclusive partition and can sum above org-level totals.

  maxItems: 100

- `limit: optional number`

  Number of results per page (1-1000, default 100).

  minimum: 1, maximum: 1000

- `order: optional BetaAnalyticsOrder`

  Sort direction: `asc` or `desc`. Applies to `order_by`, or to the endpoint's default sort field when `order_by` is omitted. Defaults to `asc` for the default sort field and to `desc` when `order_by` names a metric (a top-N ranking).

  - `"asc"`

  - `"desc"`

- `order_by: optional string`

  Sort field. The default is `email_address`. An unsupported value returns 400. Supported on this endpoint:

  - `email_address`
  - `chat_cowork_unified_metrics.chat.message_count`
  - `chat_cowork_unified_metrics.sessions.action_count`
  - `chat_cowork_unified_metrics.sessions.artifacts_created_count`
  - `chat_cowork_unified_metrics.sessions.file_edit_count`
  - `chat_cowork_unified_metrics.sessions.message_count`
  - `chat_metrics.distinct_skills_used_count`
  - `chat_metrics.message_count`
  - `claude_code_metrics.core_metrics.artifacts_created_count`
  - `claude_code_metrics.core_metrics.commit_count`
  - `claude_code_metrics.core_metrics.distinct_session_count`
  - `claude_code_metrics.core_metrics.lines_of_code.added_count`
  - `claude_code_metrics.core_metrics.lines_of_code.removed_count`
  - `claude_code_metrics.core_metrics.pull_request_count`
  - `cowork_metrics.action_count`
  - `cowork_metrics.artifacts_created_count`
  - `cowork_metrics.distinct_connectors_used_count`
  - `cowork_metrics.distinct_plugins_used_count`
  - `cowork_metrics.distinct_session_count`
  - `cowork_metrics.file_edit_count`
  - `cowork_metrics.message_count`
  - `design_metrics.distinct_projects_used_count`
  - `design_metrics.distinct_session_count`
  - `design_metrics.message_count`
  - `last_activity_date`
  - `office_metrics.excel.distinct_session_count`
  - `office_metrics.excel.message_count`
  - `office_metrics.outlook.distinct_session_count`
  - `office_metrics.outlook.message_count`
  - `office_metrics.powerpoint.distinct_session_count`
  - `office_metrics.powerpoint.message_count`
  - `office_metrics.word.distinct_session_count`
  - `office_metrics.word.message_count`
  - `web_search_count`

  If the request also has `group_by[]`, sending `email_address`, or sending `order` without `order_by`, returns 400. `last_activity_date` can be used only with `starting_date`. The `chat_cowork_unified_metrics` values can be used only where Chat and Cowork unified is available. With a `project_id` filter, the only metrics supported are `chat_metrics.message_count`, `chat_cowork_unified_metrics.chat.message_count`, and `last_activity_date`.

- `page: optional string`

  Opaque cursor from a previous response's `next_page` field.

- `starting_date: optional string`

  UTC date in YYYY-MM-DD format. Start of a date range (inclusive). Use either `date` or `starting_date`, not both. No earlier than 2026-01-01. Data is typically available with a 1-day lag (varies by query; the error for a too-recent date names the latest available day) and may be revised by a few percent over the following days.

  Enables rollup mode: one row per entity, aggregated over the whole range. Additive counters are summed across days. A distinct count is never summed where summing could double-count. Instead, its range value is recomputed exactly over the window, approximated (typical error under 2%), or null. Creation-event counts are the exception: their per-day values cannot overlap, so their per-day sum is itself exact. Each field's description says which rule applies.

  format: date
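
The parameters above can be combined into a top-N ranking over a date range. This is a minimal sketch, assuming `ANTHROPIC_API_KEY` holds a suitable key; the function name `top_committers` and its argument order are hypothetical. It repeats `filter[]` once per group, so members of any listed group match.

```bash
# Hypothetical helper: top_committers START END N [GROUP_ID...]
# Assumes ANTHROPIC_API_KEY holds a key with the read:analytics scope.
top_committers() {
  local start="$1" end="$2" n="$3"
  shift 3

  # Repeating filter[] for the same dimension means OR across the groups.
  for group in "$@"; do
    set -- "$@" --data-urlencode "filter[]=rbac_group_id:$group"
    shift
  done

  # order is omitted: it defaults to desc when order_by names a metric.
  curl -sS -G https://api.anthropic.com/v1/organizations/analytics/users \
    -H 'anthropic-version: 2026-10-21' \
    -H "Authorization: Bearer $ANTHROPIC_API_KEY" \
    --data-urlencode "starting_date=$start" \
    --data-urlencode "ending_date=$end" \
    --data-urlencode 'order_by=claude_code_metrics.core_metrics.commit_count' \
    --data-urlencode "limit=$n" \
    "$@"
}
```

Because `ending_date` is exclusive, `top_committers 2026-03-01 2026-04-01 10` covers all of March and requests the ten members with the most commits in that window.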

### Headers

- `"anthropic-version": optional string`

  The version of the Claude API you want to use.

  Read more about [versioning and our version history](https://platform.claude.com/docs/en/api/versioning?sdk=http).

### Returns

- `data: array of BetaAnalyticsUserActivity`

  - `chat_metrics: BetaAnalyticsChatMetrics`

    Claude.ai activity metrics for a single user on a given day.

    - `connectors_used_count: number`

      Number of MCP connector invocations.

    - `distinct_artifacts_created_count: number`

      Number of distinct artifacts created. Exact in date-range mode: a creation belongs to exactly one day, so the per-day counts never overlap and their sum over the window is the exact count of distinct creations in it.

    - `distinct_connectors_used_count: number or null`

      Distinct claude.ai connectors this user used. Excludes calls whose connector could not be identified and all calls from organizations with zero data retention. Approximate (typical error <2%) in date-range mode. Null on aggregated rows where a distinct count cannot be computed.

    - `distinct_conversation_count: number or null`

      Number of distinct conversations the user participated in. Approximate (typical error <2%) in date-range mode. Null on aggregated rows where a distinct count cannot be computed.

    - `distinct_files_uploaded_count: number or null`

      Number of distinct files linked to the user. This includes files they upload and images Claude's tools return while it works, but usually not files Claude delivers to them in Chat. An image or PDF uploaded to a chat while code execution and file creation is on often counts as two files. Long text pasted into Chat usually counts as one file. Approximate (typical error <2%) in date-range mode. Null on aggregated rows where a distinct count cannot be computed.

    - `distinct_projects_created_count: number`

      Number of distinct projects created. Exact in date-range mode: a creation belongs to exactly one day, so the per-day counts never overlap and their sum over the window is the exact count of distinct creations in it.

    - `distinct_projects_used_count: number or null`

      Number of distinct projects used. Approximate (typical error <2%) in date-range mode. Null on aggregated rows where a distinct count cannot be computed.

    - `distinct_shared_artifacts_viewed_count: number or null`

      Number of distinct shared artifacts the user viewed. Approximate (typical error <2%) in date-range mode. Null on aggregated rows where a distinct count cannot be computed.

    - `distinct_skills_used_count: number or null`

      Number of distinct skills used. Approximate (typical error <2%) in date-range mode. Null on aggregated rows where a distinct count cannot be computed.

    - `message_count: number`

      Number of messages sent

    - `shared_conversations_viewed_count: number`

      Number of times the user opened a shared conversation in a project

    - `thinking_message_count: number`

      Number of messages that used extended thinking

  - `claude_apps_tagged_request_count: number or null`

    Number of the user's requests to Claude models that ran under a tag, across all products. A request in a project counts if the project has a tag. Any other request counts if its chat or session has one. A recent day's count can still grow. Null if tags aren't available to the organization, the date range is over 31 days, rows are grouped, the request filters by `rbac_group_id` or `project_id`, or the counts can't be read.

  - `claude_code_metrics: BetaAnalyticsClaudeCodeMetrics`

    Claude Code activity metrics for a single user on a given day.

    - `core_metrics: BetaAnalyticsCoreCodeMetrics`

      Core Claude Code activity metrics for a single user on a given day.

      - `artifacts_created_count: number`

        Number of artifacts created in Claude Code sessions: an artifact counts once, on the day a session first saves it. Counted from 2026-08-17; 0 on earlier days. Exact in date-range mode: a creation belongs to exactly one day, so the per-day counts never overlap and their sum over the window is the exact count of distinct creations in it.

      - `commit_count: number`

        Number of commits made via Claude Code

      - `distinct_session_count: number or null`

        Number of distinct Claude Code sessions. On aggregated rows and in date-range mode, this is the sum of the per-day distinct counts. A session almost never crosses a UTC day boundary, so in practice the sum is the true distinct count.

      - `lines_of_code: BetaAnalyticsLinesOfCode`

        Lines of code added and removed via Claude Code.

        - `added_count: number`

          Lines of code added

        - `removed_count: number`

          Lines of code removed

      - `pull_request_count: number`

        Number of pull requests created via Claude Code

    - `tool_actions: BetaAnalyticsToolActions`

      Per-tool accepted/rejected counts for Claude Code file modification tools.

      - `edit_tool: BetaAnalyticsToolActionCounts`

        Accepted/rejected counts for a single Claude Code tool type.

        - `accepted_count: number`

          Number of tool proposals accepted

        - `rejected_count: number`

          Number of tool proposals rejected

      - `multi_edit_tool: BetaAnalyticsToolActionCounts`

        Accepted/rejected counts for a single Claude Code tool type.

      - `notebook_edit_tool: BetaAnalyticsToolActionCounts`

        Accepted/rejected counts for a single Claude Code tool type.

      - `write_tool: BetaAnalyticsToolActionCounts`

        Accepted/rejected counts for a single Claude Code tool type.

  - `connector_file_download_count: number or null`

    Number of completed connector file downloads by the user, into any product. File content that a connector takes or returns inside a tool call does not count, which excludes the Google Drive, Gmail and Microsoft 365 connectors. A transfer on a day when the user had no other activity is not reported. Null if the organization has a customer-managed encryption key, the row is filtered by project, no covered day was measured, or the value cannot be read for the request. Counted from 2026-12-14; a date range that starts earlier covers only the days since.

  - `connector_file_upload_count: number or null`

    Number of completed connector file uploads by the user, from any product. File content that a connector takes or returns inside a tool call does not count, which excludes the Google Drive, Gmail and Microsoft 365 connectors. A transfer on a day when the user had no other activity is not reported. Null if the organization has a customer-managed encryption key, the row is filtered by project, no covered day was measured, or the value cannot be read for the request. Counted from 2026-12-14; a date range that starts earlier covers only the days since.

  - `cowork_metrics: BetaAnalyticsCoworkMetrics`

    Cowork activity metrics for a single user on a given day.

    - `action_count: number`

      Number of tool actions completed in Cowork sessions

    - `artifacts_created_count: number`

      Number of artifacts created in Cowork sessions: an artifact counts once, on the day a session first saves it. Counted from 2026-08-17; 0 on earlier days. Exact in date-range mode: a creation belongs to exactly one day, so the per-day counts never overlap and their sum over the window is the exact count of distinct creations in it.

    - `connectors_used_count: number`

      Total number of connector invocations in Cowork sessions

    - `dispatch_turn_count: number`

      Number of Dispatch (background agent) turns completed

    - `distinct_connectors_used_count: number or null`

      Number of distinct connectors used in Cowork sessions. Approximate (typical error <2%) in date-range mode. Null on aggregated rows where a distinct count cannot be computed.

    - `distinct_plugins_used_count: number or null`

      Number of distinct plugins used in Cowork sessions. Null while Cowork plugin-use metrics are not enabled for this organization. Approximate (typical error <2%) in date-range mode. Null on aggregated rows where a distinct count cannot be computed.

    - `distinct_session_count: number or null`

      Number of distinct Cowork sessions. Approximate (typical error <2%) in date-range mode. Null on aggregated rows where a distinct count cannot be computed.

    - `distinct_skills_used_count: number or null`

      Number of distinct skills used in Cowork sessions. Approximate (typical error <2%) in date-range mode. Null on aggregated rows where a distinct count cannot be computed.

    - `edit_tool_count: number or null`

      Number of successful Edit tool calls in Cowork sessions. Null while the file-edit metrics are not enabled for this organization.

    - `file_edit_count: number or null`

      Number of successful file-edit tool calls (Edit, MultiEdit, Write, NotebookEdit) in Cowork sessions. Null, never 0, while the file-edit metrics are not enabled for this organization.

    - `message_count: number`

      Number of messages sent in Cowork sessions

    - `multi_edit_tool_count: number or null`

      Number of successful MultiEdit tool calls in Cowork sessions. Null while the file-edit metrics are not enabled for this organization.

    - `notebook_edit_tool_count: number or null`

      Number of successful NotebookEdit tool calls in Cowork sessions. Null while the file-edit metrics are not enabled for this organization.

    - `plugins_used_count: number or null`

      Total number of plugin invocations in Cowork sessions. Null while Cowork plugin-use metrics are not enabled for this organization.

    - `sessions_with_file_edits_count: number or null`

      Number of distinct Cowork sessions with at least one successful file-edit tool call. Null while the file-edit metrics are not enabled for this organization. Approximate (typical error <2%) in date-range mode. Null on aggregated rows where a distinct count cannot be computed.

    - `skills_used_count: number`

      Total number of skill invocations in Cowork sessions

    - `write_tool_count: number or null`

      Number of successful Write tool calls in Cowork sessions. Null while the file-edit metrics are not enabled for this organization.

  - `design_metrics: BetaAnalyticsDesignMetrics`

    Claude Design activity metrics for a single user on a given day.

    - `distinct_projects_created_count: number`

      Number of distinct Claude Design projects created. Exact in date-range mode: a creation belongs to exactly one day, so the per-day counts never overlap and their sum over the window is the exact count of distinct creations in it.

    - `distinct_projects_used_count: number or null`

      Number of distinct Claude Design projects the user worked in. Approximate (typical error <2%) in date-range mode. Null on aggregated rows where a distinct count cannot be computed.

    - `distinct_session_count: number or null`

      Number of distinct Claude Design sessions. Approximate (typical error <2%) in date-range mode. Null on aggregated rows where a distinct count cannot be computed.

    - `message_count: number`

      Number of messages sent in Claude Design sessions

  - `distinct_user_count: number or null`

    Number of distinct active users represented by this row. Only set for grouped rollups (`group_by[]`); null for per-user rows. In date-range mode, recomputed as an exact distinct count of the group's active members over the requested window, never a sum of per-day values.

  - `office_metrics: BetaAnalyticsOfficeMetrics`

    Office Agent activity metrics for a single user on a given day, broken out by Office product.

    - `excel: BetaAnalyticsOfficeProductMetrics`

      Office Agent activity metrics for a single user on a given day within one Office product.

      - `connectors_used_count: number`

        Number of MCP connector invocations

      - `distinct_connectors_used_count: number or null`

        Number of distinct MCP connectors used. Approximate (typical error <2%) in date-range mode. Null on aggregated rows where a distinct count cannot be computed.

      - `distinct_session_count: number or null`

        Number of distinct Office Agent sessions. Approximate (typical error <2%) in date-range mode. Null on aggregated rows where a distinct count cannot be computed.

      - `distinct_skills_used_count: number or null`

        Number of distinct skills used. Approximate (typical error <2%) in date-range mode. Null on aggregated rows where a distinct count cannot be computed.

      - `message_count: number`

        Number of messages sent

      - `skills_used_count: number`

        Number of skill invocations

    - `outlook: BetaAnalyticsOfficeProductMetrics`

      Office Agent activity metrics for a single user on a given day within one Office product.

    - `powerpoint: BetaAnalyticsOfficeProductMetrics`

      Office Agent activity metrics for a single user on a given day within one Office product.

    - `word: BetaAnalyticsOfficeProductMetrics`

      Office Agent activity metrics for a single user on a given day within one Office product.

  - `science_metrics: BetaAnalyticsScienceMetrics`

    Claude Science activity metrics for a single user on a given day.

    - `delegation_count: number`

      Number of delegations (handoffs to a specialized agent) in Claude Science sessions

    - `distinct_session_count: number or null`

      Number of distinct Claude Science sessions. Approximate (typical error <2%) in date-range mode. Null on aggregated rows where a distinct count cannot be computed.

    - `message_count: number`

      Number of messages sent in Claude Science sessions

    - `remote_compute_job_count: number`

      Number of remote compute jobs launched from Claude Science sessions

    - `skills_used_count: number`

      Total number of skill invocations in Claude Science sessions

  - `user: BetaAnalyticsUser or null`

    The user this row describes. Null on rows aggregated across users.

    - `type: "user"`

      Object type. Always `user`.

      default: user

    - `id: string`

      Tagged user identifier (e.g. `user_...`)

    - `email_address: string`

      Email address of the user

  - `web_search_count: number`

    Number of web searches performed

  - `chat_cowork_unified_metrics: optional BetaAnalyticsChatCoworkUnifiedMetrics or null`

    Activity recorded while the member had Chat and Cowork unified (Cowork's features inside claude.ai chat) turned on, split into `chat` (chat activity) and `sessions` (Cowork activity). Omitted from the response where Chat and Cowork unified is not available.

    - `chat: BetaAnalyticsChatCoworkUnifiedChatMetrics`

      Chat activity recorded while members had Chat and Cowork unified turned
      on.

      - `connectors_used_count: number`

        Same measure as `chat_metrics.connectors_used_count`, for activity recorded while members had Chat and Cowork unified turned on.

      - `distinct_artifacts_created_count: number`

        Same measure as `chat_metrics.distinct_artifacts_created_count`, for activity recorded while members had Chat and Cowork unified turned on. Exact in date-range mode: a creation belongs to exactly one day, so the per-day counts never overlap and their sum over the window is the exact count of distinct creations in it.

      - `distinct_connectors_used_count: number or null`

        Same measure as `chat_metrics.distinct_connectors_used_count`, for activity recorded while members had Chat and Cowork unified turned on. Approximate (typical error <2%) in date-range mode. Null on aggregated rows where a distinct count cannot be computed.

      - `distinct_conversation_count: number or null`

        Number of distinct chat conversations the user participated in while they had Chat and Cowork unified turned on. A chat can be left out on a day when all its messages count in `sessions.message_count`. Approximate (typical error <2%) in date-range mode. Null on aggregated rows where a distinct count cannot be computed.

      - `distinct_files_uploaded_count: number or null`

        Number of distinct files linked to the user while they had Chat and Cowork unified turned on, such as files they upload and images Claude's tools return while it works. Unlike `chat_metrics.distinct_files_uploaded_count`, it often includes files Claude delivers to them in Chat. Long text pasted into Chat usually counts as one file. Approximate (typical error <2%) in date-range mode. Null on aggregated rows where a distinct count cannot be computed.

      - `distinct_projects_created_count: number`

        Same measure as `chat_metrics.distinct_projects_created_count`, for activity recorded while members had Chat and Cowork unified turned on. Exact in date-range mode: a creation belongs to exactly one day, so the per-day counts never overlap and their sum over the window is the exact count of distinct creations in it.

      - `distinct_projects_used_count: number or null`

        Same measure as `chat_metrics.distinct_projects_used_count`, for activity recorded while members had Chat and Cowork unified turned on. Approximate (typical error <2%) in date-range mode. Null on aggregated rows where a distinct count cannot be computed.

      - `distinct_shared_artifacts_viewed_count: number or null`

        Always null: shared-artifact views are not currently measured.

      - `distinct_skills_used_count: number or null`

        Same measure as `chat_metrics.distinct_skills_used_count`, for activity recorded while members had Chat and Cowork unified turned on. Approximate (typical error <2%) in date-range mode. Null on aggregated rows where a distinct count cannot be computed.

      - `message_count: number`

        Number of chat messages sent while members had Chat and Cowork unified
        turned on. A chat can start counting as a Cowork session, for example when
        Claude runs code or edits a file in it. Later messages in that chat can then
        count in `sessions.message_count` instead of here, so don't compare this
        count directly with `chat_metrics.message_count`.

      - `shared_conversations_viewed_count: number`

        Same measure as `chat_metrics.shared_conversations_viewed_count`, for activity recorded while members had Chat and Cowork unified turned on.

      - `thinking_message_count: number`

        Number of chat messages that used extended thinking while members had
        Chat and Cowork unified turned on. It leaves out messages that count in
        `sessions.message_count`, and `sessions` has no thinking count.

    - `sessions: BetaAnalyticsChatCoworkUnifiedSessionsMetrics`

      Cowork session activity recorded while members had Chat and Cowork
      unified turned on.

      - `action_count: number`

        Same measure as `cowork_metrics.action_count`, for activity recorded while members had Chat and Cowork unified turned on.

      - `artifacts_created_count: number`

        Same measure as `cowork_metrics.artifacts_created_count`, for activity recorded while members had Chat and Cowork unified turned on. Exact in date-range mode: a creation belongs to exactly one day, so the per-day counts never overlap and their sum over the window is the exact count of distinct creations in it.

      - `connectors_used_count: number`

        Same measure as `cowork_metrics.connectors_used_count`, for activity recorded while members had Chat and Cowork unified turned on.

      - `dispatch_turn_count: number`

        Same measure as `cowork_metrics.dispatch_turn_count`, for activity recorded while members had Chat and Cowork unified turned on.

      - `distinct_connectors_used_count: number or null`

        Same measure as `cowork_metrics.distinct_connectors_used_count`, for activity recorded while members had Chat and Cowork unified turned on. Approximate (typical error <2%) in date-range mode. Null on aggregated rows where a distinct count cannot be computed.

      - `distinct_plugins_used_count: number or null`

        Same measure as `cowork_metrics.distinct_plugins_used_count`, for activity recorded while members had Chat and Cowork unified turned on. Approximate (typical error <2%) in date-range mode. Null on aggregated rows where a distinct count cannot be computed.

      - `distinct_session_count: number or null`

        Same measure as `cowork_metrics.distinct_session_count`, for activity recorded while members had Chat and Cowork unified turned on. Approximate (typical error <2%) in date-range mode. Null on aggregated rows where a distinct count cannot be computed.

      - `distinct_skills_used_count: number or null`

        Same measure as `cowork_metrics.distinct_skills_used_count`, for activity recorded while members had Chat and Cowork unified turned on. Approximate (typical error <2%) in date-range mode. Null on aggregated rows where a distinct count cannot be computed.

      - `edit_tool_count: number or null`

        Same measure as `cowork_metrics.edit_tool_count`, for activity recorded while members had Chat and Cowork unified turned on.

      - `file_edit_count: number or null`

        Same measure as `cowork_metrics.file_edit_count`, for activity recorded while members had Chat and Cowork unified turned on.

      - `message_count: number`

        Same measure as `cowork_metrics.message_count`, for activity recorded while members had Chat and Cowork unified turned on.

      - `multi_edit_tool_count: number or null`

        Same measure as `cowork_metrics.multi_edit_tool_count`, for activity recorded while members had Chat and Cowork unified turned on. Claude no longer has a multi-edit tool, so expect 0 when not null; each edit is now a separate Edit tool call, counted in `edit_tool_count` and `file_edit_count`.

      - `notebook_edit_tool_count: number or null`

        Same measure as `cowork_metrics.notebook_edit_tool_count`, for activity recorded while members had Chat and Cowork unified turned on.

      - `plugins_used_count: number or null`

        Same measure as `cowork_metrics.plugins_used_count`, for activity recorded while members had Chat and Cowork unified turned on.

      - `sessions_with_file_edits_count: number or null`

        Same measure as `cowork_metrics.sessions_with_file_edits_count`, for activity recorded while members had Chat and Cowork unified turned on. Approximate (typical error <2%) in date-range mode. Null on aggregated rows where a distinct count cannot be computed.

      - `skills_used_count: number`

        Same measure as `cowork_metrics.skills_used_count`, for activity recorded while members had Chat and Cowork unified turned on.

      - `write_tool_count: number or null`

        Same measure as `cowork_metrics.write_tool_count`, for activity recorded while members had Chat and Cowork unified turned on.

  - `claude_tag_metrics: optional BetaAnalyticsClaudeTagMetrics or null`

    Claude Tag activity in Slack by a user who has linked a Claude account. Activity by Slack users who have not linked an account appears only in the `/summaries` Claude Tag counts, so these rows do not add up to those counts. Omitted from the response on deployments that do not offer Claude Tag reporting.

    - `active_day_count: number or null`

      1 on a day the user was active in Claude Tag in Slack, otherwise 0. In date-range mode it is summed over the window, giving the number of active days; on grouped rows it is the sum of the members' active days. Null when Claude Tag data cannot be read for the request. Otherwise, 0 on a row filtered by project, and null on any other row when no covered day was measured.

    - `active_message_count: number or null`

      Number of the user's Slack messages that made them active: @-mentions, direct messages, requests in group direct messages, and thread posts Claude answered. Other messages are not counted. Null when Claude Tag data cannot be read for the request. Otherwise, 0 on a row filtered by project, and null on any other row when no covered day was measured.

  - `last_activity_date: optional string or null`

    Most recent UTC day (YYYY-MM-DD) within the requested window on which the user had any counted activity. In single-day mode it equals the requested `date`. In date-range rollup mode it is the latest active day from `starting_date` (inclusive) to `ending_date` (exclusive), and never a day earlier than the window start. On filtered requests (`filter[]`), only days matching the filter count: with `filter[]=rbac_group_id:{id}` it is the last day the user was active while a member of that group, consistent with the row's other metrics. On grouped (`group_by[]`) rows it is the latest day any member of the group was active (the requested `date` in single-day mode). Omitted from the response while last-activity reporting is not enabled for this organization.

    format: date

  - `rbac_group_id: optional string or null`

    Tagged RBAC group identifier (`rbac_group_...`), matching the spend-limits API spelling. Present only when the request grouped by `rbac_group_id`.

  - `rbac_group_name: optional string or null`

    Resolved RBAC group display name, alongside `rbac_group_id` when name resolution is available. Null if the group has been deleted or its name could not be resolved; `rbac_group_id` remains the stable key.

- `next_page: string or null`

  Opaque cursor for the next page, or null if there are no more results.
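
The null rules for the Claude Tag counts and the window rule for `last_activity_date` can be modeled locally. This is a minimal sketch of those descriptions, not the service's implementation. The helpers `claude_tag_value` and `last_activity_date`, their arguments, and the sample dates are hypothetical. A project-filtered row reports 0 whenever the data is readable.

```bash
# Hypothetical helper: resolve a Claude Tag count for one row.
# Usage: claude_tag_value READABLE PROJECT_FILTERED MEASURED_DAYS TOTAL
claude_tag_value() {
  if [ "$1" != yes ]; then
    echo null   # Claude Tag data cannot be read for the request
  elif [ "$2" = yes ]; then
    echo 0      # 0 on a project-filtered row
  elif [ "$3" -eq 0 ]; then
    echo null   # no covered day was measured
  else
    echo "$4"   # the value summed over the window
  fi
}

# Hypothetical helper: latest active day in [START, END).
# Usage: last_activity_date START END ACTIVE_DAY...
last_activity_date() {
  local start="$1" end="$2" latest="" day
  shift 2
  for day in "$@"; do
    # YYYY-MM-DD strings sort chronologically, so text comparison is enough.
    if [ "$day" \< "$start" ]; then continue; fi   # start is inclusive
    if ! [ "$day" \< "$end" ]; then continue; fi   # end is exclusive
    if [ -z "$latest" ] || [ "$day" \> "$latest" ]; then latest="$day"; fi
  done
  echo "$latest"
}

claude_tag_value yes yes 0 0   # prints 0
last_activity_date 2026-03-01 2026-03-08 2026-02-27 2026-03-05 2026-03-08   # prints 2026-03-05
```

In the second call, `2026-02-27` falls before the window and `2026-03-08` is excluded because `ending_date` is exclusive.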

### Example

```bash
# ANTHROPIC_API_KEY must have the read:analytics scope.
curl https://api.anthropic.com/v1/organizations/analytics/users \
    -H 'anthropic-version: 2026-10-21' \
    -H "Authorization: Bearer $ANTHROPIC_API_KEY"
```
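
To receive rows that carry `rbac_group_id` and `rbac_group_name`, group the request by RBAC group. A minimal sketch for a date range follows; the wrapper name `group_activity` is hypothetical, and it assumes `group_by[]` takes the literal value `rbac_group_id`.

```bash
# Hypothetical wrapper: per-group activity for [STARTING_DATE, ENDING_DATE).
# Usage: group_activity STARTING_DATE ENDING_DATE
group_activity() {
  # --get sends the --data-urlencode pairs as query parameters.
  # Assumed: group_by[] accepts the value rbac_group_id.
  curl --get https://api.anthropic.com/v1/organizations/analytics/users \
    -H 'anthropic-version: 2026-10-21' \
    -H "Authorization: Bearer $ANTHROPIC_API_KEY" \
    --data-urlencode "starting_date=$1" \
    --data-urlencode "ending_date=$2" \
    --data-urlencode 'group_by[]=rbac_group_id'
}
```

For example, `group_activity 2026-03-01 2026-03-08` covers March 1 through March 7. Join the resulting rows on `rbac_group_id`, since `rbac_group_name` can be null.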

#### Response (200)

```json
{
  "data": [
    {
      "chat_metrics": {
        "connectors_used_count": 0,
        "distinct_artifacts_created_count": 0,
        "distinct_connectors_used_count": 0,
        "distinct_conversation_count": 0,
        "distinct_files_uploaded_count": 0,
        "distinct_projects_created_count": 0,
        "distinct_projects_used_count": 0,
        "distinct_shared_artifacts_viewed_count": 0,
        "distinct_skills_used_count": 0,
        "message_count": 0,
        "shared_conversations_viewed_count": 0,
        "thinking_message_count": 0
      },
      "claude_apps_tagged_request_count": 0,
      "claude_code_metrics": {
        "core_metrics": {
          "artifacts_created_count": 0,
          "commit_count": 0,
          "distinct_session_count": 0,
          "lines_of_code": {
            "added_count": 0,
            "removed_count": 0
          },
          "pull_request_count": 0
        },
        "tool_actions": {
          "edit_tool": {
            "accepted_count": 0,
            "rejected_count": 0
          },
          "multi_edit_tool": {
            "accepted_count": 0,
            "rejected_count": 0
          },
          "notebook_edit_tool": {
            "accepted_count": 0,
            "rejected_count": 0
          },
          "write_tool": {
            "accepted_count": 0,
            "rejected_count": 0
          }
        }
      },
      "connector_file_download_count": 0,
      "connector_file_upload_count": 0,
      "cowork_metrics": {
        "action_count": 0,
        "artifacts_created_count": 0,
        "connectors_used_count": 0,
        "dispatch_turn_count": 0,
        "distinct_connectors_used_count": 0,
        "distinct_plugins_used_count": 0,
        "distinct_session_count": 0,
        "distinct_skills_used_count": 0,
        "edit_tool_count": 0,
        "file_edit_count": 0,
        "message_count": 0,
        "multi_edit_tool_count": 0,
        "notebook_edit_tool_count": 0,
        "plugins_used_count": 0,
        "sessions_with_file_edits_count": 0,
        "skills_used_count": 0,
        "write_tool_count": 0
      },
      "design_metrics": {
        "distinct_projects_created_count": 0,
        "distinct_projects_used_count": 0,
        "distinct_session_count": 0,
        "message_count": 0
      },
      "distinct_user_count": 0,
      "office_metrics": {
        "excel": {
          "connectors_used_count": 0,
          "distinct_connectors_used_count": 0,
          "distinct_session_count": 0,
          "distinct_skills_used_count": 0,
          "message_count": 0,
          "skills_used_count": 0
        },
        "outlook": {
          "connectors_used_count": 0,
          "distinct_connectors_used_count": 0,
          "distinct_session_count": 0,
          "distinct_skills_used_count": 0,
          "message_count": 0,
          "skills_used_count": 0
        },
        "powerpoint": {
          "connectors_used_count": 0,
          "distinct_connectors_used_count": 0,
          "distinct_session_count": 0,
          "distinct_skills_used_count": 0,
          "message_count": 0,
          "skills_used_count": 0
        },
        "word": {
          "connectors_used_count": 0,
          "distinct_connectors_used_count": 0,
          "distinct_session_count": 0,
          "distinct_skills_used_count": 0,
          "message_count": 0,
          "skills_used_count": 0
        }
      },
      "science_metrics": {
        "delegation_count": 0,
        "distinct_session_count": 0,
        "message_count": 0,
        "remote_compute_job_count": 0,
        "skills_used_count": 0
      },
      "user": {
        "id": "id",
        "email_address": "email_address",
        "type": "user"
      },
      "web_search_count": 0,
      "chat_cowork_unified_metrics": {
        "chat": {
          "connectors_used_count": 0,
          "distinct_artifacts_created_count": 0,
          "distinct_connectors_used_count": 0,
          "distinct_conversation_count": 0,
          "distinct_files_uploaded_count": 0,
          "distinct_projects_created_count": 0,
          "distinct_projects_used_count": 0,
          "distinct_shared_artifacts_viewed_count": 0,
          "distinct_skills_used_count": 0,
          "message_count": 0,
          "shared_conversations_viewed_count": 0,
          "thinking_message_count": 0
        },
        "sessions": {
          "action_count": 0,
          "artifacts_created_count": 0,
          "connectors_used_count": 0,
          "dispatch_turn_count": 0,
          "distinct_connectors_used_count": 0,
          "distinct_plugins_used_count": 0,
          "distinct_session_count": 0,
          "distinct_skills_used_count": 0,
          "edit_tool_count": 0,
          "file_edit_count": 0,
          "message_count": 0,
          "multi_edit_tool_count": 0,
          "notebook_edit_tool_count": 0,
          "plugins_used_count": 0,
          "sessions_with_file_edits_count": 0,
          "skills_used_count": 0,
          "write_tool_count": 0
        }
      },
      "claude_tag_metrics": {
        "active_day_count": 0,
        "active_message_count": 0
      },
      "last_activity_date": "2019-12-27",
      "rbac_group_id": "rbac_group_id",
      "rbac_group_name": "rbac_group_name"
    }
  ],
  "next_page": "next_page"
}
```
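
Reading every page means repeating the request with the returned `next_page` cursor until it is null. A minimal sketch follows. The helper name `fetch_all_pages` is hypothetical, the cursor parameter name `page` is an assumption to check against the query parameters, and the `sed` extraction assumes the cursor contains no escaped quotes.

```bash
# Hypothetical helper: print the response body of every page for one day.
# Usage: fetch_all_pages DATE
fetch_all_pages() {
  local day="$1" cursor="" body
  while :; do
    # Assumed: the cursor is sent back as "page". It is omitted on the first request.
    body=$(curl --silent --show-error --fail --get \
      https://api.anthropic.com/v1/organizations/analytics/users \
      -H 'anthropic-version: 2026-10-21' \
      -H "Authorization: Bearer $ANTHROPIC_API_KEY" \
      --data-urlencode "date=$day" \
      ${cursor:+--data-urlencode "page=$cursor"}) || return 1
    printf '%s\n' "$body"

    # Matches only a quoted value, so "next_page": null leaves cursor empty.
    cursor=$(printf '%s\n' "$body" |
      sed -n 's/.*"next_page"[[:space:]]*:[[:space:]]*"\([^"]*\)".*/\1/p')
    [ -n "$cursor" ] || break
  done
}
```

The cursor is opaque, so the loop passes it back unchanged. Where `jq` is available, `jq -r '.next_page // empty'` is a sturdier way to extract it than `sed`.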