---
title: Validate an MCP OAuth Credential
url: https://platform.claude.com/docs/en/api/beta/vaults/credentials/mcp_oauth_validate
---

# Validate an MCP OAuth Credential

**POST** `/v1/vaults/{vault_id}/credentials/{credential_id}/mcp_oauth_validate`

Probes an MCP OAuth credential against its configured MCP server and reports the verdict as `valid`, `invalid`, or `unknown`.

## Path parameters

- `vault_id: string`

  Identifier of the vault containing the credential.

- `credential_id: string`

  Unique identifier of the credential to validate.
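
Both parameters are required path segments, so an unset shell variable produces a malformed URL. A minimal sketch of building the path with a guard follows; `validate_path` is a hypothetical helper, and it assumes the IDs contain no characters that need URL encoding.

```bash
# Hypothetical helper: prints the request path for one credential.
# Assumption: the IDs need no URL encoding.
validate_path() {
  vault_id=${1:-}
  credential_id=${2:-}
  # Refuse to build a path with an empty segment.
  if [ -z "$vault_id" ] || [ -z "$credential_id" ]; then
    echo "vault_id and credential_id are required" >&2
    return 1
  fi
  printf '/v1/vaults/%s/credentials/%s/mcp_oauth_validate\n' \
    "$vault_id" "$credential_id"
}

validate_path vlt_011CZkZDLs7fYzm1hXNPeRjv vcrd_011CZkZEMt8gZan2iYPQfSkw
```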

## Headers

- `"anthropic-version": optional string`

  The version of the Claude API you want to use.

  For details, see [versioning and version history](https://platform.claude.com/docs/en/api/versioning?sdk=http).

- `"anthropic-beta": optional array of AnthropicBeta`

  This endpoint is in beta, so every request must include `managed-agents-2026-04-01` in this header even though the header is typed as optional.

  - `string`

  - `"computer-use-2024-10-22"`

  - `"computer-use-2025-01-24"`

  - `"output-128k-2025-02-19"`

  - `"mcp-client-2025-04-04"`

  - `"mcp-client-2025-11-20"`

  - `"dev-full-thinking-2025-05-14"`

  - `"interleaved-thinking-2025-05-14"`

  - `"code-execution-2025-05-22"`

  - `"context-1m-2025-08-07"`

  - `"context-management-2025-06-27"`

  - `"model-context-window-exceeded-2025-08-26"`

  - `"fast-mode-2026-02-01"`

  - `"output-300k-2026-03-24"`

  - `"user-profiles-2026-03-24"`

  - `"user-profiles-2026-08-18"`

  - `"user-profiles-2026-09-04"`

  - `"advisor-tool-2026-03-01"`

  - `"managed-agents-2026-04-01"`

  - `"dreaming-2026-04-21"`

  - `"thinking-token-count-2026-05-13"`

  - `"server-side-fallback-2026-06-01"`

  - `"server-side-fallback-2026-07-01"`

  - `"fallback-credit-2026-06-01"`

  - `"fallback-credit-2026-07-01"`

  - `"agent-memory-2026-07-22"`

  - `"mid-conversation-tool-changes-2026-07-01"`

  - `"compact-2026-01-12"`

  - `"computer-use-2025-11-24"`

  - `"mcp-tunnels-2026-06-22"`

  - `"structured-outputs-2025-11-13"`

  - `"task-budgets-2026-03-13"`

  - `"thinking-display-updates-2026-08-18"`

  - `"mid-conversation-output-config-2026-07-01"`

  - `"thinking-binding-controls-2026-08-01"`

  - `"mid-conversation-system-clear-at-2026-08-21"`

  - `"compact-2026-09-04"`

  - `"inline-tools-2026-09-15"`

  - `"mcp-client-2026-09-15"`

  - `"ce-plugins-2026-09-01"`

  - `"spend-limit-reads-2026-09-26"`

  - `"telemetry-destinations-2026-08-11"`

  - `"webhooks-2026-10-07"`

  - `"admin-user-sign-out-2026-10-08"`

  - `"message-threads-2026-08-12"`

  - `"analytics-usage-cost-2026-08-24"`

  - `"experimental-claude-tag-2026-10-21"`

  - `"admin-ip-allowlist-2026-10-22"`

  - `"ce-claude-code-managed-settings-2026-10-06"`

  - `"ce-connectors-2026-09-16"`

  - `"ce-project-tags-2026-10-09"`

  - `"efs-2026-10-01"`

  - `"google-managed-data-controls-2026-09-01"`

  - `"mcp-client-2026-11-21"`

  - `"platform-efs-attestation-2026-11-05"`

  - `"resumption-2026-10-08"`

  - `"thinking-display-titles-2026-12-01"`

  - `"user-profiles-billing-2026-10-01"`

- `"anthropic-workspace-id": optional string`

  Selects the Workspace for this request. The value is a Workspace ID (for example, `wrkspc_011CZkZaBF1tNoB5wlCeusgy`).

  Needed only when the credential that authenticates the request can act on more than one Workspace. A credential that belongs to a specific Workspace may omit this header; if the header is sent, it must match that Workspace.
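
The header rules above can be sketched as a small function that always emits the version and beta headers and adds the Workspace header only when an ID is supplied. `request_headers` is a hypothetical helper, and the `2026-10-21` version value is taken from the example requests on this page.

```bash
# Hypothetical helper: prints one request header per line.
# $1 (optional): Workspace ID to select for the request.
request_headers() {
  printf '%s\n' \
    'anthropic-version: 2026-10-21' \
    'anthropic-beta: managed-agents-2026-04-01'
  # Emit the Workspace header only when an ID was passed.
  if [ -n "${1:-}" ]; then
    printf 'anthropic-workspace-id: %s\n' "$1"
  fi
}

request_headers wrkspc_011CZkZaBF1tNoB5wlCeusgy
```

curl 7.55.0 and later can read headers from standard input with `-H @-`, so the output can be piped into a request. Authentication is not covered here and still has to be passed separately.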

## Returns

- `BetaManagedAgentsCredentialValidation object`

  Result of live-probing a credential against its configured MCP server.

  - `type: "vault_credential_validation"`

  - `credential_id: string`

    Unique identifier of the credential that was validated.

  - `has_refresh_token: boolean`

    Whether the credential has a refresh token configured.

  - `mcp_probe: BetaManagedAgentsMCPProbe or null`

    Details of the MCP probe step that failed, or `null` if the probe succeeded or there was no access token to test.

    - `http_response: BetaManagedAgentsRefreshHTTPResponse or null`

      The HTTP error response from the MCP server, or `null` if the MCP server didn't return one for the failing step, for example after a timeout or a DNS or TLS failure.

      - `body: string`

        Response body, with sensitive values scrubbed. May be truncated; see `body_truncated`.

      - `body_truncated: boolean`

        Whether `body` was truncated.

      - `content_type: string`

        Value of the `Content-Type` response header.

      - `status_code: number`

        HTTP status code.

        format: int32

    - `method: string`

      The MCP method that failed (for example `initialize` or `tools/list`).

  - `refresh: BetaManagedAgentsRefreshObject or null`

    Details of the refresh-token exchange attempted after a 401 response, or `null` if no refresh was attempted.

    - `http_response: BetaManagedAgentsRefreshHTTPResponse or null`

      The captured HTTP error response from the token endpoint. Populated only when `refresh.status` is `failed`.

    - `status: "succeeded" or "failed" or "connect_error" or "no_refresh_token"`

      Outcome of the refresh attempt.

      - `"succeeded"`

        The token endpoint returned a new access token.

      - `"failed"`

        The token endpoint returned an error response. See `refresh.http_response` for details.

      - `"connect_error"`

        The token endpoint could not be reached (DNS, TLS, or connection error).

      - `"no_refresh_token"`

        No refresh token is stored for the credential, so no exchange was attempted.

  - `status: BetaManagedAgentsCredentialValidationStatus`

    Overall verdict of the validation probe.

    - `"valid"`

      The credential successfully authenticated against its MCP server.

    - `"invalid"`

      Either the MCP server was reached and rejected the credential, or no access token is stored. If a refresh was attempted, it didn't recover the credential. The end user usually needs to authorize again.

    - `"unknown"`

      The probe couldn't tell whether the credential works, for example because of a network error or because a refresh succeeded but the new access token wasn't tested. Validate the credential again to find out.

  - `validated_at: string`

    When the validation probe was performed.

    format: date-time

  - `vault_id: string`

    Identifier of the vault containing the credential.
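
The top-level `status` suggests what to do next, while `mcp_probe` and `refresh` explain why. A minimal sketch of reading the three fields follows. The functions `next_step`, `describe_probe`, and `describe_refresh`, along with the strings they print, are hypothetical; each takes already-extracted field values and treats an empty argument as `null`.

```bash
# Hypothetical helper: maps the top-level status to an action label.
next_step() {
  case "${1:-}" in
    valid)   echo "use-credential" ;;
    invalid) echo "reauthorize-user" ;;
    unknown) echo "validate-again" ;;
    *)       echo "unexpected status: ${1:-}" >&2; return 1 ;;
  esac
}

# Hypothetical helper. $1: mcp_probe.method, $2: mcp_probe.http_response.status_code.
describe_probe() {
  if [ -z "${1:-}" ]; then
    # mcp_probe is null.
    echo "probe succeeded or no access token to test"
  elif [ -z "${2:-}" ]; then
    # mcp_probe.http_response is null.
    echo "$1 failed without an HTTP response"
  else
    echo "$1 failed with HTTP $2"
  fi
}

# Hypothetical helper. $1: refresh.status, empty when refresh is null.
describe_refresh() {
  case "${1:-}" in
    "")               echo "no refresh attempted" ;;
    succeeded)        echo "new access token issued" ;;
    failed)           echo "token endpoint returned an error" ;;
    connect_error)    echo "token endpoint unreachable" ;;
    no_refresh_token) echo "no refresh token stored" ;;
    *)                echo "unexpected refresh status: $1" >&2; return 1 ;;
  esac
}

# Illustrative values, not a real response.
next_step invalid            # prints "reauthorize-user"
describe_probe initialize 401 # prints "initialize failed with HTTP 401"
describe_refresh failed      # prints "token endpoint returned an error"
```

Assuming `jq` is available, nullable fields can be extracted with filters such as `jq -r '.refresh.status // empty'` and `jq -r '.mcp_probe.http_response.status_code // empty'`, which print nothing when a parent object is `null`.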

## Example

```bash
# The request has no body; the vault and credential are identified by the path.
curl "https://api.anthropic.com/v1/vaults/$VAULT_ID/credentials/$CREDENTIAL_ID/mcp_oauth_validate" \
    -X POST \
    -H 'Content-Length: 0' \
    -H 'anthropic-version: 2026-10-21' \
    -H 'anthropic-beta: managed-agents-2026-04-01' \
    -H "Authorization: Bearer $ANTHROPIC_API_KEY"
```

### Response (200)

```json
{
  "credential_id": "vcrd_011CZkZEMt8gZan2iYPQfSkw",
  "has_refresh_token": true,
  "mcp_probe": null,
  "refresh": null,
  "status": "valid",
  "type": "vault_credential_validation",
  "validated_at": "2026-03-15T10:00:00Z",
  "vault_id": "vlt_011CZkZDLs7fYzm1hXNPeRjv"
}
```
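
An `unknown` status calls for validating the credential again. One possible approach is a bounded retry loop with a fixed delay, sketched here around the same request. `fetch_status` and `validate_until_known` are hypothetical helpers, `jq` is assumed to be installed, and the attempt count and delay are left to the caller.

```bash
# Hypothetical helper: calls the endpoint and prints the top-level status.
# Assumption: jq is installed and the three environment variables are set.
fetch_status() {
  response=$(curl -sS --fail \
    "https://api.anthropic.com/v1/vaults/$VAULT_ID/credentials/$CREDENTIAL_ID/mcp_oauth_validate" \
    -X POST \
    -H 'Content-Length: 0' \
    -H 'anthropic-version: 2026-10-21' \
    -H 'anthropic-beta: managed-agents-2026-04-01' \
    -H "Authorization: Bearer $ANTHROPIC_API_KEY") || return 1
  printf '%s' "$response" | jq -er '.status'
}

# Hypothetical helper: reruns a command while it prints "unknown".
# $1: maximum attempts, $2: delay in seconds, remaining args: the command.
validate_until_known() {
  max_attempts=$1
  delay=$2
  shift 2
  attempt=1
  while :; do
    # Stop immediately if the command itself fails.
    verdict=$("$@") || return 1
    # Print the verdict once it is definite or the attempts are used up.
    if [ "$verdict" != "unknown" ] || [ "$attempt" -ge "$max_attempts" ]; then
      echo "$verdict"
      return 0
    fi
    sleep "$delay"
    attempt=$((attempt + 1))
  done
}
```

For example, `validate_until_known 3 5 fetch_status` makes up to three requests, five seconds apart, and still prints `unknown` if none of them gives a definite verdict.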

## Example (Claude Platform on AWS)

```bash
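# Signs the request with AWS SigV4. The x-amz-security-token header carries
# the session token that accompanies temporary AWS credentials.
curl "https://aws-external-anthropic.$AWS_REGION.api.aws/v1/vaults/$VAULT_ID/credentials/$CREDENTIAL_ID/mcp_oauth_validate" \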
    -X POST \
    -H 'anthropic-version: 2026-10-21' \
    -H 'anthropic-beta: managed-agents-2026-04-01' \
    --aws-sigv4 "aws:amz:$AWS_REGION:aws-external-anthropic" \
    --user "$AWS_ACCESS_KEY_ID:$AWS_SECRET_ACCESS_KEY" \
    -H "x-amz-security-token: $AWS_SESSION_TOKEN" \
    -H "anthropic-workspace-id: $ANTHROPIC_AWS_WORKSPACE_ID"
```

## Example (Google Cloud, Anthropic managed)

```bash
# Authenticates with an Application Default Credentials access token from gcloud.
curl "https://claude.googleapis.com/v1/projects/$ANTHROPIC_GOOGLE_CLOUD_PROJECT/locations/global/workspaces/$ANTHROPIC_GOOGLE_CLOUD_WORKSPACE_ID/invoke/v1/vaults/$VAULT_ID/credentials/$CREDENTIAL_ID/mcp_oauth_validate" \
    -X POST \
    -H 'Content-Length: 0' \
    -H 'anthropic-version: 2026-10-21' \
    -H 'anthropic-beta: managed-agents-2026-04-01' \
    -H "Authorization: Bearer $(gcloud auth application-default print-access-token)"
```