---
title: Validate External Key
url: https://platform.claude.com/docs/en/api/beta/organization/external_keys/validate
---

# Validate External Key

**POST** `/v1/organizations/external_keys/{external_key_id}/validate`

Validate an external key configuration against the customer's key management service (KMS).

Anthropic performs an encrypt/decrypt roundtrip against the configured
KMS key and waits up to 30 seconds for the result. The `status` field in the
response body is `success` if the roundtrip succeeded, or `failure` if it
failed or timed out, in which case `error` contains the error message.
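
Because the server can wait up to 30 seconds on the KMS, a shorter client timeout may abort the request before the result arrives. The following is a minimal sketch of a wrapper that leaves headroom. The function name `validate_external_key` is hypothetical, and the 45-second limit is an assumed value, not a documented recommendation.

```bash
# Hypothetical helper: request validation and print the response body.
# Usage: validate_external_key <external_key_id>
validate_external_key() {
  # Assumption: 45 seconds covers the 30-second KMS wait plus network overhead.
  curl --silent --show-error --max-time 45 \
    -X POST \
    -H 'Content-Length: 0' \
    -H 'anthropic-version: 2026-10-21' \
    -H "Authorization: Bearer $ANTHROPIC_API_KEY" \
    "https://api.anthropic.com/v1/organizations/external_keys/$1/validate"
}
```

With `ANTHROPIC_API_KEY` set, call it as `validate_external_key "$EXTERNAL_KEY_ID"`.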

## Path parameters

- `external_key_id: string`

  ID of the external key to validate.

  maxLength: 2048
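
A client can check the length limit before sending the request. This sketch builds the request path from an ID. The helper name `external_key_validate_path` is hypothetical.

```bash
# Hypothetical helper: print the validate path for an external key ID.
external_key_validate_path() {
  local id="$1"
  # 2048 is the documented maxLength.
  if [ "${#id}" -gt 2048 ]; then
    echo "external_key_id must be at most 2048 characters" >&2
    return 1
  fi
  printf '/v1/organizations/external_keys/%s/validate\n' "$id"
}
```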

## Headers

- `"anthropic-version": optional string`

  The version of the Claude API you want to use.

  Read more about [versioning and our version history](https://platform.claude.com/docs/en/api/versioning?sdk=http).

## Returns

- `type: "external_key_validation"`

  default: external_key_validation

- `error: string or null`

  Error message when `status` is `failure`; `null` otherwise.

- `status: "failure" or "success"`

  `success` means the encrypt/decrypt roundtrip succeeded. `failure` means the roundtrip failed or timed out; see `error` for the reason.

  - `"failure"`

  - `"success"`
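
The sample 200 response on this page has `status` set to `failure`, so a client should branch on `status` rather than on the HTTP code alone. The sketch below turns the response body into an exit code. The helper name `check_validation_result` and its messages are hypothetical, and it assumes the `error` string contains no escaped quotes.

```bash
# Hypothetical helper: exit 0 on success, 1 otherwise.
# Usage: check_validation_result <response_body>
check_validation_result() {
  local body="$1"
  local msg
  if printf '%s\n' "$body" | grep -Eq '"status"[[:space:]]*:[[:space:]]*"success"'; then
    echo "external key OK"
    return 0
  fi
  # Extract the "error" string. Assumption: it has no escaped quotes.
  msg=$(printf '%s\n' "$body" | sed -n 's/.*"error"[[:space:]]*:[[:space:]]*"\([^"]*\)".*/\1/p')
  echo "external key validation failed: ${msg:-no error message}" >&2
  return 1
}
```

The pattern matching keeps the sketch free of extra dependencies; a JSON parser such as `jq` is more robust for production scripts.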

## Errors

Any method can also return the general [HTTP errors](https://platform.claude.com/docs/en/api/errors?sdk=http).

Each code below is the value of `error.details.error_code` in the response body.

- `sandbox_egress_restricted` (HTTP status 403)

  The request came from a Claude sandbox with restricted network access, and such sandboxes are not allowed to call this endpoint. Send the request from outside the sandbox, or from a sandbox with unrestricted network access.
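
To tell this error apart from other HTTP errors, check both the status code and the error code. The following is a minimal sketch: the helper name `classify_validate_response` and the labels `ok` and `http_error` are hypothetical, and it assumes the `error_code` key appears only under `error.details`.

```bash
# Hypothetical helper: print a label for an HTTP status and response body.
# Usage: classify_validate_response <http_status> <response_body>
classify_validate_response() {
  local http_status="$1"
  local body="$2"
  if [ "$http_status" = "200" ]; then
    # The request completed; the body's "status" field still needs checking.
    echo "ok"
  elif [ "$http_status" = "403" ] &&
    printf '%s\n' "$body" | grep -Eq '"error_code"[[:space:]]*:[[:space:]]*"sandbox_egress_restricted"'; then
    # Assumption: "error_code" occurs only at error.details.error_code.
    echo "sandbox_egress_restricted"
  else
    echo "http_error"
  fi
}
```

To capture both inputs, add `-o body.json -w '%{http_code}'` to the `curl` call (the file name is arbitrary): the status code goes to standard output and the body to the file.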

## Example

```bash
curl "https://api.anthropic.com/v1/organizations/external_keys/$EXTERNAL_KEY_ID/validate" \
    -X POST \
    -H 'Content-Length: 0' \
    -H 'anthropic-version: 2026-10-21' \
    -H "Authorization: Bearer $ANTHROPIC_API_KEY"
```

### Response (200)

```json
{
  "error": "error",
  "status": "failure",
  "type": "external_key_validation"
}
```

## Example (Google Cloud, Anthropic managed)

```bash
curl "https://claude.googleapis.com/v1/projects/$ANTHROPIC_GOOGLE_CLOUD_PROJECT/locations/global/claudeOrganization/invoke/v1/organizations/external_keys/$EXTERNAL_KEY_ID/validate" \
    -X POST \
    -H 'Content-Length: 0' \
    -H 'anthropic-version: 2026-10-21' \
    -H "Authorization: Bearer $(gcloud auth application-default print-access-token)"
```