---
title: Validate Plugin Marketplace Archive
url: https://platform.claude.com/docs/en/api/beta/organization/plugin_marketplaces/validate_archive
---

# Validate Plugin Marketplace Archive

**POST** `/v1/organizations/plugin_marketplaces/validate_archive`

Check whether a plugin marketplace, uploaded as a `.zip` of the marketplace
directory, would synchronize into claude.ai, without connecting or storing it.

To check a public GitHub repository instead, use Validate Plugin Marketplace Repository.

The report says whether `marketplace.json` is well-formed, which plugins a
synchronization would skip and why, and which plugins have warnings. An archive
that cannot be read as a marketplace is reported, not refused: the response is a
report with `valid: false`.

Plugin sources outside the marketplace are fetched anonymously from GitHub, so a
private one is reported as not found or as needing a GitHub sign-in; a source on
any other host is not fetched here, and the report notes that it will be checked
when the marketplace actually synchronizes.
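Because an unreadable archive still produces a report, the HTTP status alone does not tell you whether the marketplace is valid. A minimal sketch of checking both, assuming `curl` and `jq` are installed and `ANTHROPIC_API_KEY` holds an Admin API key; `report_outcome`, `validate_archive` and the words they print are hypothetical names, not part of the API.

```bash
# Hypothetical helper: combine the HTTP status and the report's `valid` field.
# Prints "valid", "invalid", or "no_report" (the request itself failed).
report_outcome() {
  local status="$1" valid="$2"
  if [ "$status" != "200" ]; then
    echo "no_report"
  elif [ "$valid" = "true" ]; then
    echo "valid"
  else
    echo "invalid"
  fi
}

# Hypothetical helper: upload one archive and print its outcome.
# Assumes curl, jq, and an Admin API key in ANTHROPIC_API_KEY.
validate_archive() {
  local archive="$1" body status valid
  body="$(mktemp)"
  # -o saves the response body; -w prints only the status code to stdout.
  status="$(curl -sS -o "$body" -w '%{http_code}' \
    https://api.anthropic.com/v1/organizations/plugin_marketplaces/validate_archive \
    -H 'anthropic-version: 2026-10-21' \
    -H "Authorization: Bearer $ANTHROPIC_API_KEY" \
    -F "archive=@$archive")"
  # An error body may not be JSON, so jq failures are ignored here.
  valid="$(jq -r '.valid' "$body" 2>/dev/null || true)"
  rm -f "$body"
  report_outcome "$status" "$valid"
}
```

Keeping `invalid` apart from `no_report` separates "fix the marketplace" from "fix the request".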

Nothing is recorded on the Compliance API activity feed.

For a worked example, see [Validate marketplace content](https://platform.claude.com/docs/en/manage-claude/plugins-api?sdk=http#validate-marketplace-content)
in the Plugins API guide.

**Accepted credentials:** an Admin API key with the `read:plugins` or `write:plugins` scope. The `read:org_audit` and `read:compliance_org_data` scopes do not grant access to this endpoint.

**Rate limit:** 10 requests per minute per organization, shared by both validation endpoints. Each request also counts toward the limit of 300 requests per minute that Plugins API `GET` requests share.
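Ten requests per minute works out to one request every 60 / 10 = 6 seconds. A minimal sketch of pacing a batch of archives at that rate, assuming nothing else in the organization is calling either validation endpoint at the same time; `pace_seconds` and `run_paced` are hypothetical helpers.

```bash
# Hypothetical helper: whole seconds to wait between requests for a
# per-minute limit, rounded up.
pace_seconds() {
  local limit="$1"
  echo $(( (60 + limit - 1) / limit ))
}

# Hypothetical helper: run COMMAND once per item, sleeping between runs.
# Usage: run_paced LIMIT COMMAND ITEM...
# Assumes this script is the organization's only caller during the batch.
run_paced() {
  local delay cmd item first=1
  delay="$(pace_seconds "$1")"
  cmd="$2"
  shift 2
  for item in "$@"; do
    # No wait is needed before the first request.
    [ "$first" = 1 ] || sleep "$delay"
    first=0
    "$cmd" "$item"
  done
}
```

For example, `run_paced 10 my_upload a.zip b.zip` runs a hypothetical `my_upload` command on each file with a 6-second pause in between.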

The `anthropic-beta: ce-plugins-2026-09-01` header is accepted but not required. A request without it must send `anthropic-version`. The Plugins API is available to Claude Enterprise organizations only. It is not available to Claude Platform (Claude Console) organizations, or to organizations with HIPAA readiness enabled.
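The header rule above can be checked before sending. A minimal sketch, assuming that either header on its own satisfies the rule; `headers_satisfy_rule` is a hypothetical helper.

```bash
# Hypothetical helper: succeed if the given "Name: value" headers include
# anthropic-version or the ce-plugins beta.
# Assumption: either header alone is enough.
headers_satisfy_rule() {
  local h lower
  for h in "$@"; do
    # HTTP header names are case-insensitive, so compare in lowercase.
    lower="$(printf '%s' "$h" | tr '[:upper:]' '[:lower:]')"
    case "$lower" in
      anthropic-version:*) return 0 ;;
      anthropic-beta:*ce-plugins-2026-09-01*) return 0 ;;
    esac
  done
  return 1
}
```

Under that assumption, a request that sends only an unrelated beta value fails the check and still needs `anthropic-version`.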

## Headers

- `"anthropic-version": optional string`

  The version of the Claude API you want to use. Required when the request does not send `anthropic-beta: ce-plugins-2026-09-01`.

  Read more about [versioning and our version history](https://platform.claude.com/docs/en/api/versioning?sdk=http).

- `"anthropic-beta": optional array of AnthropicBeta`

  Optional header to specify the beta version(s) you want to use.

  - `string`

  - `"computer-use-2024-10-22"`

  - `"computer-use-2025-01-24"`

  - `"output-128k-2025-02-19"`

  - `"mcp-client-2025-04-04"`

  - `"mcp-client-2025-11-20"`

  - `"dev-full-thinking-2025-05-14"`

  - `"interleaved-thinking-2025-05-14"`

  - `"code-execution-2025-05-22"`

  - `"context-1m-2025-08-07"`

  - `"context-management-2025-06-27"`

  - `"model-context-window-exceeded-2025-08-26"`

  - `"fast-mode-2026-02-01"`

  - `"output-300k-2026-03-24"`

  - `"user-profiles-2026-03-24"`

  - `"user-profiles-2026-08-18"`

  - `"user-profiles-2026-09-04"`

  - `"advisor-tool-2026-03-01"`

  - `"managed-agents-2026-04-01"`

  - `"dreaming-2026-04-21"`

  - `"thinking-token-count-2026-05-13"`

  - `"server-side-fallback-2026-06-01"`

  - `"server-side-fallback-2026-07-01"`

  - `"fallback-credit-2026-06-01"`

  - `"fallback-credit-2026-07-01"`

  - `"agent-memory-2026-07-22"`

  - `"mid-conversation-tool-changes-2026-07-01"`

  - `"compact-2026-01-12"`

  - `"computer-use-2025-11-24"`

  - `"mcp-tunnels-2026-06-22"`

  - `"structured-outputs-2025-11-13"`

  - `"task-budgets-2026-03-13"`

  - `"thinking-display-updates-2026-08-18"`

  - `"mid-conversation-output-config-2026-07-01"`

  - `"thinking-binding-controls-2026-08-01"`

  - `"mid-conversation-system-clear-at-2026-08-21"`

  - `"compact-2026-09-04"`

  - `"inline-tools-2026-09-15"`

  - `"mcp-client-2026-09-15"`

  - `"ce-plugins-2026-09-01"`

  - `"spend-limit-reads-2026-09-26"`

  - `"telemetry-destinations-2026-08-11"`

  - `"webhooks-2026-10-07"`

  - `"admin-user-sign-out-2026-10-08"`

  - `"message-threads-2026-08-12"`

  - `"analytics-usage-cost-2026-08-24"`

  - `"experimental-claude-tag-2026-10-21"`

  - `"admin-ip-allowlist-2026-10-22"`

  - `"ce-claude-code-managed-settings-2026-10-06"`

  - `"ce-connectors-2026-09-16"`

  - `"ce-project-tags-2026-10-09"`

  - `"efs-2026-10-01"`

  - `"google-managed-data-controls-2026-09-01"`

  - `"mcp-client-2026-11-21"`

  - `"platform-efs-attestation-2026-11-05"`

  - `"resumption-2026-10-08"`

  - `"thinking-display-titles-2026-12-01"`

  - `"user-profiles-billing-2026-10-01"`

## Body parameters (form-data)

- `archive: file`

  A `.zip` of the marketplace directory, with its contents either at the root or wrapped in one folder (as a Git host's download produces). Send it as a file part with a filename. It must be DEFLATE- or STORE-compressed and at most 32 MB. A part sent without a filename, a second `archive` part, or any other form field returns a 400; a larger archive returns a 413.

  format: binary
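One way to produce such an archive is `git archive`, which writes a DEFLATE-compressed `.zip` and stores the commit ID in the archive's comment. A minimal sketch, assuming the marketplace directory is the root of a Git repository and reading 32 MB as 32,000,000 bytes (the stricter interpretation); `MAX_BYTES`, `archive_size_ok` and `build_archive` are hypothetical names.

```bash
# Assumption: 32 MB means 32,000,000 bytes, the stricter reading of the limit.
MAX_BYTES=32000000

# Hypothetical helper: succeed if the file is within the size limit.
archive_size_ok() {
  local size
  # Arithmetic expansion strips the padding some wc versions print.
  size=$(( $(wc -c < "$1") ))
  [ "$size" -le "$MAX_BYTES" ]
}

# Hypothetical helper: zip the committed contents of a marketplace repository.
# Usage: build_archive REPO_DIR OUTPUT_ZIP
# Assumes REPO_DIR is the repository root and is the marketplace directory.
build_archive() {
  local dir="$1" out="$2"
  git -C "$dir" archive --format=zip HEAD > "$out" || return 1
  if ! archive_size_ok "$out"; then
    echo "$out is over $MAX_BYTES bytes" >&2
    return 1
  fi
}
```

`git archive HEAD` includes only committed files, so commit any edits you want validated first.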

## Returns

- `BetaPluginMarketplaceValidationReport object`

  The outcome of validating plugin marketplace content: a report, not a
  stored object, so nothing in it can be retrieved afterwards.

  - `type: "plugin_marketplace_validation_report"`

    Always `plugin_marketplace_validation_report`.

    default: plugin_marketplace_validation_report

  - `commit_sha: string or null`

    The full SHA of the commit that was validated. For a repository, this is the commit that was read. For an uploaded archive, it is the commit recorded in the archive's comment (as a Git host's download writes it; not verified), or null if none is recorded.

  - `manifest_error: string or null`

    Set when nothing could be validated: the repository or archive could not be read, or `marketplace.json` is missing, malformed or over a limit. Null otherwise.

  - `manifest_error_code: string or null`

    A stable identifier for `manifest_error`; null when `manifest_error` is null. For these codes, try the same request again later: `marketplace_host_rate_limited`, `marketplace_host_server_error`, `marketplace_host_timeout`, `marketplace_host_unreachable`, `marketplace_repo_access_denied`, `marketplace_validate_deadline_exceeded`, `marketplace_validate_network_error`. Of these, `marketplace_validate_deadline_exceeded` can recur when plugin sources outside the marketplace are too many or too large. Any other code usually means something to fix, which `manifest_error` describes. More codes may be added.

  - `plugin_errors: array of BetaPluginMarketplaceValidationPluginErrorObject`

    One entry per plugin that a synchronization would skip entirely, identified by the plugin's name in `marketplace.json`.

    - `error: string`

      Why the plugin would be skipped by a synchronization.

    - `error_code: string`

      A stable identifier for the reason; branch on this value rather than on the text of `error`. For these codes, try the same request again later: `marketplace_host_rate_limited`, `marketplace_host_server_error`, `marketplace_host_timeout`, `marketplace_host_unreachable`, `marketplace_repo_access_denied`, `marketplace_sync_transient_fetch_budget_exhausted`. Any other code usually means something to fix, which `error` describes. More codes may be added.

    - `name: string`

      The plugin's name, as its entry in `marketplace.json` declares it.

  - `plugin_warnings: array of BetaPluginMarketplaceValidationPluginWarnings`

    One entry per plugin that has warnings, identified by the plugin's name in `marketplace.json`.

    - `name: string`

      The plugin's name, as its entry in `marketplace.json` declares it.

    - `warnings: array of BetaPluginMarketplaceValidationPluginWarning`

      The plugin's warnings.

      - `error_code: string`

        A stable identifier for the kind of warning. `message` says what to do, if anything. More codes may be added.

      - `message: string`

        What the warning is about, such as what would be left out and why.

  - `ref: string or null`

    For a repository, the branch that was read by name: the one requested, or else the branch a synchronization of this repository is set to read. Null in three cases: no branch was named or set (so the repository's default branch was read), the request was by commit SHA, or the content was an uploaded archive.

  - `total_plugin_count: number`

    How many plugins `marketplace.json` declares; 0 when it could not be read.

  - `valid: boolean`

    True when `marketplace.json` is well-formed and no plugin would be skipped; warnings never make it false.
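The two retry lists above overlap but are not identical, so a caller has to know whether a code came from `manifest_error_code` or from `plugin_errors`. A minimal sketch that turns a saved report into a next step, assuming `jq` is installed and treating any unlisted code as something to fix; `is_retryable`, `report_codes`, `next_action` and the `manifest`/`plugin` labels are hypothetical.

```bash
# Hypothetical helper: succeed if CODE is listed as retryable at LEVEL.
# LEVEL is "manifest" (manifest_error_code) or "plugin" (plugin_errors[].error_code).
is_retryable() {
  local level="$1" code="$2"
  case "$code" in
    # Retryable at both levels.
    marketplace_host_rate_limited | marketplace_host_server_error | \
    marketplace_host_timeout | marketplace_host_unreachable | \
    marketplace_repo_access_denied)
      return 0 ;;
    # Listed only for manifest_error_code.
    marketplace_validate_deadline_exceeded | marketplace_validate_network_error)
      [ "$level" = "manifest" ] ;;
    # Listed only for plugin_errors.
    marketplace_sync_transient_fetch_budget_exhausted)
      [ "$level" = "plugin" ] ;;
    # Assumption: unlisted codes, including new ones, need a fix.
    *)
      return 1 ;;
  esac
}

# Hypothetical helper: print one "LEVEL CODE" line per error in a report file.
# Warnings are left out because they never make a report invalid.
report_codes() {
  jq -r '(select(.manifest_error_code != null) | "manifest \(.manifest_error_code)"),
         (.plugin_errors[] | "plugin \(.error_code)")' "$1"
}

# Hypothetical helper: read "LEVEL CODE" lines and print ok, retry, or fix.
next_action() {
  local level code action="ok"
  while read -r level code; do
    if is_retryable "$level" "$code"; then
      # A single fixable error outranks any number of retryable ones.
      [ "$action" = "fix" ] || action="retry"
    else
      action="fix"
    fi
  done
  echo "$action"
}
```

With a response saved to a hypothetical `report.json`, run `report_codes report.json | next_action`. Cap the number of retries, since `marketplace_validate_deadline_exceeded` can recur.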

## Errors

Any method can also return the general [HTTP errors](https://platform.claude.com/docs/en/api/errors?sdk=http).

Each code below is the value of `error.details.error_code` in the response body.

- `unsupported_charset` (HTTP status 400)

  The request's `Content-Type` header names a charset other than UTF-8, ISO-8859-1 or US-ASCII. Send the request with no charset, or with one of these.

- `sandbox_egress_restricted` (HTTP status 403)

  The request came from a Claude sandbox with restricted network access, which is not allowed to make this request. Send it from outside the sandbox, or from a sandbox with unrestricted network access.
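These codes can be combined with the HTTP status to pick a remedy. A minimal sketch, assuming `jq` is installed and that `error.details.error_code` may be absent on general errors; `error_code_of`, `explain_error` and the printed hints are hypothetical.

```bash
# Hypothetical helper: print error.details.error_code from a saved response
# body, or an empty line when the field is absent (assumed possible).
error_code_of() {
  jq -r '.error.details.error_code // ""' "$1"
}

# Hypothetical helper: print a hint for an HTTP status and error code.
# Specific status/code pairs come first so they win over the fallbacks.
explain_error() {
  case "$1:$2" in
    400:unsupported_charset)
      echo "send no charset, or UTF-8, ISO-8859-1 or US-ASCII" ;;
    403:sandbox_egress_restricted)
      echo "send from outside the sandbox or with unrestricted network access" ;;
    413:*)
      echo "shrink the archive to at most 32 MB" ;;
    400:*)
      echo "check for exactly one archive part with a filename and no other fields" ;;
    *)
      echo "see the general HTTP errors" ;;
  esac
}
```

For example, `explain_error "$status" "$(error_code_of body.json)"`, where `status` and `body.json` are hypothetical names for the saved status code and response body.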

## Example

```bash
curl https://api.anthropic.com/v1/organizations/plugin_marketplaces/validate_archive \
    -H 'Content-Type: multipart/form-data' \
    -H 'anthropic-version: 2026-10-21' \
    -H "Authorization: Bearer $ANTHROPIC_API_KEY" \
    -F 'archive=@/path/to/archive'
```

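### Response (200)

The values are placeholders that show the shape of each field. Because `manifest_error` means nothing could be validated, a real report that sets it would not be expected to list plugin errors or warnings as well.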

```json
{
  "commit_sha": "9fceb02d0ae598e95dc970b74767f19372d61af8",
  "manifest_error": "manifest_error",
  "manifest_error_code": "marketplace_sync_manifest_not_found",
  "plugin_errors": [
    {
      "error": "error",
      "error_code": "marketplace_sync_plugin_missing_manifest",
      "name": "name"
    }
  ],
  "plugin_warnings": [
    {
      "name": "name",
      "warnings": [
        {
          "error_code": "marketplace_sync_zipball_symlink_dangling",
          "message": "message"
        }
      ]
    }
  ],
  "ref": "main",
  "total_plugin_count": 0,
  "type": "plugin_marketplace_validation_report",
  "valid": false
}
```