---
title: Validate Plugin Marketplace Repository
url: https://platform.claude.com/docs/en/api/beta/organization/plugin_marketplaces/validate_repository
---

# Validate Plugin Marketplace Repository

**POST** `/v1/organizations/plugin_marketplaces/validate_repository`

Check whether a plugin marketplace held in a public GitHub repository would
synchronize into claude.ai, without connecting or storing it.

To check a `.zip` of the marketplace directory instead, use Validate Plugin Marketplace Archive.

The report says whether `marketplace.json` is well-formed, which plugins a
synchronization would skip and why, and which plugins have warnings. A repository
that is missing or private, or that lacks the requested branch or commit, is
reported rather than refused: the response is a report with `valid: false`.

Plugin sources outside the marketplace that are hosted on GitHub are fetched
anonymously, so a private one is reported as not found or as needing a GitHub
sign-in. A source on any other host is not fetched by this endpoint; the report
notes that it will be checked when the marketplace actually synchronizes.

Nothing is recorded on the Compliance API activity feed.

For a worked example, see [Validate marketplace content](https://platform.claude.com/docs/en/manage-claude/plugins-api?sdk=http#validate-marketplace-content)
in the Plugins API guide.

**Accepted credentials:** an Admin API key with the `read:plugins` or `write:plugins` scope. The `read:org_audit` and `read:compliance_org_data` scopes do not grant access to this endpoint.

**Rate limit:** 10 requests per minute per organization, shared by both validation endpoints. Each request also counts toward the limit of 300 requests per minute that Plugins API `GET` requests share.
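
When validating several repositories in a row, spacing the requests evenly is one way to stay under 10 per minute. This is a minimal sketch, assuming a single caller is using the organization's budget; `pace_seconds` and `run_paced` are hypothetical helper names.

```bash
# Assumption: this script is the only caller spending the shared budget.
LIMIT_PER_MINUTE=10

# Hypothetical helper: seconds between requests for a per-minute limit, rounded up.
pace_seconds() {
  echo $(( (60 + $1 - 1) / $1 ))
}

# Hypothetical helper: run the given command once per URL read from stdin,
# sleeping between runs (but not before the first one).
run_paced() {
  delay=$(pace_seconds "$LIMIT_PER_MINUTE")
  first=1
  while IFS= read -r url; do
    [ "$first" -eq 1 ] || sleep "$delay"
    first=0
    "$@" "$url" </dev/null  # keep the command from consuming the URL list
  done
}
```

At 10 requests per minute the delay is 6 seconds. Because the limit is per organization, other callers (including calls to the archive endpoint) can still exhaust it.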

The `anthropic-beta: ce-plugins-2026-09-01` header is accepted but not required. A request without it must send `anthropic-version`. The Plugins API is available to Claude Enterprise organizations only. It is not available to Claude Platform (Claude Console) organizations, or to organizations with HIPAA readiness enabled.
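
The sketch below sends a request carrying the beta header together with `anthropic-version`; `validate_with_beta_header` is a hypothetical name, and `ANTHROPIC_API_KEY` is assumed to hold an Admin API key with an accepted scope.

```bash
# Hypothetical helper.
# $1: repository URL (assumed to contain no characters that need JSON escaping)
validate_with_beta_header() {
  curl -sS https://api.anthropic.com/v1/organizations/plugin_marketplaces/validate_repository \
    -H 'Content-Type: application/json' \
    -H 'anthropic-version: 2026-10-21' \
    -H 'anthropic-beta: ce-plugins-2026-09-01' \
    -H "Authorization: Bearer $ANTHROPIC_API_KEY" \
    -d "{\"repository_url\": \"$1\"}"
}
```

The body omits `ref`, so the branch a synchronization would read is the one validated.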

## Headers

- `"anthropic-version": optional string`

  The version of the Claude API you want to use. Required when the request omits the `anthropic-beta: ce-plugins-2026-09-01` header.

  Read more about versioning and our version history [here](https://platform.claude.com/docs/en/api/versioning?sdk=http).

- `"anthropic-beta": optional array of AnthropicBeta`

  Optional header to specify the beta version(s) you want to use.

  - `string`

  - `"computer-use-2024-10-22"`

  - `"computer-use-2025-01-24"`

  - `"output-128k-2025-02-19"`

  - `"mcp-client-2025-04-04"`

  - `"mcp-client-2025-11-20"`

  - `"dev-full-thinking-2025-05-14"`

  - `"interleaved-thinking-2025-05-14"`

  - `"code-execution-2025-05-22"`

  - `"context-1m-2025-08-07"`

  - `"context-management-2025-06-27"`

  - `"model-context-window-exceeded-2025-08-26"`

  - `"fast-mode-2026-02-01"`

  - `"output-300k-2026-03-24"`

  - `"user-profiles-2026-03-24"`

  - `"user-profiles-2026-08-18"`

  - `"user-profiles-2026-09-04"`

  - `"advisor-tool-2026-03-01"`

  - `"managed-agents-2026-04-01"`

  - `"dreaming-2026-04-21"`

  - `"thinking-token-count-2026-05-13"`

  - `"server-side-fallback-2026-06-01"`

  - `"server-side-fallback-2026-07-01"`

  - `"fallback-credit-2026-06-01"`

  - `"fallback-credit-2026-07-01"`

  - `"agent-memory-2026-07-22"`

  - `"mid-conversation-tool-changes-2026-07-01"`

  - `"compact-2026-01-12"`

  - `"computer-use-2025-11-24"`

  - `"mcp-tunnels-2026-06-22"`

  - `"structured-outputs-2025-11-13"`

  - `"task-budgets-2026-03-13"`

  - `"thinking-display-updates-2026-08-18"`

  - `"mid-conversation-output-config-2026-07-01"`

  - `"thinking-binding-controls-2026-08-01"`

  - `"mid-conversation-system-clear-at-2026-08-21"`

  - `"compact-2026-09-04"`

  - `"inline-tools-2026-09-15"`

  - `"mcp-client-2026-09-15"`

  - `"ce-plugins-2026-09-01"`

  - `"spend-limit-reads-2026-09-26"`

  - `"telemetry-destinations-2026-08-11"`

  - `"webhooks-2026-10-07"`

  - `"admin-user-sign-out-2026-10-08"`

  - `"message-threads-2026-08-12"`

  - `"analytics-usage-cost-2026-08-24"`

  - `"experimental-claude-tag-2026-10-21"`

  - `"admin-ip-allowlist-2026-10-22"`

  - `"ce-claude-code-managed-settings-2026-10-06"`

  - `"ce-connectors-2026-09-16"`

  - `"ce-project-tags-2026-10-09"`

  - `"efs-2026-10-01"`

  - `"google-managed-data-controls-2026-09-01"`

  - `"mcp-client-2026-11-21"`

  - `"platform-efs-attestation-2026-11-05"`

  - `"resumption-2026-10-08"`

  - `"thinking-display-titles-2026-12-01"`

  - `"user-profiles-billing-2026-10-01"`

## Body parameters

- `repository_url: string`

  The `https://` URL of the public github.com repository that holds the marketplace. The request is rejected with a 400 if the URL is longer than 2,048 characters, uses any other host or scheme, specifies a port other than 443 or 80, contains credentials, or does not name exactly `owner/repo` (a trailing `.git` or `/` is accepted). A private or missing repository is reported in the response, not refused.

  minLength: 1

- `ref: optional string or null`

  The branch whose tip to validate, or the full 40-character SHA of the commit to validate. When omitted, the branch a synchronization would read is validated (usually the repository's default branch); if that is not the default branch, the report's `ref` says which branch was read. The request is rejected with a 400 if the value is empty, is longer than 255 characters, contains `..`, or contains a character other than ASCII letters, digits, `.`, `_`, `-`, `+`, and `/`. Any other value that is not a 40-character SHA is read as a branch name; if the repository has no such branch, the response is a report with `valid: false`, not a 400.

  minLength: 1
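
The 400 rules for both parameters can be approximated on the client to catch bad input before sending it. This is a sketch of the rules as written, not the server's validator; `url_looks_valid` and `ref_kind` are hypothetical names.

```bash
# Hypothetical helper: succeeds when $1 appears to pass the repository_url rules.
url_looks_valid() {
  [ "${#1}" -le 2048 ] || return 1
  # The host must follow the scheme directly, which rules out credentials.
  # A trailing .git is matched as part of the repository segment.
  printf '%s\n' "$1" |
    grep -Eq '^https://github\.com(:(443|80))?/[^/?#]+/[^/?#]+/?$'
}

# Hypothetical helper: prints "invalid", "sha", or "branch" for a ref value.
# Runs in a subshell so the locale change does not leak to the caller.
ref_kind() (
  LC_ALL=C  # keep the character ranges ASCII-only
  case $1 in
    '' | *..* | *[!A-Za-z0-9._+/-]*) echo invalid; exit 0 ;;
  esac
  if [ "${#1}" -gt 255 ]; then echo invalid; exit 0; fi
  case $1 in
    *[!0-9a-fA-F]*) echo branch ;;
    *) if [ "${#1}" -eq 40 ]; then echo sha; else echo branch; fi ;;
  esac
)
```

Under these rules an abbreviated SHA such as `9fceb02` is read as a branch name, so it yields a report with `valid: false` unless a branch of that name exists.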

## Returns

- `BetaPluginMarketplaceValidationReport object`

  The outcome of validating plugin marketplace content: a report, not a
  stored object, so nothing in it can be retrieved afterwards.

  - `type: "plugin_marketplace_validation_report"`

    Always `plugin_marketplace_validation_report`.

    default: plugin_marketplace_validation_report

  - `commit_sha: string or null`

    The full SHA of the commit that was validated. For a repository, this is the commit that was read. For an uploaded archive, it is the commit recorded in the archive's comment (as a Git host's download writes it; not verified). Null otherwise.

  - `manifest_error: string or null`

    Set when nothing could be validated: the repository or archive could not be read, or `marketplace.json` is missing, malformed, or over a limit. Null otherwise.

  - `manifest_error_code: string or null`

    A stable identifier for `manifest_error`; null when `manifest_error` is null. For these codes, try the same request again later: `marketplace_host_rate_limited`, `marketplace_host_server_error`, `marketplace_host_timeout`, `marketplace_host_unreachable`, `marketplace_repo_access_denied`, `marketplace_validate_deadline_exceeded`, `marketplace_validate_network_error`. Note that `marketplace_validate_deadline_exceeded` can recur when plugin sources outside the marketplace are too many or too large. Any other code usually means something to fix, which `manifest_error` describes. More codes may be added.

  - `plugin_errors: array of BetaPluginMarketplaceValidationPluginErrorObject`

    One entry per plugin a synchronization would skip entirely, identified by the plugin's name in `marketplace.json`.

    - `error: string`

      Why a synchronization would skip the plugin.

    - `error_code: string`

      A stable identifier for the reason; branch on this value rather than on `error`. For these codes, try the same request again later: `marketplace_host_rate_limited`, `marketplace_host_server_error`, `marketplace_host_timeout`, `marketplace_host_unreachable`, `marketplace_repo_access_denied`, `marketplace_sync_transient_fetch_budget_exhausted`. Any other code usually means something to fix, which `error` describes. More codes may be added.

    - `name: string`

      The plugin's name, as its entry in `marketplace.json` declares it.

  - `plugin_warnings: array of BetaPluginMarketplaceValidationPluginWarnings`

    One entry per plugin that has warnings, identified by the plugin's name in `marketplace.json`.

    - `name: string`

      The plugin's name, as its entry in `marketplace.json` declares it.

    - `warnings: array of BetaPluginMarketplaceValidationPluginWarning`

      The plugin's warnings.

      - `error_code: string`

        A stable identifier for the kind of warning. `message` says what to do, if anything. More codes may be added.

      - `message: string`

        What the warning is about, such as what would be left out and why.

  - `ref: string or null`

    For a repository, the branch that was read by name: the one requested, or else the branch a synchronization of this repository is set to read. Null in three cases: no branch was named or set and the repository's default branch was read, the request named a commit SHA, or the content was an uploaded archive.

  - `total_plugin_count: number`

    How many plugins `marketplace.json` declares; 0 when it could not be read.

  - `valid: boolean`

    True when `marketplace.json` is well-formed and no plugin would be skipped; warnings never make it false.
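
The `valid`, `manifest_error_code`, and `plugin_errors[].error_code` fields are enough to decide whether to accept a result, retry, or fix the marketplace. This is a minimal sketch: the function names and the `ok`, `retry`, and `fix` labels are hypothetical, retrying only when every plugin error is transient is one possible policy, and `report_file_action` assumes `jq` is installed.

```bash
# Codes documented as retryable for both manifest and plugin errors.
is_transient_host_code() {
  case $1 in
    marketplace_host_rate_limited | marketplace_host_server_error | \
      marketplace_host_timeout | marketplace_host_unreachable | \
      marketplace_repo_access_denied) return 0 ;;
    *) return 1 ;;
  esac
}

is_transient_manifest_code() {
  case $1 in
    marketplace_validate_deadline_exceeded | \
      marketplace_validate_network_error) return 0 ;;
    *) is_transient_host_code "$1" ;;
  esac
}

is_transient_plugin_code() {
  case $1 in
    marketplace_sync_transient_fetch_budget_exhausted) return 0 ;;
    *) is_transient_host_code "$1" ;;
  esac
}

# Hypothetical helper. Prints ok, retry, or fix.
# $1: valid, $2: manifest_error_code ("" for null), rest: plugin error codes
report_action() {
  valid=$1
  manifest_code=$2
  shift 2
  if [ "$valid" = true ]; then
    echo ok
  elif [ -n "$manifest_code" ]; then
    if is_transient_manifest_code "$manifest_code"; then echo retry; else echo fix; fi
  else
    # Assumed policy: retry only when every plugin error is transient.
    action=retry
    [ "$#" -gt 0 ] || action=fix
    for code in "$@"; do
      is_transient_plugin_code "$code" || action=fix
    done
    echo "$action"
  fi
}

# Hypothetical helper: apply report_action to a saved report (assumes jq).
report_file_action() {
  # The last substitution is unquoted so each code becomes its own argument.
  report_action "$(jq -r '.valid' "$1")" \
    "$(jq -r '.manifest_error_code // ""' "$1")" \
    $(jq -r '.plugin_errors[].error_code' "$1")
}
```

Unknown codes fall through to `fix`, which matches the guidance that any other code usually means something to fix. Retries should be capped, since `marketplace_validate_deadline_exceeded` can recur.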

## Errors

Any method can also return the general [HTTP errors](https://platform.claude.com/docs/en/api/errors?sdk=http).

Each code below is the value of `error.details.error_code` in the response body.

- `sandbox_egress_restricted` (HTTP status 403)

  The request came from a Claude sandbox with restricted network access, which is not allowed to make this request. Send it from outside the sandbox, or from a sandbox with unrestricted network access.
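
A refused request and a report with `valid: false` need different handling, so a client can branch on the HTTP status first and on `error.details.error_code` second. The sketch below assumes `jq` is installed; `describe_response`, `validate_and_describe`, and the printed messages are hypothetical.

```bash
# Hypothetical helper. $1: HTTP status, $2: error.details.error_code or ""
describe_response() {
  case $1 in
    200) echo "report returned: check its valid field" ;;
    400) echo "bad request: check repository_url and ref" ;;
    403)
      if [ "$2" = sandbox_egress_restricted ]; then
        echo "send the request from outside the restricted sandbox"
      else
        echo "forbidden"
      fi
      ;;
    *) echo "HTTP $1: see the general HTTP errors" ;;
  esac
}

# Hypothetical helper (assumes jq). $1: repository URL
validate_and_describe() {
  body_file=$(mktemp)
  # -o saves the body; -w prints the status code to stdout.
  http_status=$(curl -sS -o "$body_file" -w '%{http_code}' \
    https://api.anthropic.com/v1/organizations/plugin_marketplaces/validate_repository \
    -H 'Content-Type: application/json' \
    -H 'anthropic-version: 2026-10-21' \
    -H "Authorization: Bearer $ANTHROPIC_API_KEY" \
    -d "{\"repository_url\": \"$1\"}")
  # Prints nothing when the body has no error.details.error_code.
  error_code=$(jq -r '.error.details.error_code // empty' "$body_file")
  rm -f "$body_file"
  describe_response "$http_status" "$error_code"
}
```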

## Example

```bash
curl https://api.anthropic.com/v1/organizations/plugin_marketplaces/validate_repository \
    -H 'Content-Type: application/json' \
    -H 'anthropic-version: 2026-10-21' \
    -H "Authorization: Bearer $ANTHROPIC_API_KEY" \
    -d '{
          "repository_url": "https://github.com/example-org/example-marketplace",
          "ref": "main"
        }'
```
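
To validate one exact commit rather than the tip of a branch, pass the full SHA as `ref`. This variant is a sketch assuming it runs inside a local clone whose `HEAD` commit has already been pushed to GitHub; `validate_head_commit` is a hypothetical name.

```bash
# Hypothetical helper. $1: repository URL
# Assumption: the local HEAD commit already exists in the GitHub repository.
validate_head_commit() {
  sha=$(git rev-parse HEAD) || return 1  # full, unabbreviated SHA
  curl -sS https://api.anthropic.com/v1/organizations/plugin_marketplaces/validate_repository \
    -H 'Content-Type: application/json' \
    -H 'anthropic-version: 2026-10-21' \
    -H "Authorization: Bearer $ANTHROPIC_API_KEY" \
    -d "{\"repository_url\": \"$1\", \"ref\": \"$sha\"}"
}
```

For a request by commit SHA, the report's `ref` is null.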

### Response (200)

```json
{
  "commit_sha": "9fceb02d0ae598e95dc970b74767f19372d61af8",
  "manifest_error": "manifest_error",
  "manifest_error_code": "marketplace_sync_manifest_not_found",
  "plugin_errors": [
    {
      "error": "error",
      "error_code": "marketplace_sync_plugin_missing_manifest",
      "name": "name"
    }
  ],
  "plugin_warnings": [
    {
      "name": "name",
      "warnings": [
        {
          "error_code": "marketplace_sync_zipball_symlink_dangling",
          "message": "message"
        }
      ]
    }
  ],
  "ref": "main",
  "total_plugin_count": 0,
  "type": "plugin_marketplace_validation_report",
  "valid": false
}
```
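
A report of this shape can be flattened into one line per finding for logs. This is a sketch assuming `jq` is installed; `summarize_report` and the line prefixes are hypothetical.

```bash
# Hypothetical helper (assumes jq): reads a report on stdin and prints the
# manifest error if any, then each skipped plugin, then each warning.
summarize_report() {
  jq -r '
    (if .manifest_error
      then "manifest: \(.manifest_error_code): \(.manifest_error)"
      else empty end),
    (.plugin_errors[] | "skipped: \(.name): \(.error_code): \(.error)"),
    (.plugin_warnings[] | .name as $name | .warnings[]
      | "warning: \($name): \(.error_code): \(.message)")
  '
}
```

A valid marketplace can still produce `warning:` lines, because warnings never make `valid` false.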