---
title: Values
url: https://platform.claude.com/docs/en/api/beta/organization/apps/project_tag_keys/values
---

# Values

## List Project Tag Values

**GET** `/v1/organizations/apps/project_tag_keys/{project_tag_key_id}/values`

List the values on a tag key's list, ordered by their lowercase form.

If the key's `allow_any_value` is `true`, the request returns `400` with error code `tag_key_not_list`, even if the key still has a list from before it was switched to allow any value.

**Accepted credentials:** an organization-level Admin API key with the `read:project_tags` scope.

Every request must include the beta header `anthropic-beta: ce-project-tags-2026-10-09`. The SDKs and the `ant` CLI send it for you. A request without it, or from an organization that doesn't have access to project tags, returns `404`. The Admin API for project tags is in beta for eligible Claude Enterprise organizations. See [Before you begin](https://platform.claude.com/docs/en/manage-claude/project-tags?sdk=http#before-you-begin).

### Path parameters

- `project_tag_key_id: string`

  ID of the tag key (prefixed `tkey_`).

### Query parameters

- `include_archived: optional boolean`

  Whether to include archived values. Defaults to `false`.

  default: false

- `limit: optional number`

  Number of items to return per page.

  Defaults to `20`. Ranges from `1` to `100`.

  default: 20, minimum: 1, maximum: 100

- `page: optional string`

  Cursor from the previous response's `next_page`. Send it with the same `include_archived` and `prefix` values as the request that returned it; otherwise, the request returns `400`.

  maxLength: 48000

- `prefix: optional string`

  Only return values that begin with this text, ignoring letter case. Must be 1 to 256 characters.

  minLength: 1, maxLength: 256
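
A minimal sketch of how these query parameters might be combined in one request. The function name `list_values_by_prefix` is hypothetical, and sending the boolean as the literal `true` is an assumption. The URL and headers come from this page.

```bash
# Hypothetical helper: fetch one page of values that start with a prefix.
# Usage: list_values_by_prefix TAG_KEY_ID PREFIX
list_values_by_prefix() {
  # -G moves the --data-urlencode pairs into the query string of a GET request.
  # Assumption: the boolean is sent as the literal text "true".
  curl -sS -G "https://api.anthropic.com/v1/organizations/apps/project_tag_keys/$1/values" \
    --data-urlencode "prefix=$2" \
    --data-urlencode "include_archived=true" \
    --data-urlencode "limit=100" \
    -H 'anthropic-version: 2026-10-21' \
    -H 'anthropic-beta: ce-project-tags-2026-10-09' \
    -H "Authorization: Bearer $ANTHROPIC_API_KEY"
}
```

For example, `list_values_by_prefix "$PROJECT_TAG_KEY_ID" 'team a'` would also match a value such as `Team Alpha`, because `prefix` ignores letter case. Using `--data-urlencode` keeps spaces and other reserved characters in the prefix from breaking the URL.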

### Headers

- `"anthropic-version": optional string`

  The version of the Claude API you want to use.

  Read more about [versioning and our version history](https://platform.claude.com/docs/en/api/versioning?sdk=http).

- `"anthropic-beta": array of AnthropicBeta`

  This endpoint is in beta: requests must send `ce-project-tags-2026-10-09` in this header.

  - `string`

  - `"computer-use-2024-10-22"`

  - `"computer-use-2025-01-24"`

  - `"output-128k-2025-02-19"`

  - `"mcp-client-2025-04-04"`

  - `"mcp-client-2025-11-20"`

  - `"dev-full-thinking-2025-05-14"`

  - `"interleaved-thinking-2025-05-14"`

  - `"code-execution-2025-05-22"`

  - `"context-1m-2025-08-07"`

  - `"context-management-2025-06-27"`

  - `"model-context-window-exceeded-2025-08-26"`

  - `"fast-mode-2026-02-01"`

  - `"output-300k-2026-03-24"`

  - `"user-profiles-2026-03-24"`

  - `"user-profiles-2026-08-18"`

  - `"user-profiles-2026-09-04"`

  - `"advisor-tool-2026-03-01"`

  - `"managed-agents-2026-04-01"`

  - `"dreaming-2026-04-21"`

  - `"thinking-token-count-2026-05-13"`

  - `"server-side-fallback-2026-06-01"`

  - `"server-side-fallback-2026-07-01"`

  - `"fallback-credit-2026-06-01"`

  - `"fallback-credit-2026-07-01"`

  - `"agent-memory-2026-07-22"`

  - `"mid-conversation-tool-changes-2026-07-01"`

  - `"compact-2026-01-12"`

  - `"computer-use-2025-11-24"`

  - `"mcp-tunnels-2026-06-22"`

  - `"structured-outputs-2025-11-13"`

  - `"task-budgets-2026-03-13"`

  - `"thinking-display-updates-2026-08-18"`

  - `"mid-conversation-output-config-2026-07-01"`

  - `"thinking-binding-controls-2026-08-01"`

  - `"mid-conversation-system-clear-at-2026-08-21"`

  - `"compact-2026-09-04"`

  - `"inline-tools-2026-09-15"`

  - `"mcp-client-2026-09-15"`

  - `"ce-plugins-2026-09-01"`

  - `"spend-limit-reads-2026-09-26"`

  - `"telemetry-destinations-2026-08-11"`

  - `"webhooks-2026-10-07"`

  - `"admin-user-sign-out-2026-10-08"`

  - `"message-threads-2026-08-12"`

  - `"analytics-usage-cost-2026-08-24"`

  - `"experimental-claude-tag-2026-10-21"`

  - `"admin-ip-allowlist-2026-10-22"`

  - `"ce-claude-code-managed-settings-2026-10-06"`

  - `"ce-connectors-2026-09-16"`

  - `"ce-project-tags-2026-10-09"`

  - `"efs-2026-10-01"`

  - `"google-managed-data-controls-2026-09-01"`

  - `"mcp-client-2026-11-21"`

  - `"platform-efs-attestation-2026-11-05"`

  - `"resumption-2026-10-08"`

  - `"thinking-display-titles-2026-12-01"`

  - `"user-profiles-billing-2026-10-01"`

### Returns

- `data: array of BetaProjectTagValue`

  The values on this page, ordered by their lowercase form.

  - `type: "project_tag_value"`

    Object type. Always `project_tag_value`.

    default: project_tag_value

  - `archived_at: string or null`

    RFC 3339 datetime at which the value was archived, or `null` while it is active.

    format: date-time

  - `created_at: string`

    RFC 3339 datetime at which the tag key first had this value, whether it was added to the list or set on a project.

    format: date-time

  - `project_tag_key_id: string`

    ID of the tag key the value belongs to (prefixed `tkey_`).

  - `value: string`

    The value's text. Unique within its tag key and matched exactly, including letter case.

- `next_page: string or null`

  Opaque cursor for the next page, or `null` if there are no more results. Pass it as `page`.
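
One way to walk every page is to feed `next_page` back as `page` until it is `null`, resending the same filters each time. This is a sketch: `list_all_value_pages` is a hypothetical name, and the `sed` extraction assumes the cursor contains no JSON escape sequences.

```bash
# Hypothetical helper: print the raw JSON body of every page, in order.
# Usage: list_all_value_pages TAG_KEY_ID [PREFIX]
list_all_value_pages() {
  local key_id="$1" prefix="${2:-}" cursor="" body
  while :; do
    # Rebuild the query arguments on each pass. The prefix must stay the same
    # across pages, or the request returns 400.
    set -- --data-urlencode "limit=100"
    if [ -n "$prefix" ]; then set -- "$@" --data-urlencode "prefix=$prefix"; fi
    if [ -n "$cursor" ]; then set -- "$@" --data-urlencode "page=$cursor"; fi

    # --fail makes curl exit non-zero on HTTP errors, which stops the loop.
    body=$(curl -sS --fail -G \
      "https://api.anthropic.com/v1/organizations/apps/project_tag_keys/$key_id/values" \
      "$@" \
      -H 'anthropic-version: 2026-10-21' \
      -H 'anthropic-beta: ce-project-tags-2026-10-09' \
      -H "Authorization: Bearer $ANTHROPIC_API_KEY") || return 1
    printf '%s\n' "$body"

    # Assumption: the cursor has no escaped characters. A null next_page does
    # not match the pattern, so cursor becomes empty and the loop ends.
    cursor=$(printf '%s\n' "$body" | sed -n 's/.*"next_page": *"\([^"]*\)".*/\1/p')
    [ -n "$cursor" ] || break
  done
}
```

Because the cursor is opaque, the loop passes it back without inspecting it. A JSON parser such as `jq` is a sturdier way to read it in production scripts.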

### Errors

Any method can also return the general [HTTP errors](https://platform.claude.com/docs/en/api/errors?sdk=http).

Each code below is the value of `error.details.error_code` in the response body.

- `cmek_key_disabled` (HTTP status 400)

  The workspace's customer-managed encryption key is disabled or revoked. Re-enable the key, then retry.

- `tag_key_not_list` (HTTP status 400)

  The tag key accepts any value, so this API does not list its values or add values to it. An owner can switch it to a list in claude.ai's settings.

- `sandbox_egress_restricted` (HTTP status 403)

  The request came from a Claude sandbox with restricted network access, which cannot call this endpoint. Send it from outside the sandbox, or from a sandbox with unrestricted network access.
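
Two of these codes share HTTP status 400, so a script needs `error.details.error_code` to tell them apart. A minimal sketch follows; `explain_list_error` and its messages are hypothetical, and it assumes the first `error_code` field in the body is the relevant one.

```bash
# Hypothetical helper: read an error body on stdin and print a suggested action.
explain_list_error() {
  local code
  # Assumption: the first "error_code" field is error.details.error_code.
  code=$(sed -n 's/.*"error_code": *"\([^"]*\)".*/\1/p' | head -n 1)
  case "$code" in
    cmek_key_disabled)
      echo "Re-enable the customer-managed encryption key, then retry." ;;
    tag_key_not_list)
      echo "The key accepts any value; an owner can switch it to a list." ;;
    sandbox_egress_restricted)
      echo "Send the request from outside the restricted sandbox." ;;
    *)
      # No known code: fall back to the general HTTP errors.
      echo "Unrecognized error code: ${code:-none}" ;;
  esac
}
```

Pipe a failed response body into it, for example `explain_list_error < response.json`, where `response.json` is a hypothetical file holding that body.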

### Example

```bash
# ANTHROPIC_API_KEY must be an Admin API key with the read:project_tags scope.
curl "https://api.anthropic.com/v1/organizations/apps/project_tag_keys/$PROJECT_TAG_KEY_ID/values" \
    -H 'anthropic-version: 2026-10-21' \
    -H 'anthropic-beta: ce-project-tags-2026-10-09' \
    -H "Authorization: Bearer $ANTHROPIC_API_KEY"
```

#### Response (200)

```json
{
  "data": [
    {
      "archived_at": "2019-12-27T18:11:19.117Z",
      "created_at": "2019-12-27T18:11:19.117Z",
      "project_tag_key_id": "project_tag_key_id",
      "type": "project_tag_value",
      "value": "value"
    }
  ],
  "next_page": "next_page"
}
```

## Add Project Tag Value

**POST** `/v1/organizations/apps/project_tag_keys/{project_tag_key_id}/values`

Add a value to a tag key's list. If the value is already on the list, it is returned unchanged. An archived value stays archived, so check `archived_at` in the response.

If the key's `allow_any_value` is `true`, the request returns `400` with error code `tag_key_not_list`. If the key is archived, the request returns `400` with error code `tag_key_archived`.

**Accepted credentials:** an organization-level Admin API key with the `write:project_tags` scope.

Every request must include the beta header `anthropic-beta: ce-project-tags-2026-10-09`. The SDKs and the `ant` CLI send it for you. A request without it, or from an organization that doesn't have access to project tags, returns `404`. The Admin API for project tags is in beta for eligible Claude Enterprise organizations. See [Before you begin](https://platform.claude.com/docs/en/manage-claude/project-tags?sdk=http#before-you-begin).

A write that returns `503` may still have been applied. Retrying it is safe.
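
A minimal sketch of retrying on `503` with exponential backoff. The name `post_value_with_retry`, the limit of four attempts, and the delays are assumptions chosen for illustration, not values this API prescribes.

```bash
# Hypothetical helper: POST a JSON body, retrying only on HTTP 503.
# Writes the response body to OUT_FILE and prints the final status code.
# Usage: post_value_with_retry TAG_KEY_ID JSON_BODY OUT_FILE
post_value_with_retry() {
  local key_id="$1" json="$2" out_file="$3" attempt=1 http_status
  while :; do
    http_status=$(curl -sS -o "$out_file" -w '%{http_code}' \
      "https://api.anthropic.com/v1/organizations/apps/project_tag_keys/$key_id/values" \
      -H 'Content-Type: application/json' \
      -H 'anthropic-version: 2026-10-21' \
      -H 'anthropic-beta: ce-project-tags-2026-10-09' \
      -H "Authorization: Bearer $ANTHROPIC_API_KEY" \
      -d "$json") || return 1

    # Stop on any status other than 503, or after four attempts (assumed limit).
    if [ "$http_status" != 503 ] || [ "$attempt" -ge 4 ]; then break; fi

    # Assumed backoff: wait 1, 2, then 4 seconds.
    sleep $((1 << (attempt - 1)))
    attempt=$((attempt + 1))
  done
  printf '%s\n' "$http_status"
}
```

If the first attempt did apply, the retry finds the value already on the list and gets it back unchanged.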

### Path parameters

- `project_tag_key_id: string`

  ID of the tag key (prefixed `tkey_`).

### Headers

- `"anthropic-version": optional string`

  The version of the Claude API you want to use.

  Read more about [versioning and our version history](https://platform.claude.com/docs/en/api/versioning?sdk=http).

- `"anthropic-beta": array of AnthropicBeta`

  This endpoint is in beta: requests must send `ce-project-tags-2026-10-09` in this header.

  - `string`

  - `"computer-use-2024-10-22"`

  - `"computer-use-2025-01-24"`

  - `"output-128k-2025-02-19"`

  - `"mcp-client-2025-04-04"`

  - `"mcp-client-2025-11-20"`

  - `"dev-full-thinking-2025-05-14"`

  - `"interleaved-thinking-2025-05-14"`

  - `"code-execution-2025-05-22"`

  - `"context-1m-2025-08-07"`

  - `"context-management-2025-06-27"`

  - `"model-context-window-exceeded-2025-08-26"`

  - `"fast-mode-2026-02-01"`

  - `"output-300k-2026-03-24"`

  - `"user-profiles-2026-03-24"`

  - `"user-profiles-2026-08-18"`

  - `"user-profiles-2026-09-04"`

  - `"advisor-tool-2026-03-01"`

  - `"managed-agents-2026-04-01"`

  - `"dreaming-2026-04-21"`

  - `"thinking-token-count-2026-05-13"`

  - `"server-side-fallback-2026-06-01"`

  - `"server-side-fallback-2026-07-01"`

  - `"fallback-credit-2026-06-01"`

  - `"fallback-credit-2026-07-01"`

  - `"agent-memory-2026-07-22"`

  - `"mid-conversation-tool-changes-2026-07-01"`

  - `"compact-2026-01-12"`

  - `"computer-use-2025-11-24"`

  - `"mcp-tunnels-2026-06-22"`

  - `"structured-outputs-2025-11-13"`

  - `"task-budgets-2026-03-13"`

  - `"thinking-display-updates-2026-08-18"`

  - `"mid-conversation-output-config-2026-07-01"`

  - `"thinking-binding-controls-2026-08-01"`

  - `"mid-conversation-system-clear-at-2026-08-21"`

  - `"compact-2026-09-04"`

  - `"inline-tools-2026-09-15"`

  - `"mcp-client-2026-09-15"`

  - `"ce-plugins-2026-09-01"`

  - `"spend-limit-reads-2026-09-26"`

  - `"telemetry-destinations-2026-08-11"`

  - `"webhooks-2026-10-07"`

  - `"admin-user-sign-out-2026-10-08"`

  - `"message-threads-2026-08-12"`

  - `"analytics-usage-cost-2026-08-24"`

  - `"experimental-claude-tag-2026-10-21"`

  - `"admin-ip-allowlist-2026-10-22"`

  - `"ce-claude-code-managed-settings-2026-10-06"`

  - `"ce-connectors-2026-09-16"`

  - `"ce-project-tags-2026-10-09"`

  - `"efs-2026-10-01"`

  - `"google-managed-data-controls-2026-09-01"`

  - `"mcp-client-2026-11-21"`

  - `"platform-efs-attestation-2026-11-05"`

  - `"resumption-2026-10-08"`

  - `"thinking-display-titles-2026-12-01"`

  - `"user-profiles-billing-2026-10-01"`

### Body parameters

- `value: string`

  The value to add, 1 to 256 characters. If an exact, case-sensitive match is already on the list, it is returned unchanged. An archived value stays archived, so check `archived_at` in the response.

  minLength: 1, maxLength: 256
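
When the value comes from a variable, it has to be escaped before it goes into the JSON body. A minimal sketch, with `value_body` as a hypothetical helper: it escapes only backslashes and double quotes, on the assumption that the input has no control characters, which this endpoint rejects anyway.

```bash
# Hypothetical helper: print the request body for a given value.
# Assumption: the value contains no control or line-break characters.
value_body() {
  local escaped
  # Escape backslashes first so the ones added before quotes are not doubled.
  escaped=$(printf '%s\n' "$1" | sed -e 's/\\/\\\\/g' -e 's/"/\\"/g')
  printf '{"value": "%s"}\n' "$escaped"
}

value_body 'Team "A"'   # prints {"value": "Team \"A\""}
```

The result can be passed to curl as `-d "$(value_body "$VALUE")"`, where `VALUE` is a hypothetical variable holding the text to add.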

### Returns

- `BetaProjectTagValue object`

  One of a tag key's listed values.

  - `type: "project_tag_value"`

    Object type. Always `project_tag_value`.

    default: project_tag_value

  - `archived_at: string or null`

    RFC 3339 datetime at which the value was archived, or `null` while it is active.

    format: date-time

  - `created_at: string`

    RFC 3339 datetime at which the tag key first had this value, whether it was added to the list or set on a project.

    format: date-time

  - `project_tag_key_id: string`

    ID of the tag key the value belongs to (prefixed `tkey_`).

  - `value: string`

    The value's text. Unique within its tag key and matched exactly, including letter case.
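
A successful response does not guarantee the value is active, because an archived value is returned as is. A small sketch of that check follows; `value_state` and its output labels are hypothetical, and it assumes the input is a single `BetaProjectTagValue` object.

```bash
# Hypothetical helper: read one response object on stdin and print its state.
# Assumption: the input holds exactly one archived_at field.
value_state() {
  local body
  body=$(cat)
  if printf '%s\n' "$body" | grep -Eq '"archived_at":[[:space:]]*null'; then
    echo active
  elif printf '%s\n' "$body" | grep -Eq '"archived_at":[[:space:]]*"'; then
    echo archived
  else
    # No archived_at field, for example an error body.
    echo unknown
    return 1
  fi
}
```

A script can treat `archived` as a signal that the value existed before and is still not active.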

### Errors

Any method can also return the general [HTTP errors](https://platform.claude.com/docs/en/api/errors?sdk=http).

Each code below is the value of `error.details.error_code` in the response body.

- `cmek_key_disabled` (HTTP status 400)

  The workspace's customer-managed encryption key is disabled or revoked. Re-enable the key, then retry.

- `invalid_tag_value` (HTTP status 400)

  The tag value breaks a format rule. A value must be a string of 1 to 256 characters with no leading or trailing whitespace, no `anthropic:` prefix in any letter case, and no control, line-break, invisible, or blank-looking characters. A project's tags also accept `null`, which removes a key's value.

- `tag_key_archived` (HTTP status 400)

  The tag key is archived. Values cannot be added to it, and a project's value for it can only be removed or sent back unchanged.

- `tag_key_not_list` (HTTP status 400)

  The tag key accepts any value, so this API does not list its values or add values to it. An owner can switch it to a list in claude.ai's settings.

- `too_many_listed_tag_values` (HTTP status 400)

  The tag key already has the maximum number of active values on its list. Archive values in claude.ai's settings first.

- `sandbox_egress_restricted` (HTTP status 403)

  The request came from a Claude sandbox with restricted network access, which cannot call this endpoint. Send it from outside the sandbox, or from a sandbox with unrestricted network access.
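
Most of the rules behind `invalid_tag_value` can be checked before sending a request. This sketch is a partial pre-check, not the server's validation: `check_tag_value` is a hypothetical name, it assumes the shell counts characters the way the API does, and it does not detect invisible or blank-looking Unicode characters.

```bash
# Hypothetical helper: return 0 if the value passes the local checks, else 1.
check_tag_value() {
  local value="$1" lower

  # Length must be 1 to 256. Assumption: ${#value} matches the API's count.
  if [ "${#value}" -lt 1 ] || [ "${#value}" -gt 256 ]; then return 1; fi

  case "$value" in
    [[:space:]]* | *[[:space:]]) return 1 ;;  # leading or trailing whitespace
    *[[:cntrl:]]*) return 1 ;;                # control characters, incl. newline
  esac

  # Reject the reserved prefix in any letter case.
  lower=$(printf '%s' "$value" | tr '[:upper:]' '[:lower:]')
  case "$lower" in
    anthropic:*) return 1 ;;
  esac

  return 0
}
```

A value that passes can still be rejected by the API, so keep handling the `400` response.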

### Example

```bash
# ANTHROPIC_API_KEY must be an Admin API key with the write:project_tags scope.
curl "https://api.anthropic.com/v1/organizations/apps/project_tag_keys/$PROJECT_TAG_KEY_ID/values" \
    -H 'Content-Type: application/json' \
    -H 'anthropic-version: 2026-10-21' \
    -H 'anthropic-beta: ce-project-tags-2026-10-09' \
    -H "Authorization: Bearer $ANTHROPIC_API_KEY" \
    -d '{
          "value": "x"
        }'
```

#### Response (200)

```json
{
  "archived_at": "2019-12-27T18:11:19.117Z",
  "created_at": "2019-12-27T18:11:19.117Z",
  "project_tag_key_id": "project_tag_key_id",
  "type": "project_tag_value",
  "value": "value"
}
```

## Domain types

### Beta Project Tag Value

- `BetaProjectTagValue object`

  One of a tag key's listed values.

  - `type: "project_tag_value"`

    Object type. Always `project_tag_value`.

    default: project_tag_value

  - `archived_at: string or null`

    RFC 3339 datetime at which the value was archived, or `null` while it is active.

    format: date-time

  - `created_at: string`

    RFC 3339 datetime at which the tag key first had this value, whether it was added to the list or set on a project.

    format: date-time

  - `project_tag_key_id: string`

    ID of the tag key the value belongs to (prefixed `tkey_`).

  - `value: string`

    The value's text. Unique within its tag key and matched exactly, including letter case.
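
Because matching includes letter case, `Team A` and `team a` count as different values. A minimal sketch for spotting such near-duplicates before adding a value: `case_variants` is a hypothetical helper, and it assumes the existing values have already been extracted, one per line.

```bash
# Hypothetical helper: print existing values (stdin, one per line) that differ
# from the candidate only by letter case.
case_variants() {
  # Keep whole-line matches ignoring case, then drop the exact match.
  # "|| true" keeps an empty result from being treated as a failure.
  grep -ixF -- "$1" | grep -vxF -- "$1" || true
}

printf 'Team A\nteam a\nTeam B\n' | case_variants 'Team A'   # prints team a
```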