---
title: Vaults
url: https://platform.claude.com/docs/en/api/beta/vaults
---

# Vaults

## Create a Vault

**POST** `/v1/vaults`

Creates a vault that stores credentials for use by agents during sessions.

### Headers

- `"anthropic-version": optional string`

  The version of the Claude API you want to use.

  See [API versioning](https://platform.claude.com/docs/en/api/versioning?sdk=http) for details and the version history.

- `"anthropic-beta": optional array of AnthropicBeta`

  This endpoint is in beta: requests must send `managed-agents-2026-04-01` in this header.

  - `string`

  - `"computer-use-2024-10-22"`

  - `"computer-use-2025-01-24"`

  - `"output-128k-2025-02-19"`

  - `"mcp-client-2025-04-04"`

  - `"mcp-client-2025-11-20"`

  - `"dev-full-thinking-2025-05-14"`

  - `"interleaved-thinking-2025-05-14"`

  - `"code-execution-2025-05-22"`

  - `"context-1m-2025-08-07"`

  - `"context-management-2025-06-27"`

  - `"model-context-window-exceeded-2025-08-26"`

  - `"fast-mode-2026-02-01"`

  - `"output-300k-2026-03-24"`

  - `"user-profiles-2026-03-24"`

  - `"user-profiles-2026-08-18"`

  - `"user-profiles-2026-09-04"`

  - `"advisor-tool-2026-03-01"`

  - `"managed-agents-2026-04-01"`

  - `"dreaming-2026-04-21"`

  - `"thinking-token-count-2026-05-13"`

  - `"server-side-fallback-2026-06-01"`

  - `"server-side-fallback-2026-07-01"`

  - `"fallback-credit-2026-06-01"`

  - `"fallback-credit-2026-07-01"`

  - `"agent-memory-2026-07-22"`

  - `"mid-conversation-tool-changes-2026-07-01"`

  - `"compact-2026-01-12"`

  - `"computer-use-2025-11-24"`

  - `"mcp-tunnels-2026-06-22"`

  - `"structured-outputs-2025-11-13"`

  - `"task-budgets-2026-03-13"`

  - `"thinking-display-updates-2026-08-18"`

  - `"mid-conversation-output-config-2026-07-01"`

  - `"thinking-binding-controls-2026-08-01"`

  - `"mid-conversation-system-clear-at-2026-08-21"`

  - `"compact-2026-09-04"`

  - `"inline-tools-2026-09-15"`

  - `"mcp-client-2026-09-15"`

  - `"ce-plugins-2026-09-01"`

  - `"spend-limit-reads-2026-09-26"`

  - `"telemetry-destinations-2026-08-11"`

  - `"webhooks-2026-10-07"`

  - `"admin-user-sign-out-2026-10-08"`

  - `"message-threads-2026-08-12"`

  - `"analytics-usage-cost-2026-08-24"`

  - `"experimental-claude-tag-2026-10-21"`

  - `"admin-ip-allowlist-2026-10-22"`

  - `"ce-claude-code-managed-settings-2026-10-06"`

  - `"ce-connectors-2026-09-16"`

  - `"ce-project-tags-2026-10-09"`

  - `"efs-2026-10-01"`

  - `"google-managed-data-controls-2026-09-01"`

  - `"mcp-client-2026-11-21"`

  - `"platform-efs-attestation-2026-11-05"`

  - `"resumption-2026-10-08"`

  - `"thinking-display-titles-2026-12-01"`

  - `"user-profiles-billing-2026-10-01"`

- `"anthropic-workspace-id": optional string`

  Optional header to select the Workspace for this request. The value is a Workspace ID (for example, `wrkspc_011CZkZaBF1tNoB5wlCeusgy`).

  Only needed for credentials that can act on more than one Workspace. A credential that belongs to a specific Workspace may omit it; if sent, it must match that Workspace.
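
These header rules can be folded into one small wrapper. This is a minimal sketch, assuming the direct API host and the header values used in this page's curl examples. The function name `vaults_api` and the variable `ANTHROPIC_WORKSPACE_ID` are hypothetical names chosen for illustration.

```bash
# Hypothetical helper: calls the API with the version, beta, and auth headers.
# Usage: vaults_api PATH [extra curl arguments...]
vaults_api() {
  local path="$1"
  shift
  # ANTHROPIC_WORKSPACE_ID is a hypothetical variable name. The workspace
  # header is added only when it is set and non-empty.
  if [ -n "${ANTHROPIC_WORKSPACE_ID:-}" ]; then
    set -- -H "anthropic-workspace-id: $ANTHROPIC_WORKSPACE_ID" "$@"
  fi
  curl "https://api.anthropic.com$path" \
    -H 'anthropic-version: 2026-10-21' \
    -H 'anthropic-beta: managed-agents-2026-04-01' \
    -H "Authorization: Bearer $ANTHROPIC_API_KEY" \
    "$@"
}
```

With a credential that belongs to one Workspace, leave the variable unset and call, for example, `vaults_api /v1/vaults`.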

### Body parameters

- `display_name: string`

  Human-readable name for the vault. 1-255 characters.

  minLength: 1, maxLength: 255

- `metadata: optional map[string]`

  Arbitrary key-value metadata to attach to the vault. At most 16 pairs, with keys up to 64 characters and values up to 512 characters.
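
The limits on these parameters can be checked locally before a request is sent. This is a minimal sketch: the function `check_vault_input` and its `KEY=VALUE` argument format are hypothetical, and it assumes the shell counts characters the same way the API does, which may not hold for non-ASCII text.

```bash
# Hypothetical helper: returns 0 if the input fits the documented limits.
# Usage: check_vault_input DISPLAY_NAME [KEY=VALUE ...]
check_vault_input() {
  local name="$1" pair key value
  shift
  # Assumption: ${#var} measures length the same way the API does.
  if [ "${#name}" -lt 1 ] || [ "${#name}" -gt 255 ]; then
    echo "display_name must be 1-255 characters" >&2
    return 1
  fi
  if [ "$#" -gt 16 ]; then
    echo "metadata allows at most 16 pairs" >&2
    return 1
  fi
  for pair in "$@"; do
    key="${pair%%=*}"   # text before the first '='
    value="${pair#*=}"  # text after the first '='
    if [ "${#key}" -gt 64 ] || [ "${#value}" -gt 512 ]; then
      echo "metadata pair exceeds the length limits: $key" >&2
      return 1
    fi
  done
  return 0
}
```

For example, `check_vault_input "Example vault" environment=production` succeeds, while an empty display name fails. The API remains the final authority on validation.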

### Returns

- `BetaManagedAgentsVault object`

  A vault that stores credentials for use by agents during sessions.

  - `type: "vault"`

  - `id: string`

    The unique ID of the vault (`vlt_...`).

  - `archived_at: string or null`

    When the vault was archived. Null if not archived.

    format: date-time

  - `created_at: string`

    When the vault was created, as an RFC 3339 timestamp.

    format: date-time

  - `display_name: string`

    Human-readable name for the vault.

  - `metadata: map[string]`

    Arbitrary key-value metadata attached to the vault.

  - `updated_at: string`

    When the vault was last updated, as an RFC 3339 timestamp.

    format: date-time

### Example

```bash
curl https://api.anthropic.com/v1/vaults \
    -H 'Content-Type: application/json' \
    -H 'anthropic-version: 2026-10-21' \
    -H 'anthropic-beta: managed-agents-2026-04-01' \
    -H "Authorization: Bearer $ANTHROPIC_API_KEY" \
    -d '{
          "display_name": "Example vault",
          "metadata": {
            "environment": "production"
          }
        }'
```

#### Response (200)

```json
{
  "id": "vlt_011CZkZDLs7fYzm1hXNPeRjv",
  "archived_at": null,
  "created_at": "2026-03-15T10:00:00Z",
  "display_name": "Example vault",
  "metadata": {
    "environment": "production"
  },
  "type": "vault",
  "updated_at": "2026-03-15T10:00:00Z"
}
```
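
The `id` in this response is the value the other vault endpoints take as `vault_id`. A minimal sketch for capturing it follows; `create_vault` is a hypothetical name, and the `sed` pattern assumes the key and its value appear on the same line of the response.

```bash
# Hypothetical helper: creates a vault and prints its ID (vlt_...).
# Assumption: the name contains no quotes or backslashes (no JSON escaping).
create_vault() {
  local body
  body=$(curl -sS --fail https://api.anthropic.com/v1/vaults \
    -H 'Content-Type: application/json' \
    -H 'anthropic-version: 2026-10-21' \
    -H 'anthropic-beta: managed-agents-2026-04-01' \
    -H "Authorization: Bearer $ANTHROPIC_API_KEY" \
    -d "{\"display_name\": \"$1\"}") || return 1
  # Print the first "id" value that starts with vlt_.
  printf '%s\n' "$body" |
    sed -n 's/.*"id"[[:space:]]*:[[:space:]]*"\(vlt_[^"]*\)".*/\1/p' |
    head -n 1
}
```

Running `VAULT_ID=$(create_vault "Example vault")` sets the variable used by the retrieve, update, delete, and archive examples. Where `jq` is available, `jq -r '.id'` is a more robust way to read the field.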

### Example (Claude Platform on AWS)

```bash
curl https://aws-external-anthropic.$AWS_REGION.api.aws/v1/vaults \
    -H 'Content-Type: application/json' \
    -H 'anthropic-version: 2026-10-21' \
    -H 'anthropic-beta: managed-agents-2026-04-01' \
    --aws-sigv4 "aws:amz:$AWS_REGION:aws-external-anthropic" \
    --user "$AWS_ACCESS_KEY_ID:$AWS_SECRET_ACCESS_KEY" \
    -H "x-amz-security-token: $AWS_SESSION_TOKEN" \
    -H "anthropic-workspace-id: $ANTHROPIC_AWS_WORKSPACE_ID" \
    -d '{
          "display_name": "Example vault",
          "metadata": {
            "environment": "production"
          }
        }'
```

### Example (Google Cloud, Anthropic managed)

```bash
curl https://claude.googleapis.com/v1/projects/$ANTHROPIC_GOOGLE_CLOUD_PROJECT/locations/global/workspaces/$ANTHROPIC_GOOGLE_CLOUD_WORKSPACE_ID/invoke/v1/vaults \
    -H 'Content-Type: application/json' \
    -H 'anthropic-version: 2026-10-21' \
    -H 'anthropic-beta: managed-agents-2026-04-01' \
    -H "Authorization: Bearer $(gcloud auth application-default print-access-token)" \
    -d '{
          "display_name": "Example vault",
          "metadata": {
            "environment": "production"
          }
        }'
```

## List Vaults

**GET** `/v1/vaults`

Lists vaults one page at a time, newest first.

### Query parameters

- `include_archived: optional boolean`

  Whether to include archived vaults in the results. Defaults to `false`.

- `limit: optional number`

  Maximum number of vaults to return per page. Defaults to 20, maximum 100.

  format: int32, maximum: 100

- `page: optional string`

  The `next_page` value from a previous [List Vaults](https://platform.claude.com/docs/en/api/beta/vaults/list?sdk=http) response, to get the next page. Leave it out to get the first page.

### Headers

- `"anthropic-version": optional string`

  The version of the Claude API you want to use.

  See [API versioning](https://platform.claude.com/docs/en/api/versioning?sdk=http) for details and the version history.

- `"anthropic-beta": optional array of AnthropicBeta`

  This endpoint is in beta: requests must send `managed-agents-2026-04-01` in this header.

  - `string`

  - `"computer-use-2024-10-22"`

  - `"computer-use-2025-01-24"`

  - `"output-128k-2025-02-19"`

  - `"mcp-client-2025-04-04"`

  - `"mcp-client-2025-11-20"`

  - `"dev-full-thinking-2025-05-14"`

  - `"interleaved-thinking-2025-05-14"`

  - `"code-execution-2025-05-22"`

  - `"context-1m-2025-08-07"`

  - `"context-management-2025-06-27"`

  - `"model-context-window-exceeded-2025-08-26"`

  - `"fast-mode-2026-02-01"`

  - `"output-300k-2026-03-24"`

  - `"user-profiles-2026-03-24"`

  - `"user-profiles-2026-08-18"`

  - `"user-profiles-2026-09-04"`

  - `"advisor-tool-2026-03-01"`

  - `"managed-agents-2026-04-01"`

  - `"dreaming-2026-04-21"`

  - `"thinking-token-count-2026-05-13"`

  - `"server-side-fallback-2026-06-01"`

  - `"server-side-fallback-2026-07-01"`

  - `"fallback-credit-2026-06-01"`

  - `"fallback-credit-2026-07-01"`

  - `"agent-memory-2026-07-22"`

  - `"mid-conversation-tool-changes-2026-07-01"`

  - `"compact-2026-01-12"`

  - `"computer-use-2025-11-24"`

  - `"mcp-tunnels-2026-06-22"`

  - `"structured-outputs-2025-11-13"`

  - `"task-budgets-2026-03-13"`

  - `"thinking-display-updates-2026-08-18"`

  - `"mid-conversation-output-config-2026-07-01"`

  - `"thinking-binding-controls-2026-08-01"`

  - `"mid-conversation-system-clear-at-2026-08-21"`

  - `"compact-2026-09-04"`

  - `"inline-tools-2026-09-15"`

  - `"mcp-client-2026-09-15"`

  - `"ce-plugins-2026-09-01"`

  - `"spend-limit-reads-2026-09-26"`

  - `"telemetry-destinations-2026-08-11"`

  - `"webhooks-2026-10-07"`

  - `"admin-user-sign-out-2026-10-08"`

  - `"message-threads-2026-08-12"`

  - `"analytics-usage-cost-2026-08-24"`

  - `"experimental-claude-tag-2026-10-21"`

  - `"admin-ip-allowlist-2026-10-22"`

  - `"ce-claude-code-managed-settings-2026-10-06"`

  - `"ce-connectors-2026-09-16"`

  - `"ce-project-tags-2026-10-09"`

  - `"efs-2026-10-01"`

  - `"google-managed-data-controls-2026-09-01"`

  - `"mcp-client-2026-11-21"`

  - `"platform-efs-attestation-2026-11-05"`

  - `"resumption-2026-10-08"`

  - `"thinking-display-titles-2026-12-01"`

  - `"user-profiles-billing-2026-10-01"`

- `"anthropic-workspace-id": optional string`

  Optional header to select the Workspace for this request. The value is a Workspace ID (for example, `wrkspc_011CZkZaBF1tNoB5wlCeusgy`).

  Only needed for credentials that can act on more than one Workspace. A credential that belongs to a specific Workspace may omit it; if sent, it must match that Workspace.

### Returns

- `data: optional array of BetaManagedAgentsVault`

  The vaults on this page, newest first.

  - `type: "vault"`

  - `id: string`

    The unique ID of the vault (`vlt_...`).

  - `archived_at: string or null`

    When the vault was archived. Null if not archived.

    format: date-time

  - `created_at: string`

    When the vault was created, as an RFC 3339 timestamp.

    format: date-time

  - `display_name: string`

    Human-readable name for the vault.

  - `metadata: map[string]`

    Arbitrary key-value metadata attached to the vault.

  - `updated_at: string`

    When the vault was last updated, as an RFC 3339 timestamp.

    format: date-time

- `next_page: optional string or null`

  Pagination token for the next page, or null if there are no more results.

### Example

```bash
curl https://api.anthropic.com/v1/vaults \
    -H 'anthropic-version: 2026-10-21' \
    -H 'anthropic-beta: managed-agents-2026-04-01' \
    -H "Authorization: Bearer $ANTHROPIC_API_KEY"
```

#### Response (200)

```json
{
  "data": [
    {
      "id": "vlt_011CZkZDLs7fYzm1hXNPeRjv",
      "archived_at": null,
      "created_at": "2026-03-15T10:00:00Z",
      "display_name": "Example vault",
      "metadata": {
        "environment": "production"
      },
      "type": "vault",
      "updated_at": "2026-03-15T10:00:00Z"
    }
  ],
  "next_page": "page_MjAyNS0wNS0xNFQwMDowMDowMFo="
}
```
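
To fetch every vault, pass each `next_page` value back as `page` until it is null or absent. This is a minimal sketch of that loop; `list_all_vaults` is a hypothetical name, and the `sed` pattern assumes no vault has a metadata key named `next_page`.

```bash
# Hypothetical helper: prints each page of the vault list as raw JSON.
list_all_vaults() {
  local page="" body
  while :; do
    # Request the largest allowed page size; add the token after page one.
    set -- --data-urlencode "limit=100"
    if [ -n "$page" ]; then
      set -- "$@" --data-urlencode "page=$page"
    fi
    # -G sends the URL-encoded data as query parameters on a GET request.
    body=$(curl -sS --fail -G https://api.anthropic.com/v1/vaults "$@" \
      -H 'anthropic-version: 2026-10-21' \
      -H 'anthropic-beta: managed-agents-2026-04-01' \
      -H "Authorization: Bearer $ANTHROPIC_API_KEY") || return 1
    printf '%s\n' "$body"
    # Assumption: no metadata key is named next_page. A null or missing
    # token does not match the pattern, so page becomes empty.
    page=$(printf '%s\n' "$body" |
      sed -n 's/.*"next_page"[[:space:]]*:[[:space:]]*"\([^"]*\)".*/\1/p' |
      tail -n 1)
    [ -n "$page" ] || break
  done
}
```

The token is URL-encoded because it can contain reserved characters, such as the trailing `=` in the sample response. Where `jq` is available, `jq -r '.next_page // empty'` reads the token without that assumption.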

### Example (Claude Platform on AWS)

```bash
curl https://aws-external-anthropic.$AWS_REGION.api.aws/v1/vaults \
    -H 'anthropic-version: 2026-10-21' \
    -H 'anthropic-beta: managed-agents-2026-04-01' \
    --aws-sigv4 "aws:amz:$AWS_REGION:aws-external-anthropic" \
    --user "$AWS_ACCESS_KEY_ID:$AWS_SECRET_ACCESS_KEY" \
    -H "x-amz-security-token: $AWS_SESSION_TOKEN" \
    -H "anthropic-workspace-id: $ANTHROPIC_AWS_WORKSPACE_ID"
```

### Example (Google Cloud, Anthropic managed)

```bash
curl https://claude.googleapis.com/v1/projects/$ANTHROPIC_GOOGLE_CLOUD_PROJECT/locations/global/workspaces/$ANTHROPIC_GOOGLE_CLOUD_WORKSPACE_ID/invoke/v1/vaults \
    -H 'anthropic-version: 2026-10-21' \
    -H 'anthropic-beta: managed-agents-2026-04-01' \
    -H "Authorization: Bearer $(gcloud auth application-default print-access-token)"
```

## Retrieve a Vault

**GET** `/v1/vaults/{vault_id}`

Retrieves a single vault by ID.

### Path parameters

- `vault_id: string`

  Unique identifier of the vault to retrieve.

### Headers

- `"anthropic-version": optional string`

  The version of the Claude API you want to use.

  See [API versioning](https://platform.claude.com/docs/en/api/versioning?sdk=http) for details and the version history.

- `"anthropic-beta": optional array of AnthropicBeta`

  This endpoint is in beta: requests must send `managed-agents-2026-04-01` in this header.

  - `string`

  - `"computer-use-2024-10-22"`

  - `"computer-use-2025-01-24"`

  - `"output-128k-2025-02-19"`

  - `"mcp-client-2025-04-04"`

  - `"mcp-client-2025-11-20"`

  - `"dev-full-thinking-2025-05-14"`

  - `"interleaved-thinking-2025-05-14"`

  - `"code-execution-2025-05-22"`

  - `"context-1m-2025-08-07"`

  - `"context-management-2025-06-27"`

  - `"model-context-window-exceeded-2025-08-26"`

  - `"fast-mode-2026-02-01"`

  - `"output-300k-2026-03-24"`

  - `"user-profiles-2026-03-24"`

  - `"user-profiles-2026-08-18"`

  - `"user-profiles-2026-09-04"`

  - `"advisor-tool-2026-03-01"`

  - `"managed-agents-2026-04-01"`

  - `"dreaming-2026-04-21"`

  - `"thinking-token-count-2026-05-13"`

  - `"server-side-fallback-2026-06-01"`

  - `"server-side-fallback-2026-07-01"`

  - `"fallback-credit-2026-06-01"`

  - `"fallback-credit-2026-07-01"`

  - `"agent-memory-2026-07-22"`

  - `"mid-conversation-tool-changes-2026-07-01"`

  - `"compact-2026-01-12"`

  - `"computer-use-2025-11-24"`

  - `"mcp-tunnels-2026-06-22"`

  - `"structured-outputs-2025-11-13"`

  - `"task-budgets-2026-03-13"`

  - `"thinking-display-updates-2026-08-18"`

  - `"mid-conversation-output-config-2026-07-01"`

  - `"thinking-binding-controls-2026-08-01"`

  - `"mid-conversation-system-clear-at-2026-08-21"`

  - `"compact-2026-09-04"`

  - `"inline-tools-2026-09-15"`

  - `"mcp-client-2026-09-15"`

  - `"ce-plugins-2026-09-01"`

  - `"spend-limit-reads-2026-09-26"`

  - `"telemetry-destinations-2026-08-11"`

  - `"webhooks-2026-10-07"`

  - `"admin-user-sign-out-2026-10-08"`

  - `"message-threads-2026-08-12"`

  - `"analytics-usage-cost-2026-08-24"`

  - `"experimental-claude-tag-2026-10-21"`

  - `"admin-ip-allowlist-2026-10-22"`

  - `"ce-claude-code-managed-settings-2026-10-06"`

  - `"ce-connectors-2026-09-16"`

  - `"ce-project-tags-2026-10-09"`

  - `"efs-2026-10-01"`

  - `"google-managed-data-controls-2026-09-01"`

  - `"mcp-client-2026-11-21"`

  - `"platform-efs-attestation-2026-11-05"`

  - `"resumption-2026-10-08"`

  - `"thinking-display-titles-2026-12-01"`

  - `"user-profiles-billing-2026-10-01"`

- `"anthropic-workspace-id": optional string`

  Optional header to select the Workspace for this request. The value is a Workspace ID (for example, `wrkspc_011CZkZaBF1tNoB5wlCeusgy`).

  Only needed for credentials that can act on more than one Workspace. A credential that belongs to a specific Workspace may omit it; if sent, it must match that Workspace.

### Returns

- `BetaManagedAgentsVault object`

  A vault that stores credentials for use by agents during sessions.

  - `type: "vault"`

  - `id: string`

    The unique ID of the vault (`vlt_...`).

  - `archived_at: string or null`

    When the vault was archived. Null if not archived.

    format: date-time

  - `created_at: string`

    When the vault was created, as an RFC 3339 timestamp.

    format: date-time

  - `display_name: string`

    Human-readable name for the vault.

  - `metadata: map[string]`

    Arbitrary key-value metadata attached to the vault.

  - `updated_at: string`

    When the vault was last updated, as an RFC 3339 timestamp.

    format: date-time

### Example

```bash
curl https://api.anthropic.com/v1/vaults/$VAULT_ID \
    -H 'anthropic-version: 2026-10-21' \
    -H 'anthropic-beta: managed-agents-2026-04-01' \
    -H "Authorization: Bearer $ANTHROPIC_API_KEY"
```

#### Response (200)

```json
{
  "id": "vlt_011CZkZDLs7fYzm1hXNPeRjv",
  "archived_at": null,
  "created_at": "2026-03-15T10:00:00Z",
  "display_name": "Example vault",
  "metadata": {
    "environment": "production"
  },
  "type": "vault",
  "updated_at": "2026-03-15T10:00:00Z"
}
```
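
Because `archived_at` is null unless the vault has been archived, a script can use it to tell the two states apart. This is a minimal sketch; `vault_status` and its output labels are hypothetical, and it assumes no metadata key is named `archived_at`.

```bash
# Hypothetical helper: prints "archived" or "active" for the given vault ID.
vault_status() {
  local body
  body=$(curl -sS --fail "https://api.anthropic.com/v1/vaults/$1" \
    -H 'anthropic-version: 2026-10-21' \
    -H 'anthropic-beta: managed-agents-2026-04-01' \
    -H "Authorization: Bearer $ANTHROPIC_API_KEY") || return 1
  # A string value (opening quote) means a timestamp is set; null has no quote.
  # Assumption: no metadata key is named archived_at.
  if printf '%s\n' "$body" | grep -q '"archived_at"[[:space:]]*:[[:space:]]*"'; then
    echo archived
  else
    echo active
  fi
}
```

For the sample response, where `archived_at` is null, `vault_status "$VAULT_ID"` would print `active`.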

### Example (Claude Platform on AWS)

```bash
curl https://aws-external-anthropic.$AWS_REGION.api.aws/v1/vaults/$VAULT_ID \
    -H 'anthropic-version: 2026-10-21' \
    -H 'anthropic-beta: managed-agents-2026-04-01' \
    --aws-sigv4 "aws:amz:$AWS_REGION:aws-external-anthropic" \
    --user "$AWS_ACCESS_KEY_ID:$AWS_SECRET_ACCESS_KEY" \
    -H "x-amz-security-token: $AWS_SESSION_TOKEN" \
    -H "anthropic-workspace-id: $ANTHROPIC_AWS_WORKSPACE_ID"
```

### Example (Google Cloud, Anthropic managed)

```bash
curl https://claude.googleapis.com/v1/projects/$ANTHROPIC_GOOGLE_CLOUD_PROJECT/locations/global/workspaces/$ANTHROPIC_GOOGLE_CLOUD_WORKSPACE_ID/invoke/v1/vaults/$VAULT_ID \
    -H 'anthropic-version: 2026-10-21' \
    -H 'anthropic-beta: managed-agents-2026-04-01' \
    -H "Authorization: Bearer $(gcloud auth application-default print-access-token)"
```

## Update a Vault

**POST** `/v1/vaults/{vault_id}`

Updates a vault's display name, metadata, or both.

### Path parameters

- `vault_id: string`

  Unique identifier of the vault to update.

### Headers

- `"anthropic-version": optional string`

  The version of the Claude API you want to use.

  See [API versioning](https://platform.claude.com/docs/en/api/versioning?sdk=http) for details and the version history.

- `"anthropic-beta": optional array of AnthropicBeta`

  This endpoint is in beta: requests must send `managed-agents-2026-04-01` in this header.

  - `string`

  - `"computer-use-2024-10-22"`

  - `"computer-use-2025-01-24"`

  - `"output-128k-2025-02-19"`

  - `"mcp-client-2025-04-04"`

  - `"mcp-client-2025-11-20"`

  - `"dev-full-thinking-2025-05-14"`

  - `"interleaved-thinking-2025-05-14"`

  - `"code-execution-2025-05-22"`

  - `"context-1m-2025-08-07"`

  - `"context-management-2025-06-27"`

  - `"model-context-window-exceeded-2025-08-26"`

  - `"fast-mode-2026-02-01"`

  - `"output-300k-2026-03-24"`

  - `"user-profiles-2026-03-24"`

  - `"user-profiles-2026-08-18"`

  - `"user-profiles-2026-09-04"`

  - `"advisor-tool-2026-03-01"`

  - `"managed-agents-2026-04-01"`

  - `"dreaming-2026-04-21"`

  - `"thinking-token-count-2026-05-13"`

  - `"server-side-fallback-2026-06-01"`

  - `"server-side-fallback-2026-07-01"`

  - `"fallback-credit-2026-06-01"`

  - `"fallback-credit-2026-07-01"`

  - `"agent-memory-2026-07-22"`

  - `"mid-conversation-tool-changes-2026-07-01"`

  - `"compact-2026-01-12"`

  - `"computer-use-2025-11-24"`

  - `"mcp-tunnels-2026-06-22"`

  - `"structured-outputs-2025-11-13"`

  - `"task-budgets-2026-03-13"`

  - `"thinking-display-updates-2026-08-18"`

  - `"mid-conversation-output-config-2026-07-01"`

  - `"thinking-binding-controls-2026-08-01"`

  - `"mid-conversation-system-clear-at-2026-08-21"`

  - `"compact-2026-09-04"`

  - `"inline-tools-2026-09-15"`

  - `"mcp-client-2026-09-15"`

  - `"ce-plugins-2026-09-01"`

  - `"spend-limit-reads-2026-09-26"`

  - `"telemetry-destinations-2026-08-11"`

  - `"webhooks-2026-10-07"`

  - `"admin-user-sign-out-2026-10-08"`

  - `"message-threads-2026-08-12"`

  - `"analytics-usage-cost-2026-08-24"`

  - `"experimental-claude-tag-2026-10-21"`

  - `"admin-ip-allowlist-2026-10-22"`

  - `"ce-claude-code-managed-settings-2026-10-06"`

  - `"ce-connectors-2026-09-16"`

  - `"ce-project-tags-2026-10-09"`

  - `"efs-2026-10-01"`

  - `"google-managed-data-controls-2026-09-01"`

  - `"mcp-client-2026-11-21"`

  - `"platform-efs-attestation-2026-11-05"`

  - `"resumption-2026-10-08"`

  - `"thinking-display-titles-2026-12-01"`

  - `"user-profiles-billing-2026-10-01"`

- `"anthropic-workspace-id": optional string`

  Optional header to select the Workspace for this request. The value is a Workspace ID (for example, `wrkspc_011CZkZaBF1tNoB5wlCeusgy`).

  Only needed for credentials that can act on more than one Workspace. A credential that belongs to a specific Workspace may omit it; if sent, it must match that Workspace.

### Body parameters

- `display_name: optional string or null`

  Updated human-readable name for the vault. 1-255 characters.

  minLength: 1, maxLength: 255

- `metadata: optional map[string] or null`

  Metadata patch. Set a key to a string to upsert it, or to null to delete it. Omitted keys are preserved.
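
The patch rules allow one request to set one key and delete another. This is a minimal sketch; `patch_vault_metadata` is a hypothetical name, and it does no JSON escaping.

```bash
# Hypothetical helper: upserts one metadata key and deletes another.
# Usage: patch_vault_metadata VAULT_ID SET_KEY SET_VALUE DELETE_KEY
patch_vault_metadata() {
  local body
  # A string value upserts the key; null deletes it; other keys are preserved.
  # Assumption: arguments contain no quotes or backslashes (no JSON escaping).
  body=$(printf '{"metadata": {"%s": "%s", "%s": null}}' "$2" "$3" "$4")
  curl -sS --fail "https://api.anthropic.com/v1/vaults/$1" \
    -H 'Content-Type: application/json' \
    -H 'anthropic-version: 2026-10-21' \
    -H 'anthropic-beta: managed-agents-2026-04-01' \
    -H "Authorization: Bearer $ANTHROPIC_API_KEY" \
    -d "$body"
}
```

Suppose a vault has the keys `environment` and `team` (the keys `team` and `region` are hypothetical). Calling `patch_vault_metadata "$VAULT_ID" region eu team` should add `region`, remove `team`, and leave `environment` as it was.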

### Returns

- `BetaManagedAgentsVault object`

  A vault that stores credentials for use by agents during sessions.

  - `type: "vault"`

  - `id: string`

    The unique ID of the vault (`vlt_...`).

  - `archived_at: string or null`

    When the vault was archived. Null if not archived.

    format: date-time

  - `created_at: string`

    When the vault was created, as an RFC 3339 timestamp.

    format: date-time

  - `display_name: string`

    Human-readable name for the vault.

  - `metadata: map[string]`

    Arbitrary key-value metadata attached to the vault.

  - `updated_at: string`

    When the vault was last updated, as an RFC 3339 timestamp.

    format: date-time

### Example

```bash
curl https://api.anthropic.com/v1/vaults/$VAULT_ID \
    -H 'Content-Type: application/json' \
    -H 'anthropic-version: 2026-10-21' \
    -H 'anthropic-beta: managed-agents-2026-04-01' \
    -H "Authorization: Bearer $ANTHROPIC_API_KEY" \
    -d '{
          "display_name": "Example vault",
          "metadata": {
            "environment": "production"
          }
        }'
```

#### Response (200)

```json
{
  "id": "vlt_011CZkZDLs7fYzm1hXNPeRjv",
  "archived_at": null,
  "created_at": "2026-03-15T10:00:00Z",
  "display_name": "Example vault",
  "metadata": {
    "environment": "production"
  },
  "type": "vault",
  "updated_at": "2026-03-15T10:00:00Z"
}
```

### Example (Claude Platform on AWS)

```bash
curl https://aws-external-anthropic.$AWS_REGION.api.aws/v1/vaults/$VAULT_ID \
    -H 'Content-Type: application/json' \
    -H 'anthropic-version: 2026-10-21' \
    -H 'anthropic-beta: managed-agents-2026-04-01' \
    --aws-sigv4 "aws:amz:$AWS_REGION:aws-external-anthropic" \
    --user "$AWS_ACCESS_KEY_ID:$AWS_SECRET_ACCESS_KEY" \
    -H "x-amz-security-token: $AWS_SESSION_TOKEN" \
    -H "anthropic-workspace-id: $ANTHROPIC_AWS_WORKSPACE_ID" \
    -d '{
          "display_name": "Example vault",
          "metadata": {
            "environment": "production"
          }
        }'
```

### Example (Google Cloud, Anthropic managed)

```bash
curl https://claude.googleapis.com/v1/projects/$ANTHROPIC_GOOGLE_CLOUD_PROJECT/locations/global/workspaces/$ANTHROPIC_GOOGLE_CLOUD_WORKSPACE_ID/invoke/v1/vaults/$VAULT_ID \
    -H 'Content-Type: application/json' \
    -H 'anthropic-version: 2026-10-21' \
    -H 'anthropic-beta: managed-agents-2026-04-01' \
    -H "Authorization: Bearer $(gcloud auth application-default print-access-token)" \
    -d '{
          "display_name": "Example vault",
          "metadata": {
            "environment": "production"
          }
        }'
```

## Delete a Vault

**DELETE** `/v1/vaults/{vault_id}`

Deletes a vault and returns a confirmation object.

### Path parameters

- `vault_id: string`

  Unique identifier of the vault to delete.

### Headers

- `"anthropic-version": optional string`

  The version of the Claude API you want to use.

  See [API versioning](https://platform.claude.com/docs/en/api/versioning?sdk=http) for details and the version history.

- `"anthropic-beta": optional array of AnthropicBeta`

  This endpoint is in beta: requests must send `managed-agents-2026-04-01` in this header.

  - `string`

  - `"computer-use-2024-10-22"`

  - `"computer-use-2025-01-24"`

  - `"output-128k-2025-02-19"`

  - `"mcp-client-2025-04-04"`

  - `"mcp-client-2025-11-20"`

  - `"dev-full-thinking-2025-05-14"`

  - `"interleaved-thinking-2025-05-14"`

  - `"code-execution-2025-05-22"`

  - `"context-1m-2025-08-07"`

  - `"context-management-2025-06-27"`

  - `"model-context-window-exceeded-2025-08-26"`

  - `"fast-mode-2026-02-01"`

  - `"output-300k-2026-03-24"`

  - `"user-profiles-2026-03-24"`

  - `"user-profiles-2026-08-18"`

  - `"user-profiles-2026-09-04"`

  - `"advisor-tool-2026-03-01"`

  - `"managed-agents-2026-04-01"`

  - `"dreaming-2026-04-21"`

  - `"thinking-token-count-2026-05-13"`

  - `"server-side-fallback-2026-06-01"`

  - `"server-side-fallback-2026-07-01"`

  - `"fallback-credit-2026-06-01"`

  - `"fallback-credit-2026-07-01"`

  - `"agent-memory-2026-07-22"`

  - `"mid-conversation-tool-changes-2026-07-01"`

  - `"compact-2026-01-12"`

  - `"computer-use-2025-11-24"`

  - `"mcp-tunnels-2026-06-22"`

  - `"structured-outputs-2025-11-13"`

  - `"task-budgets-2026-03-13"`

  - `"thinking-display-updates-2026-08-18"`

  - `"mid-conversation-output-config-2026-07-01"`

  - `"thinking-binding-controls-2026-08-01"`

  - `"mid-conversation-system-clear-at-2026-08-21"`

  - `"compact-2026-09-04"`

  - `"inline-tools-2026-09-15"`

  - `"mcp-client-2026-09-15"`

  - `"ce-plugins-2026-09-01"`

  - `"spend-limit-reads-2026-09-26"`

  - `"telemetry-destinations-2026-08-11"`

  - `"webhooks-2026-10-07"`

  - `"admin-user-sign-out-2026-10-08"`

  - `"message-threads-2026-08-12"`

  - `"analytics-usage-cost-2026-08-24"`

  - `"experimental-claude-tag-2026-10-21"`

  - `"admin-ip-allowlist-2026-10-22"`

  - `"ce-claude-code-managed-settings-2026-10-06"`

  - `"ce-connectors-2026-09-16"`

  - `"ce-project-tags-2026-10-09"`

  - `"efs-2026-10-01"`

  - `"google-managed-data-controls-2026-09-01"`

  - `"mcp-client-2026-11-21"`

  - `"platform-efs-attestation-2026-11-05"`

  - `"resumption-2026-10-08"`

  - `"thinking-display-titles-2026-12-01"`

  - `"user-profiles-billing-2026-10-01"`

- `"anthropic-workspace-id": optional string`

  Optional header to select the Workspace for this request. The value is a Workspace ID (for example, `wrkspc_011CZkZaBF1tNoB5wlCeusgy`).

  Only needed for credentials that can act on more than one Workspace. A credential that belongs to a specific Workspace may omit it; if sent, it must match that Workspace.

### Returns

- `BetaManagedAgentsDeletedVault object`

  Confirmation of a deleted vault.

  - `type: "vault_deleted"`

  - `vault_id: string`

    The unique ID of the deleted vault (`vlt_...`).

  - `id: string`

    **Deprecated**: Use `vault_id` instead; `id` always has the same value.

    The unique ID of the deleted vault (`vlt_...`).

### Example

```bash
curl https://api.anthropic.com/v1/vaults/$VAULT_ID \
    -X DELETE \
    -H 'anthropic-version: 2026-10-21' \
    -H 'anthropic-beta: managed-agents-2026-04-01' \
    -H "Authorization: Bearer $ANTHROPIC_API_KEY"
```

#### Response (200)

```json
{
  "id": "vlt_011CZkZDLs7fYzm1hXNPeRjv",
  "type": "vault_deleted",
  "vault_id": "vlt_011CZkZDLs7fYzm1hXNPeRjv"
}
```
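
Since `id` is deprecated on this response, a script that confirms the deletion should read `vault_id`. This is a minimal sketch; `delete_vault` is a hypothetical name, and the `sed` pattern assumes the key and its value appear on the same line of the response.

```bash
# Hypothetical helper: deletes a vault and returns 0 only if the response
# confirms the same ID in vault_id (the non-deprecated field).
delete_vault() {
  local body deleted
  body=$(curl -sS --fail -X DELETE "https://api.anthropic.com/v1/vaults/$1" \
    -H 'anthropic-version: 2026-10-21' \
    -H 'anthropic-beta: managed-agents-2026-04-01' \
    -H "Authorization: Bearer $ANTHROPIC_API_KEY") || return 1
  # Assumption: "vault_id" and its value are on the same line.
  deleted=$(printf '%s\n' "$body" |
    sed -n 's/.*"vault_id"[[:space:]]*:[[:space:]]*"\([^"]*\)".*/\1/p')
  [ "$deleted" = "$1" ]
}
```

A typical call is `delete_vault "$VAULT_ID" && echo deleted`.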

### Example (Claude Platform on AWS)

```bash
curl https://aws-external-anthropic.$AWS_REGION.api.aws/v1/vaults/$VAULT_ID \
    -X DELETE \
    -H 'anthropic-version: 2026-10-21' \
    -H 'anthropic-beta: managed-agents-2026-04-01' \
    --aws-sigv4 "aws:amz:$AWS_REGION:aws-external-anthropic" \
    --user "$AWS_ACCESS_KEY_ID:$AWS_SECRET_ACCESS_KEY" \
    -H "x-amz-security-token: $AWS_SESSION_TOKEN" \
    -H "anthropic-workspace-id: $ANTHROPIC_AWS_WORKSPACE_ID"
```

### Example (Google Cloud, Anthropic managed)

```bash
curl https://claude.googleapis.com/v1/projects/$ANTHROPIC_GOOGLE_CLOUD_PROJECT/locations/global/workspaces/$ANTHROPIC_GOOGLE_CLOUD_WORKSPACE_ID/invoke/v1/vaults/$VAULT_ID \
    -X DELETE \
    -H 'anthropic-version: 2026-10-21' \
    -H 'anthropic-beta: managed-agents-2026-04-01' \
    -H "Authorization: Bearer $(gcloud auth application-default print-access-token)"
```

## Archive a Vault

**POST** `/v1/vaults/{vault_id}/archive`

Archives a vault. Archived vaults are excluded from List Vaults results unless `include_archived` is `true`.

### Path parameters

- `vault_id: string`

  Unique identifier of the vault to archive.

### Headers

- `"anthropic-version": optional string`

  The version of the Claude API you want to use.

  See [API versioning](https://platform.claude.com/docs/en/api/versioning?sdk=http) for details and the version history.

- `"anthropic-beta": optional array of AnthropicBeta`

  This endpoint is in beta: requests must send `managed-agents-2026-04-01` in this header.

  - `string`

  - `"computer-use-2024-10-22"`

  - `"computer-use-2025-01-24"`

  - `"output-128k-2025-02-19"`

  - `"mcp-client-2025-04-04"`

  - `"mcp-client-2025-11-20"`

  - `"dev-full-thinking-2025-05-14"`

  - `"interleaved-thinking-2025-05-14"`

  - `"code-execution-2025-05-22"`

  - `"context-1m-2025-08-07"`

  - `"context-management-2025-06-27"`

  - `"model-context-window-exceeded-2025-08-26"`

  - `"fast-mode-2026-02-01"`

  - `"output-300k-2026-03-24"`

  - `"user-profiles-2026-03-24"`

  - `"user-profiles-2026-08-18"`

  - `"user-profiles-2026-09-04"`

  - `"advisor-tool-2026-03-01"`

  - `"managed-agents-2026-04-01"`

  - `"dreaming-2026-04-21"`

  - `"thinking-token-count-2026-05-13"`

  - `"server-side-fallback-2026-06-01"`

  - `"server-side-fallback-2026-07-01"`

  - `"fallback-credit-2026-06-01"`

  - `"fallback-credit-2026-07-01"`

  - `"agent-memory-2026-07-22"`

  - `"mid-conversation-tool-changes-2026-07-01"`

  - `"compact-2026-01-12"`

  - `"computer-use-2025-11-24"`

  - `"mcp-tunnels-2026-06-22"`

  - `"structured-outputs-2025-11-13"`

  - `"task-budgets-2026-03-13"`

  - `"thinking-display-updates-2026-08-18"`

  - `"mid-conversation-output-config-2026-07-01"`

  - `"thinking-binding-controls-2026-08-01"`

  - `"mid-conversation-system-clear-at-2026-08-21"`

  - `"compact-2026-09-04"`

  - `"inline-tools-2026-09-15"`

  - `"mcp-client-2026-09-15"`

  - `"ce-plugins-2026-09-01"`

  - `"spend-limit-reads-2026-09-26"`

  - `"telemetry-destinations-2026-08-11"`

  - `"webhooks-2026-10-07"`

  - `"admin-user-sign-out-2026-10-08"`

  - `"message-threads-2026-08-12"`

  - `"analytics-usage-cost-2026-08-24"`

  - `"experimental-claude-tag-2026-10-21"`

  - `"admin-ip-allowlist-2026-10-22"`

  - `"ce-claude-code-managed-settings-2026-10-06"`

  - `"ce-connectors-2026-09-16"`

  - `"ce-project-tags-2026-10-09"`

  - `"efs-2026-10-01"`

  - `"google-managed-data-controls-2026-09-01"`

  - `"mcp-client-2026-11-21"`

  - `"platform-efs-attestation-2026-11-05"`

  - `"resumption-2026-10-08"`

  - `"thinking-display-titles-2026-12-01"`

  - `"user-profiles-billing-2026-10-01"`

- `"anthropic-workspace-id": optional string`

  Optional header to select the Workspace for this request. The value is a Workspace ID (for example, `wrkspc_011CZkZaBF1tNoB5wlCeusgy`).

  Only needed for credentials that can act on more than one Workspace. A credential that belongs to a specific Workspace may omit it; if sent, it must match that Workspace.

### Returns

- `BetaManagedAgentsVault object`

  A vault that stores credentials for use by agents during sessions.

  - `type: "vault"`

  - `id: string`

    The unique ID of the vault (`vlt_...`).

  - `archived_at: string or null`

    When the vault was archived. Null if not archived.

    format: date-time

  - `created_at: string`

    When the vault was created, as an RFC 3339 timestamp.

    format: date-time

  - `display_name: string`

    Human-readable name for the vault.

  - `metadata: map[string]`

    Arbitrary key-value metadata attached to the vault.

  - `updated_at: string`

    When the vault was last updated, as an RFC 3339 timestamp.

    format: date-time

### Example

```bash
curl https://api.anthropic.com/v1/vaults/$VAULT_ID/archive \
    -X POST \
    -H 'Content-Length: 0' \
    -H 'anthropic-version: 2026-10-21' \
    -H 'anthropic-beta: managed-agents-2026-04-01' \
    -H "Authorization: Bearer $ANTHROPIC_API_KEY"
```

#### Response (200)

```json
{
  "id": "vlt_011CZkZDLs7fYzm1hXNPeRjv",
  "archived_at": null,
  "created_at": "2026-03-15T10:00:00Z",
  "display_name": "Example vault",
  "metadata": {
    "environment": "production"
  },
  "type": "vault",
  "updated_at": "2026-03-15T10:00:00Z"
}
```
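
The effect of archiving can be observed through the `include_archived` parameter of List Vaults. This is a minimal sketch; `archive_vault` and `vault_listed` are hypothetical names, and the check assumes the vault falls on the first page of up to 100 results.

```bash
# Hypothetical helper: archives the given vault and discards the response.
archive_vault() {
  curl -sS --fail -X POST "https://api.anthropic.com/v1/vaults/$1/archive" \
    -H 'Content-Length: 0' \
    -H 'anthropic-version: 2026-10-21' \
    -H 'anthropic-beta: managed-agents-2026-04-01' \
    -H "Authorization: Bearer $ANTHROPIC_API_KEY" > /dev/null
}

# Hypothetical helper: returns 0 if the vault ID appears in the listing.
# Usage: vault_listed VAULT_ID true|false   (the include_archived value)
# Assumption: the vault is on the first page (limit=100).
vault_listed() {
  local body
  body=$(curl -sS --fail -G https://api.anthropic.com/v1/vaults \
    --data-urlencode "limit=100" \
    --data-urlencode "include_archived=$2" \
    -H 'anthropic-version: 2026-10-21' \
    -H 'anthropic-beta: managed-agents-2026-04-01' \
    -H "Authorization: Bearer $ANTHROPIC_API_KEY") || return 2
  printf '%s\n' "$body" | grep -qF "\"$1\""
}
```

After `archive_vault "$VAULT_ID"`, `vault_listed "$VAULT_ID" false` should fail and `vault_listed "$VAULT_ID" true` should succeed.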

### Example (Claude Platform on AWS)

```bash
curl https://aws-external-anthropic.$AWS_REGION.api.aws/v1/vaults/$VAULT_ID/archive \
    -X POST \
    -H 'anthropic-version: 2026-10-21' \
    -H 'anthropic-beta: managed-agents-2026-04-01' \
    --aws-sigv4 "aws:amz:$AWS_REGION:aws-external-anthropic" \
    --user "$AWS_ACCESS_KEY_ID:$AWS_SECRET_ACCESS_KEY" \
    -H "x-amz-security-token: $AWS_SESSION_TOKEN" \
    -H "anthropic-workspace-id: $ANTHROPIC_AWS_WORKSPACE_ID"
```

### Example (Google Cloud, Anthropic managed)

```bash
curl https://claude.googleapis.com/v1/projects/$ANTHROPIC_GOOGLE_CLOUD_PROJECT/locations/global/workspaces/$ANTHROPIC_GOOGLE_CLOUD_WORKSPACE_ID/invoke/v1/vaults/$VAULT_ID/archive \
    -X POST \
    -H 'Content-Length: 0' \
    -H 'anthropic-version: 2026-10-21' \
    -H 'anthropic-beta: managed-agents-2026-04-01' \
    -H "Authorization: Bearer $(gcloud auth application-default print-access-token)"
```

## Domain types

### Beta Managed Agents Deleted Vault

- `BetaManagedAgentsDeletedVault object`

  Confirmation of a deleted vault.

  - `type: "vault_deleted"`

  - `vault_id: string`

    The unique ID of the deleted vault (`vlt_...`).

  - `id: string`

    **Deprecated**: Use `vault_id` instead; `id` always has the same value.

    The unique ID of the deleted vault (`vlt_...`).

### Beta Managed Agents Vault

- `BetaManagedAgentsVault object`

  A vault that stores credentials for use by agents during sessions.

  - `type: "vault"`

  - `id: string`

    The unique ID of the vault (`vlt_...`).

  - `archived_at: string or null`

    When the vault was archived. Null if not archived.

    format: date-time

  - `created_at: string`

    When the vault was created, in RFC 3339 format.

    format: date-time

  - `display_name: string`

    Human-readable name for the vault.

  - `metadata: map[string]`

    Arbitrary key-value metadata attached to the vault.

  - `updated_at: string`

    When the vault was last updated, in RFC 3339 format.

    format: date-time

## Vaults › Credentials

### Create a Credential

**POST** `/v1/vaults/{vault_id}/credentials`

Create a credential in the specified vault.

#### Path parameters

- `vault_id: string`

  Identifier of the vault to create the credential in.

#### Headers

- `"anthropic-version": optional string`

  The version of the Claude API you want to use.

  Read more about versioning and our version history [here](https://platform.claude.com/docs/en/api/versioning?sdk=http).

- `"anthropic-beta": optional array of AnthropicBeta`

  This endpoint is in beta: requests must send `managed-agents-2026-04-01` in this header.

  - `string`

  - `"computer-use-2024-10-22"`

  - `"computer-use-2025-01-24"`

  - `"output-128k-2025-02-19"`

  - `"mcp-client-2025-04-04"`

  - `"mcp-client-2025-11-20"`

  - `"dev-full-thinking-2025-05-14"`

  - `"interleaved-thinking-2025-05-14"`

  - `"code-execution-2025-05-22"`

  - `"context-1m-2025-08-07"`

  - `"context-management-2025-06-27"`

  - `"model-context-window-exceeded-2025-08-26"`

  - `"fast-mode-2026-02-01"`

  - `"output-300k-2026-03-24"`

  - `"user-profiles-2026-03-24"`

  - `"user-profiles-2026-08-18"`

  - `"user-profiles-2026-09-04"`

  - `"advisor-tool-2026-03-01"`

  - `"managed-agents-2026-04-01"`

  - `"dreaming-2026-04-21"`

  - `"thinking-token-count-2026-05-13"`

  - `"server-side-fallback-2026-06-01"`

  - `"server-side-fallback-2026-07-01"`

  - `"fallback-credit-2026-06-01"`

  - `"fallback-credit-2026-07-01"`

  - `"agent-memory-2026-07-22"`

  - `"mid-conversation-tool-changes-2026-07-01"`

  - `"compact-2026-01-12"`

  - `"computer-use-2025-11-24"`

  - `"mcp-tunnels-2026-06-22"`

  - `"structured-outputs-2025-11-13"`

  - `"task-budgets-2026-03-13"`

  - `"thinking-display-updates-2026-08-18"`

  - `"mid-conversation-output-config-2026-07-01"`

  - `"thinking-binding-controls-2026-08-01"`

  - `"mid-conversation-system-clear-at-2026-08-21"`

  - `"compact-2026-09-04"`

  - `"inline-tools-2026-09-15"`

  - `"mcp-client-2026-09-15"`

  - `"ce-plugins-2026-09-01"`

  - `"spend-limit-reads-2026-09-26"`

  - `"telemetry-destinations-2026-08-11"`

  - `"webhooks-2026-10-07"`

  - `"admin-user-sign-out-2026-10-08"`

  - `"message-threads-2026-08-12"`

  - `"analytics-usage-cost-2026-08-24"`

  - `"experimental-claude-tag-2026-10-21"`

  - `"admin-ip-allowlist-2026-10-22"`

  - `"ce-claude-code-managed-settings-2026-10-06"`

  - `"ce-connectors-2026-09-16"`

  - `"ce-project-tags-2026-10-09"`

  - `"efs-2026-10-01"`

  - `"google-managed-data-controls-2026-09-01"`

  - `"mcp-client-2026-11-21"`

  - `"platform-efs-attestation-2026-11-05"`

  - `"resumption-2026-10-08"`

  - `"thinking-display-titles-2026-12-01"`

  - `"user-profiles-billing-2026-10-01"`

- `"anthropic-workspace-id": optional string`

  Optional header to select the Workspace for this request. The value is a Workspace ID (for example, `wrkspc_011CZkZaBF1tNoB5wlCeusgy`).

  Only needed when the API credential that authenticates the request can act on more than one Workspace. If that credential belongs to a specific Workspace, you may omit the header; if you send it, it must match that Workspace.
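
These headers can be collected in one place. The following is a minimal sketch that always sends the required beta header and adds `anthropic-workspace-id` only when a Workspace is selected. The function name `api_request` and the variable `ANTHROPIC_WORKSPACE_ID` are hypothetical names chosen for this example.

```bash
# Hypothetical wrapper: api_request ENDPOINT [extra curl arguments...]
api_request() {
  endpoint=$1
  shift
  # Assumption: ANTHROPIC_WORKSPACE_ID is set only when a Workspace must be selected.
  if [ -n "${ANTHROPIC_WORKSPACE_ID:-}" ]; then
    set -- -H "anthropic-workspace-id: $ANTHROPIC_WORKSPACE_ID" "$@"
  fi
  curl -sS "https://api.anthropic.com$endpoint" \
      -H 'anthropic-version: 2026-10-21' \
      -H 'anthropic-beta: managed-agents-2026-04-01' \
      -H "Authorization: Bearer $ANTHROPIC_API_KEY" \
      "$@"
}
```

For example, `api_request "/v1/vaults/$VAULT_ID/credentials" -H 'Content-Type: application/json' -d @body.json`, where `body.json` is a hypothetical file holding the request body.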

#### Body parameters

- `auth: BetaManagedAgentsMCPOAuthCreateParams or BetaManagedAgentsStaticBearerCreateParams or BetaManagedAgentsEnvironmentVariableCreateParams`

  Authentication configuration for the credential.

  - `BetaManagedAgentsMCPOAuthCreateParams object`

    Parameters for creating an MCP OAuth credential.

    - `type: "mcp_oauth"`

    - `access_token: string`

      The OAuth access token to send to the MCP server.

      minLength: 1, maxLength: 8192, pattern: `^[^\x00-\x1f\x7f]*$`

    - `mcp_server_url: string`

      URL of the MCP server this credential authenticates against.

      minLength: 1, maxLength: 2047

    - `expires_at: optional string or null`

      When `access_token` expires, in RFC 3339 format.

      Must be in the future.

      format: date-time

    - `refresh: optional BetaManagedAgentsMCPOAuthRefreshParams or null`

      Refresh token configuration, if the credential supports token refresh.

      - `client_id: string`

        The OAuth client ID to use when refreshing the access token. It can't be changed after the credential is created.

        minLength: 1, maxLength: 1024

      - `refresh_token: string`

        The OAuth refresh token that the API uses to get a new access token when the current one expires.

        minLength: 1, maxLength: 8192

      - `token_endpoint: string`

        Token endpoint URL used to refresh the access token.

        minLength: 1, maxLength: 2047

      - `token_endpoint_auth: BetaManagedAgentsTokenEndpointAuthNoneParam or BetaManagedAgentsTokenEndpointAuthBasicParam or BetaManagedAgentsTokenEndpointAuthPostParam`

        How the OAuth client authenticates to `token_endpoint` when refreshing the access token.

        - `BetaManagedAgentsTokenEndpointAuthNoneParam object`

          Token endpoint requires no client authentication.

          - `type: "none"`

        - `BetaManagedAgentsTokenEndpointAuthBasicParam object`

          Token endpoint uses HTTP Basic authentication with client credentials.

          - `type: "client_secret_basic"`

          - `client_secret: string`

            The OAuth client secret, sent to `token_endpoint` with HTTP Basic authentication.

            minLength: 1, maxLength: 512

        - `BetaManagedAgentsTokenEndpointAuthPostParam object`

          Token endpoint uses POST body authentication with client credentials.

          - `type: "client_secret_post"`

          - `client_secret: string`

            The OAuth client secret, sent to `token_endpoint` in the POST body.

            minLength: 1, maxLength: 512

      - `resource: optional string or null`

        OAuth resource indicator (RFC 8707).

        minLength: 1, maxLength: 2047

      - `scope: optional string or null`

        OAuth scope for the refresh request.

        minLength: 1, maxLength: 8192

  - `BetaManagedAgentsStaticBearerCreateParams object`

    Parameters for creating a static bearer token credential.

    - `type: "static_bearer"`

    - `token: string`

      The static bearer token to send to the MCP server, such as an API key or personal access token.

      minLength: 1, maxLength: 8192, pattern: `^[^\x00-\x1f\x7f]*$`

    - `mcp_server_url: string`

      URL of the MCP server this credential authenticates against.

      minLength: 1, maxLength: 2047

  - `BetaManagedAgentsEnvironmentVariableCreateParams object`

    Parameters for creating an environment variable credential.

    - `type: "environment_variable"`

    - `networking: BetaManagedAgentsCredentialNetworkingParams`

      The outbound hosts for which the secret value is substituted.

      - `BetaManagedAgentsUnrestrictedCredentialNetworkingParams object`

        Substitute the secret on requests to any host that the session's Environment network policy permits egress to. That policy is the only boundary on where the secret can be sent.

        - `type: "unrestricted"`

      - `BetaManagedAgentsLimitedCredentialNetworkingParams object`

        Substitute the secret only on requests to the listed hosts.

        - `type: "limited"`

        - `allowed_hosts: array of string`

          The destination hosts of the outbound requests that the credential's secret is substituted into.

          Each entry is a bare hostname (`api.example.com`), an IPv4 address (`192.0.2.1`), or a `*.` wildcard (`*.example.com`). URLs, ports, paths, and IPv6 addresses aren't accepted. The list can have up to 16 entries.

    - `secret_name: string`

      Name of the environment variable. It can't be changed after the credential is created.

      minLength: 1, maxLength: 255, pattern: `^[A-Z_][A-Z0-9_]*$`

    - `secret_value: string`

      The secret to substitute into the agent's outbound requests. It's write-only and never returned in responses.

      minLength: 1, maxLength: 4096, pattern: `^[^\x00-\x1f\x7f]*$`

    - `injection_location: optional BetaManagedAgentsInjectionLocationParams`

      Where in the outbound request the secret value may be substituted.

      - `body: optional boolean`

        Substitute when the placeholder appears in the request body.

      - `header: optional boolean`

        Substitute when the placeholder appears in a request header value.

- `display_name: optional string or null`

  Human-readable name for the credential. Up to 255 characters.

  maxLength: 255

- `metadata: optional map[string]`

  Arbitrary key-value metadata to attach to the credential. Up to 16 pairs, with keys up to 64 characters and values up to 512 characters.
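
The constraints on `secret_name` and `allowed_hosts` can be checked before sending a request. The sketch below mirrors the documented rules only; the function names are hypothetical, the host check is partial (it doesn't verify full hostname or IPv4 syntax), and the API remains the authority on what it accepts.

```bash
# Hypothetical helper: succeed when $1 matches ^[A-Z_][A-Z0-9_]*$ and is 1 to 255 characters.
valid_secret_name() {
  [ "${#1}" -le 255 ] || return 1
  # Letters are listed explicitly so the result doesn't depend on the locale.
  case $1 in
    ''|[0123456789]*|*[!ABCDEFGHIJKLMNOPQRSTUVWXYZ0123456789_]*) return 1 ;;
  esac
}

# Hypothetical helper: partial check of allowed_hosts entries, one per argument.
valid_allowed_hosts() {
  [ "$#" -le 16 ] || return 1
  for entry in "$@"; do
    # Drop a leading "*." so only the hostname part is inspected.
    host=${entry#\*.}
    case $host in
      # ":" catches URLs, ports, and IPv6; "/" catches paths.
      # Assumption: "*" is valid only as the leading "*." wildcard.
      ''|*:*|*/*|*\**) return 1 ;;
    esac
  done
}
```

For example, `valid_allowed_hosts api.example.com '*.example.com'` succeeds, while `valid_allowed_hosts api.example.com:443` fails because ports aren't accepted.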

#### Returns

- `BetaManagedAgentsCredential object`

  A credential stored in a vault. Sensitive fields are never returned in responses.

  - `type: "vault_credential"`

  - `id: string`

    The unique ID of the credential (`vcrd_...`).

  - `archived_at: string or null`

    When the credential was archived. Null if not archived.

    format: date-time

  - `auth: BetaManagedAgentsMCPOAuthAuthResponse or BetaManagedAgentsStaticBearerAuthResponse or BetaManagedAgentsEnvironmentVariableAuthResponse`

    Authentication configuration for this credential.

    - `BetaManagedAgentsMCPOAuthAuthResponse object`

      OAuth credential details for an MCP server.

      - `type: "mcp_oauth"`

      - `mcp_server_url: string`

        URL of the MCP server this credential authenticates against.

      - `expires_at: optional string or null`

        When the credential's access token expires, in RFC 3339 format. Absent if the expiry isn't known.

        format: date-time

      - `refresh: optional BetaManagedAgentsMCPOAuthRefreshResponse or null`

        Refresh token configuration, if the credential supports token refresh.

        - `client_id: string`

          The OAuth client ID used when refreshing the access token.

        - `token_endpoint: string`

          Token endpoint URL used to refresh the access token.

        - `token_endpoint_auth: BetaManagedAgentsTokenEndpointAuthNoneResponse or BetaManagedAgentsTokenEndpointAuthBasicResponse or BetaManagedAgentsTokenEndpointAuthPostResponse`

          How the OAuth client authenticates to `token_endpoint` when refreshing the access token.

          - `BetaManagedAgentsTokenEndpointAuthNoneResponse object`

            Token endpoint requires no client authentication.

            - `type: "none"`

          - `BetaManagedAgentsTokenEndpointAuthBasicResponse object`

            Token endpoint uses HTTP Basic authentication with client credentials.

            - `type: "client_secret_basic"`

          - `BetaManagedAgentsTokenEndpointAuthPostResponse object`

            Token endpoint uses POST body authentication with client credentials.

            - `type: "client_secret_post"`

        - `resource: optional string or null`

          OAuth resource indicator (RFC 8707).

        - `scope: optional string or null`

          OAuth scope for the refresh request.

    - `BetaManagedAgentsStaticBearerAuthResponse object`

      Static bearer token credential details for an MCP server.

      - `type: "static_bearer"`

      - `mcp_server_url: string`

        URL of the MCP server this credential authenticates against.

    - `BetaManagedAgentsEnvironmentVariableAuthResponse object`

      Environment variable credential details. The secret value is never returned.

      - `type: "environment_variable"`

      - `injection_location: BetaManagedAgentsInjectionLocationResponse`

        Where in the outbound request the secret value is substituted.

        - `body: boolean`

          Whether the placeholder is substituted in the request body.

        - `header: boolean`

          Whether the placeholder is substituted in request header values.

      - `networking: BetaManagedAgentsUnrestrictedCredentialNetworkingResponse or BetaManagedAgentsLimitedCredentialNetworkingResponse`

        The outbound hosts for which the secret value is substituted.

        - `BetaManagedAgentsUnrestrictedCredentialNetworkingResponse object`

          The secret is substituted on requests to any host that the session's Environment network policy permits egress to.

          - `type: "unrestricted"`

        - `BetaManagedAgentsLimitedCredentialNetworkingResponse object`

          The secret is substituted only on requests to the listed hosts.

          - `type: "limited"`

          - `allowed_hosts: array of string`

            The destination hosts of the outbound requests that the credential's secret is substituted into.

            A hostname or IPv4 entry must match the request host exactly. A wildcard entry such as `*.example.com` matches any subdomain of `example.com` but not `example.com` itself.

      - `secret_name: string`

        Name of the environment variable.

  - `created_at: string`

    When the credential was created, in RFC 3339 format.

    format: date-time

  - `metadata: map[string]`

    Arbitrary key-value metadata attached to the credential.

  - `updated_at: string`

    When the credential was last updated, in RFC 3339 format.

    format: date-time

  - `vault_id: string`

    Identifier of the vault this credential belongs to.

  - `display_name: optional string or null`

    Human-readable name for the credential.
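
The `allowed_hosts` matching rule can be sketched as follows, which may help predict whether a request will receive the secret. This is an illustration of the documented rule, not the service's implementation. The function names are hypothetical, and it assumes that hosts are already lowercase and that "any subdomain" includes nested ones such as `a.b.example.com`.

```bash
# Hypothetical helper: host_matches HOST ENTRY
host_matches() {
  case $2 in
    \*.*)
      # Keep the leading dot (".example.com") so the apex domain and
      # lookalikes such as "badexample.com" don't match.
      # Assumption: nested subdomains match too.
      suffix=${2#\*}
      case $1 in
        ?*"$suffix") return 0 ;;
      esac
      return 1
      ;;
    *)
      # Hostnames and IPv4 addresses must match exactly.
      [ "$1" = "$2" ]
      ;;
  esac
}

# Hypothetical helper: host_allowed HOST ENTRY... succeeds if any entry matches.
host_allowed() {
  request_host=$1
  shift
  for entry in "$@"; do
    if host_matches "$request_host" "$entry"; then
      return 0
    fi
  done
  return 1
}
```

Under this rule, covering both a domain and its subdomains takes two entries: `example.com` and `*.example.com`.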

#### Example

```bash
curl https://api.anthropic.com/v1/vaults/$VAULT_ID/credentials \
    -H 'Content-Type: application/json' \
    -H 'anthropic-version: 2026-10-21' \
    -H 'anthropic-beta: managed-agents-2026-04-01' \
    -H "Authorization: Bearer $ANTHROPIC_API_KEY" \
    -d '{
          "auth": {
            "token": "bearer_exampletoken",
            "mcp_server_url": "https://example-server.modelcontextprotocol.io/sse",
            "type": "static_bearer"
          },
          "display_name": "Example credential",
          "metadata": {
            "environment": "production"
          }
        }'
```

##### Response (200)

```json
{
  "id": "vcrd_011CZkZEMt8gZan2iYPQfSkw",
  "archived_at": null,
  "auth": {
    "mcp_server_url": "https://example-server.modelcontextprotocol.io/sse",
    "type": "static_bearer"
  },
  "created_at": "2026-03-15T10:00:00Z",
  "metadata": {
    "environment": "production"
  },
  "type": "vault_credential",
  "updated_at": "2026-03-15T10:00:00Z",
  "vault_id": "vlt_011CZkZDLs7fYzm1hXNPeRjv",
  "display_name": "Example credential"
}
```
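
An `mcp_oauth` credential uses the same endpoint with a different `auth` object. The following is a minimal sketch that includes refresh configuration with `client_secret_basic`. The function name, the `MCP_*` and `OAUTH_*` variables, and the `token_endpoint` URL are hypothetical, and the values are assumed to contain no characters that need JSON escaping.

```bash
# Hypothetical helper: create an MCP OAuth credential in $VAULT_ID.
# Assumptions: MCP_TOKEN_EXPIRES_AT is a future RFC 3339 timestamp, and the
# interpolated values contain no double quotes or backslashes.
create_oauth_credential() {
  curl -sS "https://api.anthropic.com/v1/vaults/$VAULT_ID/credentials" \
      -H 'Content-Type: application/json' \
      -H 'anthropic-version: 2026-10-21' \
      -H 'anthropic-beta: managed-agents-2026-04-01' \
      -H "Authorization: Bearer $ANTHROPIC_API_KEY" \
      -d @- <<EOF
{
  "auth": {
    "type": "mcp_oauth",
    "mcp_server_url": "https://example-server.modelcontextprotocol.io/sse",
    "access_token": "$MCP_ACCESS_TOKEN",
    "expires_at": "$MCP_TOKEN_EXPIRES_AT",
    "refresh": {
      "client_id": "$OAUTH_CLIENT_ID",
      "refresh_token": "$MCP_REFRESH_TOKEN",
      "token_endpoint": "https://auth.example.com/oauth/token",
      "token_endpoint_auth": {
        "type": "client_secret_basic",
        "client_secret": "$OAUTH_CLIENT_SECRET"
      }
    }
  },
  "display_name": "Example OAuth credential"
}
EOF
}
```

Reading the body from standard input with `-d @-` keeps the OAuth tokens out of curl's command-line arguments.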

#### Example (Claude Platform on AWS)

```bash
curl https://aws-external-anthropic.$AWS_REGION.api.aws/v1/vaults/$VAULT_ID/credentials \
    -H 'Content-Type: application/json' \
    -H 'anthropic-version: 2026-10-21' \
    -H 'anthropic-beta: managed-agents-2026-04-01' \
    --aws-sigv4 "aws:amz:$AWS_REGION:aws-external-anthropic" \
    --user "$AWS_ACCESS_KEY_ID:$AWS_SECRET_ACCESS_KEY" \
    -H "x-amz-security-token: $AWS_SESSION_TOKEN" \
    -H "anthropic-workspace-id: $ANTHROPIC_AWS_WORKSPACE_ID" \
    -d '{
          "auth": {
            "token": "bearer_exampletoken",
            "mcp_server_url": "https://example-server.modelcontextprotocol.io/sse",
            "type": "static_bearer"
          },
          "display_name": "Example credential",
          "metadata": {
            "environment": "production"
          }
        }'
```

#### Example (Google Cloud, Anthropic managed)

```bash
curl https://claude.googleapis.com/v1/projects/$ANTHROPIC_GOOGLE_CLOUD_PROJECT/locations/global/workspaces/$ANTHROPIC_GOOGLE_CLOUD_WORKSPACE_ID/invoke/v1/vaults/$VAULT_ID/credentials \
    -H 'Content-Type: application/json' \
    -H 'anthropic-version: 2026-10-21' \
    -H 'anthropic-beta: managed-agents-2026-04-01' \
    -H "Authorization: Bearer $(gcloud auth application-default print-access-token)" \
    -d '{
          "auth": {
            "token": "bearer_exampletoken",
            "mcp_server_url": "https://example-server.modelcontextprotocol.io/sse",
            "type": "static_bearer"
          },
          "display_name": "Example credential",
          "metadata": {
            "environment": "production"
          }
        }'
```
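
An `environment_variable` credential can be scoped so that the secret is substituted only in request headers sent to specific hosts. The sketch below shows one such request against `api.anthropic.com`. The function name, the `EXAMPLE_API_KEY` secret name, the `EXAMPLE_SECRET` variable, and the listed hosts are hypothetical, and the secret is assumed to need no JSON escaping.

```bash
# Hypothetical helper: store $EXAMPLE_SECRET in $VAULT_ID as EXAMPLE_API_KEY.
# Assumption: the secret contains no double quotes or backslashes.
create_env_credential() {
  curl -sS "https://api.anthropic.com/v1/vaults/$VAULT_ID/credentials" \
      -H 'Content-Type: application/json' \
      -H 'anthropic-version: 2026-10-21' \
      -H 'anthropic-beta: managed-agents-2026-04-01' \
      -H "Authorization: Bearer $ANTHROPIC_API_KEY" \
      -d @- <<EOF
{
  "auth": {
    "type": "environment_variable",
    "secret_name": "EXAMPLE_API_KEY",
    "secret_value": "$EXAMPLE_SECRET",
    "networking": {
      "type": "limited",
      "allowed_hosts": ["api.example.com", "*.internal.example.com"]
    },
    "injection_location": {
      "header": true,
      "body": false
    }
  },
  "display_name": "Example environment variable credential"
}
EOF
}
```

Choosing `limited` rather than `unrestricted` adds a second boundary on top of the Environment's network policy.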

### List Credentials

**GET** `/v1/vaults/{vault_id}/credentials`

List the credentials in the specified vault, newest first.

#### Path parameters

- `vault_id: string`

  Identifier of the vault to list credentials for.

#### Query parameters

- `include_archived: optional boolean`

  Whether to include archived credentials in the results. Defaults to `false`.

- `limit: optional number`

  Maximum number of credentials to return per page. Defaults to 20; the maximum is 100.

  format: int32, maximum: 100

- `page: optional string`

  The `next_page` value from a previous [List Credentials](https://platform.claude.com/docs/en/api/beta/vaults/credentials/list?sdk=http) response, to get the next page. Leave it out to get the first page.

#### Headers

- `"anthropic-version": optional string`

  The version of the Claude API you want to use.

  Read more about versioning and our version history [here](https://platform.claude.com/docs/en/api/versioning?sdk=http).

- `"anthropic-beta": optional array of AnthropicBeta`

  This endpoint is in beta: requests must send `managed-agents-2026-04-01` in this header.

  - `string`

  - `"computer-use-2024-10-22"`

  - `"computer-use-2025-01-24"`

  - `"output-128k-2025-02-19"`

  - `"mcp-client-2025-04-04"`

  - `"mcp-client-2025-11-20"`

  - `"dev-full-thinking-2025-05-14"`

  - `"interleaved-thinking-2025-05-14"`

  - `"code-execution-2025-05-22"`

  - `"context-1m-2025-08-07"`

  - `"context-management-2025-06-27"`

  - `"model-context-window-exceeded-2025-08-26"`

  - `"fast-mode-2026-02-01"`

  - `"output-300k-2026-03-24"`

  - `"user-profiles-2026-03-24"`

  - `"user-profiles-2026-08-18"`

  - `"user-profiles-2026-09-04"`

  - `"advisor-tool-2026-03-01"`

  - `"managed-agents-2026-04-01"`

  - `"dreaming-2026-04-21"`

  - `"thinking-token-count-2026-05-13"`

  - `"server-side-fallback-2026-06-01"`

  - `"server-side-fallback-2026-07-01"`

  - `"fallback-credit-2026-06-01"`

  - `"fallback-credit-2026-07-01"`

  - `"agent-memory-2026-07-22"`

  - `"mid-conversation-tool-changes-2026-07-01"`

  - `"compact-2026-01-12"`

  - `"computer-use-2025-11-24"`

  - `"mcp-tunnels-2026-06-22"`

  - `"structured-outputs-2025-11-13"`

  - `"task-budgets-2026-03-13"`

  - `"thinking-display-updates-2026-08-18"`

  - `"mid-conversation-output-config-2026-07-01"`

  - `"thinking-binding-controls-2026-08-01"`

  - `"mid-conversation-system-clear-at-2026-08-21"`

  - `"compact-2026-09-04"`

  - `"inline-tools-2026-09-15"`

  - `"mcp-client-2026-09-15"`

  - `"ce-plugins-2026-09-01"`

  - `"spend-limit-reads-2026-09-26"`

  - `"telemetry-destinations-2026-08-11"`

  - `"webhooks-2026-10-07"`

  - `"admin-user-sign-out-2026-10-08"`

  - `"message-threads-2026-08-12"`

  - `"analytics-usage-cost-2026-08-24"`

  - `"experimental-claude-tag-2026-10-21"`

  - `"admin-ip-allowlist-2026-10-22"`

  - `"ce-claude-code-managed-settings-2026-10-06"`

  - `"ce-connectors-2026-09-16"`

  - `"ce-project-tags-2026-10-09"`

  - `"efs-2026-10-01"`

  - `"google-managed-data-controls-2026-09-01"`

  - `"mcp-client-2026-11-21"`

  - `"platform-efs-attestation-2026-11-05"`

  - `"resumption-2026-10-08"`

  - `"thinking-display-titles-2026-12-01"`

  - `"user-profiles-billing-2026-10-01"`

- `"anthropic-workspace-id": optional string`

  Optional header to select the Workspace for this request. The value is a Workspace ID (for example, `wrkspc_011CZkZaBF1tNoB5wlCeusgy`).

  Only needed when the API credential that authenticates the request can act on more than one Workspace. If that credential belongs to a specific Workspace, you may omit the header; if you send it, it must match that Workspace.

#### Returns

- `data: optional array of BetaManagedAgentsCredential`

  The credentials on this page, newest first.

  - `type: "vault_credential"`

  - `id: string`

    The unique ID of the credential (`vcrd_...`).

  - `archived_at: string or null`

    When the credential was archived. Null if not archived.

    format: date-time

  - `auth: BetaManagedAgentsMCPOAuthAuthResponse or BetaManagedAgentsStaticBearerAuthResponse or BetaManagedAgentsEnvironmentVariableAuthResponse`

    Authentication configuration for this credential.

    - `BetaManagedAgentsMCPOAuthAuthResponse object`

      OAuth credential details for an MCP server.

      - `type: "mcp_oauth"`

      - `mcp_server_url: string`

        URL of the MCP server this credential authenticates against.

      - `expires_at: optional string or null`

        When the credential's access token expires, in RFC 3339 format. Absent if the expiry isn't known.

        format: date-time

      - `refresh: optional BetaManagedAgentsMCPOAuthRefreshResponse or null`

        Refresh token configuration, if the credential supports token refresh.

        - `client_id: string`

          The OAuth client ID used when refreshing the access token.

        - `token_endpoint: string`

          Token endpoint URL used to refresh the access token.

        - `token_endpoint_auth: BetaManagedAgentsTokenEndpointAuthNoneResponse or BetaManagedAgentsTokenEndpointAuthBasicResponse or BetaManagedAgentsTokenEndpointAuthPostResponse`

          How the OAuth client authenticates to `token_endpoint` when refreshing the access token.

          - `BetaManagedAgentsTokenEndpointAuthNoneResponse object`

            Token endpoint requires no client authentication.

            - `type: "none"`

          - `BetaManagedAgentsTokenEndpointAuthBasicResponse object`

            Token endpoint uses HTTP Basic authentication with client credentials.

            - `type: "client_secret_basic"`

          - `BetaManagedAgentsTokenEndpointAuthPostResponse object`

            Token endpoint uses POST body authentication with client credentials.

            - `type: "client_secret_post"`

        - `resource: optional string or null`

          OAuth resource indicator (RFC 8707).

        - `scope: optional string or null`

          OAuth scope for the refresh request.

    - `BetaManagedAgentsStaticBearerAuthResponse object`

      Static bearer token credential details for an MCP server.

      - `type: "static_bearer"`

      - `mcp_server_url: string`

        URL of the MCP server this credential authenticates against.

    - `BetaManagedAgentsEnvironmentVariableAuthResponse object`

      Environment variable credential details. The secret value is never returned.

      - `type: "environment_variable"`

      - `injection_location: BetaManagedAgentsInjectionLocationResponse`

        Where in the outbound request the secret value is substituted.

        - `body: boolean`

          Whether the placeholder is substituted in the request body.

        - `header: boolean`

          Whether the placeholder is substituted in request header values.

      - `networking: BetaManagedAgentsUnrestrictedCredentialNetworkingResponse or BetaManagedAgentsLimitedCredentialNetworkingResponse`

        The outbound hosts for which the secret value is substituted.

        - `BetaManagedAgentsUnrestrictedCredentialNetworkingResponse object`

          The secret is substituted on requests to any host that the session's Environment network policy permits egress to.

          - `type: "unrestricted"`

        - `BetaManagedAgentsLimitedCredentialNetworkingResponse object`

          The secret is substituted only on requests to the listed hosts.

          - `type: "limited"`

          - `allowed_hosts: array of string`

            The destination hosts of the outbound requests that the credential's secret is substituted into.

            A hostname or IPv4 entry must match the request host exactly. A wildcard entry such as `*.example.com` matches any subdomain of `example.com` but not `example.com` itself.

      - `secret_name: string`

        Name of the environment variable.

  - `created_at: string`

    When the credential was created, in RFC 3339 format.

    format: date-time

  - `metadata: map[string]`

    Arbitrary key-value metadata attached to the credential.

  - `updated_at: string`

    When the credential was last updated, in RFC 3339 format.

    format: date-time

  - `vault_id: string`

    Identifier of the vault this credential belongs to.

  - `display_name: optional string or null`

    Human-readable name for the credential.

- `next_page: optional string or null`

  Pagination token to pass as `page` to get the next page, or null if there are no more results.

#### Example

```bash
curl https://api.anthropic.com/v1/vaults/$VAULT_ID/credentials \
    -H 'anthropic-version: 2026-10-21' \
    -H 'anthropic-beta: managed-agents-2026-04-01' \
    -H "Authorization: Bearer $ANTHROPIC_API_KEY"
```

##### Response (200)

```json
{
  "data": [
    {
      "id": "vcrd_011CZkZEMt8gZan2iYPQfSkw",
      "archived_at": null,
      "auth": {
        "mcp_server_url": "https://example-server.modelcontextprotocol.io/sse",
        "type": "static_bearer"
      },
      "created_at": "2026-03-15T10:00:00Z",
      "metadata": {
        "environment": "production"
      },
      "type": "vault_credential",
      "updated_at": "2026-03-15T10:00:00Z",
      "vault_id": "vlt_011CZkZDLs7fYzm1hXNPeRjv",
      "display_name": "Example credential"
    }
  ],
  "next_page": "page_MjAyNS0wNS0xNFQwMDowMDowMFo="
}
```
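
To fetch every credential, pass each `next_page` value back as `page` until it is null. A minimal sketch of that loop follows. The function name is hypothetical, and the `sed` extraction is a simplification that assumes no `metadata` key is named `next_page`.

```bash
# Hypothetical helper: print every page of credentials for the vault ID in $1.
list_all_credentials() {
  vault_id=$1
  page=''
  while :; do
    # Omit the page parameter on the first request.
    if [ -n "$page" ]; then
      set -- --data-urlencode "page=$page"
    else
      set --
    fi
    # -G sends the URL-encoded pairs as query parameters.
    body=$(curl -sS --fail -G "https://api.anthropic.com/v1/vaults/$vault_id/credentials" \
        --data-urlencode 'limit=100' \
        --data-urlencode 'include_archived=true' \
        "$@" \
        -H 'anthropic-version: 2026-10-21' \
        -H 'anthropic-beta: managed-agents-2026-04-01' \
        -H "Authorization: Bearer $ANTHROPIC_API_KEY") || return 1
    printf '%s\n' "$body"
    # Empty when next_page is null or absent.
    # Assumption: no metadata key is named "next_page".
    page=$(printf '%s\n' "$body" |
      sed -n 's/.*"next_page"[[:space:]]*:[[:space:]]*"\([^"]*\)".*/\1/p')
    [ -n "$page" ] || break
  done
}
```

URL-encoding the token matters because it can contain characters such as `=`, as the sample `next_page` value does.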

#### Example (Claude Platform on AWS)

```bash
curl https://aws-external-anthropic.$AWS_REGION.api.aws/v1/vaults/$VAULT_ID/credentials \
    -H 'anthropic-version: 2026-10-21' \
    -H 'anthropic-beta: managed-agents-2026-04-01' \
    --aws-sigv4 "aws:amz:$AWS_REGION:aws-external-anthropic" \
    --user "$AWS_ACCESS_KEY_ID:$AWS_SECRET_ACCESS_KEY" \
    -H "x-amz-security-token: $AWS_SESSION_TOKEN" \
    -H "anthropic-workspace-id: $ANTHROPIC_AWS_WORKSPACE_ID"
```

#### Example (Google Cloud, Anthropic managed)

```bash
curl https://claude.googleapis.com/v1/projects/$ANTHROPIC_GOOGLE_CLOUD_PROJECT/locations/global/workspaces/$ANTHROPIC_GOOGLE_CLOUD_WORKSPACE_ID/invoke/v1/vaults/$VAULT_ID/credentials \
    -H 'anthropic-version: 2026-10-21' \
    -H 'anthropic-beta: managed-agents-2026-04-01' \
    -H "Authorization: Bearer $(gcloud auth application-default print-access-token)"
```

### Retrieve a Credential

**GET** `/v1/vaults/{vault_id}/credentials/{credential_id}`

Retrieve a credential from the specified vault by its ID.

#### Path parameters

- `vault_id: string`

  Identifier of the vault containing the credential.

- `credential_id: string`

  Unique identifier of the credential to retrieve.

#### Headers

- `"anthropic-version": optional string`

  The version of the Claude API you want to use.

  Read more about versioning and our version history [here](https://platform.claude.com/docs/en/api/versioning?sdk=http).

- `"anthropic-beta": optional array of AnthropicBeta`

  This endpoint is in beta: requests must send `managed-agents-2026-04-01` in this header.

  - `string`

  - `"computer-use-2024-10-22"`

  - `"computer-use-2025-01-24"`

  - `"output-128k-2025-02-19"`

  - `"mcp-client-2025-04-04"`

  - `"mcp-client-2025-11-20"`

  - `"dev-full-thinking-2025-05-14"`

  - `"interleaved-thinking-2025-05-14"`

  - `"code-execution-2025-05-22"`

  - `"context-1m-2025-08-07"`

  - `"context-management-2025-06-27"`

  - `"model-context-window-exceeded-2025-08-26"`

  - `"fast-mode-2026-02-01"`

  - `"output-300k-2026-03-24"`

  - `"user-profiles-2026-03-24"`

  - `"user-profiles-2026-08-18"`

  - `"user-profiles-2026-09-04"`

  - `"advisor-tool-2026-03-01"`

  - `"managed-agents-2026-04-01"`

  - `"dreaming-2026-04-21"`

  - `"thinking-token-count-2026-05-13"`

  - `"server-side-fallback-2026-06-01"`

  - `"server-side-fallback-2026-07-01"`

  - `"fallback-credit-2026-06-01"`

  - `"fallback-credit-2026-07-01"`

  - `"agent-memory-2026-07-22"`

  - `"mid-conversation-tool-changes-2026-07-01"`

  - `"compact-2026-01-12"`

  - `"computer-use-2025-11-24"`

  - `"mcp-tunnels-2026-06-22"`

  - `"structured-outputs-2025-11-13"`

  - `"task-budgets-2026-03-13"`

  - `"thinking-display-updates-2026-08-18"`

  - `"mid-conversation-output-config-2026-07-01"`

  - `"thinking-binding-controls-2026-08-01"`

  - `"mid-conversation-system-clear-at-2026-08-21"`

  - `"compact-2026-09-04"`

  - `"inline-tools-2026-09-15"`

  - `"mcp-client-2026-09-15"`

  - `"ce-plugins-2026-09-01"`

  - `"spend-limit-reads-2026-09-26"`

  - `"telemetry-destinations-2026-08-11"`

  - `"webhooks-2026-10-07"`

  - `"admin-user-sign-out-2026-10-08"`

  - `"message-threads-2026-08-12"`

  - `"analytics-usage-cost-2026-08-24"`

  - `"experimental-claude-tag-2026-10-21"`

  - `"admin-ip-allowlist-2026-10-22"`

  - `"ce-claude-code-managed-settings-2026-10-06"`

  - `"ce-connectors-2026-09-16"`

  - `"ce-project-tags-2026-10-09"`

  - `"efs-2026-10-01"`

  - `"google-managed-data-controls-2026-09-01"`

  - `"mcp-client-2026-11-21"`

  - `"platform-efs-attestation-2026-11-05"`

  - `"resumption-2026-10-08"`

  - `"thinking-display-titles-2026-12-01"`

  - `"user-profiles-billing-2026-10-01"`

- `"anthropic-workspace-id": optional string`

  Optional header to select the Workspace for this request. The value is a Workspace ID (for example, `wrkspc_011CZkZaBF1tNoB5wlCeusgy`).

  Only needed when the API credential that authenticates the request can act on more than one Workspace. If that credential belongs to a specific Workspace, you may omit the header; if you send it, it must match that Workspace.

#### Returns

- `BetaManagedAgentsCredential object`

  A credential stored in a vault. Sensitive fields are never returned in responses.

  - `type: "vault_credential"`

  - `id: string`

    The unique ID of the credential (`vcrd_...`).

  - `archived_at: string or null`

    When the credential was archived. Null if not archived.

    format: date-time

  - `auth: BetaManagedAgentsMCPOAuthAuthResponse or BetaManagedAgentsStaticBearerAuthResponse or BetaManagedAgentsEnvironmentVariableAuthResponse`

    Authentication configuration for this credential.

    - `BetaManagedAgentsMCPOAuthAuthResponse object`

      OAuth credential details for an MCP server.

      - `type: "mcp_oauth"`

      - `mcp_server_url: string`

        URL of the MCP server this credential authenticates against.

      - `expires_at: optional string or null`

        When the credential's access token expires, in RFC 3339 format. Absent if the expiry isn't known.

        format: date-time

      - `refresh: optional BetaManagedAgentsMCPOAuthRefreshResponse or null`

        Refresh token configuration, if the credential supports token refresh.

        - `client_id: string`

          The OAuth client ID used when refreshing the access token.

        - `token_endpoint: string`

          Token endpoint URL used to refresh the access token.

        - `token_endpoint_auth: BetaManagedAgentsTokenEndpointAuthNoneResponse or BetaManagedAgentsTokenEndpointAuthBasicResponse or BetaManagedAgentsTokenEndpointAuthPostResponse`

          How the OAuth client authenticates to `token_endpoint` when refreshing the access token.

          - `BetaManagedAgentsTokenEndpointAuthNoneResponse object`

            Token endpoint requires no client authentication.

            - `type: "none"`

          - `BetaManagedAgentsTokenEndpointAuthBasicResponse object`

            Token endpoint uses HTTP Basic authentication with client credentials.

            - `type: "client_secret_basic"`

          - `BetaManagedAgentsTokenEndpointAuthPostResponse object`

            Token endpoint uses POST body authentication with client credentials.

            - `type: "client_secret_post"`

        - `resource: optional string or null`

          OAuth resource indicator.

        - `scope: optional string or null`

          OAuth scope for the refresh request.

    - `BetaManagedAgentsStaticBearerAuthResponse object`

      Static bearer token credential details for an MCP server.

      - `type: "static_bearer"`

      - `mcp_server_url: string`

        URL of the MCP server this credential authenticates against.

    - `BetaManagedAgentsEnvironmentVariableAuthResponse object`

      Environment variable credential details. The secret value is never returned.

      - `type: "environment_variable"`

      - `injection_location: BetaManagedAgentsInjectionLocationResponse`

        Where in the outbound request the secret value is substituted.

        - `body: boolean`

          Whether the placeholder is substituted in the request body.

        - `header: boolean`

          Whether the placeholder is substituted in request header values.

      - `networking: BetaManagedAgentsUnrestrictedCredentialNetworkingResponse or BetaManagedAgentsLimitedCredentialNetworkingResponse`

        Which outbound hosts receive requests with the secret value substituted in.

        - `BetaManagedAgentsUnrestrictedCredentialNetworkingResponse object`

          The secret is substituted in requests to any host that the session's Environment network policy allows egress to.

          - `type: "unrestricted"`

        - `BetaManagedAgentsLimitedCredentialNetworkingResponse object`

          The secret is substituted only on requests to the listed hosts.

          - `type: "limited"`

          - `allowed_hosts: array of string`

            The destination hosts whose outbound requests have the credential's secret substituted in.

            A plain entry must match the request host exactly. A wildcard entry such as `*.example.com` matches any subdomain of `example.com` but not `example.com` itself.

      - `secret_name: string`

        Name of the environment variable.

  - `created_at: string`

    When the credential was created, as an RFC 3339 timestamp.

    format: date-time

  - `metadata: map[string]`

    Arbitrary key-value metadata attached to the credential.

  - `updated_at: string`

    When the credential was last updated, as an RFC 3339 timestamp.

    format: date-time

  - `vault_id: string`

    Identifier of the vault this credential belongs to.

  - `display_name: optional string or null`

    Human-readable name for the credential.
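
The `allowed_hosts` matching rule can be sketched locally to predict whether a host is covered by an entry. The `host_matches` helper is hypothetical. It approximates the rule described above and is not the server's implementation.

```bash
# Hypothetical helper: succeeds if host $1 is covered by allowed_hosts entry $2.
host_matches() {
  case $2 in
    '*.'*)
      # Drop the leading "*" and require at least one character before the suffix.
      case $1 in
        ?*"${2#?}") return 0 ;;
        *) return 1 ;;
      esac
      ;;
    *)
      # Plain entries must match the host exactly.
      [ "$1" = "$2" ]
      ;;
  esac
}

for host in api.example.com example.com; do
  if host_matches "$host" '*.example.com'; then
    echo "$host: substituted"
  else
    echo "$host: not substituted"
  fi
done
# api.example.com: substituted
# example.com: not substituted
```

To cover both the apex domain and its subdomains, list `example.com` and `*.example.com` as separate entries.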

#### Example

```bash
curl https://api.anthropic.com/v1/vaults/$VAULT_ID/credentials/$CREDENTIAL_ID \
    -H 'anthropic-version: 2026-10-21' \
    -H 'anthropic-beta: managed-agents-2026-04-01' \
    -H "Authorization: Bearer $ANTHROPIC_API_KEY"
```

##### Response (200)

```json
{
  "id": "vcrd_011CZkZEMt8gZan2iYPQfSkw",
  "archived_at": null,
  "auth": {
    "mcp_server_url": "https://example-server.modelcontextprotocol.io/sse",
    "type": "static_bearer"
  },
  "created_at": "2026-03-15T10:00:00Z",
  "metadata": {
    "environment": "production"
  },
  "type": "vault_credential",
  "updated_at": "2026-03-15T10:00:00Z",
  "vault_id": "vlt_011CZkZDLs7fYzm1hXNPeRjv",
  "display_name": "Example credential"
}
```

#### Example (Claude Platform on AWS)

```bash
curl https://aws-external-anthropic.$AWS_REGION.api.aws/v1/vaults/$VAULT_ID/credentials/$CREDENTIAL_ID \
    -H 'anthropic-version: 2026-10-21' \
    -H 'anthropic-beta: managed-agents-2026-04-01' \
    --aws-sigv4 "aws:amz:$AWS_REGION:aws-external-anthropic" \
    --user "$AWS_ACCESS_KEY_ID:$AWS_SECRET_ACCESS_KEY" \
    -H "x-amz-security-token: $AWS_SESSION_TOKEN" \
    -H "anthropic-workspace-id: $ANTHROPIC_AWS_WORKSPACE_ID"
```

#### Example (Google Cloud, Anthropic managed)

```bash
curl https://claude.googleapis.com/v1/projects/$ANTHROPIC_GOOGLE_CLOUD_PROJECT/locations/global/workspaces/$ANTHROPIC_GOOGLE_CLOUD_WORKSPACE_ID/invoke/v1/vaults/$VAULT_ID/credentials/$CREDENTIAL_ID \
    -H 'anthropic-version: 2026-10-21' \
    -H 'anthropic-beta: managed-agents-2026-04-01' \
    -H "Authorization: Bearer $(gcloud auth application-default print-access-token)"
```

### Update a Credential

**POST** `/v1/vaults/{vault_id}/credentials/{credential_id}`

Updates a credential's authentication settings, display name, or metadata.

#### Path parameters

- `vault_id: string`

  Identifier of the vault containing the credential.

- `credential_id: string`

  Unique identifier of the credential to update.

#### Headers

- `"anthropic-version": optional string`

  The version of the Claude API you want to use.

  Read more about [versioning and our version history](https://platform.claude.com/docs/en/api/versioning?sdk=http).

- `"anthropic-beta": optional array of AnthropicBeta`

  This endpoint is in beta: requests must send `managed-agents-2026-04-01` in this header.

  - `string`

  - `"computer-use-2024-10-22"`

  - `"computer-use-2025-01-24"`

  - `"output-128k-2025-02-19"`

  - `"mcp-client-2025-04-04"`

  - `"mcp-client-2025-11-20"`

  - `"dev-full-thinking-2025-05-14"`

  - `"interleaved-thinking-2025-05-14"`

  - `"code-execution-2025-05-22"`

  - `"context-1m-2025-08-07"`

  - `"context-management-2025-06-27"`

  - `"model-context-window-exceeded-2025-08-26"`

  - `"fast-mode-2026-02-01"`

  - `"output-300k-2026-03-24"`

  - `"user-profiles-2026-03-24"`

  - `"user-profiles-2026-08-18"`

  - `"user-profiles-2026-09-04"`

  - `"advisor-tool-2026-03-01"`

  - `"managed-agents-2026-04-01"`

  - `"dreaming-2026-04-21"`

  - `"thinking-token-count-2026-05-13"`

  - `"server-side-fallback-2026-06-01"`

  - `"server-side-fallback-2026-07-01"`

  - `"fallback-credit-2026-06-01"`

  - `"fallback-credit-2026-07-01"`

  - `"agent-memory-2026-07-22"`

  - `"mid-conversation-tool-changes-2026-07-01"`

  - `"compact-2026-01-12"`

  - `"computer-use-2025-11-24"`

  - `"mcp-tunnels-2026-06-22"`

  - `"structured-outputs-2025-11-13"`

  - `"task-budgets-2026-03-13"`

  - `"thinking-display-updates-2026-08-18"`

  - `"mid-conversation-output-config-2026-07-01"`

  - `"thinking-binding-controls-2026-08-01"`

  - `"mid-conversation-system-clear-at-2026-08-21"`

  - `"compact-2026-09-04"`

  - `"inline-tools-2026-09-15"`

  - `"mcp-client-2026-09-15"`

  - `"ce-plugins-2026-09-01"`

  - `"spend-limit-reads-2026-09-26"`

  - `"telemetry-destinations-2026-08-11"`

  - `"webhooks-2026-10-07"`

  - `"admin-user-sign-out-2026-10-08"`

  - `"message-threads-2026-08-12"`

  - `"analytics-usage-cost-2026-08-24"`

  - `"experimental-claude-tag-2026-10-21"`

  - `"admin-ip-allowlist-2026-10-22"`

  - `"ce-claude-code-managed-settings-2026-10-06"`

  - `"ce-connectors-2026-09-16"`

  - `"ce-project-tags-2026-10-09"`

  - `"efs-2026-10-01"`

  - `"google-managed-data-controls-2026-09-01"`

  - `"mcp-client-2026-11-21"`

  - `"platform-efs-attestation-2026-11-05"`

  - `"resumption-2026-10-08"`

  - `"thinking-display-titles-2026-12-01"`

  - `"user-profiles-billing-2026-10-01"`

- `"anthropic-workspace-id": optional string`

  Optional header to select the Workspace for this request. The value is a Workspace ID (for example, `wrkspc_011CZkZaBF1tNoB5wlCeusgy`).

  Only needed when the API credential authenticating the request can act on more than one Workspace. An API credential that belongs to a specific Workspace may omit the header; if sent, it must match that Workspace.
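
A minimal sketch of combining these headers, sending `anthropic-workspace-id` only when a Workspace ID is configured. The `update_credential` function and the `WORKSPACE_ID` variable are hypothetical names; the URL and header values follow the examples on this page.

```bash
# Hypothetical wrapper: POSTs the JSON body in $1 to the update endpoint.
# WORKSPACE_ID is an assumed variable name; leave it unset to omit the header.
update_credential() {
  curl "https://api.anthropic.com/v1/vaults/$VAULT_ID/credentials/$CREDENTIAL_ID" \
      -H 'Content-Type: application/json' \
      -H 'anthropic-version: 2026-10-21' \
      -H 'anthropic-beta: managed-agents-2026-04-01' \
      -H "Authorization: Bearer $ANTHROPIC_API_KEY" \
      ${WORKSPACE_ID:+-H "anthropic-workspace-id: $WORKSPACE_ID"} \
      -d "$1"
}

# Usage: update_credential '{"display_name": "Example credential"}'
```

The `${WORKSPACE_ID:+...}` expansion is left unquoted on purpose, so it produces no arguments when the variable is unset or empty and two arguments (`-H` and the header) when it is set.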

#### Body parameters

- `auth: optional BetaManagedAgentsMCPOAuthUpdateParams or BetaManagedAgentsStaticBearerUpdateParams or BetaManagedAgentsEnvironmentVariableUpdateParams`

  New authentication settings for the credential. The `type` must match the credential's current type, which can't be changed.

  - `BetaManagedAgentsMCPOAuthUpdateParams object`

    Parameters for updating an MCP OAuth credential. The `mcp_server_url` is immutable.

    - `type: "mcp_oauth"`

    - `access_token: optional string or null`

      The new OAuth access token to replace the stored one.

      minLength: 1, maxLength: 8192, pattern: `^[^\x00-\x1f\x7f]*$`

    - `expires_at: optional string or null`

      When the credential's access token expires, as an RFC 3339 timestamp. Omit it to keep the stored expiry.

      If you send a new `access_token`, also send its `expires_at`; otherwise the new token keeps the old expiry.

      Must be in the future.

      format: date-time

    - `refresh: optional BetaManagedAgentsMCPOAuthRefreshUpdateParams or null`

      Updated refresh token configuration.

      - `refresh_token: optional string or null`

        The new OAuth refresh token to replace the stored one.

        minLength: 1, maxLength: 8192

      - `scope: optional string or null`

        The new OAuth scope for refresh requests. Send an empty string to clear the stored scope.

        maxLength: 8192

      - `token_endpoint_auth: optional BetaManagedAgentsTokenEndpointAuthBasicUpdateParam or BetaManagedAgentsTokenEndpointAuthPostUpdateParam`

        - `BetaManagedAgentsTokenEndpointAuthBasicUpdateParam object`

          Updated HTTP Basic authentication parameters for the token endpoint.

          - `type: "client_secret_basic"`

          - `client_secret: optional string or null`

            A new OAuth client secret to replace the stored one.

            The credential must already use `client_secret_basic` or `client_secret_post`. Its `token_endpoint_auth` type doesn't change, even if you send the other `type` with this secret.

            minLength: 1, maxLength: 512

        - `BetaManagedAgentsTokenEndpointAuthPostUpdateParam object`

          Updated POST body authentication parameters for the token endpoint.

          - `type: "client_secret_post"`

          - `client_secret: optional string or null`

            A new OAuth client secret to replace the stored one.

            The credential must already use `client_secret_basic` or `client_secret_post`. Its `token_endpoint_auth` type doesn't change, even if you send the other `type` with this secret.

            minLength: 1, maxLength: 512

  - `BetaManagedAgentsStaticBearerUpdateParams object`

    Parameters for updating a static bearer token credential. The `mcp_server_url` is immutable.

    - `type: "static_bearer"`

    - `token: optional string or null`

      The new static bearer token to replace the stored one.

      minLength: 1, maxLength: 8192, pattern: `^[^\x00-\x1f\x7f]*$`

  - `BetaManagedAgentsEnvironmentVariableUpdateParams object`

    Parameters for updating an environment variable credential. The `secret_name` is immutable.

    - `type: "environment_variable"`

    - `injection_location: optional BetaManagedAgentsInjectionLocationUpdateParams`

      Updated settings for where in the outbound request the secret value is substituted.

      - `body: optional boolean`

        Whether to substitute the secret when the placeholder appears in the request body.

      - `header: optional boolean`

        Whether to substitute the secret when the placeholder appears in a request header value.

    - `networking: optional BetaManagedAgentsCredentialNetworkingParams or null`

      The new networking scope, which replaces the stored one as a whole.

      - `BetaManagedAgentsUnrestrictedCredentialNetworkingParams object`

        Substitute the secret in requests to any host that the session's Environment network policy allows egress to. That policy is the only limit on where the secret can be sent.

        - `type: "unrestricted"`

      - `BetaManagedAgentsLimitedCredentialNetworkingParams object`

        Substitute the secret only on requests to the listed hosts.

        - `type: "limited"`

        - `allowed_hosts: array of string`

          The destination hosts whose outbound requests have the credential's secret substituted in.

          Each entry is a bare hostname (`api.example.com`), an IPv4 address (`192.0.2.1`), or a `*.` wildcard (`*.example.com`). URLs, ports, paths, and IPv6 addresses aren't accepted. The list can have up to 16 entries.

    - `secret_value: optional string or null`

      The new secret value to replace the stored one.

      minLength: 1, maxLength: 4096, pattern: `^[^\x00-\x1f\x7f]*$`

- `display_name: optional string or null`

  Updated human-readable name for the credential. 1-255 characters.

  minLength: 1, maxLength: 255

- `metadata: optional map[string] or null`

  Metadata patch. Set a key to a string to upsert it, or to null to delete it. Omitted keys are preserved.
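
A minimal sketch of the `metadata` patch semantics: one request that upserts one key and deletes another. The `patch_metadata` function and the `team` key are hypothetical, and the sketch assumes the credential already has an `environment` key.

```bash
# Hypothetical helper: upserts "team" (an example key) and deletes "environment".
# Any other stored keys are omitted from the body, so they are preserved.
patch_metadata() {
  curl "https://api.anthropic.com/v1/vaults/$VAULT_ID/credentials/$CREDENTIAL_ID" \
      -H 'Content-Type: application/json' \
      -H 'anthropic-version: 2026-10-21' \
      -H 'anthropic-beta: managed-agents-2026-04-01' \
      -H "Authorization: Bearer $ANTHROPIC_API_KEY" \
      -d '{"metadata": {"team": "payments", "environment": null}}'
}

# Usage: patch_metadata
```

The deletion uses the JSON literal `null`; the string `"null"` would be stored as a value.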

#### Returns

- `BetaManagedAgentsCredential object`

  A credential stored in a vault. Sensitive fields are never returned in responses.

  - `type: "vault_credential"`

  - `id: string`

    The unique ID of the credential (`vcrd_...`).

  - `archived_at: string or null`

    When the credential was archived. Null if not archived.

    format: date-time

  - `auth: BetaManagedAgentsMCPOAuthAuthResponse or BetaManagedAgentsStaticBearerAuthResponse or BetaManagedAgentsEnvironmentVariableAuthResponse`

    Authentication configuration for this credential.

    - `BetaManagedAgentsMCPOAuthAuthResponse object`

      OAuth credential details for an MCP server.

      - `type: "mcp_oauth"`

      - `mcp_server_url: string`

        URL of the MCP server this credential authenticates against.

      - `expires_at: optional string or null`

        When the credential's access token expires, as an RFC 3339 timestamp. Absent if the expiry isn't known.

        format: date-time

      - `refresh: optional BetaManagedAgentsMCPOAuthRefreshResponse or null`

        Refresh token configuration, if the credential supports token refresh.

        - `client_id: string`

          The OAuth client ID used when refreshing the access token.

        - `token_endpoint: string`

          Token endpoint URL used to refresh the access token.

        - `token_endpoint_auth: BetaManagedAgentsTokenEndpointAuthNoneResponse or BetaManagedAgentsTokenEndpointAuthBasicResponse or BetaManagedAgentsTokenEndpointAuthPostResponse`

          - `BetaManagedAgentsTokenEndpointAuthNoneResponse object`

            Token endpoint requires no client authentication.

            - `type: "none"`

          - `BetaManagedAgentsTokenEndpointAuthBasicResponse object`

            Token endpoint uses HTTP Basic authentication with client credentials.

            - `type: "client_secret_basic"`

          - `BetaManagedAgentsTokenEndpointAuthPostResponse object`

            Token endpoint uses POST body authentication with client credentials.

            - `type: "client_secret_post"`

        - `resource: optional string or null`

          OAuth resource indicator.

        - `scope: optional string or null`

          OAuth scope for the refresh request.

    - `BetaManagedAgentsStaticBearerAuthResponse object`

      Static bearer token credential details for an MCP server.

      - `type: "static_bearer"`

      - `mcp_server_url: string`

        URL of the MCP server this credential authenticates against.

    - `BetaManagedAgentsEnvironmentVariableAuthResponse object`

      Environment variable credential details. The secret value is never returned.

      - `type: "environment_variable"`

      - `injection_location: BetaManagedAgentsInjectionLocationResponse`

        Where in the outbound request the secret value is substituted.

        - `body: boolean`

          Whether the placeholder is substituted in the request body.

        - `header: boolean`

          Whether the placeholder is substituted in request header values.

      - `networking: BetaManagedAgentsUnrestrictedCredentialNetworkingResponse or BetaManagedAgentsLimitedCredentialNetworkingResponse`

        Which outbound hosts receive requests with the secret value substituted in.

        - `BetaManagedAgentsUnrestrictedCredentialNetworkingResponse object`

          The secret is substituted in requests to any host that the session's Environment network policy allows egress to.

          - `type: "unrestricted"`

        - `BetaManagedAgentsLimitedCredentialNetworkingResponse object`

          The secret is substituted only on requests to the listed hosts.

          - `type: "limited"`

          - `allowed_hosts: array of string`

            The destination hosts whose outbound requests have the credential's secret substituted in.

            A plain entry must match the request host exactly. A wildcard entry such as `*.example.com` matches any subdomain of `example.com` but not `example.com` itself.

      - `secret_name: string`

        Name of the environment variable.

  - `created_at: string`

    When the credential was created, as an RFC 3339 timestamp.

    format: date-time

  - `metadata: map[string]`

    Arbitrary key-value metadata attached to the credential.

  - `updated_at: string`

    When the credential was last updated, as an RFC 3339 timestamp.

    format: date-time

  - `vault_id: string`

    Identifier of the vault this credential belongs to.

  - `display_name: optional string or null`

    Human-readable name for the credential.

#### Example

```bash
curl https://api.anthropic.com/v1/vaults/$VAULT_ID/credentials/$CREDENTIAL_ID \
    -H 'Content-Type: application/json' \
    -H 'anthropic-version: 2026-10-21' \
    -H 'anthropic-beta: managed-agents-2026-04-01' \
    -H "Authorization: Bearer $ANTHROPIC_API_KEY" \
    -d '{
          "display_name": "Example credential",
          "metadata": {
            "environment": "production"
          }
        }'
```

##### Response (200)

```json
{
  "id": "vcrd_011CZkZEMt8gZan2iYPQfSkw",
  "archived_at": null,
  "auth": {
    "mcp_server_url": "https://example-server.modelcontextprotocol.io/sse",
    "type": "static_bearer"
  },
  "created_at": "2026-03-15T10:00:00Z",
  "metadata": {
    "environment": "production"
  },
  "type": "vault_credential",
  "updated_at": "2026-03-15T10:00:00Z",
  "vault_id": "vlt_011CZkZDLs7fYzm1hXNPeRjv",
  "display_name": "Example credential"
}
```
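
#### Example (rotate an OAuth access token)

A minimal sketch of replacing the stored token on an `mcp_oauth` credential while sending `expires_at` with it. The `rotate_oauth_token` function is hypothetical, and it assumes you know the token's lifetime in seconds (for example, from your OAuth provider's token response).

```bash
# Hypothetical helper: $1 is the new access token, $2 is its lifetime in seconds (assumed known).
rotate_oauth_token() {
  # Escape backslashes and double quotes so the token is a valid JSON string.
  token=$(printf '%s' "$1" | sed 's/[\\"]/\\&/g')

  # Convert the lifetime to an RFC 3339 UTC timestamp (GNU date first, BSD date as fallback).
  expiry=$(( $(date +%s) + $2 ))
  expires_at=$(date -u -d "@$expiry" +%Y-%m-%dT%H:%M:%SZ 2>/dev/null ||
    date -u -r "$expiry" +%Y-%m-%dT%H:%M:%SZ)

  # Send the body on stdin so the token is not one of curl's command-line arguments.
  printf '{"auth":{"type":"mcp_oauth","access_token":"%s","expires_at":"%s"}}' \
      "$token" "$expires_at" |
    curl "https://api.anthropic.com/v1/vaults/$VAULT_ID/credentials/$CREDENTIAL_ID" \
        -H 'Content-Type: application/json' \
        -H 'anthropic-version: 2026-10-21' \
        -H 'anthropic-beta: managed-agents-2026-04-01' \
        -H "Authorization: Bearer $ANTHROPIC_API_KEY" \
        -d @-
}

# Usage: rotate_oauth_token "$NEW_ACCESS_TOKEN" 3600
```

For a `static_bearer` credential, the `auth` object would instead carry `"type": "static_bearer"` and the new `token`.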

#### Example (Claude Platform on AWS)

```bash
curl https://aws-external-anthropic.$AWS_REGION.api.aws/v1/vaults/$VAULT_ID/credentials/$CREDENTIAL_ID \
    -H 'Content-Type: application/json' \
    -H 'anthropic-version: 2026-10-21' \
    -H 'anthropic-beta: managed-agents-2026-04-01' \
    --aws-sigv4 "aws:amz:$AWS_REGION:aws-external-anthropic" \
    --user "$AWS_ACCESS_KEY_ID:$AWS_SECRET_ACCESS_KEY" \
    -H "x-amz-security-token: $AWS_SESSION_TOKEN" \
    -H "anthropic-workspace-id: $ANTHROPIC_AWS_WORKSPACE_ID" \
    -d '{
          "display_name": "Example credential",
          "metadata": {
            "environment": "production"
          }
        }'
```

#### Example (Google Cloud, Anthropic managed)

```bash
curl https://claude.googleapis.com/v1/projects/$ANTHROPIC_GOOGLE_CLOUD_PROJECT/locations/global/workspaces/$ANTHROPIC_GOOGLE_CLOUD_WORKSPACE_ID/invoke/v1/vaults/$VAULT_ID/credentials/$CREDENTIAL_ID \
    -H 'Content-Type: application/json' \
    -H 'anthropic-version: 2026-10-21' \
    -H 'anthropic-beta: managed-agents-2026-04-01' \
    -H "Authorization: Bearer $(gcloud auth application-default print-access-token)" \
    -d '{
          "display_name": "Example credential",
          "metadata": {
            "environment": "production"
          }
        }'
```
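
#### Example (limit an environment variable credential to specific hosts)

Because `networking` replaces the stored scope as a whole, the request must list every host that should remain allowed. This is a minimal sketch for an `environment_variable` credential. The `set_allowed_hosts` function is hypothetical, and its character check is a loose local approximation of the `allowed_hosts` rules, not the server's validation.

```bash
# Hypothetical helper: each argument becomes one allowed_hosts entry.
set_allowed_hosts() {
  if [ "$#" -gt 16 ]; then
    echo "allowed_hosts accepts at most 16 entries" >&2
    return 1
  fi

  hosts=
  for h in "$@"; do
    # Assumed approximation: allow only letters, digits, ".", "*", and "-",
    # which rejects URLs, ports, paths, and IPv6 addresses.
    case $h in
      ''|*[!A-Za-z0-9.*-]*)
        echo "invalid entry: $h" >&2
        return 1
        ;;
    esac
    hosts="$hosts${hosts:+,}\"$h\""
  done

  printf '{"auth":{"type":"environment_variable","networking":{"type":"limited","allowed_hosts":[%s]}}}' \
      "$hosts" |
    curl "https://api.anthropic.com/v1/vaults/$VAULT_ID/credentials/$CREDENTIAL_ID" \
        -H 'Content-Type: application/json' \
        -H 'anthropic-version: 2026-10-21' \
        -H 'anthropic-beta: managed-agents-2026-04-01' \
        -H "Authorization: Bearer $ANTHROPIC_API_KEY" \
        -d @-
}

# Usage: set_allowed_hosts api.example.com '*.example.com' 192.0.2.1
```

Quote wildcard entries so the shell does not expand them as filename patterns.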

### Delete a Credential

**DELETE** `/v1/vaults/{vault_id}/credentials/{credential_id}`

Deletes a credential from a vault.

#### Path parameters

- `vault_id: string`

  Identifier of the vault containing the credential.

- `credential_id: string`

  Unique identifier of the credential to delete.

#### Headers

- `"anthropic-version": optional string`

  The version of the Claude API you want to use.

  Read more about [versioning and our version history](https://platform.claude.com/docs/en/api/versioning?sdk=http).

- `"anthropic-beta": optional array of AnthropicBeta`

  This endpoint is in beta: requests must send `managed-agents-2026-04-01` in this header.

  - `string`

  - `"computer-use-2024-10-22"`

  - `"computer-use-2025-01-24"`

  - `"output-128k-2025-02-19"`

  - `"mcp-client-2025-04-04"`

  - `"mcp-client-2025-11-20"`

  - `"dev-full-thinking-2025-05-14"`

  - `"interleaved-thinking-2025-05-14"`

  - `"code-execution-2025-05-22"`

  - `"context-1m-2025-08-07"`

  - `"context-management-2025-06-27"`

  - `"model-context-window-exceeded-2025-08-26"`

  - `"fast-mode-2026-02-01"`

  - `"output-300k-2026-03-24"`

  - `"user-profiles-2026-03-24"`

  - `"user-profiles-2026-08-18"`

  - `"user-profiles-2026-09-04"`

  - `"advisor-tool-2026-03-01"`

  - `"managed-agents-2026-04-01"`

  - `"dreaming-2026-04-21"`

  - `"thinking-token-count-2026-05-13"`

  - `"server-side-fallback-2026-06-01"`

  - `"server-side-fallback-2026-07-01"`

  - `"fallback-credit-2026-06-01"`

  - `"fallback-credit-2026-07-01"`

  - `"agent-memory-2026-07-22"`

  - `"mid-conversation-tool-changes-2026-07-01"`

  - `"compact-2026-01-12"`

  - `"computer-use-2025-11-24"`

  - `"mcp-tunnels-2026-06-22"`

  - `"structured-outputs-2025-11-13"`

  - `"task-budgets-2026-03-13"`

  - `"thinking-display-updates-2026-08-18"`

  - `"mid-conversation-output-config-2026-07-01"`

  - `"thinking-binding-controls-2026-08-01"`

  - `"mid-conversation-system-clear-at-2026-08-21"`

  - `"compact-2026-09-04"`

  - `"inline-tools-2026-09-15"`

  - `"mcp-client-2026-09-15"`

  - `"ce-plugins-2026-09-01"`

  - `"spend-limit-reads-2026-09-26"`

  - `"telemetry-destinations-2026-08-11"`

  - `"webhooks-2026-10-07"`

  - `"admin-user-sign-out-2026-10-08"`

  - `"message-threads-2026-08-12"`

  - `"analytics-usage-cost-2026-08-24"`

  - `"experimental-claude-tag-2026-10-21"`

  - `"admin-ip-allowlist-2026-10-22"`

  - `"ce-claude-code-managed-settings-2026-10-06"`

  - `"ce-connectors-2026-09-16"`

  - `"ce-project-tags-2026-10-09"`

  - `"efs-2026-10-01"`

  - `"google-managed-data-controls-2026-09-01"`

  - `"mcp-client-2026-11-21"`

  - `"platform-efs-attestation-2026-11-05"`

  - `"resumption-2026-10-08"`

  - `"thinking-display-titles-2026-12-01"`

  - `"user-profiles-billing-2026-10-01"`

- `"anthropic-workspace-id": optional string`

  Optional header to select the Workspace for this request. The value is a Workspace ID (for example, `wrkspc_011CZkZaBF1tNoB5wlCeusgy`).

  Only needed when the API credential authenticating the request can act on more than one Workspace. An API credential that belongs to a specific Workspace may omit the header; if sent, it must match that Workspace.

#### Returns

- `BetaManagedAgentsDeletedCredential object`

  Confirmation of a deleted credential.

  - `type: "vault_credential_deleted"`

  - `vault_credential_id: string`

    The unique ID of the deleted credential (`vcrd_...`).

  - `id: string`

    **Deprecated**: Use `vault_credential_id` instead; `id` always has the same value.

    The unique ID of the deleted credential (`vcrd_...`).
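
A minimal sketch of reading the deleted ID from `vault_credential_id` rather than the deprecated `id` field. The `delete_credential` function is hypothetical, and the `sed` extraction assumes the field name and its value appear on the same line of the response; a JSON parser such as `jq` is more robust.

```bash
# Hypothetical helper: deletes the credential and prints vault_credential_id.
# Assumption: the key and its value are on the same line of the JSON response.
delete_credential() {
  curl -sS "https://api.anthropic.com/v1/vaults/$VAULT_ID/credentials/$CREDENTIAL_ID" \
      -X DELETE \
      -H 'anthropic-version: 2026-10-21' \
      -H 'anthropic-beta: managed-agents-2026-04-01' \
      -H "Authorization: Bearer $ANTHROPIC_API_KEY" |
    sed -n 's/.*"vault_credential_id": *"\([^"]*\)".*/\1/p'
}

# Usage: deleted_id=$(delete_credential)
```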

#### Example

```bash
curl https://api.anthropic.com/v1/vaults/$VAULT_ID/credentials/$CREDENTIAL_ID \
    -X DELETE \
    -H 'anthropic-version: 2026-10-21' \
    -H 'anthropic-beta: managed-agents-2026-04-01' \
    -H "Authorization: Bearer $ANTHROPIC_API_KEY"
```

##### Response (200)

```json
{
  "id": "vcrd_011CZkZEMt8gZan2iYPQfSkw",
  "type": "vault_credential_deleted",
  "vault_credential_id": "vcrd_011CZkZEMt8gZan2iYPQfSkw"
}
```

#### Example (Claude Platform on AWS)

```bash
curl https://aws-external-anthropic.$AWS_REGION.api.aws/v1/vaults/$VAULT_ID/credentials/$CREDENTIAL_ID \
    -X DELETE \
    -H 'anthropic-version: 2026-10-21' \
    -H 'anthropic-beta: managed-agents-2026-04-01' \
    --aws-sigv4 "aws:amz:$AWS_REGION:aws-external-anthropic" \
    --user "$AWS_ACCESS_KEY_ID:$AWS_SECRET_ACCESS_KEY" \
    -H "x-amz-security-token: $AWS_SESSION_TOKEN" \
    -H "anthropic-workspace-id: $ANTHROPIC_AWS_WORKSPACE_ID"
```

#### Example (Google Cloud, Anthropic managed)

```bash
curl https://claude.googleapis.com/v1/projects/$ANTHROPIC_GOOGLE_CLOUD_PROJECT/locations/global/workspaces/$ANTHROPIC_GOOGLE_CLOUD_WORKSPACE_ID/invoke/v1/vaults/$VAULT_ID/credentials/$CREDENTIAL_ID \
    -X DELETE \
    -H 'anthropic-version: 2026-10-21' \
    -H 'anthropic-beta: managed-agents-2026-04-01' \
    -H "Authorization: Bearer $(gcloud auth application-default print-access-token)"
```

### Archive a Credential

**POST** `/v1/vaults/{vault_id}/credentials/{credential_id}/archive`

Archives a credential in a vault.

#### Path parameters

- `vault_id: string`

  Identifier of the vault containing the credential.

- `credential_id: string`

  Unique identifier of the credential to archive.

#### Headers

- `"anthropic-version": optional string`

  The version of the Claude API you want to use.

  Read more about [versioning and our version history](https://platform.claude.com/docs/en/api/versioning?sdk=http).

- `"anthropic-beta": optional array of AnthropicBeta`

  This endpoint is in beta: requests must send `managed-agents-2026-04-01` in this header.

  - `string`

  - `"computer-use-2024-10-22"`

  - `"computer-use-2025-01-24"`

  - `"output-128k-2025-02-19"`

  - `"mcp-client-2025-04-04"`

  - `"mcp-client-2025-11-20"`

  - `"dev-full-thinking-2025-05-14"`

  - `"interleaved-thinking-2025-05-14"`

  - `"code-execution-2025-05-22"`

  - `"context-1m-2025-08-07"`

  - `"context-management-2025-06-27"`

  - `"model-context-window-exceeded-2025-08-26"`

  - `"fast-mode-2026-02-01"`

  - `"output-300k-2026-03-24"`

  - `"user-profiles-2026-03-24"`

  - `"user-profiles-2026-08-18"`

  - `"user-profiles-2026-09-04"`

  - `"advisor-tool-2026-03-01"`

  - `"managed-agents-2026-04-01"`

  - `"dreaming-2026-04-21"`

  - `"thinking-token-count-2026-05-13"`

  - `"server-side-fallback-2026-06-01"`

  - `"server-side-fallback-2026-07-01"`

  - `"fallback-credit-2026-06-01"`

  - `"fallback-credit-2026-07-01"`

  - `"agent-memory-2026-07-22"`

  - `"mid-conversation-tool-changes-2026-07-01"`

  - `"compact-2026-01-12"`

  - `"computer-use-2025-11-24"`

  - `"mcp-tunnels-2026-06-22"`

  - `"structured-outputs-2025-11-13"`

  - `"task-budgets-2026-03-13"`

  - `"thinking-display-updates-2026-08-18"`

  - `"mid-conversation-output-config-2026-07-01"`

  - `"thinking-binding-controls-2026-08-01"`

  - `"mid-conversation-system-clear-at-2026-08-21"`

  - `"compact-2026-09-04"`

  - `"inline-tools-2026-09-15"`

  - `"mcp-client-2026-09-15"`

  - `"ce-plugins-2026-09-01"`

  - `"spend-limit-reads-2026-09-26"`

  - `"telemetry-destinations-2026-08-11"`

  - `"webhooks-2026-10-07"`

  - `"admin-user-sign-out-2026-10-08"`

  - `"message-threads-2026-08-12"`

  - `"analytics-usage-cost-2026-08-24"`

  - `"experimental-claude-tag-2026-10-21"`

  - `"admin-ip-allowlist-2026-10-22"`

  - `"ce-claude-code-managed-settings-2026-10-06"`

  - `"ce-connectors-2026-09-16"`

  - `"ce-project-tags-2026-10-09"`

  - `"efs-2026-10-01"`

  - `"google-managed-data-controls-2026-09-01"`

  - `"mcp-client-2026-11-21"`

  - `"platform-efs-attestation-2026-11-05"`

  - `"resumption-2026-10-08"`

  - `"thinking-display-titles-2026-12-01"`

  - `"user-profiles-billing-2026-10-01"`

- `"anthropic-workspace-id": optional string`

  Optional header to select the Workspace for this request. The value is a Workspace ID (for example, `wrkspc_011CZkZaBF1tNoB5wlCeusgy`).

  Only needed when the API credential authenticating the request can act on more than one Workspace. An API credential that belongs to a specific Workspace may omit the header; if sent, it must match that Workspace.

#### Returns

- `BetaManagedAgentsCredential object`

  A credential stored in a vault. Sensitive fields are never returned in responses.

  - `type: "vault_credential"`

  - `id: string`

    The unique ID of the credential (`vcrd_...`).

  - `archived_at: string or null`

    When the credential was archived. Null if not archived.

    format: date-time

  - `auth: BetaManagedAgentsMCPOAuthAuthResponse or BetaManagedAgentsStaticBearerAuthResponse or BetaManagedAgentsEnvironmentVariableAuthResponse`

    Authentication configuration for this credential.

    - `BetaManagedAgentsMCPOAuthAuthResponse object`

      OAuth credential details for an MCP server.

      - `type: "mcp_oauth"`

      - `mcp_server_url: string`

        URL of the MCP server this credential authenticates against.

      - `expires_at: optional string or null`

        When the credential's access token expires, as an RFC 3339 timestamp. Absent if the expiry isn't known.

        format: date-time

      - `refresh: optional BetaManagedAgentsMCPOAuthRefreshResponse or null`

        Refresh token configuration, if the credential supports token refresh.

        - `client_id: string`

          The OAuth client ID used when refreshing the access token.

        - `token_endpoint: string`

          Token endpoint URL used to refresh the access token.

        - `token_endpoint_auth: BetaManagedAgentsTokenEndpointAuthNoneResponse or BetaManagedAgentsTokenEndpointAuthBasicResponse or BetaManagedAgentsTokenEndpointAuthPostResponse`

          - `BetaManagedAgentsTokenEndpointAuthNoneResponse object`

            Token endpoint requires no client authentication.

            - `type: "none"`

          - `BetaManagedAgentsTokenEndpointAuthBasicResponse object`

            Token endpoint uses HTTP Basic authentication with client credentials.

            - `type: "client_secret_basic"`

          - `BetaManagedAgentsTokenEndpointAuthPostResponse object`

            Token endpoint uses POST body authentication with client credentials.

            - `type: "client_secret_post"`

        - `resource: optional string or null`

          OAuth resource indicator.

        - `scope: optional string or null`

          OAuth scope for the refresh request.

    - `BetaManagedAgentsStaticBearerAuthResponse object`

      Static bearer token credential details for an MCP server.

      - `type: "static_bearer"`

      - `mcp_server_url: string`

        URL of the MCP server this credential authenticates against.

    - `BetaManagedAgentsEnvironmentVariableAuthResponse object`

      Environment variable credential details. The secret value is never returned.

      - `type: "environment_variable"`

      - `injection_location: BetaManagedAgentsInjectionLocationResponse`

        Where in the outbound request the secret value is substituted.

        - `body: boolean`

          Whether the placeholder is substituted in the request body.

        - `header: boolean`

          Whether the placeholder is substituted in request header values.

      - `networking: BetaManagedAgentsUnrestrictedCredentialNetworkingResponse or BetaManagedAgentsLimitedCredentialNetworkingResponse`

        Which outbound hosts receive requests with the secret value substituted in.

        - `BetaManagedAgentsUnrestrictedCredentialNetworkingResponse object`

          The secret is substituted in requests to any host that the session's Environment network policy allows egress to.

          - `type: "unrestricted"`

        - `BetaManagedAgentsLimitedCredentialNetworkingResponse object`

          The secret is substituted only on requests to the listed hosts.

          - `type: "limited"`

          - `allowed_hosts: array of string`

            The destination hosts whose outbound requests have the credential's secret substituted in.

            A plain entry must match the request host exactly. A wildcard entry such as `*.example.com` matches any subdomain of `example.com` but not `example.com` itself.

      - `secret_name: string`

        Name of the environment variable.

  - `created_at: string`

    When the credential was created, as an RFC 3339 timestamp.

    format: date-time

  - `metadata: map[string]`

    Arbitrary key-value metadata attached to the credential.

  - `updated_at: string`

    When the credential was last updated, as an RFC 3339 timestamp.

    format: date-time

  - `vault_id: string`

    Identifier of the vault this credential belongs to.

  - `display_name: optional string or null`

    Human-readable name for the credential.

#### Example

```bash
curl https://api.anthropic.com/v1/vaults/$VAULT_ID/credentials/$CREDENTIAL_ID/archive \
    -X POST \
    -H 'Content-Length: 0' \
    -H 'anthropic-version: 2026-10-21' \
    -H 'anthropic-beta: managed-agents-2026-04-01' \
    -H "Authorization: Bearer $ANTHROPIC_API_KEY"
```

##### Response (200)

```json
{
  "id": "vcrd_011CZkZEMt8gZan2iYPQfSkw",
  "archived_at": null,
  "auth": {
    "mcp_server_url": "https://example-server.modelcontextprotocol.io/sse",
    "type": "static_bearer"
  },
  "created_at": "2026-03-15T10:00:00Z",
  "metadata": {
    "environment": "production"
  },
  "type": "vault_credential",
  "updated_at": "2026-03-15T10:00:00Z",
  "vault_id": "vlt_011CZkZDLs7fYzm1hXNPeRjv",
  "display_name": "Example credential"
}
```

#### Example (Claude Platform on AWS)

```bash
curl https://aws-external-anthropic.$AWS_REGION.api.aws/v1/vaults/$VAULT_ID/credentials/$CREDENTIAL_ID/archive \
    -X POST \
    -H 'anthropic-version: 2026-10-21' \
    -H 'anthropic-beta: managed-agents-2026-04-01' \
    --aws-sigv4 "aws:amz:$AWS_REGION:aws-external-anthropic" \
    --user "$AWS_ACCESS_KEY_ID:$AWS_SECRET_ACCESS_KEY" \
    -H "x-amz-security-token: $AWS_SESSION_TOKEN" \
    -H "anthropic-workspace-id: $ANTHROPIC_AWS_WORKSPACE_ID"
```

#### Example (Google Cloud, Anthropic managed)

```bash
curl https://claude.googleapis.com/v1/projects/$ANTHROPIC_GOOGLE_CLOUD_PROJECT/locations/global/workspaces/$ANTHROPIC_GOOGLE_CLOUD_WORKSPACE_ID/invoke/v1/vaults/$VAULT_ID/credentials/$CREDENTIAL_ID/archive \
    -X POST \
    -H 'Content-Length: 0' \
    -H 'anthropic-version: 2026-10-21' \
    -H 'anthropic-beta: managed-agents-2026-04-01' \
    -H "Authorization: Bearer $(gcloud auth application-default print-access-token)"
```

### Validate an MCP OAuth Credential

**POST** `/v1/vaults/{vault_id}/credentials/{credential_id}/mcp_oauth_validate`

Validate an MCP OAuth credential by probing it live against its configured MCP server.

#### Path parameters

- `vault_id: string`

  Identifier of the vault containing the credential.

- `credential_id: string`

  Unique identifier of the credential to validate.

#### Headers

- `"anthropic-version": optional string`

  The version of the Claude API you want to use.

  Read more about versioning and our version history [here](https://platform.claude.com/docs/en/api/versioning?sdk=http).

- `"anthropic-beta": optional array of AnthropicBeta`

  This endpoint is in beta: requests must send `managed-agents-2026-04-01` in this header.

  - `string`

  - `"computer-use-2024-10-22"`

  - `"computer-use-2025-01-24"`

  - `"output-128k-2025-02-19"`

  - `"mcp-client-2025-04-04"`

  - `"mcp-client-2025-11-20"`

  - `"dev-full-thinking-2025-05-14"`

  - `"interleaved-thinking-2025-05-14"`

  - `"code-execution-2025-05-22"`

  - `"context-1m-2025-08-07"`

  - `"context-management-2025-06-27"`

  - `"model-context-window-exceeded-2025-08-26"`

  - `"fast-mode-2026-02-01"`

  - `"output-300k-2026-03-24"`

  - `"user-profiles-2026-03-24"`

  - `"user-profiles-2026-08-18"`

  - `"user-profiles-2026-09-04"`

  - `"advisor-tool-2026-03-01"`

  - `"managed-agents-2026-04-01"`

  - `"dreaming-2026-04-21"`

  - `"thinking-token-count-2026-05-13"`

  - `"server-side-fallback-2026-06-01"`

  - `"server-side-fallback-2026-07-01"`

  - `"fallback-credit-2026-06-01"`

  - `"fallback-credit-2026-07-01"`

  - `"agent-memory-2026-07-22"`

  - `"mid-conversation-tool-changes-2026-07-01"`

  - `"compact-2026-01-12"`

  - `"computer-use-2025-11-24"`

  - `"mcp-tunnels-2026-06-22"`

  - `"structured-outputs-2025-11-13"`

  - `"task-budgets-2026-03-13"`

  - `"thinking-display-updates-2026-08-18"`

  - `"mid-conversation-output-config-2026-07-01"`

  - `"thinking-binding-controls-2026-08-01"`

  - `"mid-conversation-system-clear-at-2026-08-21"`

  - `"compact-2026-09-04"`

  - `"inline-tools-2026-09-15"`

  - `"mcp-client-2026-09-15"`

  - `"ce-plugins-2026-09-01"`

  - `"spend-limit-reads-2026-09-26"`

  - `"telemetry-destinations-2026-08-11"`

  - `"webhooks-2026-10-07"`

  - `"admin-user-sign-out-2026-10-08"`

  - `"message-threads-2026-08-12"`

  - `"analytics-usage-cost-2026-08-24"`

  - `"experimental-claude-tag-2026-10-21"`

  - `"admin-ip-allowlist-2026-10-22"`

  - `"ce-claude-code-managed-settings-2026-10-06"`

  - `"ce-connectors-2026-09-16"`

  - `"ce-project-tags-2026-10-09"`

  - `"efs-2026-10-01"`

  - `"google-managed-data-controls-2026-09-01"`

  - `"mcp-client-2026-11-21"`

  - `"platform-efs-attestation-2026-11-05"`

  - `"resumption-2026-10-08"`

  - `"thinking-display-titles-2026-12-01"`

  - `"user-profiles-billing-2026-10-01"`

- `"anthropic-workspace-id": optional string`

  Optional header to select the Workspace for this request. The value is a Workspace ID (for example, `wrkspc_011CZkZaBF1tNoB5wlCeusgy`).

  Only needed when the credential that authenticates the request can act on more than one Workspace. If that credential belongs to a specific Workspace, the header may be omitted; if sent, it must match that Workspace.
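
The header rules above can be sketched as a small helper that always sends the beta flag and adds the Workspace header only when a Workspace ID is given. The `request_headers` name is hypothetical, and the version value is assumed to be the one used in this page's examples.

```bash
# Hypothetical helper: prints one header per line.
# Optional first argument: a Workspace ID.
request_headers() {
  # Assumed version value, copied from the examples on this page.
  echo 'anthropic-version: 2026-10-21'
  # Required while the endpoint is in beta.
  echo 'anthropic-beta: managed-agents-2026-04-01'
  # Sent only when a Workspace must be selected.
  if [ -n "${1:-}" ]; then
    echo "anthropic-workspace-id: $1"
  fi
}

request_headers wrkspc_011CZkZaBF1tNoB5wlCeusgy
# anthropic-version: 2026-10-21
# anthropic-beta: managed-agents-2026-04-01
# anthropic-workspace-id: wrkspc_011CZkZaBF1tNoB5wlCeusgy
```

With curl 7.55.0 or later, the output can be piped into `curl -H @-`, which reads headers from standard input.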

#### Returns

- `BetaManagedAgentsCredentialValidation object`

  Result of live-probing a credential against its configured MCP server.

  - `type: "vault_credential_validation"`

  - `credential_id: string`

    Unique identifier of the credential that was validated.

  - `has_refresh_token: boolean`

    Whether the credential has a refresh token configured.

  - `mcp_probe: BetaManagedAgentsMCPProbe or null`

    Details of the MCP probe step that failed, or `null` if the probe succeeded or there was no access token to test.

    - `http_response: BetaManagedAgentsRefreshHTTPResponse or null`

      The HTTP error response from the MCP server, or `null` if the MCP server didn't return one for the failing step, for example after a timeout or a DNS or TLS failure.

      - `body: string`

        Response body, with sensitive values scrubbed. It may be truncated; see `body_truncated`.

      - `body_truncated: boolean`

        Whether `body` was truncated.

      - `content_type: string`

        Value of the `Content-Type` response header.

      - `status_code: number`

        HTTP status code.

        format: int32

    - `method: string`

      The MCP method that failed (for example, `initialize` or `tools/list`).

  - `refresh: BetaManagedAgentsRefreshObject or null`

    Details of the refresh-token exchange attempted after a 401 response, or `null` if no refresh was attempted.

    - `http_response: BetaManagedAgentsRefreshHTTPResponse or null`

      The captured HTTP error response from the token endpoint, with the same fields as `mcp_probe.http_response`. Populated only when `status` is `failed`.

    - `status: "succeeded" or "failed" or "connect_error" or "no_refresh_token"`

      Outcome of the refresh attempt.

      - `"succeeded"`

        The token endpoint returned a new access token.

      - `"failed"`

        The token endpoint returned an error response. See `http_response` for detail.

      - `"connect_error"`

        The token endpoint could not be reached (DNS, TLS, or connection error).

      - `"no_refresh_token"`

        No refresh token is stored for the credential, so no exchange was attempted.

  - `status: BetaManagedAgentsCredentialValidationStatus`

    Overall verdict of the validation probe.

    - `"valid"`

      The credential successfully authenticated against its MCP server.

    - `"invalid"`

      The probe reached the MCP server and the server rejected the credential, or no access token is stored. If a refresh was attempted, it didn't recover the credential. The end user usually needs to authorize again.

    - `"unknown"`

      The probe couldn't tell whether the credential works, for example because of a network error or because a refresh succeeded but the new access token wasn't tested. Validate the credential again to find out.

  - `validated_at: string`

    When the validation probe was performed.

    format: date-time

  - `vault_id: string`

    Identifier of the vault containing the credential.
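
One way to act on the result is to branch on the top-level `status` and use `refresh.status` only as diagnostic detail. A minimal sketch follows; the `next_step` and `refresh_detail` helpers and their messages are hypothetical, and it assumes an absent `refresh` object is passed in as the string `null`.

```bash
# Hypothetical helper: maps the top-level `status` to a suggested action.
next_step() {
  case $1 in
    valid)   echo 'use the credential' ;;
    invalid) echo 'ask the end user to authorize again' ;;
    unknown) echo 'validate again' ;;
    *)       echo "unrecognized status: $1" >&2; return 1 ;;
  esac
}

# Hypothetical helper: describes `refresh.status` for a log line.
# Assumption: the string "null" stands for a null `refresh` object.
refresh_detail() {
  case $1 in
    succeeded)        echo 'new access token issued' ;;
    failed)           echo 'token endpoint error, see refresh.http_response' ;;
    connect_error)    echo 'token endpoint unreachable' ;;
    no_refresh_token) echo 'no refresh token stored' ;;
    null)             echo 'no refresh attempted' ;;
    *)                echo "unrecognized refresh status: $1" >&2; return 1 ;;
  esac
}

echo "$(next_step unknown) ($(refresh_detail succeeded))"
# validate again (new access token issued)
```

The action depends on `status` alone because a refresh that `succeeded` can still leave the verdict `unknown` when the new access token wasn't tested.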

#### Example

```bash
curl https://api.anthropic.com/v1/vaults/$VAULT_ID/credentials/$CREDENTIAL_ID/mcp_oauth_validate \
    -X POST \
    -H 'Content-Length: 0' \
    -H 'anthropic-version: 2026-10-21' \
    -H 'anthropic-beta: managed-agents-2026-04-01' \
    -H "Authorization: Bearer $ANTHROPIC_API_KEY"
```

##### Response (200)

```json
{
  "credential_id": "vcrd_011CZkZEMt8gZan2iYPQfSkw",
  "has_refresh_token": true,
  "mcp_probe": null,
  "refresh": null,
  "status": "valid",
  "type": "vault_credential_validation",
  "validated_at": "2026-03-15T10:00:00Z",
  "vault_id": "vlt_011CZkZDLs7fYzm1hXNPeRjv"
}
```
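
Because `unknown` means the credential should be validated again, a caller can repeat the request a bounded number of times. This is a sketch under assumptions: `fetch_status` and `validate_with_retry` are hypothetical helpers, `jq` is assumed to be installed, and the attempt count and delay are arbitrary defaults rather than documented limits.

```bash
# Hypothetical helper: calls the endpoint and prints the top-level `status`.
# Prints nothing if the request fails. Assumes jq is installed.
fetch_status() {
  curl -sS --fail \
      "https://api.anthropic.com/v1/vaults/$VAULT_ID/credentials/$CREDENTIAL_ID/mcp_oauth_validate" \
      -X POST \
      -H 'Content-Length: 0' \
      -H 'anthropic-version: 2026-10-21' \
      -H 'anthropic-beta: managed-agents-2026-04-01' \
      -H "Authorization: Bearer $ANTHROPIC_API_KEY" \
    | jq -r '.status'
}

# Hypothetical helper: repeats the call while the verdict is "unknown".
# Arguments: maximum attempts, seconds between attempts (assumed defaults).
validate_with_retry() {
  local max="${1:-3}" delay="${2:-2}" attempt=1 verdict
  while :; do
    verdict=$(fetch_status)
    # An empty verdict means the API request itself failed.
    if [ -z "$verdict" ]; then return 1; fi
    # Stop on a definite verdict or when attempts run out.
    if [ "$verdict" != unknown ] || [ "$attempt" -ge "$max" ]; then
      echo "$verdict"
      return 0
    fi
    attempt=$((attempt + 1))
    sleep "$delay"
  done
}
```

For example, `validate_with_retry 3 2` makes at most three calls and prints the last verdict, which may still be `unknown`.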

#### Example (Claude Platform on AWS)

```bash
curl https://aws-external-anthropic.$AWS_REGION.api.aws/v1/vaults/$VAULT_ID/credentials/$CREDENTIAL_ID/mcp_oauth_validate \
    -X POST \
    -H 'anthropic-version: 2026-10-21' \
    -H 'anthropic-beta: managed-agents-2026-04-01' \
    --aws-sigv4 "aws:amz:$AWS_REGION:aws-external-anthropic" \
    --user "$AWS_ACCESS_KEY_ID:$AWS_SECRET_ACCESS_KEY" \
    -H "x-amz-security-token: $AWS_SESSION_TOKEN" \
    -H "anthropic-workspace-id: $ANTHROPIC_AWS_WORKSPACE_ID"
```

#### Example (Google Cloud, Anthropic managed)

```bash
curl https://claude.googleapis.com/v1/projects/$ANTHROPIC_GOOGLE_CLOUD_PROJECT/locations/global/workspaces/$ANTHROPIC_GOOGLE_CLOUD_WORKSPACE_ID/invoke/v1/vaults/$VAULT_ID/credentials/$CREDENTIAL_ID/mcp_oauth_validate \
    -X POST \
    -H 'Content-Length: 0' \
    -H 'anthropic-version: 2026-10-21' \
    -H 'anthropic-beta: managed-agents-2026-04-01' \
    -H "Authorization: Bearer $(gcloud auth application-default print-access-token)"
```