---
title: Versions (Amazon Bedrock)
url: https://platform.claude.com/docs/en/api/beta/bedrock/agents/versions
---

# Versions (Amazon Bedrock)

## List Agent Versions

**GET** `/anthropic/v1/agents/{agent_id}/versions`

Lists the versions of a single agent, one page at a time.

### Path parameters

- `agent_id: string`

  ID of the agent whose versions you want to list.

### Query parameters

- `limit: optional number`

  Maximum number of results per page. Defaults to 20 and cannot exceed 100.

  format: int32, maximum: 100

- `page: optional string`

  Opaque pagination cursor. Pass the `next_page` value from the previous response to fetch the next page.
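
The path and query parameters combine into one request URL. The following is a minimal sketch of that assembly. The `versions_url` helper is hypothetical, and the host comes from the curl example on this page.

```bash
# versions_url is a hypothetical helper, not part of any SDK or CLI.
# Usage: versions_url REGION AGENT_ID [LIMIT] [PAGE]
versions_url() {
  region="$1"
  agent_id="$2"
  limit="${3:-20}" # documented default
  page="${4:-}"    # empty on the first request

  # The maximum of 100 is documented.
  if ! printf '%s\n' "$limit" | grep -Eq '^[0-9]{1,3}$' || [ "$limit" -gt 100 ]; then
    echo "limit must be a whole number no greater than 100" >&2
    return 1
  fi

  url="https://bedrock.$region.amazonaws.com/anthropic/v1/agents/$agent_id/versions?limit=$limit"

  # Append the cursor only when one was given.
  if [ -n "$page" ]; then
    url="$url&page=$page"
  fi
  printf '%s\n' "$url"
}

versions_url us-east-1 agent_011CZkYpogX7uDKUyvBTophP 50 page_N
```

The cursor is appended without percent-encoding because the documented `next_page` pattern allows only URL-safe characters. The region `us-east-1` is a placeholder.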

### Headers

- `"anthropic-version": optional string`

  The version of the Claude API you want to use.

  Read more about [versioning and our version history](https://platform.claude.com/docs/en/api/versioning?sdk=http).

- `"anthropic-beta": optional array of AnthropicBeta`

  Although this header is typed as optional, this endpoint is in beta, so requests must include `managed-agents-2026-04-01` in it.

  - `string`

  - `"computer-use-2024-10-22"`

  - `"computer-use-2025-01-24"`

  - `"output-128k-2025-02-19"`

  - `"mcp-client-2025-04-04"`

  - `"mcp-client-2025-11-20"`

  - `"dev-full-thinking-2025-05-14"`

  - `"interleaved-thinking-2025-05-14"`

  - `"code-execution-2025-05-22"`

  - `"context-1m-2025-08-07"`

  - `"context-management-2025-06-27"`

  - `"model-context-window-exceeded-2025-08-26"`

  - `"fast-mode-2026-02-01"`

  - `"output-300k-2026-03-24"`

  - `"user-profiles-2026-03-24"`

  - `"user-profiles-2026-08-18"`

  - `"user-profiles-2026-09-04"`

  - `"advisor-tool-2026-03-01"`

  - `"managed-agents-2026-04-01"`

  - `"dreaming-2026-04-21"`

  - `"thinking-token-count-2026-05-13"`

  - `"server-side-fallback-2026-06-01"`

  - `"server-side-fallback-2026-07-01"`

  - `"fallback-credit-2026-06-01"`

  - `"fallback-credit-2026-07-01"`

  - `"agent-memory-2026-07-22"`

  - `"mid-conversation-tool-changes-2026-07-01"`

  - `"compact-2026-01-12"`

  - `"computer-use-2025-11-24"`

  - `"mcp-tunnels-2026-06-22"`

  - `"structured-outputs-2025-11-13"`

  - `"task-budgets-2026-03-13"`

  - `"thinking-display-updates-2026-08-18"`

  - `"mid-conversation-output-config-2026-07-01"`

  - `"thinking-binding-controls-2026-08-01"`

  - `"mid-conversation-system-clear-at-2026-08-21"`

  - `"compact-2026-09-04"`

  - `"inline-tools-2026-09-15"`

  - `"mcp-client-2026-09-15"`

  - `"ce-plugins-2026-09-01"`

  - `"spend-limit-reads-2026-09-26"`

  - `"telemetry-destinations-2026-08-11"`

  - `"webhooks-2026-10-07"`

  - `"admin-user-sign-out-2026-10-08"`

  - `"message-threads-2026-08-12"`

  - `"analytics-usage-cost-2026-08-24"`

  - `"experimental-claude-tag-2026-10-21"`

  - `"admin-ip-allowlist-2026-10-22"`

  - `"ce-claude-code-managed-settings-2026-10-06"`

  - `"ce-connectors-2026-09-16"`

  - `"ce-project-tags-2026-10-09"`

  - `"efs-2026-10-01"`

  - `"google-managed-data-controls-2026-09-01"`

  - `"mcp-client-2026-11-21"`

  - `"platform-efs-attestation-2026-11-05"`

  - `"resumption-2026-10-08"`

  - `"thinking-display-titles-2026-12-01"`

  - `"user-profiles-billing-2026-10-01"`
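
Because `managed-agents-2026-04-01` is required, it can help to build the header so that value is always present. This sketch assumes that multiple betas are sent as one comma-separated header value; the `beta_header` helper is hypothetical.

```bash
# beta_header is a hypothetical helper.
# It always starts with the beta this endpoint requires, then appends any extras.
beta_header() {
  value='managed-agents-2026-04-01'
  for beta in "$@"; do
    case ",$value," in
      *",$beta,"*) ;;            # already present, skip the duplicate
      *) value="$value,$beta" ;; # assumption: values are comma-separated
    esac
  done
  printf 'anthropic-beta: %s\n' "$value"
}

beta_header context-management-2025-06-27
# anthropic-beta: managed-agents-2026-04-01,context-management-2025-06-27
```

The output can be passed to curl as `-H "$(beta_header)"`.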

### Returns

- `data: array of BetaManagedAgentsBedrockAgentListItem`

  Agent versions.

  - `type: "agent"`

  - `id: string`

    Unique identifier of the agent.

    pattern: ^agent_(local_)?01[1-9A-HJ-NP-Za-km-z]{22}$

  - `archived_at: string or null`

    When the agent was archived. Null if not archived.

    format: date-time

  - `created_at: string`

    When version 1 was created. This value is the same for every version.

    format: date-time

  - `model: BetaManagedAgentsBedrockAgentListItemModel`

    Model the agent uses. List responses include only the model's `id`.

    - `id: BetaManagedAgentsModel`

      The model that will power your agent.

      See [models](https://docs.anthropic.com/en/docs/models-overview) for additional details and options.

      - `"claude-opus-5-6"`

        Powerful intelligence for coding, knowledge work, and long-running agents

      - `"claude-sonnet-5-6"`

        Efficient model for coding and agents

      - `"claude-fable-5-2"`

        Built for the most ambitious work in coding, enterprise workflows, and the sciences

      - `"claude-haiku-5-5"`

        Fastest model for high-volume, real-time tasks

      - `"claude-sonnet-5-5"`

        Efficient model for coding and agents

      - `"claude-opus-5-5"`

        Powerful intelligence for coding, knowledge work, and long-running agents

      - `"claude-fable-5-1"`

        Frontier intelligence for ambitious tasks across coding, scientific discovery, and enterprise workflows

      - `"claude-sonnet-5"`

        Efficient model for coding and agents

      - `"claude-fable-5"`

        Next generation of intelligence for the hardest knowledge work and coding problems

      - `"claude-opus-5"`

        Powerful intelligence for long-running agents and coding

      - `"claude-opus-4-8"`

        Powerful intelligence for long-running agents and coding

      - `"claude-opus-4-7"`

        Powerful intelligence for long-running agents and coding

      - `"claude-opus-4-6"`

        Powerful intelligence for long-running agents and coding

      - `"claude-sonnet-4-6"`

        Best combination of speed and intelligence

      - `"claude-haiku-4-5"`

      - `"claude-haiku-4-5-20251001"`

      - `"claude-opus-4-5"`

        **Deprecated**: Will reach end-of-life on January 22, 2027. Please migrate to claude-opus-5-5. Visit https://docs.anthropic.com/en/docs/resources/model-deprecations for more information.

        Powerful intelligence for long-running agents and coding

      - `"claude-opus-4-5-20251101"`

        **Deprecated**: Will reach end-of-life on January 22, 2027. Please migrate to claude-opus-5-5. Visit https://docs.anthropic.com/en/docs/resources/model-deprecations for more information.

        Powerful intelligence for long-running agents and coding

      - `string`

  - `name: string`

    Human-readable name of the agent.

  - `resource_arn: string or null`

    ARN of the agent itself, not of an IAM role. The value never changes. Null if the agent was created without one.

    maxLength: 512

  - `updated_at: string`

    When this version was written.

    format: date-time

  - `version: number`

    The agent version this item represents. When listing agents, this is each agent's current version. When listing an agent's versions, each item has a different version. Starts at 1 and increments whenever an update changes the agent.

    format: int32

- `next_page: optional string or null`

  Opaque cursor for the next page. Null or omitted when there are no more results.

  pattern: ^page_[A-Za-z0-9_-]+$
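
The `id` and `next_page` patterns above can double as client-side checks before a value is placed in a URL. In this sketch the regular expressions are copied from the field descriptions, the function names are hypothetical, and applying the `id` pattern to the `agent_id` path parameter is an assumption.

```bash
# is_agent_id and is_page_cursor are hypothetical helpers.
# LC_ALL=C makes the character ranges match by byte value in any locale.

# Succeeds when the argument matches the documented `id` pattern.
# Assumption: the agent_id path parameter follows the same pattern.
is_agent_id() {
  printf '%s\n' "$1" | LC_ALL=C grep -Eq '^agent_(local_)?01[1-9A-HJ-NP-Za-km-z]{22}$'
}

# Succeeds when the argument matches the documented `next_page` pattern.
is_page_cursor() {
  printf '%s\n' "$1" | LC_ALL=C grep -Eq '^page_[A-Za-z0-9_-]+$'
}

if is_agent_id 'agent_011CZkYpogX7uDKUyvBTophP'; then
  echo "valid agent id"
fi
```

The 22 characters after `01` exclude `0`, `I`, `O`, and `l`. The cursor check confirms only the shape of the value, which should otherwise be treated as opaque.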

### Example

```bash
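# Requires AWS_REGION, AGENT_ID, and AWS credentials in the environment.
# The x-amz-security-token header carries the session token for temporary credentials.
curl "https://bedrock.$AWS_REGION.amazonaws.com/anthropic/v1/agents/$AGENT_ID/versions" \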
    -H 'anthropic-version: 2026-10-21' \
    -H 'anthropic-beta: managed-agents-2026-04-01' \
    --aws-sigv4 "aws:amz:$AWS_REGION:bedrock" \
    --user "$AWS_ACCESS_KEY_ID:$AWS_SECRET_ACCESS_KEY" \
    -H "x-amz-security-token: $AWS_SESSION_TOKEN"
```
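
A single request returns one page. To collect every version, repeat the request with `page` set to the previous `next_page` until the cursor is null or omitted. The following is a minimal sketch of that loop: `list_all_versions` is a hypothetical helper, it uses the same environment variables as the request above, and it assumes the `next_page` key and its value appear on the same line of the response.

```bash
# list_all_versions is a hypothetical helper.
# It prints the JSON body of each page in turn.
list_all_versions() {
  page=''
  while :; do
    url="https://bedrock.$AWS_REGION.amazonaws.com/anthropic/v1/agents/$AGENT_ID/versions?limit=100"
    if [ -n "$page" ]; then
      url="$url&page=$page"
    fi

    # --fail makes curl exit nonzero on HTTP errors, which ends the loop.
    body=$(curl --silent --show-error --fail "$url" \
        -H 'anthropic-version: 2026-10-21' \
        -H 'anthropic-beta: managed-agents-2026-04-01' \
        --aws-sigv4 "aws:amz:$AWS_REGION:bedrock" \
        --user "$AWS_ACCESS_KEY_ID:$AWS_SECRET_ACCESS_KEY" \
        -H "x-amz-security-token: $AWS_SESSION_TOKEN") || return 1
    printf '%s\n' "$body"

    # Extract the cursor. A null or missing next_page yields an empty string.
    # Assumption: the key and its value are on the same line.
    page=$(printf '%s\n' "$body" |
      sed -n 's/.*"next_page"[[:space:]]*:[[:space:]]*"\(page_[A-Za-z0-9_-]*\)".*/\1/p')
    if [ -z "$page" ]; then
      break
    fi
  done
}
```

For example, `list_all_versions > versions.json` writes all pages to one file. Setting `limit=100` keeps the number of requests low. A JSON-aware tool such as `jq` would be a sturdier way to read `next_page` than `sed`.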

#### Response (200)

```json
{
  "data": [
    {
      "id": "agent_011CZkYpogX7uDKUyvBTophP",
      "archived_at": null,
      "created_at": "2026-03-15T10:00:00Z",
      "model": {
        "id": "us.anthropic.claude-sonnet-5-5"
      },
      "name": "My First Agent",
      "resource_arn": null,
      "type": "agent",
      "updated_at": "2026-03-15T10:00:00Z",
      "version": 1
    }
  ],
  "next_page": "page_N"
}
```
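
Since `version` starts at 1 and increments with each change, the largest value identifies the newest version. The order of items in `data` is not specified on this page, so this sketch compares values instead of relying on position. The `latest_version` helper and the trimmed sample input are hypothetical.

```bash
# latest_version is a hypothetical helper.
# It reads one or more response bodies on stdin and prints the highest version.
latest_version() {
  grep -oE '"version"[[:space:]]*:[[:space:]]*[0-9]+' | # keep each version field
    grep -oE '[0-9]+$' |                                # keep only the number
    sort -n |
    tail -n 1
}

# Hypothetical input, trimmed to the field the helper reads.
echo '{"data":[{"version":2},{"version":10},{"version":1}],"next_page":null}' | latest_version
# 10
```

The result covers only the pages supplied on stdin, so include every page when an agent's versions span more than one.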