---
title: Versions
url: https://platform.claude.com/docs/en/api/beta/agents/versions
---

# Versions

See the [Amazon Bedrock version](/docs/en/api/http/beta/bedrock/agents/versions.md) of this page.

## List Agent Versions

**GET** `/v1/agents/{agent_id}/versions`

Lists the versions of an agent, one page at a time.

### Path parameters

- `agent_id: string`

  ID of the agent whose versions to list.

### Query parameters

- `limit: optional number`

  Maximum number of results per page. Defaults to 20; the maximum is 100.

  format: int32, maximum: 100

- `page: optional string`

  Opaque pagination cursor. Pass the `next_page` value from a previous response to fetch the following page.
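
A minimal sketch of sending both query parameters for a single page. The function name `fetch_versions_page` is hypothetical, and the headers are copied from this page's curl example.

```bash
# Hypothetical helper: fetch one page of versions.
# Usage: fetch_versions_page AGENT_ID [LIMIT] [CURSOR]
fetch_versions_page() {
  local agent_id="$1" limit="${2:-20}" cursor="${3:-}"

  # Reject anything that is not a plain non-negative integer.
  case "$limit" in
    *[!0-9]*) echo "limit must be an integer" >&2; return 1 ;;
  esac
  # The maximum of 100 is documented.
  if [ "$limit" -gt 100 ]; then
    echo "limit must be at most 100" >&2
    return 1
  fi

  # --get moves the --data-urlencode pairs into the query string.
  set -- --get --data-urlencode "limit=$limit"
  # Send the cursor only when there is one, and let curl encode it.
  if [ -n "$cursor" ]; then
    set -- "$@" --data-urlencode "page=$cursor"
  fi

  curl --silent --show-error --fail "$@" \
    -H 'anthropic-version: 2026-10-21' \
    -H 'anthropic-beta: managed-agents-2026-04-01' \
    -H "Authorization: Bearer $ANTHROPIC_API_KEY" \
    "https://api.anthropic.com/v1/agents/$agent_id/versions"
}
```

Because the cursor is opaque, `--data-urlencode` is safer than pasting it into the URL: it may contain characters that need escaping.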

### Headers

- `"anthropic-version": optional string`

  The version of the Claude API you want to use.

  Read more about [versioning and our version history](https://platform.claude.com/docs/en/api/versioning?sdk=http).

- `"anthropic-beta": optional array of AnthropicBeta`

  This endpoint is in beta: although the header is typed as optional, requests must include `managed-agents-2026-04-01` in it.

  - `string`

  - `"computer-use-2024-10-22"`

  - `"computer-use-2025-01-24"`

  - `"output-128k-2025-02-19"`

  - `"mcp-client-2025-04-04"`

  - `"mcp-client-2025-11-20"`

  - `"dev-full-thinking-2025-05-14"`

  - `"interleaved-thinking-2025-05-14"`

  - `"code-execution-2025-05-22"`

  - `"context-1m-2025-08-07"`

  - `"context-management-2025-06-27"`

  - `"model-context-window-exceeded-2025-08-26"`

  - `"fast-mode-2026-02-01"`

  - `"output-300k-2026-03-24"`

  - `"user-profiles-2026-03-24"`

  - `"user-profiles-2026-08-18"`

  - `"user-profiles-2026-09-04"`

  - `"advisor-tool-2026-03-01"`

  - `"managed-agents-2026-04-01"`

  - `"dreaming-2026-04-21"`

  - `"thinking-token-count-2026-05-13"`

  - `"server-side-fallback-2026-06-01"`

  - `"server-side-fallback-2026-07-01"`

  - `"fallback-credit-2026-06-01"`

  - `"fallback-credit-2026-07-01"`

  - `"agent-memory-2026-07-22"`

  - `"mid-conversation-tool-changes-2026-07-01"`

  - `"compact-2026-01-12"`

  - `"computer-use-2025-11-24"`

  - `"mcp-tunnels-2026-06-22"`

  - `"structured-outputs-2025-11-13"`

  - `"task-budgets-2026-03-13"`

  - `"thinking-display-updates-2026-08-18"`

  - `"mid-conversation-output-config-2026-07-01"`

  - `"thinking-binding-controls-2026-08-01"`

  - `"mid-conversation-system-clear-at-2026-08-21"`

  - `"compact-2026-09-04"`

  - `"inline-tools-2026-09-15"`

  - `"mcp-client-2026-09-15"`

  - `"ce-plugins-2026-09-01"`

  - `"spend-limit-reads-2026-09-26"`

  - `"telemetry-destinations-2026-08-11"`

  - `"webhooks-2026-10-07"`

  - `"admin-user-sign-out-2026-10-08"`

  - `"message-threads-2026-08-12"`

  - `"analytics-usage-cost-2026-08-24"`

  - `"experimental-claude-tag-2026-10-21"`

  - `"admin-ip-allowlist-2026-10-22"`

  - `"ce-claude-code-managed-settings-2026-10-06"`

  - `"ce-connectors-2026-09-16"`

  - `"ce-project-tags-2026-10-09"`

  - `"efs-2026-10-01"`

  - `"google-managed-data-controls-2026-09-01"`

  - `"mcp-client-2026-11-21"`

  - `"platform-efs-attestation-2026-11-05"`

  - `"resumption-2026-10-08"`

  - `"thinking-display-titles-2026-12-01"`

  - `"user-profiles-billing-2026-10-01"`

- `"anthropic-workspace-id": optional string`

  Optional header to select the Workspace for this request. The value is a Workspace ID (for example, `wrkspc_011CZkZaBF1tNoB5wlCeusgy`).

  Only needed for credentials that can act on more than one Workspace. A credential that belongs to a specific Workspace may omit it; if sent, it must match that Workspace.
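
The header rules above can be sketched as a small wrapper that always sends the required beta and adds the Workspace header only when one is configured. The function name `list_versions` is hypothetical, and several betas are sent as one comma-separated value.

```bash
# Hypothetical helper.
# Usage: list_versions AGENT_ID [EXTRA_BETAS]
list_versions() {
  local agent_id="$1" extra_betas="${2:-}"
  local betas='managed-agents-2026-04-01'  # required for this endpoint

  # Multiple betas are joined with commas in a single header.
  if [ -n "$extra_betas" ]; then
    betas="$betas,$extra_betas"
  fi

  set -- -H 'anthropic-version: 2026-10-21' \
    -H "anthropic-beta: $betas" \
    -H "Authorization: Bearer $ANTHROPIC_API_KEY"

  # Leave ANTHROPIC_WORKSPACE_ID unset
  # when the credential already belongs to a single Workspace.
  if [ -n "${ANTHROPIC_WORKSPACE_ID:-}" ]; then
    set -- "$@" -H "anthropic-workspace-id: $ANTHROPIC_WORKSPACE_ID"
  fi

  curl --silent --show-error --fail "$@" \
    "https://api.anthropic.com/v1/agents/$agent_id/versions"
}
```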

### Returns

- `data: array of BetaManagedAgentsAgent`

  Agent versions.

  - `type: "agent"`

  - `id: string`

  - `archived_at: string or null`

    When the agent was archived. Null if not archived.

    format: date-time

  - `created_at: string`

    A timestamp in RFC 3339 format.

    format: date-time

  - `description: string or null`

  - `execution_identity: BetaManagedAgentsExecutionIdentity`

    Execution principal for runs of this agent. Always present; `{"type": "service_account"}` when runs carry no customer-named principal.

    - `BetaManagedAgentsAWSRoleExecutionIdentity object`

      An AWS IAM role principal as returned in API responses.

      - `type: "aws_role"`

      - `role_arn: string`

        The IAM role's ARN.

    - `BetaManagedAgentsServiceAccountExecutionIdentity object`

      The Anthropic-managed service account as returned in API responses.

      - `type: "service_account"`

  - `mcp_servers: array of BetaManagedAgentsMCPServerURLDefinition`

    - `type: "url"`

    - `name: string`

    - `url: string`

  - `metadata: map[string]`

  - `model: BetaManagedAgentsModelConfig`

    Model identifier and configuration.

    - `id: BetaManagedAgentsModel`

      The model that powers your agent.

      See [models](https://docs.anthropic.com/en/docs/models-overview) for additional details and options.

      - `"claude-opus-5-6"`

        Powerful intelligence for coding, knowledge work, and long-running agents

      - `"claude-sonnet-5-6"`

        Efficient model for coding and agents

      - `"claude-fable-5-2"`

        Built for the most ambitious work in coding, enterprise workflows, and the sciences

      - `"claude-haiku-5-5"`

        Fastest model for high-volume, real-time tasks

      - `"claude-sonnet-5-5"`

        Efficient model for coding and agents

      - `"claude-opus-5-5"`

        Powerful intelligence for coding, knowledge work, and long-running agents

      - `"claude-fable-5-1"`

        Frontier intelligence for ambitious tasks across coding, scientific discovery, and enterprise workflows

      - `"claude-sonnet-5"`

        Efficient model for coding and agents

      - `"claude-fable-5"`

        Next generation of intelligence for the hardest knowledge work and coding problems

      - `"claude-opus-5"`

        Powerful intelligence for long-running agents and coding

      - `"claude-opus-4-8"`

        Powerful intelligence for long-running agents and coding

      - `"claude-opus-4-7"`

        Powerful intelligence for long-running agents and coding

      - `"claude-opus-4-6"`

        Powerful intelligence for long-running agents and coding

      - `"claude-sonnet-4-6"`

        Best combination of speed and intelligence

      - `"claude-haiku-4-5"`

      - `"claude-haiku-4-5-20251001"`

      - `"claude-opus-4-5"`

        **Deprecated**: Will reach end-of-life on January 22, 2027. Please migrate to `claude-opus-5-5`. See [model deprecations](https://docs.anthropic.com/en/docs/resources/model-deprecations) for more information.

        Powerful intelligence for long-running agents and coding

      - `"claude-opus-4-5-20251101"`

        **Deprecated**: Will reach end-of-life on January 22, 2027. Please migrate to `claude-opus-5-5`. See [model deprecations](https://docs.anthropic.com/en/docs/resources/model-deprecations) for more information.

        Powerful intelligence for long-running agents and coding

      - `string`

    - `effort: optional BetaManagedAgentsEffortLow or BetaManagedAgentsEffortMedium or BetaManagedAgentsEffortHigh or 2 more`

      How hard Claude works on each inference call. An object whose `type` is one of `low`, `medium`, `high`, `xhigh`, or `max`. Always present; resolved to the per-model default at save time when not supplied.

      - `BetaManagedAgentsEffortLow object`

        Low effort. Favors latency over reasoning depth.

        - `type: "low"`

      - `BetaManagedAgentsEffortMedium object`

        Medium effort. Balances latency and reasoning depth.

        - `type: "medium"`

      - `BetaManagedAgentsEffortHigh object`

        High effort. Favors reasoning depth.

        - `type: "high"`

      - `BetaManagedAgentsEffortXHigh object`

        Extra-high effort. Not all models accept this level.

        - `type: "xhigh"`

      - `BetaManagedAgentsEffortMax object`

        Maximum effort. Favors reasoning depth over latency.

        - `type: "max"`

    - `inference_geo: optional string`

      Geographic region for model inference. When unset, requests fall back to the workspace's `default_inference_geo`.

    - `speed: optional "standard" or "fast"`

      Inference speed mode. `fast` provides significantly faster output token generation at premium pricing. Defaults to `standard`. Not all models support `fast`; invalid combinations are rejected at create time.

      - `"standard"`

      - `"fast"`

  - `multiagent: BetaManagedAgentsMultiagent or null`

    Multiagent orchestration configuration. Null when the agent is single-threaded.

    - `BetaManagedAgentsMultiagentCoordinator object`

      Resolved coordinator topology with a concrete agent roster.

      - `type: "coordinator"`

      - `agents: array of BetaManagedAgentsAgentReference or BetaManagedAgentsAdvisor`

        Agents the coordinator may spawn as session threads, each resolved to a specific version.

        - `BetaManagedAgentsAgentReference object`

          A resolved agent reference with a concrete version.

          - `type: "agent"`

          - `id: string`

          - `version: number`

            format: int32

        - `BetaManagedAgentsAdvisor object`

          Platform advisor roster entry: a model the session's primary thread may consult mid-turn.

          - `type: "advisor"`

          - `model: string`

            The advisor model ID.

    - `BetaManagedAgentsMultiagent20261001 object`

      Resolved multiagent configuration with three members (`advisor`, `subagents`, and `workflows`), each enabled or disabled independently.

      - `type: "multiagent_20261001"`

      - `advisor: BetaManagedAgentsMultiagentAdvisor`

        Whether the session's primary thread can consult an advisor model.

        - `BetaManagedAgentsMultiagentAdvisorEnabled object`

          The session's primary thread can consult `model` mid-turn.

          - `type: "enabled"`

          - `model: string`

            The advisor model ID.

        - `BetaManagedAgentsMultiagentAdvisorDisabled object`

          The agent has no advisor.

          - `type: "disabled"`

      - `subagents: BetaManagedAgentsMultiagentSubagents`

        Whether the agent can spawn session threads.

        - `BetaManagedAgentsMultiagentSubagentsEnabled object`

          The agent can spawn session threads.

          - `type: "enabled"`

          - `inline_agents: BetaManagedAgentsMultiagentInlineAgents`

            Whether the agent can define inline agents, which are not saved, when it spawns session threads.

            - `BetaManagedAgentsMultiagentInlineAgentsEnabled object`

              The agent can define inline agents.

              - `type: "enabled"`

            - `BetaManagedAgentsMultiagentInlineAgentsDisabled object`

              The agent cannot define inline agents.

              - `type: "disabled"`

          - `predefined_agents: array of BetaManagedAgentsAgentReference`

            Saved agents that this agent can spawn as session threads, each resolved to a specific version.

            - `type: "agent"`

            - `id: string`

            - `version: number`

              format: int32

        - `BetaManagedAgentsMultiagentSubagentsDisabled object`

          The agent cannot spawn session threads.

          - `type: "disabled"`

      - `workflows: BetaManagedAgentsMultiagentWorkflows`

        Whether the agent can start workflow runs.

        - `BetaManagedAgentsMultiagentWorkflowsEnabled object`

          The agent can start workflow runs.

          - `type: "enabled"`

          - `inline_agents: BetaManagedAgentsMultiagentInlineAgents`

            Whether a run's plan can define inline agents, which are not saved.

          - `predefined_agents: array of BetaManagedAgentsAgentReference`

            Saved agents that a run's plan can use, each resolved to a specific version.

            - `type: "agent"`

            - `id: string`

            - `version: number`

              format: int32

        - `BetaManagedAgentsMultiagentWorkflowsDisabled object`

          The agent cannot start workflow runs.

          - `type: "disabled"`

  - `name: string`

  - `skills: array of BetaManagedAgentsAnthropicSkill or BetaManagedAgentsCustomSkill`

    - `BetaManagedAgentsAnthropicSkill object`

      A resolved Anthropic-managed skill.

      - `type: "anthropic"`

      - `skill_id: string`

      - `version: string`

    - `BetaManagedAgentsCustomSkill object`

      A resolved user-created custom skill.

      - `type: "custom"`

      - `skill_id: string`

      - `version: string`

  - `system: string or null`

  - `tools: array of BetaManagedAgentsAgentToolset20260401 or BetaManagedAgentsMCPToolset or BetaManagedAgentsCustomTool`

    - `BetaManagedAgentsAgentToolset20260401 object`

      - `type: "agent_toolset_20260401"`

      - `configs: array of BetaManagedAgentsAgentToolConfig`

        - `BetaManagedAgentsBashToolConfig object`

          Configuration for the bash tool.

          - `type: "bash"`

          - `enabled: boolean`

          - `name: "bash"`

          - `permission_policy: BetaManagedAgentsAlwaysAllowPolicy or BetaManagedAgentsAlwaysAskPolicy or BetaManagedAgentsAutoPolicy`

            Permission policy for tool execution.

            - `BetaManagedAgentsAlwaysAllowPolicy object`

              Tool calls are automatically approved without user confirmation.

              - `type: "always_allow"`

            - `BetaManagedAgentsAlwaysAskPolicy object`

              Tool calls require user confirmation before execution.

              - `type: "always_ask"`

            - `BetaManagedAgentsAutoPolicy object`

              The server evaluates each tool call individually, based on the tool, its input, and the session content so far. Calls judged safe are allowed; calls judged high-risk are denied. When the server cannot reach a judgment, the call evaluates to ask or, for some causes, to deny (for example, when the organization is out of credits or has reached a spend limit).

              - `type: "auto"`

        - `BetaManagedAgentsEditToolConfig object`

          Configuration for the edit tool.

          - `type: "edit"`

          - `enabled: boolean`

          - `name: "edit"`

          - `permission_policy: BetaManagedAgentsAlwaysAllowPolicy or BetaManagedAgentsAlwaysAskPolicy or BetaManagedAgentsAutoPolicy`

            Permission policy for tool execution.

            - `BetaManagedAgentsAlwaysAllowPolicy object`

              Tool calls are automatically approved without user confirmation.

            - `BetaManagedAgentsAlwaysAskPolicy object`

              Tool calls require user confirmation before execution.

            - `BetaManagedAgentsAutoPolicy object`

              The server evaluates each tool call individually, based on the tool, its input, and the session content so far. Calls judged safe are allowed; calls judged high-risk are denied. When the server cannot reach a judgment, the call evaluates to ask or, for some causes, to deny (for example, when the organization is out of credits or has reached a spend limit).

        - `BetaManagedAgentsReadToolConfig object`

          Configuration for the read tool.

          - `type: "read"`

          - `enabled: boolean`

          - `name: "read"`

          - `permission_policy: BetaManagedAgentsAlwaysAllowPolicy or BetaManagedAgentsAlwaysAskPolicy or BetaManagedAgentsAutoPolicy`

            Permission policy for tool execution.

            - `BetaManagedAgentsAlwaysAllowPolicy object`

              Tool calls are automatically approved without user confirmation.

            - `BetaManagedAgentsAlwaysAskPolicy object`

              Tool calls require user confirmation before execution.

            - `BetaManagedAgentsAutoPolicy object`

              The server evaluates each tool call individually, based on the tool, its input, and the session content so far. Calls judged safe are allowed; calls judged high-risk are denied. When the server cannot reach a judgment, the call evaluates to ask or, for some causes, to deny (for example, when the organization is out of credits or has reached a spend limit).

        - `BetaManagedAgentsWriteToolConfig object`

          Configuration for the write tool.

          - `type: "write"`

          - `enabled: boolean`

          - `name: "write"`

          - `permission_policy: BetaManagedAgentsAlwaysAllowPolicy or BetaManagedAgentsAlwaysAskPolicy or BetaManagedAgentsAutoPolicy`

            Permission policy for tool execution.

            - `BetaManagedAgentsAlwaysAllowPolicy object`

              Tool calls are automatically approved without user confirmation.

            - `BetaManagedAgentsAlwaysAskPolicy object`

              Tool calls require user confirmation before execution.

            - `BetaManagedAgentsAutoPolicy object`

              The server evaluates each tool call individually, based on the tool, its input, and the session content so far. Calls judged safe are allowed; calls judged high-risk are denied. When the server cannot reach a judgment, the call evaluates to ask or, for some causes, to deny (for example, when the organization is out of credits or has reached a spend limit).

        - `BetaManagedAgentsGlobToolConfig object`

          Configuration for the glob tool.

          - `type: "glob"`

          - `enabled: boolean`

          - `name: "glob"`

          - `permission_policy: BetaManagedAgentsAlwaysAllowPolicy or BetaManagedAgentsAlwaysAskPolicy or BetaManagedAgentsAutoPolicy`

            Permission policy for tool execution.

            - `BetaManagedAgentsAlwaysAllowPolicy object`

              Tool calls are automatically approved without user confirmation.

            - `BetaManagedAgentsAlwaysAskPolicy object`

              Tool calls require user confirmation before execution.

            - `BetaManagedAgentsAutoPolicy object`

              The server evaluates each tool call individually, based on the tool, its input, and the session content so far. Calls judged safe are allowed; calls judged high-risk are denied. When the server cannot reach a judgment, the call evaluates to ask or, for some causes, to deny (for example, when the organization is out of credits or has reached a spend limit).

        - `BetaManagedAgentsGrepToolConfig object`

          Configuration for the grep tool.

          - `type: "grep"`

          - `enabled: boolean`

          - `name: "grep"`

          - `permission_policy: BetaManagedAgentsAlwaysAllowPolicy or BetaManagedAgentsAlwaysAskPolicy or BetaManagedAgentsAutoPolicy`

            Permission policy for tool execution.

            - `BetaManagedAgentsAlwaysAllowPolicy object`

              Tool calls are automatically approved without user confirmation.

            - `BetaManagedAgentsAlwaysAskPolicy object`

              Tool calls require user confirmation before execution.

            - `BetaManagedAgentsAutoPolicy object`

              The server evaluates each tool call individually, based on the tool, its input, and the session content so far. Calls judged safe are allowed; calls judged high-risk are denied. When the server cannot reach a judgment, the call evaluates to ask or, for some causes, to deny (for example, when the organization is out of credits or has reached a spend limit).

        - `BetaManagedAgentsWebFetchToolConfig object`

          Configuration for the `web_fetch` tool.

          - `type: "web_fetch"`

          - `enabled: boolean`

          - `name: "web_fetch"`

          - `permission_policy: BetaManagedAgentsAlwaysAllowPolicy or BetaManagedAgentsAlwaysAskPolicy or BetaManagedAgentsAutoPolicy`

            Permission policy for tool execution.

            - `BetaManagedAgentsAlwaysAllowPolicy object`

              Tool calls are automatically approved without user confirmation.

            - `BetaManagedAgentsAlwaysAskPolicy object`

              Tool calls require user confirmation before execution.

            - `BetaManagedAgentsAutoPolicy object`

              The server evaluates each tool call individually, based on the tool, its input, and the session content so far. Calls judged safe are allowed; calls judged high-risk are denied. When the server cannot reach a judgment, the call evaluates to ask or, for some causes, to deny (for example, when the organization is out of credits or has reached a spend limit).

          - `url_sources: BetaManagedAgentsWebFetchURLSources or null`

            Which sources contribute URLs the tool may fetch. Always returned in object form. Null when not set, which allows every source.

            - `client_tool_results: BetaManagedAgentsWebFetchURLSourceToolFilter or null`

              Which custom tools' results contribute URLs that may be fetched. Null when not set, which allows every custom tool's results.

              - `BetaManagedAgentsWebFetchURLSourceAll object`

                Every URL from this source may be fetched. This is the default.

                - `type: "all"`

              - `BetaManagedAgentsWebFetchURLSourceNone object`

                This source contributes no URLs that may be fetched.

                - `type: "none"`

              - `BetaManagedAgentsWebFetchURLSourceOnly object`

                Only the named tools' results contribute URLs that may be fetched.

                - `type: "only"`

                - `tools: array of BetaManagedAgentsWebFetchURLSourceToolReference`

                  The tools whose results contribute. Between 1 and 128 entries, each with a unique name. An empty list is rejected; use `"none"` to exclude every tool's results.

                  - `type: "tool_reference"`

                    Must be `"tool_reference"`.

                  - `name: string`

                    Name of the tool. Matched exactly, so the comparison is case-sensitive.

                    minLength: 1, maxLength: 128

              - `BetaManagedAgentsWebFetchURLSourceExcept object`

                Every tool's results contribute URLs that may be fetched, except the named tools' results.

                - `type: "except"`

                - `tools: array of BetaManagedAgentsWebFetchURLSourceToolReference`

                  The tools whose results do not contribute. Between 1 and 128 entries, each with a unique name. An empty list is rejected; use `"all"` to include every tool's results.

                  - `type: "tool_reference"`

                    Must be `"tool_reference"`.

                  - `name: string`

                    Name of the tool. Matched exactly, so the comparison is case-sensitive.

                    minLength: 1, maxLength: 128

            - `server_tool_results: BetaManagedAgentsWebFetchURLSourceToolFilter or null`

              Which server tools' results (`web_search`, `web_fetch`) contribute URLs that may be fetched. Null when not set, which allows both.

            - `user_input: BetaManagedAgentsWebFetchURLSourceUserInput or null`

              Whether URLs in the text of user messages may be fetched. Null when not set, which allows them.

              - `BetaManagedAgentsWebFetchURLSourceAll object`

                Every URL from this source may be fetched. This is the default.

              - `BetaManagedAgentsWebFetchURLSourceNone object`

                This source contributes no URLs that may be fetched.

          - `allowed_domains: optional array of string`

          - `blocked_domains: optional array of string`

          - `max_content_tokens: optional number or null`

            format: int32

        - `BetaManagedAgentsWebSearchToolConfig object`

          Configuration for the `web_search` tool.

          - `type: "web_search"`

          - `enabled: boolean`

          - `name: "web_search"`

          - `permission_policy: BetaManagedAgentsAlwaysAllowPolicy or BetaManagedAgentsAlwaysAskPolicy or BetaManagedAgentsAutoPolicy`

            Permission policy for tool execution.

            - `BetaManagedAgentsAlwaysAllowPolicy object`

              Tool calls are automatically approved without user confirmation.

            - `BetaManagedAgentsAlwaysAskPolicy object`

              Tool calls require user confirmation before execution.

            - `BetaManagedAgentsAutoPolicy object`

              The server evaluates each tool call individually, based on the tool, its input, and the session content so far. Calls judged safe are allowed; calls judged high-risk are denied. When the server cannot reach a judgment, the call evaluates to ask or, for some causes, to deny (for example, when the organization is out of credits or has reached a spend limit).

          - `allowed_domains: optional array of string`

          - `blocked_domains: optional array of string`

          - `user_location: optional BetaManagedAgentsUserLocation or null`

            Approximate user location for search result localization.

            - `type: "approximate"`

              Location precision. Only `"approximate"` is supported.

            - `city: optional string or null`

              City name.

              minLength: 1, maxLength: 255

            - `country: optional string or null`

              Two-letter ISO 3166-1 country code, uppercase.

              pattern: `^[A-Z]{2}$`

            - `region: optional string or null`

              Region or state name.

              minLength: 1, maxLength: 255

            - `timezone: optional string or null`

              IANA timezone identifier, e.g. `"America/Los_Angeles"`.

              minLength: 1, maxLength: 255

      - `default_config: BetaManagedAgentsAgentToolsetDefaultConfig`

        Resolved default configuration for agent tools.

        - `enabled: boolean`

        - `permission_policy: BetaManagedAgentsAlwaysAllowPolicy or BetaManagedAgentsAlwaysAskPolicy or BetaManagedAgentsAutoPolicy`

          Permission policy for tool execution.

          - `BetaManagedAgentsAlwaysAllowPolicy object`

            Tool calls are automatically approved without user confirmation.

          - `BetaManagedAgentsAlwaysAskPolicy object`

            Tool calls require user confirmation before execution.

          - `BetaManagedAgentsAutoPolicy object`

            The server evaluates each tool call individually, based on the tool, its input, and the session content so far. Calls judged safe are allowed; calls judged high-risk are denied. When the server cannot reach a judgment, the call evaluates to ask or, for some causes, to deny (for example, when the organization is out of credits or has reached a spend limit).

    - `BetaManagedAgentsMCPToolset object`

      - `type: "mcp_toolset"`

      - `configs: array of BetaManagedAgentsMCPToolConfig`

        - `enabled: boolean`

        - `name: string`

        - `permission_policy: BetaManagedAgentsAlwaysAllowPolicy or BetaManagedAgentsAlwaysAskPolicy or BetaManagedAgentsAutoPolicy`

          Permission policy for tool execution.

          - `BetaManagedAgentsAlwaysAllowPolicy object`

            Tool calls are automatically approved without user confirmation.

          - `BetaManagedAgentsAlwaysAskPolicy object`

            Tool calls require user confirmation before execution.

          - `BetaManagedAgentsAutoPolicy object`

            The server evaluates each tool call individually, based on the tool, its input, and the session content so far. Calls judged safe are allowed; calls judged high-risk are denied. When the server cannot reach a judgment, the call evaluates to ask or, for some causes, to deny (for example, when the organization is out of credits or has reached a spend limit).

      - `default_config: BetaManagedAgentsMCPToolsetDefaultConfig`

        Resolved default configuration for all tools from an MCP server.

        - `enabled: boolean`

        - `permission_policy: BetaManagedAgentsAlwaysAllowPolicy or BetaManagedAgentsAlwaysAskPolicy or BetaManagedAgentsAutoPolicy`

          Permission policy for tool execution.

          - `BetaManagedAgentsAlwaysAllowPolicy object`

            Tool calls are automatically approved without user confirmation.

          - `BetaManagedAgentsAlwaysAskPolicy object`

            Tool calls require user confirmation before execution.

          - `BetaManagedAgentsAutoPolicy object`

            The server evaluates each tool call individually, based on the tool, its input, and the session content so far. Calls judged safe are allowed; calls judged high-risk are denied. When the server cannot reach a judgment, the call evaluates to ask or, for some causes, to deny (for example, when the organization is out of credits or has reached a spend limit).

      - `mcp_server_name: string`

    - `BetaManagedAgentsCustomTool object`

      A custom tool as returned in API responses.

      - `type: "custom"`

      - `description: string`

      - `input_schema: BetaManagedAgentsCustomToolInputSchema`

        JSON Schema for custom tool input parameters.

        - `type: "object"`

        - `properties: optional map[unknown] or null`

        - `required: optional array of string or null`

      - `name: string`

      - `permission_policy: optional BetaManagedAgentsAlwaysAllowPolicy or BetaManagedAgentsAlwaysAskPolicy or BetaManagedAgentsAutoPolicy`

        Permission policy for this tool. May be absent when none was set, in which case the tool behaves as `always_allow`.

        - `BetaManagedAgentsAlwaysAllowPolicy object`

          Tool calls are automatically approved without user confirmation.

        - `BetaManagedAgentsAlwaysAskPolicy object`

          Tool calls require user confirmation before execution.

        - `BetaManagedAgentsAutoPolicy object`

          The server evaluates each tool call individually, based on the tool, its input, and the session content so far. Calls judged safe are allowed; calls judged high-risk are denied. When the server cannot reach a judgment, the call evaluates to ask or, for some causes, to deny (for example, when the organization is out of credits or has reached a spend limit).

  - `updated_at: string`

    A timestamp in RFC 3339 format.

    format: date-time

  - `version: number`

    The agent's current version. Starts at 1 and increments when the agent is modified.

    format: int32

- `next_page: optional string or null`

  Opaque cursor for the next page. Null when there are no more results.
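
One way to walk every page is to feed each `next_page` value back as the `page` parameter until it is null or absent. This is a sketch, assuming `jq` is installed; the function name `list_all_versions` is hypothetical.

```bash
# Hypothetical helper: print every version as one compact JSON object per line.
# Assumes jq is installed. Usage: list_all_versions AGENT_ID
list_all_versions() {
  local agent_id="$1" cursor="" body
  while :; do
    # Request the largest documented page size to reduce round trips.
    set -- --get --data-urlencode 'limit=100'
    if [ -n "$cursor" ]; then
      set -- "$@" --data-urlencode "page=$cursor"
    fi

    # --fail makes curl exit non-zero on HTTP errors, which ends the loop.
    body=$(curl --silent --show-error --fail "$@" \
      -H 'anthropic-version: 2026-10-21' \
      -H 'anthropic-beta: managed-agents-2026-04-01' \
      -H "Authorization: Bearer $ANTHROPIC_API_KEY" \
      "https://api.anthropic.com/v1/agents/$agent_id/versions") || return 1

    printf '%s' "$body" | jq -c '.data[]'

    # "// empty" yields an empty string when next_page is null or missing.
    cursor=$(printf '%s' "$body" | jq -r '.next_page // empty')
    [ -n "$cursor" ] || break
  done
}
```

For example, `list_all_versions "$AGENT_ID" | jq -s 'length'` counts the versions returned across all pages.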

### Example

```bash
# Requires AGENT_ID and ANTHROPIC_API_KEY to be set in the environment.
curl "https://api.anthropic.com/v1/agents/$AGENT_ID/versions" \
    -H 'anthropic-version: 2026-10-21' \
    -H 'anthropic-beta: managed-agents-2026-04-01' \
    -H "Authorization: Bearer $ANTHROPIC_API_KEY"
```
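
To turn that request's output into a compact version history, pipe it through a filter like the sketch below. It assumes `jq` is installed, and the name `version_history` is hypothetical. This page does not state the order of `data`, so the filter sorts by `version` itself.

```bash
# Hypothetical filter: reads a response on stdin and prints one
# tab-separated row per version (version, updated_at, model ID, effort).
# Assumes jq is installed.
version_history() {
  jq -r '
    .data
    | sort_by(.version)
    | .[]
    # effort is typed as optional, so print "-" if it is missing
    | [.version, .updated_at, .model.id, (.model.effort.type // "-")]
    | @tsv
  '
}
```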

#### Response (200)

```json
{
  "data": [
    {
      "id": "agent_011CZkYpogX7uDKUyvBTophP",
      "archived_at": null,
      "created_at": "2026-03-15T10:00:00Z",
      "description": "A general-purpose starter agent.",
      "execution_identity": {
        "type": "service_account"
      },
      "mcp_servers": [
        {
          "name": "example-mcp",
          "type": "url",
          "url": "https://example-server.modelcontextprotocol.io/sse"
        }
      ],
      "metadata": {
        "foo": "bar"
      },
      "model": {
        "id": "claude-opus-5-5",
        "effort": {
          "type": "low"
        },
        "inference_geo": "inference_geo",
        "speed": "standard"
      },
      "multiagent": null,
      "name": "My First Agent",
      "skills": [
        {
          "skill_id": "xlsx",
          "type": "anthropic",
          "version": "1"
        },
        {
          "skill_id": "skill_011CZkZFNu9hAbo3jZPRgTmx",
          "type": "custom",
          "version": "2"
        }
      ],
      "system": "You are a general-purpose agent that can research, write code, run commands, and use connected tools to complete the user's task end to end.",
      "tools": [
        {
          "configs": [],
          "default_config": {
            "enabled": true,
            "permission_policy": {
              "type": "always_ask"
            }
          },
          "type": "agent_toolset_20260401"
        }
      ],
      "type": "agent",
      "updated_at": "2026-03-15T10:00:00Z",
      "version": 1
    }
  ],
  "next_page": "next_page"
}
```
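
Entries in `tools` are a union keyed on `type`: the two toolset variants store permission policies in `default_config` and `configs`, while a custom tool stores its policy on the entry itself. A minimal sketch of listing those policies per version, assuming `jq` is installed; the name `summarize_permissions` and the `(default)` label are hypothetical.

```bash
# Hypothetical filter: reads a response on stdin and prints tab-separated
# rows of version, tool, and permission policy type. Assumes jq is installed.
summarize_permissions() {
  jq -r '
    .data[]
    | .version as $v
    | .tools[]
    | if .type == "custom" then
        # A custom tool with no policy set behaves as always_allow.
        [$v, .name, (.permission_policy.type // "always_allow")]
      else
        # Toolsets: label MCP toolsets by server name, others by type.
        (.mcp_server_name // .type) as $set
        | [$v, "\($set) (default)", .default_config.permission_policy.type],
          (.configs[] | [$v, "\($set)/\(.name)", .permission_policy.type])
      end
    | @tsv
  '
}
```

On the response above, this prints one row: version `1`, `agent_toolset_20260401 (default)`, and `always_ask`. The filter ignores the `enabled` flags, so disabled tools are listed too.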

### Example (Claude Platform on AWS)

```bash
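# Signs the request with AWS SigV4 (--aws-sigv4 requires curl 7.75.0 or later).
# x-amz-security-token is needed only with temporary credentials.
curl "https://aws-external-anthropic.$AWS_REGION.api.aws/v1/agents/$AGENT_ID/versions" \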
    -H 'anthropic-version: 2026-10-21' \
    -H 'anthropic-beta: managed-agents-2026-04-01' \
    --aws-sigv4 "aws:amz:$AWS_REGION:aws-external-anthropic" \
    --user "$AWS_ACCESS_KEY_ID:$AWS_SECRET_ACCESS_KEY" \
    -H "x-amz-security-token: $AWS_SESSION_TOKEN" \
    -H "anthropic-workspace-id: $ANTHROPIC_AWS_WORKSPACE_ID"
```

### Example (Google Cloud, Anthropic managed)

```bash
# Authenticates with an access token from Application Default Credentials.
curl "https://claude.googleapis.com/v1/projects/$ANTHROPIC_GOOGLE_CLOUD_PROJECT/locations/global/workspaces/$ANTHROPIC_GOOGLE_CLOUD_WORKSPACE_ID/invoke/v1/agents/$AGENT_ID/versions" \
    -H 'anthropic-version: 2026-10-21' \
    -H 'anthropic-beta: managed-agents-2026-04-01' \
    -H "Authorization: Bearer $(gcloud auth application-default print-access-token)"
```
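
The three curl examples share the path `/v1/agents/{agent_id}/versions` and differ in base URL and authentication. A script that targets more than one platform could isolate the URL part as sketched here; the function name `versions_url` and the labels `anthropic`, `aws`, and `gcp` are hypothetical, while the URLs come from the examples on this page.

```bash
# Hypothetical helper: print the endpoint URL for a platform.
# Usage: versions_url anthropic|aws|gcp AGENT_ID
versions_url() {
  local platform="$1" agent_id="$2" base
  case "$platform" in
    anthropic)
      base="https://api.anthropic.com" ;;
    aws)
      # The Workspace is sent separately, in the anthropic-workspace-id header.
      base="https://aws-external-anthropic.$AWS_REGION.api.aws" ;;
    gcp)
      # The project and Workspace are part of the URL path.
      base="https://claude.googleapis.com/v1/projects/$ANTHROPIC_GOOGLE_CLOUD_PROJECT"
      base="$base/locations/global/workspaces/$ANTHROPIC_GOOGLE_CLOUD_WORKSPACE_ID/invoke" ;;
    *)
      echo "unknown platform: $platform" >&2
      return 1 ;;
  esac
  printf '%s/v1/agents/%s/versions\n' "$base" "$agent_id"
}
```

Authentication flags still need to match the platform, as in the corresponding example.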