---
title: Versions
url: https://platform.claude.com/docs/en/api/beta/skills/versions
---

# Versions

## Create Skill Version

**POST** `/v1/skills/{skill_id}/versions`

Create a new version of an existing skill by uploading its files.

### Path parameters

- `skill_id: string`

  Unique identifier for the skill.

  The format and length of IDs may change over time.

### Headers

- `"anthropic-version": optional string`

  The version of the Claude API you want to use.

  Read more in the [versioning and version history](https://platform.claude.com/docs/en/api/versioning?sdk=http) documentation.

- `"anthropic-beta": optional array of AnthropicBeta`

  Optional header to specify the beta version(s) you want to use.

  - `string`

  - `"computer-use-2024-10-22"`

  - `"computer-use-2025-01-24"`

  - `"output-128k-2025-02-19"`

  - `"mcp-client-2025-04-04"`

  - `"mcp-client-2025-11-20"`

  - `"dev-full-thinking-2025-05-14"`

  - `"interleaved-thinking-2025-05-14"`

  - `"code-execution-2025-05-22"`

  - `"context-1m-2025-08-07"`

  - `"context-management-2025-06-27"`

  - `"model-context-window-exceeded-2025-08-26"`

  - `"fast-mode-2026-02-01"`

  - `"output-300k-2026-03-24"`

  - `"user-profiles-2026-03-24"`

  - `"user-profiles-2026-08-18"`

  - `"user-profiles-2026-09-04"`

  - `"advisor-tool-2026-03-01"`

  - `"managed-agents-2026-04-01"`

  - `"dreaming-2026-04-21"`

  - `"thinking-token-count-2026-05-13"`

  - `"server-side-fallback-2026-06-01"`

  - `"server-side-fallback-2026-07-01"`

  - `"fallback-credit-2026-06-01"`

  - `"fallback-credit-2026-07-01"`

  - `"agent-memory-2026-07-22"`

  - `"mid-conversation-tool-changes-2026-07-01"`

  - `"compact-2026-01-12"`

  - `"computer-use-2025-11-24"`

  - `"mcp-tunnels-2026-06-22"`

  - `"structured-outputs-2025-11-13"`

  - `"task-budgets-2026-03-13"`

  - `"thinking-display-updates-2026-08-18"`

  - `"mid-conversation-output-config-2026-07-01"`

  - `"thinking-binding-controls-2026-08-01"`

  - `"mid-conversation-system-clear-at-2026-08-21"`

  - `"compact-2026-09-04"`

  - `"inline-tools-2026-09-15"`

  - `"mcp-client-2026-09-15"`

  - `"ce-plugins-2026-09-01"`

  - `"spend-limit-reads-2026-09-26"`

  - `"telemetry-destinations-2026-08-11"`

  - `"webhooks-2026-10-07"`

  - `"admin-user-sign-out-2026-10-08"`

  - `"message-threads-2026-08-12"`

  - `"analytics-usage-cost-2026-08-24"`

  - `"experimental-claude-tag-2026-10-21"`

  - `"admin-ip-allowlist-2026-10-22"`

  - `"ce-claude-code-managed-settings-2026-10-06"`

  - `"ce-connectors-2026-09-16"`

  - `"ce-project-tags-2026-10-09"`

  - `"efs-2026-10-01"`

  - `"google-managed-data-controls-2026-09-01"`

  - `"mcp-client-2026-11-21"`

  - `"platform-efs-attestation-2026-11-05"`

  - `"resumption-2026-10-08"`

  - `"thinking-display-titles-2026-12-01"`

  - `"user-profiles-billing-2026-10-01"`

- `"anthropic-workspace-id": optional string`

  Optional header to select the Workspace for this request. The value is a Workspace ID (for example, `wrkspc_011CZkZaBF1tNoB5wlCeusgy`).

  Only needed for credentials that can act on more than one Workspace. A credential that belongs to a specific Workspace may omit it; if sent, it must match that Workspace.
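
The header rules above can be collected into one wrapper so that optional headers are sent only when they apply. This is a minimal sketch: the function `anthropic_curl` and the variables `ANTHROPIC_BETAS` and `ANTHROPIC_WORKSPACE_ID` are hypothetical names, and passing several betas as one comma-separated value is an assumption.

```bash
# Hypothetical wrapper: prepends the shared headers, then forwards all arguments to curl.
anthropic_curl() {
  set -- -H 'anthropic-version: 2026-10-21' \
    -H "Authorization: Bearer $ANTHROPIC_API_KEY" "$@"

  # Assumption: ANTHROPIC_BETAS (hypothetical) holds a comma-separated list of beta names.
  if [ -n "${ANTHROPIC_BETAS:-}" ]; then
    set -- -H "anthropic-beta: $ANTHROPIC_BETAS" "$@"
  fi

  # Send the Workspace header only when ANTHROPIC_WORKSPACE_ID (hypothetical) is set.
  if [ -n "${ANTHROPIC_WORKSPACE_ID:-}" ]; then
    set -- -H "anthropic-workspace-id: $ANTHROPIC_WORKSPACE_ID" "$@"
  fi

  curl -sS "$@"
}
```

A credential scoped to a single Workspace can leave `ANTHROPIC_WORKSPACE_ID` unset, which avoids sending a value that does not match.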

### Body parameters (form-data)

- `"files[]": array of file`

  Files to upload for the skill.

  All files must be in the same top-level directory, and the upload must include a SKILL.md file at the root of that directory.
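
The directory requirement matters when uploading with curl, because `-F` sends only a file's base name unless `filename=` overrides it. The sketch below uploads a whole skill directory with one `files[]` part per file. The function name `upload_skill_version` is hypothetical, and it assumes the API reads the directory structure from each part's file name and that paths contain no newlines, commas, semicolons, or quotes.

```bash
# Hypothetical helper: uploads every file under a named skill directory as a new version.
# Usage: upload_skill_version path/to/my-skill
upload_skill_version() {
  local skill_dir parent top rel
  skill_dir=${1%/}
  parent=$(dirname "$skill_dir")
  top=$(basename "$skill_dir")

  # Fail early if SKILL.md is missing from the root of the directory.
  if [ ! -f "$skill_dir/SKILL.md" ]; then
    echo "missing $skill_dir/SKILL.md" >&2
    return 1
  fi

  # Build one -F argument per file. Assumption: the server uses filename=
  # (for example, my-skill/SKILL.md) to recover the top-level directory.
  set --
  while IFS= read -r rel; do
    set -- "$@" -F "files[]=@$parent/$rel;filename=$rel"
  done <<EOF
$(cd "$parent" && find "$top" -type f | sort)
EOF

  # -F makes curl send a multipart/form-data POST request.
  curl -sS "https://api.anthropic.com/v1/skills/$SKILL_ID/versions" \
    -H 'anthropic-version: 2026-10-21' \
    -H "Authorization: Bearer $ANTHROPIC_API_KEY" \
    "$@"
}
```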

### Returns

- `BetaSkillVersion object`

  - `type: "skill_version"`

    Object type.

    For Skill Versions, this is always `"skill_version"`.

    default: skill_version

  - `id: string`

    Unique identifier for this Skill Version. The ID addresses the version in
    request paths and pins it in references.

  - `created_at: string`

    ISO 8601 timestamp of when the skill was created.

    format: date-time

  - `description: string`

    Description of the skill version.

    This is extracted from the SKILL.md file in the skill upload.

  - `name: string`

    The Skill's immutable kebab-case slug, set at creation from the `name` field
    in the first upload's SKILL.md frontmatter (or from its enclosing directory).
    Every later upload must resolve to the same value. The slug is also the name
    of the top-level directory of the Skill's mounted files and the base name of
    a downloaded archive.

  - `skill_id: string`

    Unique identifier for the skill.

    The format and length of IDs may change over time.
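
Because every later upload must resolve to the same `name`, a local check before uploading can catch a mismatch early. This sketch only approximates the server's rule: the helpers `resolve_skill_name` and `check_skill_name` are hypothetical, and they assume an unquoted, single-line `name:` entry and a fallback to the directory name only when that entry is absent.

```bash
# Hypothetical helper: prints the frontmatter name, or the directory name if there is none.
resolve_skill_name() {
  local skill_dir name
  skill_dir=${1%/}
  # Assumption: frontmatter is delimited by --- lines and name is an unquoted scalar.
  name=$(awk '
    NR == 1 && $0 != "---" { exit }
    NR > 1 && $0 == "---" { exit }
    /^name:/ { sub(/^name:[ \t]*/, ""); print; exit }
  ' "$skill_dir/SKILL.md")
  printf '%s\n' "${name:-$(basename "$skill_dir")}"
}

# Hypothetical helper: fails when the directory resolves to a different slug.
# Usage: check_skill_name path/to/my-skill expected-name
check_skill_name() {
  local resolved
  resolved=$(resolve_skill_name "$1")
  if [ "$resolved" != "$2" ]; then
    echo "name mismatch: expected $2, got $resolved" >&2
    return 1
  fi
}
```

The expected value can come from the `name` field of any existing version of the skill.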

### Errors

Each code below is the value of `error.details.error_code` in the response body.

In addition to these codes, any method can return the general [HTTP errors](https://platform.claude.com/docs/en/api/errors?sdk=http).

- `claude_code_key_creator_not_member` (HTTP status 400)

  The API key belongs to the Claude Code workspace, and the user who created it is no longer a member of the organization or of that workspace.

- `cmek_key_disabled` (HTTP status 400)

  The workspace's customer-managed encryption key is disabled or revoked. Re-enable the key, then retry.

- `cmek_key_network_blocked` (HTTP status 400)

  The key management service's network access controls blocked the request to the workspace's customer-managed encryption key. The key itself may be healthy.

- `organization_on_hold` (HTTP status 400)

  Anthropic has disabled the organization for trust and safety reasons. An organization disabled for any other reason, such as billing, does not get this code. `appeal_url`, when present, is where the organization can appeal.

- `storage_quota_exceeded` (HTTP status 400)

  The organization's file storage quota is exhausted. Delete files to free up space, then retry the upload.

- `cmek_context_unavailable` (HTTP status 503)

  The workspace's encryption settings could not be read, so the request was refused. Retry in a few minutes.
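
Of the codes above, only `cmek_context_unavailable` calls for simply waiting and retrying, with no corrective action first. One way to handle it is sketched here, assuming `jq` is installed; the function name `create_version_with_retry`, the three-attempt limit, and the 120-second delay are illustrative choices rather than API requirements.

```bash
# Hypothetical helper: extra arguments (the -F parts) are passed through to curl.
# Prints the final response body and succeeds only if a skill version was created.
create_version_with_retry() {
  local attempt body code
  attempt=1
  while :; do
    body=$(curl -sS "https://api.anthropic.com/v1/skills/$SKILL_ID/versions" \
      -H 'anthropic-version: 2026-10-21' \
      -H "Authorization: Bearer $ANTHROPIC_API_KEY" \
      "$@")
    # Empty when the response carries no error code.
    code=$(printf '%s' "$body" | jq -r '.error.details.error_code // empty')

    # Stop on success, on any other error, or after three attempts (assumed limit).
    if [ "$code" != cmek_context_unavailable ] || [ "$attempt" -ge 3 ]; then
      break
    fi
    sleep 120  # assumed delay for "a few minutes"
    attempt=$((attempt + 1))
  done

  printf '%s\n' "$body"
  printf '%s' "$body" | jq -e '.type == "skill_version"' >/dev/null
}
```

The call omits curl's `--fail` option on purpose so that the error body, and therefore the error code, stays readable.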

### Example

```bash
curl https://api.anthropic.com/v1/skills/$SKILL_ID/versions \
    -H 'Content-Type: multipart/form-data' \
    -H 'anthropic-version: 2026-10-21' \
    -H "Authorization: Bearer $ANTHROPIC_API_KEY" \
    -F 'files[]=@/path/to/file'
```

#### Response (200)

```json
{
  "id": "id",
  "created_at": "2024-10-30T23:58:27.427722Z",
  "description": "description",
  "name": "name",
  "skill_id": "skill_01JAbcdefghijklmnopqrstuvw",
  "type": "skill_version"
}
```

### Example (Claude Platform on AWS)

```bash
curl https://aws-external-anthropic.$AWS_REGION.api.aws/v1/skills/$SKILL_ID/versions \
    -H 'Content-Type: multipart/form-data' \
    -H 'anthropic-version: 2026-10-21' \
    -H "Authorization: Bearer $ANTHROPIC_AWS_API_KEY" \
    -H "anthropic-workspace-id: $ANTHROPIC_AWS_WORKSPACE_ID" \
    -F 'files[]=@/path/to/file'
```

### Example (Google Cloud, Anthropic managed)

```bash
curl https://claude.googleapis.com/v1/projects/$ANTHROPIC_GOOGLE_CLOUD_PROJECT/locations/global/workspaces/$ANTHROPIC_GOOGLE_CLOUD_WORKSPACE_ID/invoke/v1/skills/$SKILL_ID/versions \
    -H 'Content-Type: multipart/form-data' \
    -H 'anthropic-version: 2026-10-21' \
    -H "Authorization: Bearer $(gcloud auth application-default print-access-token)" \
    -F 'files[]=@/path/to/file'
```

### Example (Microsoft Foundry)

```bash
curl https://$ANTHROPIC_FOUNDRY_RESOURCE.services.ai.azure.com/anthropic/v1/skills/$SKILL_ID/versions \
    -H 'Content-Type: multipart/form-data' \
    -H 'anthropic-version: 2026-10-21' \
    -H "api-key: $ANTHROPIC_FOUNDRY_API_KEY" \
    -F 'files[]=@/path/to/file'
```

## List Skill Versions

**GET** `/v1/skills/{skill_id}/versions`

List the versions of a skill, one page at a time.

### Path parameters

- `skill_id: string`

  Unique identifier for the skill.

  The format and length of IDs may change over time.

### Query parameters

- `limit: optional number`

  Number of results to return per page.

  Ranges from `1` to `1000`. Defaults to `20`.

  default: 20, minimum: 1, maximum: 1000

- `page: optional string`

  Optionally set to the `next_page` token from the previous response.

### Headers

- `"anthropic-version": optional string`

  The version of the Claude API you want to use.

  Read more in the [versioning and version history](https://platform.claude.com/docs/en/api/versioning?sdk=http) documentation.

- `"anthropic-beta": optional array of AnthropicBeta`

  Optional header to specify the beta version(s) you want to use.

  - `string`

  - `"computer-use-2024-10-22"`

  - `"computer-use-2025-01-24"`

  - `"output-128k-2025-02-19"`

  - `"mcp-client-2025-04-04"`

  - `"mcp-client-2025-11-20"`

  - `"dev-full-thinking-2025-05-14"`

  - `"interleaved-thinking-2025-05-14"`

  - `"code-execution-2025-05-22"`

  - `"context-1m-2025-08-07"`

  - `"context-management-2025-06-27"`

  - `"model-context-window-exceeded-2025-08-26"`

  - `"fast-mode-2026-02-01"`

  - `"output-300k-2026-03-24"`

  - `"user-profiles-2026-03-24"`

  - `"user-profiles-2026-08-18"`

  - `"user-profiles-2026-09-04"`

  - `"advisor-tool-2026-03-01"`

  - `"managed-agents-2026-04-01"`

  - `"dreaming-2026-04-21"`

  - `"thinking-token-count-2026-05-13"`

  - `"server-side-fallback-2026-06-01"`

  - `"server-side-fallback-2026-07-01"`

  - `"fallback-credit-2026-06-01"`

  - `"fallback-credit-2026-07-01"`

  - `"agent-memory-2026-07-22"`

  - `"mid-conversation-tool-changes-2026-07-01"`

  - `"compact-2026-01-12"`

  - `"computer-use-2025-11-24"`

  - `"mcp-tunnels-2026-06-22"`

  - `"structured-outputs-2025-11-13"`

  - `"task-budgets-2026-03-13"`

  - `"thinking-display-updates-2026-08-18"`

  - `"mid-conversation-output-config-2026-07-01"`

  - `"thinking-binding-controls-2026-08-01"`

  - `"mid-conversation-system-clear-at-2026-08-21"`

  - `"compact-2026-09-04"`

  - `"inline-tools-2026-09-15"`

  - `"mcp-client-2026-09-15"`

  - `"ce-plugins-2026-09-01"`

  - `"spend-limit-reads-2026-09-26"`

  - `"telemetry-destinations-2026-08-11"`

  - `"webhooks-2026-10-07"`

  - `"admin-user-sign-out-2026-10-08"`

  - `"message-threads-2026-08-12"`

  - `"analytics-usage-cost-2026-08-24"`

  - `"experimental-claude-tag-2026-10-21"`

  - `"admin-ip-allowlist-2026-10-22"`

  - `"ce-claude-code-managed-settings-2026-10-06"`

  - `"ce-connectors-2026-09-16"`

  - `"ce-project-tags-2026-10-09"`

  - `"efs-2026-10-01"`

  - `"google-managed-data-controls-2026-09-01"`

  - `"mcp-client-2026-11-21"`

  - `"platform-efs-attestation-2026-11-05"`

  - `"resumption-2026-10-08"`

  - `"thinking-display-titles-2026-12-01"`

  - `"user-profiles-billing-2026-10-01"`

- `"anthropic-workspace-id": optional string`

  Optional header to select the Workspace for this request. The value is a Workspace ID (for example, `wrkspc_011CZkZaBF1tNoB5wlCeusgy`).

  Only needed for credentials that can act on more than one Workspace. A credential that belongs to a specific Workspace may omit it; if sent, it must match that Workspace.

### Returns

- `data: array of BetaSkillVersion`

  List of skills.

  - `type: "skill_version"`

    Object type.

    For Skill Versions, this is always `"skill_version"`.

    default: skill_version

  - `id: string`

    Unique identifier for this Skill Version. The ID addresses the version in
    request paths and pins it in references.

  - `created_at: string`

    ISO 8601 timestamp of when the skill was created.

    format: date-time

  - `description: string`

    Description of the skill version.

    This is extracted from the SKILL.md file in the skill upload.

  - `name: string`

    The Skill's immutable kebab-case slug, set at creation from the `name` field
    in the first upload's SKILL.md frontmatter (or from its enclosing directory).
    Every later upload must resolve to the same value. The slug is also the name
    of the top-level directory of the Skill's mounted files and the base name of
    a downloaded archive.

  - `skill_id: string`

    Unique identifier for the skill.

    The format and length of IDs may change over time.

- `next_page: string or null`

  Token for fetching the next page of results.

  Pass this value as the `page` parameter in the next request to get the next page. If `null`, no more results are available.
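
The `page` and `next_page` fields form a simple cursor loop. A minimal sketch, assuming `jq` is installed; the function name `list_all_version_ids` is hypothetical and the page size of `100` is an arbitrary value within the allowed range.

```bash
# Hypothetical helper: prints the ID of every version of $SKILL_ID, one per line.
list_all_version_ids() {
  local page body
  page=''
  while :; do
    # limit=100 is an arbitrary page size; page is sent only after the first request.
    set -- --data-urlencode 'limit=100'
    if [ -n "$page" ]; then
      set -- "$@" --data-urlencode "page=$page"
    fi

    # -G moves the encoded data into the query string of a GET request.
    body=$(curl -sS --fail -G "https://api.anthropic.com/v1/skills/$SKILL_ID/versions" \
      -H 'anthropic-version: 2026-10-21' \
      -H "Authorization: Bearer $ANTHROPIC_API_KEY" \
      "$@") || return 1

    printf '%s' "$body" | jq -r '.data[].id'

    # A null next_page becomes an empty string and ends the loop.
    page=$(printf '%s' "$body" | jq -r '.next_page // empty')
    [ -n "$page" ] || break
  done
}
```

URL-encoding the token treats it as opaque, so the loop does not depend on its format.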

### Errors

Each code below is the value of `error.details.error_code` in the response body.

In addition to these codes, any method can return the general [HTTP errors](https://platform.claude.com/docs/en/api/errors?sdk=http).

- `claude_code_key_creator_not_member` (HTTP status 400)

  The API key belongs to the Claude Code workspace, and the user who created it is no longer a member of the organization or of that workspace.

- `organization_on_hold` (HTTP status 400)

  Anthropic has disabled the organization for trust and safety reasons. An organization disabled for any other reason, such as billing, does not get this code. `appeal_url`, when present, is where the organization can appeal.

### Example

```bash
curl https://api.anthropic.com/v1/skills/$SKILL_ID/versions \
    -H 'anthropic-version: 2026-10-21' \
    -H "Authorization: Bearer $ANTHROPIC_API_KEY"
```

#### Response (200)

```json
{
  "data": [
    {
      "id": "id",
      "created_at": "2024-10-30T23:58:27.427722Z",
      "description": "description",
      "name": "name",
      "skill_id": "skill_01JAbcdefghijklmnopqrstuvw",
      "type": "skill_version"
    }
  ],
  "next_page": "next_page"
}
```

### Example (Claude Platform on AWS)

```bash
curl https://aws-external-anthropic.$AWS_REGION.api.aws/v1/skills/$SKILL_ID/versions \
    -H 'anthropic-version: 2026-10-21' \
    --aws-sigv4 "aws:amz:$AWS_REGION:aws-external-anthropic" \
    --user "$AWS_ACCESS_KEY_ID:$AWS_SECRET_ACCESS_KEY" \
    -H "x-amz-security-token: $AWS_SESSION_TOKEN" \
    -H "anthropic-workspace-id: $ANTHROPIC_AWS_WORKSPACE_ID"
```

### Example (Google Cloud, Anthropic managed)

```bash
curl https://claude.googleapis.com/v1/projects/$ANTHROPIC_GOOGLE_CLOUD_PROJECT/locations/global/workspaces/$ANTHROPIC_GOOGLE_CLOUD_WORKSPACE_ID/invoke/v1/skills/$SKILL_ID/versions \
    -H 'anthropic-version: 2026-10-21' \
    -H "Authorization: Bearer $(gcloud auth application-default print-access-token)"
```

### Example (Microsoft Foundry)

```bash
curl https://$ANTHROPIC_FOUNDRY_RESOURCE.services.ai.azure.com/anthropic/v1/skills/$SKILL_ID/versions \
    -H 'anthropic-version: 2026-10-21' \
    -H "api-key: $ANTHROPIC_FOUNDRY_API_KEY"
```

## Download Skill Version Content

**GET** `/v1/skills/{skill_id}/versions/{version}/content`

Download a skill version's content as a zip archive.

### Path parameters

- `skill_id: string`

  Unique identifier for the skill.

  The format and length of IDs may change over time.

- `version: string`

  Identifies the skill version by its version ID.

  Requests carrying the `skills-2025-10-02` beta header address versions by their Unix epoch timestamp instead (e.g., "1759178010641129").
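
To illustrate the timestamp form of `version`, the sketch below pairs it with the `skills-2025-10-02` beta header. The function name is hypothetical.

```bash
# Hypothetical helper: downloads a version addressed by timestamp.
# Usage: download_by_timestamp TIMESTAMP OUTPUT_FILE
download_by_timestamp() {
  # The beta header switches the version path segment from an ID to a timestamp.
  curl -sS --fail "https://api.anthropic.com/v1/skills/$SKILL_ID/versions/$1/content" \
    -H 'anthropic-version: 2026-10-21' \
    -H 'anthropic-beta: skills-2025-10-02' \
    -H "Authorization: Bearer $ANTHROPIC_API_KEY" \
    -o "$2"
}
```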

### Headers

- `"anthropic-version": optional string`

  The version of the Claude API you want to use.

  Read more in the [versioning and version history](https://platform.claude.com/docs/en/api/versioning?sdk=http) documentation.

- `"anthropic-beta": optional array of AnthropicBeta`

  Optional header to specify the beta version(s) you want to use.

  - `string`

  - `"computer-use-2024-10-22"`

  - `"computer-use-2025-01-24"`

  - `"output-128k-2025-02-19"`

  - `"mcp-client-2025-04-04"`

  - `"mcp-client-2025-11-20"`

  - `"dev-full-thinking-2025-05-14"`

  - `"interleaved-thinking-2025-05-14"`

  - `"code-execution-2025-05-22"`

  - `"context-1m-2025-08-07"`

  - `"context-management-2025-06-27"`

  - `"model-context-window-exceeded-2025-08-26"`

  - `"fast-mode-2026-02-01"`

  - `"output-300k-2026-03-24"`

  - `"user-profiles-2026-03-24"`

  - `"user-profiles-2026-08-18"`

  - `"user-profiles-2026-09-04"`

  - `"advisor-tool-2026-03-01"`

  - `"managed-agents-2026-04-01"`

  - `"dreaming-2026-04-21"`

  - `"thinking-token-count-2026-05-13"`

  - `"server-side-fallback-2026-06-01"`

  - `"server-side-fallback-2026-07-01"`

  - `"fallback-credit-2026-06-01"`

  - `"fallback-credit-2026-07-01"`

  - `"agent-memory-2026-07-22"`

  - `"mid-conversation-tool-changes-2026-07-01"`

  - `"compact-2026-01-12"`

  - `"computer-use-2025-11-24"`

  - `"mcp-tunnels-2026-06-22"`

  - `"structured-outputs-2025-11-13"`

  - `"task-budgets-2026-03-13"`

  - `"thinking-display-updates-2026-08-18"`

  - `"mid-conversation-output-config-2026-07-01"`

  - `"thinking-binding-controls-2026-08-01"`

  - `"mid-conversation-system-clear-at-2026-08-21"`

  - `"compact-2026-09-04"`

  - `"inline-tools-2026-09-15"`

  - `"mcp-client-2026-09-15"`

  - `"ce-plugins-2026-09-01"`

  - `"spend-limit-reads-2026-09-26"`

  - `"telemetry-destinations-2026-08-11"`

  - `"webhooks-2026-10-07"`

  - `"admin-user-sign-out-2026-10-08"`

  - `"message-threads-2026-08-12"`

  - `"analytics-usage-cost-2026-08-24"`

  - `"experimental-claude-tag-2026-10-21"`

  - `"admin-ip-allowlist-2026-10-22"`

  - `"ce-claude-code-managed-settings-2026-10-06"`

  - `"ce-connectors-2026-09-16"`

  - `"ce-project-tags-2026-10-09"`

  - `"efs-2026-10-01"`

  - `"google-managed-data-controls-2026-09-01"`

  - `"mcp-client-2026-11-21"`

  - `"platform-efs-attestation-2026-11-05"`

  - `"resumption-2026-10-08"`

  - `"thinking-display-titles-2026-12-01"`

  - `"user-profiles-billing-2026-10-01"`

- `"anthropic-workspace-id": optional string`

  Optional header to select the Workspace for this request. The value is a Workspace ID (for example, `wrkspc_011CZkZaBF1tNoB5wlCeusgy`).

  Only needed for credentials that can act on more than one Workspace. A credential that belongs to a specific Workspace may omit it; if sent, it must match that Workspace.

### Example

```bash
curl https://api.anthropic.com/v1/skills/$SKILL_ID/versions/$VERSION/content \
    -H 'anthropic-version: 2026-10-21' \
    -H "Authorization: Bearer $ANTHROPIC_API_KEY" \
    -o skill-version.zip  # save the binary archive; the file name is arbitrary
```
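
Since the response is a zip archive, a common follow-up is to unpack it. The sketch below assumes `unzip` is installed; the function name `fetch_skill_version` is hypothetical.

```bash
# Hypothetical helper: downloads $VERSION of $SKILL_ID and extracts it into a directory.
# Usage: fetch_skill_version DEST_DIR
fetch_skill_version() {
  local dest archive rc
  dest=$1
  archive=$(mktemp) || return 1
  rc=0

  # --fail makes curl exit non-zero on an HTTP error, so an error body is never unzipped.
  curl -sS --fail "https://api.anthropic.com/v1/skills/$SKILL_ID/versions/$VERSION/content" \
    -H 'anthropic-version: 2026-10-21' \
    -H "Authorization: Bearer $ANTHROPIC_API_KEY" \
    -o "$archive" &&
    mkdir -p "$dest" &&
    unzip -q "$archive" -d "$dest" ||
    rc=1

  # Remove the temporary archive whether or not the steps above succeeded.
  rm -f "$archive"
  return "$rc"
}
```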

### Example (Claude Platform on AWS)

```bash
curl https://aws-external-anthropic.$AWS_REGION.api.aws/v1/skills/$SKILL_ID/versions/$VERSION/content \
    -H 'anthropic-version: 2026-10-21' \
    --aws-sigv4 "aws:amz:$AWS_REGION:aws-external-anthropic" \
    --user "$AWS_ACCESS_KEY_ID:$AWS_SECRET_ACCESS_KEY" \
    -H "x-amz-security-token: $AWS_SESSION_TOKEN" \
    -H "anthropic-workspace-id: $ANTHROPIC_AWS_WORKSPACE_ID" \
    -o skill-version.zip  # save the binary archive; the file name is arbitrary
```

### Example (Google Cloud, Anthropic managed)

```bash
curl https://claude.googleapis.com/v1/projects/$ANTHROPIC_GOOGLE_CLOUD_PROJECT/locations/global/workspaces/$ANTHROPIC_GOOGLE_CLOUD_WORKSPACE_ID/invoke/v1/skills/$SKILL_ID/versions/$VERSION/content \
    -H 'anthropic-version: 2026-10-21' \
    -H "Authorization: Bearer $(gcloud auth application-default print-access-token)" \
    -o skill-version.zip  # save the binary archive; the file name is arbitrary
```

### Example (Microsoft Foundry)

```bash
curl https://$ANTHROPIC_FOUNDRY_RESOURCE.services.ai.azure.com/anthropic/v1/skills/$SKILL_ID/versions/$VERSION/content \
    -H 'anthropic-version: 2026-10-21' \
    -H "api-key: $ANTHROPIC_FOUNDRY_API_KEY" \
    -o skill-version.zip  # save the binary archive; the file name is arbitrary
```

## Get Skill Version

**GET** `/v1/skills/{skill_id}/versions/{version}`

Retrieve the metadata for a single skill version.

### Path parameters

- `skill_id: string`

  Unique identifier for the skill.

  The format and length of IDs may change over time.

- `version: string`

  Identifies the skill version: a version ID, or the literal `latest` for the skill's most recent version.

  Requests carrying the `skills-2025-10-02` beta header address versions by their Unix epoch timestamp instead (e.g., "1759178010641129").
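
The download and delete endpoints document only a version ID for this parameter, so `latest` is useful for looking up a concrete ID first. A minimal sketch, assuming `jq` is installed; the function name `resolve_latest_version_id` is hypothetical.

```bash
# Hypothetical helper: prints the ID of the most recent version of $SKILL_ID.
resolve_latest_version_id() {
  local body
  body=$(curl -sS --fail "https://api.anthropic.com/v1/skills/$SKILL_ID/versions/latest" \
    -H 'anthropic-version: 2026-10-21' \
    -H "Authorization: Bearer $ANTHROPIC_API_KEY") || return 1

  # -e makes jq exit non-zero if the id field is missing or null.
  printf '%s' "$body" | jq -er '.id'
}
```

Running `VERSION=$(resolve_latest_version_id)` once pins later requests to that version, even if a newer one is uploaded in the meantime.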

### Headers

- `"anthropic-version": optional string`

  The version of the Claude API you want to use.

  Read more in the [versioning and version history](https://platform.claude.com/docs/en/api/versioning?sdk=http) documentation.

- `"anthropic-beta": optional array of AnthropicBeta`

  Optional header to specify the beta version(s) you want to use.

  - `string`

  - `"computer-use-2024-10-22"`

  - `"computer-use-2025-01-24"`

  - `"output-128k-2025-02-19"`

  - `"mcp-client-2025-04-04"`

  - `"mcp-client-2025-11-20"`

  - `"dev-full-thinking-2025-05-14"`

  - `"interleaved-thinking-2025-05-14"`

  - `"code-execution-2025-05-22"`

  - `"context-1m-2025-08-07"`

  - `"context-management-2025-06-27"`

  - `"model-context-window-exceeded-2025-08-26"`

  - `"fast-mode-2026-02-01"`

  - `"output-300k-2026-03-24"`

  - `"user-profiles-2026-03-24"`

  - `"user-profiles-2026-08-18"`

  - `"user-profiles-2026-09-04"`

  - `"advisor-tool-2026-03-01"`

  - `"managed-agents-2026-04-01"`

  - `"dreaming-2026-04-21"`

  - `"thinking-token-count-2026-05-13"`

  - `"server-side-fallback-2026-06-01"`

  - `"server-side-fallback-2026-07-01"`

  - `"fallback-credit-2026-06-01"`

  - `"fallback-credit-2026-07-01"`

  - `"agent-memory-2026-07-22"`

  - `"mid-conversation-tool-changes-2026-07-01"`

  - `"compact-2026-01-12"`

  - `"computer-use-2025-11-24"`

  - `"mcp-tunnels-2026-06-22"`

  - `"structured-outputs-2025-11-13"`

  - `"task-budgets-2026-03-13"`

  - `"thinking-display-updates-2026-08-18"`

  - `"mid-conversation-output-config-2026-07-01"`

  - `"thinking-binding-controls-2026-08-01"`

  - `"mid-conversation-system-clear-at-2026-08-21"`

  - `"compact-2026-09-04"`

  - `"inline-tools-2026-09-15"`

  - `"mcp-client-2026-09-15"`

  - `"ce-plugins-2026-09-01"`

  - `"spend-limit-reads-2026-09-26"`

  - `"telemetry-destinations-2026-08-11"`

  - `"webhooks-2026-10-07"`

  - `"admin-user-sign-out-2026-10-08"`

  - `"message-threads-2026-08-12"`

  - `"analytics-usage-cost-2026-08-24"`

  - `"experimental-claude-tag-2026-10-21"`

  - `"admin-ip-allowlist-2026-10-22"`

  - `"ce-claude-code-managed-settings-2026-10-06"`

  - `"ce-connectors-2026-09-16"`

  - `"ce-project-tags-2026-10-09"`

  - `"efs-2026-10-01"`

  - `"google-managed-data-controls-2026-09-01"`

  - `"mcp-client-2026-11-21"`

  - `"platform-efs-attestation-2026-11-05"`

  - `"resumption-2026-10-08"`

  - `"thinking-display-titles-2026-12-01"`

  - `"user-profiles-billing-2026-10-01"`

- `"anthropic-workspace-id": optional string`

  Optional header to select the Workspace for this request. The value is a Workspace ID (for example, `wrkspc_011CZkZaBF1tNoB5wlCeusgy`).

  Only needed for credentials that can act on more than one Workspace. A credential that belongs to a specific Workspace may omit it; if sent, it must match that Workspace.

### Returns

- `BetaSkillVersion object`

  - `type: "skill_version"`

    Object type.

    For Skill Versions, this is always `"skill_version"`.

    default: skill_version

  - `id: string`

    Unique identifier for this Skill Version. The ID addresses the version in
    request paths and pins it in references.

  - `created_at: string`

    ISO 8601 timestamp of when the skill was created.

    format: date-time

  - `description: string`

    Description of the skill version.

    This is extracted from the SKILL.md file in the skill upload.

  - `name: string`

    The Skill's immutable kebab-case slug, set at creation from the `name` field
    in the first upload's SKILL.md frontmatter (or from its enclosing directory).
    Every later upload must resolve to the same value. The slug is also the name
    of the top-level directory of the Skill's mounted files and the base name of
    a downloaded archive.

  - `skill_id: string`

    Unique identifier for the skill.

    The format and length of IDs may change over time.

### Errors

Each code below is the value of `error.details.error_code` in the response body.

In addition to these codes, any method can return the general [HTTP errors](https://platform.claude.com/docs/en/api/errors?sdk=http).

- `claude_code_key_creator_not_member` (HTTP status 400)

  The API key belongs to the Claude Code workspace, and the user who created it is no longer a member of the organization or of that workspace.

- `organization_on_hold` (HTTP status 400)

  Anthropic has disabled the organization for trust and safety reasons. An organization disabled for any other reason, such as billing, does not get this code. `appeal_url`, when present, is where the organization can appeal.

### Example

```bash
curl https://api.anthropic.com/v1/skills/$SKILL_ID/versions/$VERSION \
    -H 'anthropic-version: 2026-10-21' \
    -H "Authorization: Bearer $ANTHROPIC_API_KEY"
```

#### Response (200)

```json
{
  "id": "id",
  "created_at": "2024-10-30T23:58:27.427722Z",
  "description": "description",
  "name": "name",
  "skill_id": "skill_01JAbcdefghijklmnopqrstuvw",
  "type": "skill_version"
}
```

### Example (Claude Platform on AWS)

```bash
curl https://aws-external-anthropic.$AWS_REGION.api.aws/v1/skills/$SKILL_ID/versions/$VERSION \
    -H 'anthropic-version: 2026-10-21' \
    --aws-sigv4 "aws:amz:$AWS_REGION:aws-external-anthropic" \
    --user "$AWS_ACCESS_KEY_ID:$AWS_SECRET_ACCESS_KEY" \
    -H "x-amz-security-token: $AWS_SESSION_TOKEN" \
    -H "anthropic-workspace-id: $ANTHROPIC_AWS_WORKSPACE_ID"
```

### Example (Google Cloud, Anthropic managed)

```bash
curl https://claude.googleapis.com/v1/projects/$ANTHROPIC_GOOGLE_CLOUD_PROJECT/locations/global/workspaces/$ANTHROPIC_GOOGLE_CLOUD_WORKSPACE_ID/invoke/v1/skills/$SKILL_ID/versions/$VERSION \
    -H 'anthropic-version: 2026-10-21' \
    -H "Authorization: Bearer $(gcloud auth application-default print-access-token)"
```

### Example (Microsoft Foundry)

```bash
curl https://$ANTHROPIC_FOUNDRY_RESOURCE.services.ai.azure.com/anthropic/v1/skills/$SKILL_ID/versions/$VERSION \
    -H 'anthropic-version: 2026-10-21' \
    -H "api-key: $ANTHROPIC_FOUNDRY_API_KEY"
```

## Delete Skill Version

**DELETE** `/v1/skills/{skill_id}/versions/{version}`

Delete a single version of a skill.

### Path parameters

- `skill_id: string`

  Unique identifier for the skill.

  The format and length of IDs may change over time.

- `version: string`

  Identifies the skill version by its version ID.

  Requests carrying the `skills-2025-10-02` beta header address versions by their Unix epoch timestamp instead (e.g., "1759178010641129").

### Headers

- `"anthropic-version": optional string`

  The version of the Claude API you want to use.

  Read more in the [versioning and version history](https://platform.claude.com/docs/en/api/versioning?sdk=http) documentation.

- `"anthropic-beta": optional array of AnthropicBeta`

  Optional header to specify the beta version(s) you want to use.

  - `string`

  - `"computer-use-2024-10-22"`

  - `"computer-use-2025-01-24"`

  - `"output-128k-2025-02-19"`

  - `"mcp-client-2025-04-04"`

  - `"mcp-client-2025-11-20"`

  - `"dev-full-thinking-2025-05-14"`

  - `"interleaved-thinking-2025-05-14"`

  - `"code-execution-2025-05-22"`

  - `"context-1m-2025-08-07"`

  - `"context-management-2025-06-27"`

  - `"model-context-window-exceeded-2025-08-26"`

  - `"fast-mode-2026-02-01"`

  - `"output-300k-2026-03-24"`

  - `"user-profiles-2026-03-24"`

  - `"user-profiles-2026-08-18"`

  - `"user-profiles-2026-09-04"`

  - `"advisor-tool-2026-03-01"`

  - `"managed-agents-2026-04-01"`

  - `"dreaming-2026-04-21"`

  - `"thinking-token-count-2026-05-13"`

  - `"server-side-fallback-2026-06-01"`

  - `"server-side-fallback-2026-07-01"`

  - `"fallback-credit-2026-06-01"`

  - `"fallback-credit-2026-07-01"`

  - `"agent-memory-2026-07-22"`

  - `"mid-conversation-tool-changes-2026-07-01"`

  - `"compact-2026-01-12"`

  - `"computer-use-2025-11-24"`

  - `"mcp-tunnels-2026-06-22"`

  - `"structured-outputs-2025-11-13"`

  - `"task-budgets-2026-03-13"`

  - `"thinking-display-updates-2026-08-18"`

  - `"mid-conversation-output-config-2026-07-01"`

  - `"thinking-binding-controls-2026-08-01"`

  - `"mid-conversation-system-clear-at-2026-08-21"`

  - `"compact-2026-09-04"`

  - `"inline-tools-2026-09-15"`

  - `"mcp-client-2026-09-15"`

  - `"ce-plugins-2026-09-01"`

  - `"spend-limit-reads-2026-09-26"`

  - `"telemetry-destinations-2026-08-11"`

  - `"webhooks-2026-10-07"`

  - `"admin-user-sign-out-2026-10-08"`

  - `"message-threads-2026-08-12"`

  - `"analytics-usage-cost-2026-08-24"`

  - `"experimental-claude-tag-2026-10-21"`

  - `"admin-ip-allowlist-2026-10-22"`

  - `"ce-claude-code-managed-settings-2026-10-06"`

  - `"ce-connectors-2026-09-16"`

  - `"ce-project-tags-2026-10-09"`

  - `"efs-2026-10-01"`

  - `"google-managed-data-controls-2026-09-01"`

  - `"mcp-client-2026-11-21"`

  - `"platform-efs-attestation-2026-11-05"`

  - `"resumption-2026-10-08"`

  - `"thinking-display-titles-2026-12-01"`

  - `"user-profiles-billing-2026-10-01"`

- `"anthropic-workspace-id": optional string`

  Optional header to select the Workspace for this request. The value is a Workspace ID (for example, `wrkspc_011CZkZaBF1tNoB5wlCeusgy`).

  Only needed for credentials that can act on more than one Workspace. A credential that belongs to a specific Workspace may omit it; if sent, it must match that Workspace.

### Returns

- `BetaDeletedSkillVersion object`

  - `type: "skill_version_deleted"`

    Deleted object type.

    For Skill Versions, this is always `"skill_version_deleted"`.

    default: skill_version_deleted

  - `skill_version_id: string`

    ID of the deleted Skill Version.

  - `id: string`

    **Deprecated**: Use `skill_version_id` instead; `id` always has the same value.

    Unique identifier for this Skill Version. The ID addresses the version in
    request paths and pins it in references.
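
A client can confirm a deletion by checking `type` and reading `skill_version_id` rather than the deprecated `id`. This sketch assumes `jq` is installed; the function name `delete_skill_version` is hypothetical.

```bash
# Hypothetical helper: deletes one version of $SKILL_ID and prints the deleted ID.
# Usage: delete_skill_version VERSION_ID
delete_skill_version() {
  local body
  body=$(curl -sS --fail -X DELETE \
    "https://api.anthropic.com/v1/skills/$SKILL_ID/versions/$1" \
    -H 'anthropic-version: 2026-10-21' \
    -H "Authorization: Bearer $ANTHROPIC_API_KEY") || return 1

  # select() yields nothing for any other type, and -e turns that into a non-zero exit.
  printf '%s' "$body" |
    jq -er 'select(.type == "skill_version_deleted") | .skill_version_id'
}
```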

### Errors

Each code below is the value of `error.details.error_code` in the response body.

In addition to these codes, any method can return the general [HTTP errors](https://platform.claude.com/docs/en/api/errors?sdk=http).

- `claude_code_key_creator_not_member` (HTTP status 400)

  The API key belongs to the Claude Code workspace, and the user who created it is no longer a member of the organization or of that workspace.

- `organization_on_hold` (HTTP status 400)

  Anthropic has disabled the organization for trust and safety reasons. An organization disabled for any other reason, such as billing, does not get this code. `appeal_url`, when present, is where the organization can appeal.

### Example

```bash
curl https://api.anthropic.com/v1/skills/$SKILL_ID/versions/$VERSION \
    -X DELETE \
    -H 'anthropic-version: 2026-10-21' \
    -H "Authorization: Bearer $ANTHROPIC_API_KEY"
```

#### Response (200)

```json
{
  "id": "id",
  "skill_version_id": "skill_version_id",
  "type": "skill_version_deleted"
}
```

### Example (Claude Platform on AWS)

```bash
curl https://aws-external-anthropic.$AWS_REGION.api.aws/v1/skills/$SKILL_ID/versions/$VERSION \
    -X DELETE \
    -H 'anthropic-version: 2026-10-21' \
    --aws-sigv4 "aws:amz:$AWS_REGION:aws-external-anthropic" \
    --user "$AWS_ACCESS_KEY_ID:$AWS_SECRET_ACCESS_KEY" \
    -H "x-amz-security-token: $AWS_SESSION_TOKEN" \
    -H "anthropic-workspace-id: $ANTHROPIC_AWS_WORKSPACE_ID"
```

### Example (Google Cloud, Anthropic managed)

```bash
curl https://claude.googleapis.com/v1/projects/$ANTHROPIC_GOOGLE_CLOUD_PROJECT/locations/global/workspaces/$ANTHROPIC_GOOGLE_CLOUD_WORKSPACE_ID/invoke/v1/skills/$SKILL_ID/versions/$VERSION \
    -X DELETE \
    -H 'anthropic-version: 2026-10-21' \
    -H "Authorization: Bearer $(gcloud auth application-default print-access-token)"
```

### Example (Microsoft Foundry)

```bash
curl https://$ANTHROPIC_FOUNDRY_RESOURCE.services.ai.azure.com/anthropic/v1/skills/$SKILL_ID/versions/$VERSION \
    -X DELETE \
    -H 'anthropic-version: 2026-10-21' \
    -H "api-key: $ANTHROPIC_FOUNDRY_API_KEY"
```

## Domain types

### Beta Deleted Skill Version

- `BetaDeletedSkillVersion object`

  - `type: "skill_version_deleted"`

    Deleted object type.

    For Skill Versions, this is always `"skill_version_deleted"`.

    default: skill_version_deleted

  - `skill_version_id: string`

    ID of the deleted Skill Version.

  - `id: string`

    **Deprecated**: Use `skill_version_id` instead; `id` always has the same value.

    Unique identifier for this Skill Version. The ID addresses the version in
    request paths and pins it in references.

### Beta Skill Version

- `BetaSkillVersion object`

  - `type: "skill_version"`

    Object type.

    For Skill Versions, this is always `"skill_version"`.

    default: skill_version

  - `id: string`

    Unique identifier for this Skill Version. The ID addresses the version in
    request paths and pins it in references.

  - `created_at: string`

    ISO 8601 timestamp of when the skill was created.

    format: date-time

  - `description: string`

    Description of the skill version.

    This is extracted from the SKILL.md file in the skill upload.

  - `name: string`

    The Skill's immutable kebab-case slug, set at creation from the `name` field
    in the first upload's SKILL.md frontmatter (or from its enclosing directory).
    Every later upload must resolve to the same value. The slug is also the name
    of the top-level directory of the Skill's mounted files and the base name of
    a downloaded archive.

  - `skill_id: string`

    Unique identifier for the skill.

    The format and length of IDs may change over time.