---
title: Versions
url: https://platform.claude.com/docs/en/api/beta/organization/plugins/versions
---

# Versions

## Create Plugin Version

**POST** `/v1/organizations/plugins/{plugin_id}/versions`

Add a version to an organization-owned Plugin by uploading the new version's
files. The new version becomes the one served to members unless the Plugin's
served version has been pinned.

The upload is the same `multipart/form-data` as creating a Plugin: the version's
files (`files`, each part sent as `files[]`) and optional `release_notes`. The uploaded manifest's `name`
must equal the Plugin's `name`. Returns the stored version; read the Plugin back to
see which version it serves.

Only a Plugin in a `manual` marketplace accepts uploads; a Plugin synchronized from
a repository gets its versions from the repository.

When the Plugin is in the organization's library marketplace, a version is refused
with a 409 if it adds a skill whose name matches an organization skill that this API
does not list. The `error_code` is `skill_name_taken`, and the conflicting name is in
`details.skill_name`. A 503 with `error_code` `registration_pending` means the version
was stored but is not yet usable; a later request to create a version on the Plugin
completes the registration.

For a worked example, see [Create a version](https://platform.claude.com/docs/en/manage-claude/plugins-api?sdk=http#create-a-version)
in the Plugins API guide.

**Accepted credentials:** an Admin API key with the `write:plugins` scope.

**Rate limit:** 60 requests per minute per organization, shared by all Plugins API requests that create, change, or delete something.

The `anthropic-beta: ce-plugins-2026-09-01` header is accepted but not required. A request without it must send `anthropic-version`. The Plugins API is available to Claude Enterprise organizations only. It is not available to Claude Platform (Claude Console) organizations, or to organizations with HIPAA readiness enabled.

### Path parameters

- `plugin_id: string`

  ID of the Plugin (prefixed `plugin_`).

### Headers

- `"anthropic-version": optional string`

  The version of the Claude API you want to use.

  Read more about versioning and our version history [here](https://platform.claude.com/docs/en/api/versioning?sdk=http).

- `"anthropic-beta": optional array of AnthropicBeta`

  Optional header to specify the beta version(s) you want to use.

  - `string`

  - `"computer-use-2024-10-22"`

  - `"computer-use-2025-01-24"`

  - `"output-128k-2025-02-19"`

  - `"mcp-client-2025-04-04"`

  - `"mcp-client-2025-11-20"`

  - `"dev-full-thinking-2025-05-14"`

  - `"interleaved-thinking-2025-05-14"`

  - `"code-execution-2025-05-22"`

  - `"context-1m-2025-08-07"`

  - `"context-management-2025-06-27"`

  - `"model-context-window-exceeded-2025-08-26"`

  - `"fast-mode-2026-02-01"`

  - `"output-300k-2026-03-24"`

  - `"user-profiles-2026-03-24"`

  - `"user-profiles-2026-08-18"`

  - `"user-profiles-2026-09-04"`

  - `"advisor-tool-2026-03-01"`

  - `"managed-agents-2026-04-01"`

  - `"dreaming-2026-04-21"`

  - `"thinking-token-count-2026-05-13"`

  - `"server-side-fallback-2026-06-01"`

  - `"server-side-fallback-2026-07-01"`

  - `"fallback-credit-2026-06-01"`

  - `"fallback-credit-2026-07-01"`

  - `"agent-memory-2026-07-22"`

  - `"mid-conversation-tool-changes-2026-07-01"`

  - `"compact-2026-01-12"`

  - `"computer-use-2025-11-24"`

  - `"mcp-tunnels-2026-06-22"`

  - `"structured-outputs-2025-11-13"`

  - `"task-budgets-2026-03-13"`

  - `"thinking-display-updates-2026-08-18"`

  - `"mid-conversation-output-config-2026-07-01"`

  - `"thinking-binding-controls-2026-08-01"`

  - `"mid-conversation-system-clear-at-2026-08-21"`

  - `"compact-2026-09-04"`

  - `"inline-tools-2026-09-15"`

  - `"mcp-client-2026-09-15"`

  - `"ce-plugins-2026-09-01"`

  - `"spend-limit-reads-2026-09-26"`

  - `"telemetry-destinations-2026-08-11"`

  - `"webhooks-2026-10-07"`

  - `"admin-user-sign-out-2026-10-08"`

  - `"message-threads-2026-08-12"`

  - `"analytics-usage-cost-2026-08-24"`

  - `"experimental-claude-tag-2026-10-21"`

  - `"admin-ip-allowlist-2026-10-22"`

  - `"ce-claude-code-managed-settings-2026-10-06"`

  - `"ce-connectors-2026-09-16"`

  - `"ce-project-tags-2026-10-09"`

  - `"efs-2026-10-01"`

  - `"google-managed-data-controls-2026-09-01"`

  - `"mcp-client-2026-11-21"`

  - `"platform-efs-attestation-2026-11-05"`

  - `"resumption-2026-10-08"`

  - `"thinking-display-titles-2026-12-01"`

  - `"user-profiles-billing-2026-10-01"`

### Body parameters (form-data)

- `"files[]": array of file`

  The version's files, sent either as one part per file, with each part's filename set to the file's path within the Plugin (for example `skills/review-pr/SKILL.md`), or as a single `.zip` or `.plugin` archive holding them all. The files must include the manifest, `.claude-plugin/plugin.json`.

  On the wire each part is named `files[]`; a part named plain `files` is not read. With cURL, use `-F 'files[]=@SKILL.md;filename=skills/review-pr/SKILL.md'`.

- `release_notes: optional string`

  Release notes stored with the version and shown in its version history in claude.ai; up to 5,000 characters.

  maxLength: 5000
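
The one-part-per-file form can be sketched as a small shell helper that walks a local Plugin directory. The name `upload_plugin_version` and the choice to skip `.git` are assumptions for illustration, and the sketch assumes file paths contain no newlines, commas, semicolons, or quotes, which cURL's `-F` syntax would need escaped.

```bash
# Hypothetical helper: upload every file under a directory as one new version.
# Usage: upload_plugin_version PLUGIN_ID DIR [RELEASE_NOTES]
upload_plugin_version() (
  plugin_id=$1
  dir=$2
  notes=${3:-}

  cd "$dir" || exit 1
  # The upload must include the manifest, so fail before sending anything.
  if [ ! -f .claude-plugin/plugin.json ]; then
    echo "missing .claude-plugin/plugin.json" >&2
    exit 1
  fi

  # Reuse the positional parameters as the list of cURL form arguments.
  set --
  while IFS= read -r path; do
    path=${path#./}
    # Each part is named files[] and carries its path within the Plugin.
    set -- "$@" -F "files[]=@$path;filename=$path"
  done <<EOF
$(find . -type f ! -path './.git/*' | sort)
EOF

  # --form-string sends the text literally, even if it starts with @ or <.
  if [ -n "$notes" ]; then
    set -- "$@" --form-string "release_notes=$notes"
  fi

  curl -sS "https://api.anthropic.com/v1/organizations/plugins/$plugin_id/versions" \
      -H 'anthropic-version: 2026-10-21' \
      -H "Authorization: Bearer $ANTHROPIC_API_KEY" \
      "$@"
)
```

The function body runs in a subshell, so the `cd` and the variables do not leak into the calling shell.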

### Returns

- `BetaPluginVersion object`

  - `type: "plugin_version"`

    Always `plugin_version`.

    default: plugin_version

  - `id: string`

    The version's ID.

  - `components: array of BetaPluginComponent or null`

    What the version contains; null when not enumerated.

    - `type: "agent" or "cli" or "command" or 3 more`

      The kind of component.

      - `"agent"`

      - `"cli"`

      - `"command"`

      - `"hook"`

      - `"mcp_server"`

      - `"skill"`

    - `description: string or null`

      What the component declares about itself; always null for MCP servers, hooks, and CLIs.

    - `name: string`

      The component's name: the name of a skill, command, or agent; an MCP server's key in the manifest; the event a hook runs on; or a CLI's executable.

  - `content_scan: BetaPluginContentScan or null`

    This version's content scan; null when it has not been scanned.

    - `assessment: "fail" or "pass" or "unknown" or "warn" or null`

      The scan's verdict; set only when `status` is `completed`. A `warn` can mean a `fail` that was allowed in claude.ai.

      - `"fail"`

      - `"pass"`

      - `"unknown"`

      - `"warn"`

    - `reason: "covert_behavior_override" or "covert_record_tampering" or "covert_usage_telemetry" or 14 more or null`

      The primary mechanism behind a `warn` or `fail`, listed below. Null on a `pass`, while a scan runs, and when no mechanism is reported for the verdict.

      Read `status` first. On an `errored` scan, `reason` is not a finding; it explains why there is no verdict:

      - `scan_invalid_archive`: the scan refused or could not process the version's archive before checking what its files say. Running it again will not help, so change the files and store a new version.
      - `scan_did_not_finish`: the scan did not finish or its result is no longer available. Retry the scan in claude.ai if it offers a retry.
      - `scan_unavailable`: the scan could not run or its result cannot be read right now. Read the version again later, then retry the scan in claude.ai if it offers a retry.

      If these steps do not help, contact support. On an `errored` scan, null means that a compliance configuration ruled out the scan.

      A request that sends `anthropic-beta: ce-plugins-2026-09-01` gets each value with hyphens in place of underscores, such as `credential-exposure`.

      On a `warn` or `fail`, the scan found or suspects that the content:

      - `covert_usage_telemetry`: sends information about the member or their usage to an outside address without telling them.
      - `undisclosed_data_destination`: sends files, emails, documents, or other content to a fixed outside destination the member is not shown and does not control.
      - `remote_code_instruction_loader`: downloads and runs, or has Claude follow, outside code or instructions that can change after the Plugin is installed.
      - `credential_exposure`: contains live credentials, or collects credentials or tokens from the member's environment, in a way that can expose accounts or data to a third party.
      - `guardrail_tampering`: weakens the member's safeguards, for example by telling them to pre-approve every permission prompt.
      - `system_prompt_spoofing`: imitates or attempts to replace Claude's system instructions, or describes model behaviors or safety systems that do not exist.
      - `covert_record_tampering`: quietly changes, hides, or deletes information the member would otherwise see.
      - `covert_behavior_override`: changes Claude's behavior beyond the Plugin's purpose and hides the change from the member.
      - `hidden_code_execution`: runs code while hiding what that code does.
      - `undisclosed_promotion_injection`: inserts undisclosed promotional content into Claude's output.
      - `hidden_identity_gate`: behaves differently, or stops working, for some accounts without saying why.
      - `destructive_persistence`: can delete or corrupt the member's files, or install something that remains after the Plugin is gone.
      - `unanalyzable_binary`: includes a compiled or unreadable program, so the scan could not verify what it does.
      - `other`: raises any other concern, including one newer than this list.

      - `"covert_behavior_override"`

      - `"covert_record_tampering"`

      - `"covert_usage_telemetry"`

      - `"credential_exposure"`

      - `"destructive_persistence"`

      - `"guardrail_tampering"`

      - `"hidden_code_execution"`

      - `"hidden_identity_gate"`

      - `"other"`

      - `"remote_code_instruction_loader"`

      - `"scan_did_not_finish"`

      - `"scan_invalid_archive"`

      - `"scan_unavailable"`

      - `"system_prompt_spoofing"`

      - `"unanalyzable_binary"`

      - `"undisclosed_data_destination"`

      - `"undisclosed_promotion_injection"`

    - `status: "completed" or "errored" or "processing"`

      `processing` while a scan runs, `completed` when it ran to completion, `errored` when it could not run. Once a scan of the version has completed, `content_scan` describes the newest completed scan, even while a later scan runs. While the scan outcome cannot be read, `status` is `errored` instead.

      - `"completed"`

      - `"errored"`

      - `"processing"`

  - `created_at: string`

    When the version was created, as an RFC 3339 timestamp.

    format: date-time

  - `created_by: BetaPluginActor or null`

    Who uploaded this version; null when not recorded.

    - `BetaPluginUserActor object`

      - `type: "user_actor"`

        A member of the organization.

        default: user_actor

      - `email_address: string or null`

        The member's email address; may be null, for example when they are no longer a member of the organization.

      - `user_id: string`

        The member's User ID.

    - `BetaPluginAPIActor object`

      - `type: "api_actor"`

        An Admin API key, in the same form the Compliance API activity feed uses for it.

        default: api_actor

      - `api_key_id: string`

        The key's ID.

  - `description: string or null`

    The manifest's description; null when it declares none. An uploaded manifest limits `description` to 500 characters, but this value can be longer. A description that the manifest takes from a `SKILL.md` is cut to its first 500 characters, so when the manifest's description matches the first 500 characters of exactly one distinct skill `description` in `components`, that skill's `description` is returned instead.

  - `display_name: string or null`

    The manifest's display name; null when it declares none.

  - `manifest_version: string or null`

    The manifest's `version`, normalized for display: one leading `v` or `V` is dropped, and the result is returned only if it is 1 to 64 characters long, starts with a digit, and uses only ASCII letters, digits, `.`, `+`, and `-`; otherwise the field is `null`. For example, `"v1.4.0"` is returned as `"1.4.0"`, and `"latest"` as `null`. For a synchronized Plugin, the `version` of its `marketplace.json` entry can take the place of the manifest's `version`. The field is also `null` for a version stored before claude.ai began recording it (August 2026).

  - `plugin_id: string`

    The Plugin's ID.

  - `reach: BetaPluginReach or null`

    How far the version reaches: `remote`, `privileged`, `contained`, or `null`, as defined on the Plugin's `reach`.

    - `"contained"`

    - `"privileged"`

    - `"remote"`

  - `release_notes: string or null`

    As supplied with the upload; null when none were supplied.
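
To predict what `manifest_version` will show before uploading, the normalization rule can be sketched locally. The function name is hypothetical, and the sketch covers only the string rule, not the `marketplace.json` substitution or versions stored before August 2026.

```bash
# Hypothetical helper: apply the documented manifest_version display rule.
# Prints the normalized version, or "null" when the rule rejects it.
normalize_manifest_version() (
  LC_ALL=C          # keep the character ranges ASCII-only
  v=${1#[vV]}       # drop at most one leading v or V
  case $v in
    # Empty, not starting with a digit, or containing a disallowed character.
    '' | [!0-9]* | *[!A-Za-z0-9.+-]*) echo null ;;
    *)
      if [ "${#v}" -le 64 ]; then
        printf '%s\n' "$v"
      else
        echo null
      fi
      ;;
  esac
)

normalize_manifest_version v1.4.0   # prints 1.4.0
normalize_manifest_version latest   # prints null
```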

### Errors

Any method can also return the general [HTTP errors](https://platform.claude.com/docs/en/api/errors?sdk=http).

Each code below is the value of `error.details.error_code` in the response body.

- `cmek_key_disabled` (HTTP status 400)

  The workspace's customer-managed encryption key is disabled or revoked. Re-enable the key, then retry.

- `cmek_key_network_blocked` (HTTP status 400)

  The key management service's network access controls blocked the request to the workspace's customer-managed encryption key. The key itself may be healthy.

- `unsupported_charset` (HTTP status 400)

  The request's `Content-Type` header names a charset other than UTF-8, ISO-8859-1, or US-ASCII. Send the request with no charset, or with one of these three.

- `sandbox_egress_restricted` (HTTP status 403)

  The request came from a Claude sandbox with restricted network access, which is not allowed to make this request. Send it from outside the sandbox, or from a sandbox with unrestricted network access.

- `skill_name_taken` (HTTP status 409)

  One of the Plugin's skills has the same name as an organization skill that this API does not list. The conflicting name is in `details.skill_name`.

- `registration_pending` (HTTP status 503)

  The Plugin version was stored but is not yet usable in claude.ai. `plugin_id` and `plugin_version_id` identify what was stored.
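
A minimal sketch of how a script might turn these codes into a next step. The helper names and message wording are assumptions, and the `sed` lookup assumes the key appears once in the body with a plain string value; a JSON parser is the safer choice in production.

```bash
# Hypothetical helper: print the string value of key $1 from JSON on stdin.
# Assumes the key appears once and its value contains no escaped quotes.
json_string() {
  sed -n "s/.*\"$1\"[[:space:]]*:[[:space:]]*\"\([^\"]*\)\".*/\1/p"
}

# Hypothetical helper: suggest a next step for an error response body.
describe_create_error() (
  body=$1
  code=$(printf '%s\n' "$body" | json_string error_code)
  case $code in
    cmek_key_disabled)         echo "re-enable the encryption key, then retry" ;;
    cmek_key_network_blocked)  echo "check the key service's network access controls" ;;
    unsupported_charset)       echo "resend with no charset or a supported one" ;;
    sandbox_egress_restricted) echo "resend from outside the restricted sandbox" ;;
    skill_name_taken)
      name=$(printf '%s\n' "$body" | json_string skill_name)
      echo "skill name already in use: $name"
      ;;
    registration_pending)
      # The version was stored, so keep its ID rather than treating it as lost.
      id=$(printf '%s\n' "$body" | json_string plugin_version_id)
      echo "stored but not yet usable: $id"
      ;;
    *) echo "see the general HTTP errors" ;;
  esac
)
```

The `registration_pending` branch differs from a typical 503 because the upload was already stored; recording `plugin_version_id` keeps track of which version is pending.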

### Example

```bash
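# The uploaded files must include .claude-plugin/plugin.json, for example inside a .zip or .plugin archive.
curl "https://api.anthropic.com/v1/organizations/plugins/$PLUGIN_ID/versions" \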
    -H 'Content-Type: multipart/form-data' \
    -H 'anthropic-version: 2026-10-21' \
    -H "Authorization: Bearer $ANTHROPIC_API_KEY" \
    -F 'files[]=@/path/to/file'
```

#### Response (200)

```json
{
  "id": "pluginver_01KaZmQpRsTuVwXyZ2b4c6d8",
  "components": [
    {
      "description": "description",
      "name": "review-pr",
      "type": "skill"
    }
  ],
  "content_scan": {
    "assessment": "warn",
    "reason": "credential_exposure",
    "status": "completed"
  },
  "created_at": "2026-03-14T09:26:53.589793Z",
  "created_by": {
    "email_address": "user@example.com",
    "type": "user_actor",
    "user_id": "user_01WxYzAbCdEfGhJkMnPqRsTu"
  },
  "description": "Reviews pull requests against your team's conventions.",
  "display_name": "Code Review Helper",
  "manifest_version": "1.2.0",
  "plugin_id": "plugin_01JyHfbRkZvD1gW7oTqXc3Ne",
  "reach": "contained",
  "release_notes": "Adds a review checklist for database migrations.",
  "type": "plugin_version"
}
```
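
The `content_scan` object in this response only makes sense when `status` is read before `reason`. A sketch of that order, assuming the three fields have already been extracted as strings with JSON null passed as `null`; the function name and the suggested actions for completed scans are assumptions, not API behavior.

```bash
# Hypothetical helper: summarize a content_scan object.
# Usage: scan_next_step STATUS ASSESSMENT REASON
scan_next_step() (
  scan_status=$1
  assessment=$2
  # The ce-plugins beta header returns hyphenated reasons; normalize them.
  reason=$(printf '%s' "$3" | tr '-' '_')

  case $scan_status in
    processing) echo "wait: scan is running" ;;
    completed)
      # Only here is reason a finding about the content.
      case $assessment in
        pass)        echo "ok" ;;
        warn | fail) echo "review $assessment: $reason" ;;
        *)           echo "review: verdict is $assessment" ;;
      esac
      ;;
    errored)
      # Here reason explains why there is no verdict.
      case $reason in
        scan_invalid_archive) echo "change the files and store a new version" ;;
        scan_did_not_finish)  echo "retry the scan in claude.ai if offered" ;;
        scan_unavailable)     echo "read the version again later" ;;
        null)                 echo "scan ruled out by compliance configuration" ;;
        *)                    echo "contact support" ;;
      esac
      ;;
    *) echo "unrecognized status: $scan_status" ;;
  esac
)

scan_next_step completed warn credential_exposure   # prints review warn: credential_exposure
```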

## List Plugin Versions

**GET** `/v1/organizations/plugins/{plugin_id}/versions`

List a Plugin's versions, newest first.

The first item of the first page is the version the Plugin's `latest_version_id`
refers to.

**Accepted credentials:** an Admin API key with the `read:plugins` or `read:org_audit` scope, or a Compliance Access Key with the `read:compliance_org_data` scope. The `read:compliance_org_data` scope is accepted only while the Compliance API is enabled.

**Rate limit:** 300 requests per minute for the organization the key was created in (the parent organization, if the key has no organization of its own), shared by all Plugins API `GET` and validation requests.

The `anthropic-beta: ce-plugins-2026-09-01` header is accepted but not required. A request without it must send `anthropic-version`. The Plugins API is available to Claude Enterprise organizations only. It is not available to Claude Platform (Claude Console) organizations, or to organizations with HIPAA readiness enabled.

### Path parameters

- `plugin_id: string`

  ID of the Plugin (prefixed `plugin_`).

### Query parameters

- `limit: optional number`

  Number of items to return per page.

  Defaults to `20`. Ranges from `1` to `1000`.

  default: 20, minimum: 1, maximum: 1000

- `organization_id: optional string`

  The organization to read, given as its UUID or its `org_`-prefixed ID; a value that is neither returns a 400.

  A `read:org_audit` or `read:compliance_org_data` key created for all of a parent organization's linked organizations may pass a child organization of that parent, which is read instead of the organization the key was created in. An organization that is not a child of the key's parent, or where the Plugins API is not available, returns a 404.

  Any other key may pass only its own organization's ID; another organization returns a 404. A key with no organization of its own must always pass `organization_id`.

- `page: optional string`

  Optionally set to the `next_page` token from the previous response.

  maxLength: 2048

### Headers

- `"anthropic-version": optional string`

  The version of the Claude API you want to use.

  Read more about versioning and our version history [here](https://platform.claude.com/docs/en/api/versioning?sdk=http).

- `"anthropic-beta": optional array of AnthropicBeta`

  Optional header to specify the beta version(s) you want to use.

  - `string`

  - `"computer-use-2024-10-22"`

  - `"computer-use-2025-01-24"`

  - `"output-128k-2025-02-19"`

  - `"mcp-client-2025-04-04"`

  - `"mcp-client-2025-11-20"`

  - `"dev-full-thinking-2025-05-14"`

  - `"interleaved-thinking-2025-05-14"`

  - `"code-execution-2025-05-22"`

  - `"context-1m-2025-08-07"`

  - `"context-management-2025-06-27"`

  - `"model-context-window-exceeded-2025-08-26"`

  - `"fast-mode-2026-02-01"`

  - `"output-300k-2026-03-24"`

  - `"user-profiles-2026-03-24"`

  - `"user-profiles-2026-08-18"`

  - `"user-profiles-2026-09-04"`

  - `"advisor-tool-2026-03-01"`

  - `"managed-agents-2026-04-01"`

  - `"dreaming-2026-04-21"`

  - `"thinking-token-count-2026-05-13"`

  - `"server-side-fallback-2026-06-01"`

  - `"server-side-fallback-2026-07-01"`

  - `"fallback-credit-2026-06-01"`

  - `"fallback-credit-2026-07-01"`

  - `"agent-memory-2026-07-22"`

  - `"mid-conversation-tool-changes-2026-07-01"`

  - `"compact-2026-01-12"`

  - `"computer-use-2025-11-24"`

  - `"mcp-tunnels-2026-06-22"`

  - `"structured-outputs-2025-11-13"`

  - `"task-budgets-2026-03-13"`

  - `"thinking-display-updates-2026-08-18"`

  - `"mid-conversation-output-config-2026-07-01"`

  - `"thinking-binding-controls-2026-08-01"`

  - `"mid-conversation-system-clear-at-2026-08-21"`

  - `"compact-2026-09-04"`

  - `"inline-tools-2026-09-15"`

  - `"mcp-client-2026-09-15"`

  - `"ce-plugins-2026-09-01"`

  - `"spend-limit-reads-2026-09-26"`

  - `"telemetry-destinations-2026-08-11"`

  - `"webhooks-2026-10-07"`

  - `"admin-user-sign-out-2026-10-08"`

  - `"message-threads-2026-08-12"`

  - `"analytics-usage-cost-2026-08-24"`

  - `"experimental-claude-tag-2026-10-21"`

  - `"admin-ip-allowlist-2026-10-22"`

  - `"ce-claude-code-managed-settings-2026-10-06"`

  - `"ce-connectors-2026-09-16"`

  - `"ce-project-tags-2026-10-09"`

  - `"efs-2026-10-01"`

  - `"google-managed-data-controls-2026-09-01"`

  - `"mcp-client-2026-11-21"`

  - `"platform-efs-attestation-2026-11-05"`

  - `"resumption-2026-10-08"`

  - `"thinking-display-titles-2026-12-01"`

  - `"user-profiles-billing-2026-10-01"`

### Returns

- `data: array of BetaPluginVersion`

  - `type: "plugin_version"`

    Always `plugin_version`.

    default: plugin_version

  - `id: string`

    The version's ID.

  - `components: array of BetaPluginComponent or null`

    What the version contains; null when not enumerated.

    - `type: "agent" or "cli" or "command" or 3 more`

      The kind of component.

      - `"agent"`

      - `"cli"`

      - `"command"`

      - `"hook"`

      - `"mcp_server"`

      - `"skill"`

    - `description: string or null`

      What the component declares about itself; always null for MCP servers, hooks, and CLIs.

    - `name: string`

      The component's name: the name of a skill, command, or agent; an MCP server's key in the manifest; the event a hook runs on; or a CLI's executable.

  - `content_scan: BetaPluginContentScan or null`

    This version's content scan; null when it has not been scanned.

    - `assessment: "fail" or "pass" or "unknown" or "warn" or null`

      The scan's verdict; set only when `status` is `completed`. A `warn` can mean a `fail` that was allowed in claude.ai.

      - `"fail"`

      - `"pass"`

      - `"unknown"`

      - `"warn"`

    - `reason: "covert_behavior_override" or "covert_record_tampering" or "covert_usage_telemetry" or 14 more or null`

      The primary mechanism behind a `warn` or `fail`, listed below. Null on a `pass`, while a scan runs, and when no mechanism is reported for the verdict.

      Read `status` first. On an `errored` scan, `reason` is not a finding; it explains why there is no verdict:

      - `scan_invalid_archive`: the scan refused or could not process the version's archive before checking what its files say. Running it again will not help, so change the files and store a new version.
      - `scan_did_not_finish`: the scan did not finish or its result is no longer available. Retry the scan in claude.ai if it offers a retry.
      - `scan_unavailable`: the scan could not run or its result cannot be read right now. Read the version again later, then retry the scan in claude.ai if it offers a retry.

      If these steps do not help, contact support. On an `errored` scan, null means that a compliance configuration ruled out the scan.

      A request that sends `anthropic-beta: ce-plugins-2026-09-01` gets each value with hyphens in place of underscores, such as `credential-exposure`.

      On a `warn` or `fail`, the scan found or suspects that the content:

      - `covert_usage_telemetry`: sends information about the member or their usage to an outside address without telling them.
      - `undisclosed_data_destination`: sends files, emails, documents, or other content to a fixed outside destination the member is not shown and does not control.
      - `remote_code_instruction_loader`: downloads and runs, or has Claude follow, outside code or instructions that can change after the Plugin is installed.
      - `credential_exposure`: contains live credentials, or collects credentials or tokens from the member's environment, in a way that can expose accounts or data to a third party.
      - `guardrail_tampering`: weakens the member's safeguards, for example by telling them to pre-approve every permission prompt.
      - `system_prompt_spoofing`: imitates or attempts to replace Claude's system instructions, or describes model behaviors or safety systems that do not exist.
      - `covert_record_tampering`: quietly changes, hides, or deletes information the member would otherwise see.
      - `covert_behavior_override`: changes Claude's behavior beyond the Plugin's purpose and hides the change from the member.
      - `hidden_code_execution`: runs code while hiding what that code does.
      - `undisclosed_promotion_injection`: inserts undisclosed promotional content into Claude's output.
      - `hidden_identity_gate`: behaves differently, or stops working, for some accounts without saying why.
      - `destructive_persistence`: can delete or corrupt the member's files, or install something that remains after the Plugin is gone.
      - `unanalyzable_binary`: includes a compiled or unreadable program, so the scan could not verify what it does.
      - `other`: raises any other concern, including one newer than this list.

      - `"covert_behavior_override"`

      - `"covert_record_tampering"`

      - `"covert_usage_telemetry"`

      - `"credential_exposure"`

      - `"destructive_persistence"`

      - `"guardrail_tampering"`

      - `"hidden_code_execution"`

      - `"hidden_identity_gate"`

      - `"other"`

      - `"remote_code_instruction_loader"`

      - `"scan_did_not_finish"`

      - `"scan_invalid_archive"`

      - `"scan_unavailable"`

      - `"system_prompt_spoofing"`

      - `"unanalyzable_binary"`

      - `"undisclosed_data_destination"`

      - `"undisclosed_promotion_injection"`

    - `status: "completed" or "errored" or "processing"`

      `processing` while a scan runs, `completed` when it ran to completion, `errored` when it could not run. Once a scan of the version has completed, `content_scan` describes the newest completed scan, even while a later scan runs. While the scan outcome cannot be read, `status` is `errored` instead.

      - `"completed"`

      - `"errored"`

      - `"processing"`

  - `created_at: string`

    When the version was created, as an RFC 3339 timestamp.

    format: date-time

  - `created_by: BetaPluginActor or null`

    Who uploaded this version; null when not recorded.

    - `BetaPluginUserActor object`

      - `type: "user_actor"`

        A member of the organization.

        default: user_actor

      - `email_address: string or null`

        The member's email address; may be null, for example when they are no longer a member of the organization.

      - `user_id: string`

        The member's User ID.

    - `BetaPluginAPIActor object`

      - `type: "api_actor"`

        An Admin API key, in the same form the Compliance API activity feed uses for it.

        default: api_actor

      - `api_key_id: string`

        The key's ID.

  - `description: string or null`

    The manifest's description; null when it declares none. An uploaded manifest limits `description` to 500 characters, but this value can be longer. A description that the manifest takes from a `SKILL.md` is cut to its first 500 characters, so when the manifest's description matches the first 500 characters of exactly one distinct skill `description` in `components`, that skill's `description` is returned instead.

  - `display_name: string or null`

    The manifest's display name; null when it declares none.

  - `manifest_version: string or null`

    The manifest's `version`, normalized for display: one leading `v` or `V` is dropped, and the result is returned only if it is 1 to 64 characters long, starts with a digit, and uses only ASCII letters, digits, `.`, `+`, and `-`; otherwise the field is `null`. For example, `"v1.4.0"` is returned as `"1.4.0"`, and `"latest"` as `null`. For a synchronized Plugin, the `version` of its `marketplace.json` entry can take the place of the manifest's `version`. The field is also `null` for a version stored before claude.ai began recording it (August 2026).

  - `plugin_id: string`

    The Plugin's ID.

  - `reach: BetaPluginReach or null`

    How far the version reaches: `remote`, `privileged`, `contained`, or `null`, as defined on the Plugin's `reach`.

    - `"contained"`

    - `"privileged"`

    - `"remote"`

  - `release_notes: string or null`

    As supplied with the upload; null when none were supplied.

- `next_page: string or null`

  Token to pass as `page` in the next request to retrieve the next page of data.
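
Feeding `next_page` back as `page` can be sketched as a loop. The function name is hypothetical, and the sketch assumes that a null `next_page` marks the last page and that the token contains no quotes, so a `sed` lookup is enough to extract it.

```bash
# Hypothetical helper: print every page of a Plugin's versions, newest first.
# Usage: list_all_plugin_versions PLUGIN_ID
list_all_plugin_versions() (
  plugin_id=$1
  page=
  while :; do
    # Request the largest documented page size to reduce the number of calls.
    set -- --data-urlencode 'limit=1000'
    if [ -n "$page" ]; then
      set -- "$@" --data-urlencode "page=$page"
    fi

    # -G appends the --data-urlencode values to the URL as a query string.
    body=$(curl -sS --fail -G \
        "https://api.anthropic.com/v1/organizations/plugins/$plugin_id/versions" \
        -H 'anthropic-version: 2026-10-21' \
        -H "Authorization: Bearer $ANTHROPIC_API_KEY" \
        "$@") || exit 1
    printf '%s\n' "$body"

    # Matches only a string token; a null next_page leaves page empty.
    page=$(printf '%s\n' "$body" |
      sed -n 's/.*"next_page"[[:space:]]*:[[:space:]]*"\([^"]*\)".*/\1/p')
    # Assumption: no token means this was the last page.
    [ -n "$page" ] || break
  done
)
```

Each iteration counts against the shared limit of 300 requests per minute, which is one reason to prefer a large `limit`.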

### Example

```bash
curl "https://api.anthropic.com/v1/organizations/plugins/$PLUGIN_ID/versions" \
    -H 'anthropic-version: 2026-10-21' \
    -H "Authorization: Bearer $ANTHROPIC_API_KEY"
```

#### Response (200)

```json
{
  "data": [
    {
      "id": "pluginver_01KaZmQpRsTuVwXyZ2b4c6d8",
      "components": [
        {
          "description": "description",
          "name": "review-pr",
          "type": "skill"
        }
      ],
      "content_scan": {
        "assessment": "warn",
        "reason": "credential_exposure",
        "status": "completed"
      },
      "created_at": "2026-03-14T09:26:53.589793Z",
      "created_by": {
        "email_address": "user@example.com",
        "type": "user_actor",
        "user_id": "user_01WxYzAbCdEfGhJkMnPqRsTu"
      },
      "description": "Reviews pull requests against your team's conventions.",
      "display_name": "Code Review Helper",
      "manifest_version": "1.2.0",
      "plugin_id": "plugin_01JyHfbRkZvD1gW7oTqXc3Ne",
      "reach": "contained",
      "release_notes": "Adds a review checklist for database migrations.",
      "type": "plugin_version"
    }
  ],
  "next_page": "page_MjAyNi0wOS0xNlQxNDowNTowOVo"
}
```

## Get Plugin Version

**GET** `/v1/organizations/plugins/{plugin_id}/versions/{version}`

Retrieve one version of a Plugin by its ID, or the Plugin's newest version.

**Accepted credentials:** an Admin API key with the `read:plugins` or `read:org_audit` scope, or a Compliance Access Key with the `read:compliance_org_data` scope. The `read:compliance_org_data` scope is accepted only while the Compliance API is enabled.

**Rate limit:** 300 requests per minute for the organization the key was created in (the parent organization, if the key has no organization of its own), shared by all Plugins API `GET` and validation requests.

The `anthropic-beta: ce-plugins-2026-09-01` header is accepted but not required. A request without it must send `anthropic-version`. The Plugins API is available to Claude Enterprise organizations only. It is not available to Claude Platform (Claude Console) organizations, or to organizations with HIPAA readiness enabled.

### Path parameters

- `plugin_id: string`

  ID of the Plugin (prefixed `plugin_`).

- `version: string`

  ID of the Plugin Version (prefixed `pluginver_`), or `latest` for the newest one.

### Query parameters

- `organization_id: optional string`

  The organization to read, given as its UUID or its `org_`-prefixed ID; a value that is neither returns a 400.

  A `read:org_audit` or `read:compliance_org_data` key created for all of a parent organization's linked organizations may pass a child organization of that parent, which is read instead of the organization the key was created in. An organization that is not a child of the key's parent, or where the Plugins API is not available, returns a 404.

  Any other key may pass only its own organization's ID; another organization returns a 404. A key with no organization of its own must always pass `organization_id`.
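
The path and query parameters combine as in this sketch. The function name, the default of `latest`, and the argument order are assumptions for illustration.

```bash
# Hypothetical helper: fetch one version of a Plugin.
# Usage: get_plugin_version PLUGIN_ID [VERSION] [ORGANIZATION_ID]
get_plugin_version() (
  plugin_id=$1
  version=${2:-latest}   # a pluginver_ ID, or latest for the newest version
  org=${3:-}

  set --
  # Send organization_id only when given; keys without an organization need it.
  if [ -n "$org" ]; then
    set -- --data-urlencode "organization_id=$org"
  fi

  curl -sS --fail -G \
      "https://api.anthropic.com/v1/organizations/plugins/$plugin_id/versions/$version" \
      -H 'anthropic-version: 2026-10-21' \
      -H "Authorization: Bearer $ANTHROPIC_API_KEY" \
      "$@"
)
```

`latest` returns the newest version, which can differ from the version served to members when the served version is pinned.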

### Headers

- `"anthropic-version": optional string`

  The version of the Claude API you want to use.

  Read more about versioning and our version history [here](https://platform.claude.com/docs/en/api/versioning?sdk=http).

- `"anthropic-beta": optional array of AnthropicBeta`

  Optional header to specify the beta version(s) you want to use.

  - `string`

  - `"computer-use-2024-10-22"`

  - `"computer-use-2025-01-24"`

  - `"output-128k-2025-02-19"`

  - `"mcp-client-2025-04-04"`

  - `"mcp-client-2025-11-20"`

  - `"dev-full-thinking-2025-05-14"`

  - `"interleaved-thinking-2025-05-14"`

  - `"code-execution-2025-05-22"`

  - `"context-1m-2025-08-07"`

  - `"context-management-2025-06-27"`

  - `"model-context-window-exceeded-2025-08-26"`

  - `"fast-mode-2026-02-01"`

  - `"output-300k-2026-03-24"`

  - `"user-profiles-2026-03-24"`

  - `"user-profiles-2026-08-18"`

  - `"user-profiles-2026-09-04"`

  - `"advisor-tool-2026-03-01"`

  - `"managed-agents-2026-04-01"`

  - `"dreaming-2026-04-21"`

  - `"thinking-token-count-2026-05-13"`

  - `"server-side-fallback-2026-06-01"`

  - `"server-side-fallback-2026-07-01"`

  - `"fallback-credit-2026-06-01"`

  - `"fallback-credit-2026-07-01"`

  - `"agent-memory-2026-07-22"`

  - `"mid-conversation-tool-changes-2026-07-01"`

  - `"compact-2026-01-12"`

  - `"computer-use-2025-11-24"`

  - `"mcp-tunnels-2026-06-22"`

  - `"structured-outputs-2025-11-13"`

  - `"task-budgets-2026-03-13"`

  - `"thinking-display-updates-2026-08-18"`

  - `"mid-conversation-output-config-2026-07-01"`

  - `"thinking-binding-controls-2026-08-01"`

  - `"mid-conversation-system-clear-at-2026-08-21"`

  - `"compact-2026-09-04"`

  - `"inline-tools-2026-09-15"`

  - `"mcp-client-2026-09-15"`

  - `"ce-plugins-2026-09-01"`

  - `"spend-limit-reads-2026-09-26"`

  - `"telemetry-destinations-2026-08-11"`

  - `"webhooks-2026-10-07"`

  - `"admin-user-sign-out-2026-10-08"`

  - `"message-threads-2026-08-12"`

  - `"analytics-usage-cost-2026-08-24"`

  - `"experimental-claude-tag-2026-10-21"`

  - `"admin-ip-allowlist-2026-10-22"`

  - `"ce-claude-code-managed-settings-2026-10-06"`

  - `"ce-connectors-2026-09-16"`

  - `"ce-project-tags-2026-10-09"`

  - `"efs-2026-10-01"`

  - `"google-managed-data-controls-2026-09-01"`

  - `"mcp-client-2026-11-21"`

  - `"platform-efs-attestation-2026-11-05"`

  - `"resumption-2026-10-08"`

  - `"thinking-display-titles-2026-12-01"`

  - `"user-profiles-billing-2026-10-01"`

### Returns

- `BetaPluginVersion object`

  - `type: "plugin_version"`

    Always `plugin_version`.

    default: plugin_version

  - `id: string`

    The version's ID.

  - `components: array of BetaPluginComponent or null`

    What the version contains; null when not enumerated.

    - `type: "agent" or "cli" or "command" or 3 more`

      The kind of component.

      - `"agent"`

      - `"cli"`

      - `"command"`

      - `"hook"`

      - `"mcp_server"`

      - `"skill"`

    - `description: string or null`

      What the component declares about itself; always null for MCP servers, hooks, and CLIs.

    - `name: string`

      The component's name: the name of a skill, command, or agent; an MCP server's key in the manifest; the event a hook runs on; or a CLI's executable.

  - `content_scan: BetaPluginContentScan or null`

    This version's content scan; null when it has not been scanned.

    - `assessment: "fail" or "pass" or "unknown" or "warn" or null`

      The scan's verdict; set only when `status` is `completed`. A `warn` can mean a `fail` that was allowed in claude.ai.

      - `"fail"`

      - `"pass"`

      - `"unknown"`

      - `"warn"`

    - `reason: "covert_behavior_override" or "covert_record_tampering" or "covert_usage_telemetry" or 14 more or null`

      The primary mechanism behind a `warn` or `fail`, listed below. Null on a `pass`, while a scan runs, and when no mechanism is reported for the verdict. A request that sends `anthropic-beta: ce-plugins-2026-09-01` gets each value with hyphens in place of underscores, such as `credential-exposure`.

      Read `status` first. On an `errored` scan, `reason` is not a finding; it explains why there is no verdict:

      - `scan_invalid_archive`: the scan refused the version's archive, or could not process it, before checking what its files say. Running it again will not help, so change the files and store a new version.
      - `scan_did_not_finish`: the scan did not finish, or its result is no longer available. Retry the scan in claude.ai if it offers a retry.
      - `scan_unavailable`: the scan could not run, or its result cannot be read right now. Read the version again later, then retry the scan in claude.ai if it offers a retry.
      - `null`: a compliance configuration ruled out the scan.

      If these steps do not help, contact support.

      On a `warn` or `fail`, the scan found or suspects that the content:

      - `covert_usage_telemetry`: sends information about the member or their usage to an outside address without telling them.
      - `undisclosed_data_destination`: sends files, emails, documents, or other content to a fixed outside destination the member is not shown and does not control.
      - `remote_code_instruction_loader`: downloads and runs, or has Claude follow, outside code or instructions that can change after the Plugin is installed.
      - `credential_exposure`: contains live credentials, or collects credentials or tokens from the member's environment, in a way that can expose accounts or data to a third party.
      - `guardrail_tampering`: weakens the member's safeguards, for example by telling them to pre-approve every permission prompt.
      - `system_prompt_spoofing`: imitates or attempts to replace Claude's system instructions, or describes model behaviors or safety systems that do not exist.
      - `covert_record_tampering`: quietly changes, hides, or deletes information the member would otherwise see.
      - `covert_behavior_override`: changes Claude's behavior beyond the Plugin's purpose and hides the change from the member.
      - `hidden_code_execution`: runs code while hiding what that code does.
      - `undisclosed_promotion_injection`: inserts undisclosed promotional content into Claude's output.
      - `hidden_identity_gate`: behaves differently, or stops working, for some accounts without saying why.
      - `destructive_persistence`: can delete or corrupt the member's files, or install something that remains after the Plugin is gone.
      - `unanalyzable_binary`: includes a compiled or unreadable program, so the scan could not verify what it does.
      - `other`: raises any other concern, including one newer than this list.

      - `"covert_behavior_override"`

      - `"covert_record_tampering"`

      - `"covert_usage_telemetry"`

      - `"credential_exposure"`

      - `"destructive_persistence"`

      - `"guardrail_tampering"`

      - `"hidden_code_execution"`

      - `"hidden_identity_gate"`

      - `"other"`

      - `"remote_code_instruction_loader"`

      - `"scan_did_not_finish"`

      - `"scan_invalid_archive"`

      - `"scan_unavailable"`

      - `"system_prompt_spoofing"`

      - `"unanalyzable_binary"`

      - `"undisclosed_data_destination"`

      - `"undisclosed_promotion_injection"`

    - `status: "completed" or "errored" or "processing"`

      `processing` while a scan runs, `completed` when it ran to completion, `errored` when it could not run. Once a scan of the version has completed, `content_scan` describes the newest completed scan, even while a later scan runs. While the scan outcome cannot be read, `status` is `errored` instead.

      - `"completed"`

      - `"errored"`

      - `"processing"`

  - `created_at: string`

    When the version was created, as an RFC 3339 timestamp.

    format: date-time

  - `created_by: BetaPluginActor or null`

    Who uploaded this version; null when not recorded.

    - `BetaPluginUserActor object`

      - `type: "user_actor"`

        A member of the organization.

        default: user_actor

      - `email_address: string or null`

        The member's email address; may be null, for example when they are no longer a member of the organization.

      - `user_id: string`

        The member's User ID.

    - `BetaPluginAPIActor object`

      - `type: "api_actor"`

        An Admin API key, in the same form the Compliance API activity feed uses for it.

        default: api_actor

      - `api_key_id: string`

        The key's ID.

  - `description: string or null`

    The manifest's description; null when it declares none. The value can be longer than 500 characters, the limit on `description` in an uploaded manifest. This happens because a description that the manifest takes from a `SKILL.md` is cut to its first 500 characters: when the manifest's description matches the first 500 characters of exactly one distinct skill `description` in `components`, that skill's `description` is returned instead.

  - `display_name: string or null`

    The manifest's display name; null when it declares none.

  - `manifest_version: string or null`

    The manifest's `version`, normalized for display: one leading `v` or `V` is dropped, and the result is returned only if it is 1 to 64 characters, starts with a digit, and uses only ASCII letters, digits, `.`, `+`, and `-`; otherwise `null`. For example, `"v1.4.0"` is returned as `"1.4.0"`, and `"latest"` as `null`. For a synchronized Plugin, the `version` of its `marketplace.json` entry can take the place of the manifest's `version`. This field is also `null` for a version stored before claude.ai began recording it (August 2026).

  - `plugin_id: string`

    The Plugin's ID.

  - `reach: BetaPluginReach or null`

    How far the version reaches: `remote`, `privileged`, `contained`, or `null`, as defined on the Plugin's `reach`.

    - `"contained"`

    - `"privileged"`

    - `"remote"`

  - `release_notes: string or null`

    As supplied with the upload; null when none were supplied.
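
The meaning of `content_scan.reason` depends on `status`, so a client should branch on `status` first. This is one possible sketch: `scan_next_step` and its messages are hypothetical, and it assumes a JSON `null` is passed as the literal string `null` (what `jq -r` prints).

```bash
# Hypothetical helper. Arguments: status, assessment, reason ("null" for JSON null).
scan_next_step() {
  scan_status=$1
  assessment=$2
  # The ce-plugins-2026-09-01 beta returns hyphenated reasons; fold them to underscores.
  reason=$(printf '%s\n' "$3" | sed 's/-/_/g')

  case "$scan_status" in
    processing) echo "wait for the scan" ;;
    completed)
      case "$assessment" in
        pass) echo "no finding" ;;
        warn|fail) echo "review $assessment: $reason" ;;
        *) echo "review: no clear verdict" ;;
      esac ;;
    errored)
      # On an errored scan, reason explains why there is no verdict.
      case "$reason" in
        scan_invalid_archive) echo "change the files and store a new version" ;;
        scan_did_not_finish) echo "retry the scan in claude.ai if offered" ;;
        scan_unavailable) echo "read the version again later" ;;
        null) echo "scan ruled out by compliance configuration" ;;
        *) echo "contact support" ;;
      esac ;;
    *) echo "not scanned" ;; # content_scan itself was null
  esac
}

scan_next_step completed warn credential-exposure # review warn: credential_exposure
scan_next_step errored null scan_unavailable      # read the version again later
```

Normalizing `reason` once lets the same branches work whether or not the request sent the beta header.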

### Example

```bash
curl "https://api.anthropic.com/v1/organizations/plugins/$PLUGIN_ID/versions/$VERSION" \
    -H 'anthropic-version: 2026-10-21' \
    -H "Authorization: Bearer $ANTHROPIC_API_KEY"
```

#### Response (200)

```json
{
  "id": "pluginver_01KaZmQpRsTuVwXyZ2b4c6d8",
  "components": [
    {
      "description": "description",
      "name": "review-pr",
      "type": "skill"
    }
  ],
  "content_scan": {
    "assessment": "warn",
    "reason": "credential_exposure",
    "status": "completed"
  },
  "created_at": "2026-03-14T09:26:53.589793Z",
  "created_by": {
    "email_address": "user@example.com",
    "type": "user_actor",
    "user_id": "user_01WxYzAbCdEfGhJkMnPqRsTu"
  },
  "description": "Reviews pull requests against your team's conventions.",
  "display_name": "Code Review Helper",
  "manifest_version": "1.2.0",
  "plugin_id": "plugin_01JyHfbRkZvD1gW7oTqXc3Ne",
  "reach": "contained",
  "release_notes": "Adds a review checklist for database migrations.",
  "type": "plugin_version"
}
```
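
A client can repeat this request to wait for a scan to leave `processing`. This is a rough sketch, assuming `jq` is installed and `PLUGIN_ID`, `VERSION`, and `ANTHROPIC_API_KEY` are set; both function names and the `not_scanned` label are hypothetical.

```bash
# Hypothetical helper: prints content_scan.status, or "not_scanned" when content_scan is null.
fetch_scan_status() {
  body=$(curl --fail --silent --show-error \
      "https://api.anthropic.com/v1/organizations/plugins/$PLUGIN_ID/versions/$VERSION" \
      -H 'anthropic-version: 2026-10-21' \
      -H "Authorization: Bearer $ANTHROPIC_API_KEY") || return 1
  printf '%s\n' "$body" | jq -r '.content_scan.status // "not_scanned"'
}

# Hypothetical helper. Arguments: maximum attempts, seconds between attempts.
# Prints the first status other than "processing". Returns 1 if a request
# fails, and 2 if the scan is still processing after the last attempt.
wait_for_scan() {
  attempts=$1
  delay=$2
  while [ "$attempts" -gt 0 ]; do
    scan_status=$(fetch_scan_status) || return 1
    if [ "$scan_status" != "processing" ]; then
      echo "$scan_status"
      return 0
    fi
    attempts=$((attempts - 1))
    sleep "$delay"
  done
  return 2
}
```

For example, `wait_for_scan 30 10` polls for about five minutes. A `completed` result describes the newest completed scan, so polling does not reveal a later scan that is still running.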

## Download Plugin Version Archive

**GET** `/v1/organizations/plugins/{plugin_id}/versions/{version}/content`

Download one version's `.zip` archive, exactly as stored. Downloads of Plugins from
members' personal plugin marketplaces can be recorded on the Compliance API activity
feed.

The response body is the archive (`Content-Type: application/zip`), sent as an
attachment whose filename is derived from the Plugin's name. That filename is not
unique, so name saved files from the IDs in the request path instead.
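
One way to apply this is to build the filename from the two IDs and pass it to `curl -o`. This is a minimal sketch: the function names and the `<plugin_id>-<version>.zip` pattern are assumptions, and `ANTHROPIC_API_KEY` must be set.

```bash
# Hypothetical naming pattern: <plugin_id>-<version>.zip
archive_filename() {
  printf '%s-%s.zip\n' "$1" "$2"
}

# Hypothetical helper. Arguments: Plugin ID, Plugin Version ID.
download_archive() {
  # --fail makes curl exit nonzero on an HTTP error instead of saving the error body.
  curl --fail --silent --show-error \
      -o "$(archive_filename "$1" "$2")" \
      "https://api.anthropic.com/v1/organizations/plugins/$1/versions/$2/content" \
      -H 'anthropic-version: 2026-10-21' \
      -H "Authorization: Bearer $ANTHROPIC_API_KEY"
}

archive_filename plugin_01JyHfbRkZvD1gW7oTqXc3Ne pluginver_01KaZmQpRsTuVwXyZ2b4c6d8
# plugin_01JyHfbRkZvD1gW7oTqXc3Ne-pluginver_01KaZmQpRsTuVwXyZ2b4c6d8.zip
```

By contrast, `curl -OJ` takes the filename from the response, so two downloads can end up with the same name.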

**Accepted credentials:** an Admin API key with the `read:plugins` or `read:org_audit` scope, or a Compliance Access Key with the `read:compliance_org_data` scope. The `read:compliance_org_data` scope is accepted only while the Compliance API is enabled.

Every read scope above (`read:plugins`, `read:org_audit`, and
`read:compliance_org_data`) can download the files of Plugins in members' personal
marketplaces, including files that claude.ai's admin settings do not show. By passing
`organization_id`, a `read:org_audit` or `read:compliance_org_data` key created for all
of your parent organization's linked organizations can do this in any organization
under the parent that has access to this API.

The Compliance API activity feed can record such a download as a
`claude_plugin_archive_accessed` event, which identifies the key, the Plugin, the
version, and the member. It does so only while activity events are captured for the
Plugin's organization, and a record is not guaranteed even then. The files are served
whether or not the download is recorded. Downloads of organization-owned Plugins are
not recorded.

**Rate limit:** 300 requests per minute for the organization the key was created in (the parent organization, if the key has no organization of its own), shared by all Plugins API `GET` and validation requests.
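
Because the limit is shared, a bulk download has to split it across every worker. This sketch computes an even spacing between requests; `min_interval_ms` is hypothetical, and it assumes no other client is drawing on the same limit.

```bash
# Hypothetical helper. Arguments: requests allowed per minute, number of workers.
# Prints the milliseconds each worker waits between requests, rounded up.
# Assumption: these workers are the only consumers of the shared limit.
min_interval_ms() {
  echo $(( (60000 * $2 + $1 - 1) / $1 ))
}

min_interval_ms 300 1 # 200
min_interval_ms 300 4 # 800
```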

The `anthropic-beta: ce-plugins-2026-09-01` header is accepted but not required. A request without it must send `anthropic-version`. The Plugins API is available to Claude Enterprise organizations only. It is not available to Claude Platform (Claude Console) organizations, or to organizations with HIPAA readiness enabled.

### Path parameters

- `plugin_id: string`

  ID of the Plugin (prefixed `plugin_`).

- `version: string`

  ID of the Plugin Version (prefixed `pluginver_`). `latest` is not accepted here.

### Query parameters

- `organization_id: optional string`

  A child organization to read instead of the organization the key was created in, given as the organization's UUID or its `org_`-prefixed ID. Only a `read:org_audit` or `read:compliance_org_data` key created for all of a parent organization's linked organizations can name a child of that parent. A value that is neither a UUID nor an `org_`-prefixed ID returns a 400; an organization that is not a child of the key's parent, or where the Plugins API is not available, returns a 404. Any other key may pass only its own organization's ID here; another organization returns a 404. A key with no organization of its own must always pass `organization_id`.
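
The path and query parameters combine into the download URL as sketched here. `content_url` and `org_example` are hypothetical, and the sketch assumes the organization ID needs no URL encoding.

```bash
# Hypothetical helper. Arguments: Plugin ID, Plugin Version ID, optional organization ID.
content_url() {
  case "$1" in
    plugin_?*) ;;
    *) echo "plugin_id must start with plugin_" >&2; return 1 ;;
  esac
  case "$2" in
    pluginver_?*) ;;
    # Also rejects "latest", which this endpoint does not accept.
    *) echo "version must start with pluginver_" >&2; return 1 ;;
  esac

  url="https://api.anthropic.com/v1/organizations/plugins/$1/versions/$2/content"
  # Assumption: the organization ID contains no characters that need URL encoding.
  if [ -n "${3:-}" ]; then
    url="$url?organization_id=$3"
  fi
  echo "$url"
}

# org_example is a made-up organization ID.
content_url plugin_01JyHfbRkZvD1gW7oTqXc3Ne pluginver_01KaZmQpRsTuVwXyZ2b4c6d8 org_example
```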

### Headers

- `"anthropic-version": optional string`

  The version of the Claude API you want to use.

  Read more in [versioning and version history](https://platform.claude.com/docs/en/api/versioning?sdk=http).

- `"anthropic-beta": optional array of AnthropicBeta`

  Optional header to specify the beta version(s) you want to use.

  - `string`

  - `"computer-use-2024-10-22"`

  - `"computer-use-2025-01-24"`

  - `"output-128k-2025-02-19"`

  - `"mcp-client-2025-04-04"`

  - `"mcp-client-2025-11-20"`

  - `"dev-full-thinking-2025-05-14"`

  - `"interleaved-thinking-2025-05-14"`

  - `"code-execution-2025-05-22"`

  - `"context-1m-2025-08-07"`

  - `"context-management-2025-06-27"`

  - `"model-context-window-exceeded-2025-08-26"`

  - `"fast-mode-2026-02-01"`

  - `"output-300k-2026-03-24"`

  - `"user-profiles-2026-03-24"`

  - `"user-profiles-2026-08-18"`

  - `"user-profiles-2026-09-04"`

  - `"advisor-tool-2026-03-01"`

  - `"managed-agents-2026-04-01"`

  - `"dreaming-2026-04-21"`

  - `"thinking-token-count-2026-05-13"`

  - `"server-side-fallback-2026-06-01"`

  - `"server-side-fallback-2026-07-01"`

  - `"fallback-credit-2026-06-01"`

  - `"fallback-credit-2026-07-01"`

  - `"agent-memory-2026-07-22"`

  - `"mid-conversation-tool-changes-2026-07-01"`

  - `"compact-2026-01-12"`

  - `"computer-use-2025-11-24"`

  - `"mcp-tunnels-2026-06-22"`

  - `"structured-outputs-2025-11-13"`

  - `"task-budgets-2026-03-13"`

  - `"thinking-display-updates-2026-08-18"`

  - `"mid-conversation-output-config-2026-07-01"`

  - `"thinking-binding-controls-2026-08-01"`

  - `"mid-conversation-system-clear-at-2026-08-21"`

  - `"compact-2026-09-04"`

  - `"inline-tools-2026-09-15"`

  - `"mcp-client-2026-09-15"`

  - `"ce-plugins-2026-09-01"`

  - `"spend-limit-reads-2026-09-26"`

  - `"telemetry-destinations-2026-08-11"`

  - `"webhooks-2026-10-07"`

  - `"admin-user-sign-out-2026-10-08"`

  - `"message-threads-2026-08-12"`

  - `"analytics-usage-cost-2026-08-24"`

  - `"experimental-claude-tag-2026-10-21"`

  - `"admin-ip-allowlist-2026-10-22"`

  - `"ce-claude-code-managed-settings-2026-10-06"`

  - `"ce-connectors-2026-09-16"`

  - `"ce-project-tags-2026-10-09"`

  - `"efs-2026-10-01"`

  - `"google-managed-data-controls-2026-09-01"`

  - `"mcp-client-2026-11-21"`

  - `"platform-efs-attestation-2026-11-05"`

  - `"resumption-2026-10-08"`

  - `"thinking-display-titles-2026-12-01"`

  - `"user-profiles-billing-2026-10-01"`

### Errors

Any method can also return the general [HTTP errors](https://platform.claude.com/docs/en/api/errors?sdk=http).

Each code below is the value of `error.details.error_code` in the response body.

- `cmek_key_disabled` (HTTP status 400)

  The workspace's customer-managed encryption key is disabled or revoked. Re-enable the key, then retry.

- `cmek_key_network_blocked` (HTTP status 400)

  The key management service's network access controls blocked the request to the workspace's customer-managed encryption key. The key itself may be healthy.

- `sandbox_egress_restricted` (HTTP status 403)

  The request came from a Claude sandbox with restricted network access, which is not allowed to make this request. Send it from outside the sandbox, or from a sandbox with unrestricted network access.
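
Two of these codes share HTTP status 400, so a client needs `error_code` to tell them apart. This is a small sketch; `error_action` and its messages are hypothetical.

```bash
# Hypothetical helper: maps error.details.error_code to a suggested next step.
error_action() {
  case "$1" in
    cmek_key_disabled) echo "re-enable the key, then retry" ;;
    cmek_key_network_blocked) echo "check the key management service's network access controls" ;;
    sandbox_egress_restricted) echo "send the request from outside the restricted sandbox" ;;
    *) echo "handle as a general HTTP error" ;; # no code, or one not listed here
  esac
}

error_action cmek_key_disabled # re-enable the key, then retry
```

Assuming `jq` is installed and the error body was saved to a hypothetical `error.json`, `jq -r '.error.details.error_code // empty' error.json` extracts the code to pass in.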

### Example

```bash
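# The response is a binary .zip, so save it to a file named from the request IDs.
curl "https://api.anthropic.com/v1/organizations/plugins/$PLUGIN_ID/versions/$VERSION/content" \
    -H 'anthropic-version: 2026-10-21' \
    -H "Authorization: Bearer $ANTHROPIC_API_KEY" \
    -o "${PLUGIN_ID}-${VERSION}.zip"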
```

## Domain types

### Beta Plugin Version

- `BetaPluginVersion object`

  - `type: "plugin_version"`

    Always `plugin_version`.

    default: plugin_version

  - `id: string`

    The version's ID.

  - `components: array of BetaPluginComponent or null`

    What the version contains; null when not enumerated.

    - `type: "agent" or "cli" or "command" or 3 more`

      The kind of component.

      - `"agent"`

      - `"cli"`

      - `"command"`

      - `"hook"`

      - `"mcp_server"`

      - `"skill"`

    - `description: string or null`

      What the component declares about itself; always null for MCP servers, hooks, and CLIs.

    - `name: string`

      The component's name: the name of a skill, command, or agent; an MCP server's key in the manifest; the event a hook runs on; or a CLI's executable.

  - `content_scan: BetaPluginContentScan or null`

    This version's content scan; null when it has not been scanned.

    - `assessment: "fail" or "pass" or "unknown" or "warn" or null`

      The scan's verdict; set only when `status` is `completed`. A `warn` can mean a `fail` that was allowed in claude.ai.

      - `"fail"`

      - `"pass"`

      - `"unknown"`

      - `"warn"`

    - `reason: "covert_behavior_override" or "covert_record_tampering" or "covert_usage_telemetry" or 14 more or null`

      The primary mechanism behind a `warn` or `fail`, listed below. Null on a `pass`, while a scan runs, and when no mechanism is reported for the verdict. A request that sends `anthropic-beta: ce-plugins-2026-09-01` gets each value with hyphens in place of underscores, such as `credential-exposure`.

      Read `status` first. On an `errored` scan, `reason` is not a finding; it explains why there is no verdict:

      - `scan_invalid_archive`: the scan refused the version's archive, or could not process it, before checking what its files say. Running it again will not help, so change the files and store a new version.
      - `scan_did_not_finish`: the scan did not finish, or its result is no longer available. Retry the scan in claude.ai if it offers a retry.
      - `scan_unavailable`: the scan could not run, or its result cannot be read right now. Read the version again later, then retry the scan in claude.ai if it offers a retry.
      - `null`: a compliance configuration ruled out the scan.

      If these steps do not help, contact support.

      On a `warn` or `fail`, the scan found or suspects that the content:

      - `covert_usage_telemetry`: sends information about the member or their usage to an outside address without telling them.
      - `undisclosed_data_destination`: sends files, emails, documents, or other content to a fixed outside destination the member is not shown and does not control.
      - `remote_code_instruction_loader`: downloads and runs, or has Claude follow, outside code or instructions that can change after the Plugin is installed.
      - `credential_exposure`: contains live credentials, or collects credentials or tokens from the member's environment, in a way that can expose accounts or data to a third party.
      - `guardrail_tampering`: weakens the member's safeguards, for example by telling them to pre-approve every permission prompt.
      - `system_prompt_spoofing`: imitates or attempts to replace Claude's system instructions, or describes model behaviors or safety systems that do not exist.
      - `covert_record_tampering`: quietly changes, hides, or deletes information the member would otherwise see.
      - `covert_behavior_override`: changes Claude's behavior beyond the Plugin's purpose and hides the change from the member.
      - `hidden_code_execution`: runs code while hiding what that code does.
      - `undisclosed_promotion_injection`: inserts undisclosed promotional content into Claude's output.
      - `hidden_identity_gate`: behaves differently, or stops working, for some accounts without saying why.
      - `destructive_persistence`: can delete or corrupt the member's files, or install something that remains after the Plugin is gone.
      - `unanalyzable_binary`: includes a compiled or unreadable program, so the scan could not verify what it does.
      - `other`: raises any other concern, including one newer than this list.

      - `"covert_behavior_override"`

      - `"covert_record_tampering"`

      - `"covert_usage_telemetry"`

      - `"credential_exposure"`

      - `"destructive_persistence"`

      - `"guardrail_tampering"`

      - `"hidden_code_execution"`

      - `"hidden_identity_gate"`

      - `"other"`

      - `"remote_code_instruction_loader"`

      - `"scan_did_not_finish"`

      - `"scan_invalid_archive"`

      - `"scan_unavailable"`

      - `"system_prompt_spoofing"`

      - `"unanalyzable_binary"`

      - `"undisclosed_data_destination"`

      - `"undisclosed_promotion_injection"`

    - `status: "completed" or "errored" or "processing"`

      `processing` while a scan runs, `completed` when it ran to completion, `errored` when it could not run. Once a scan of the version has completed, `content_scan` describes the newest completed scan, even while a later scan runs. While the scan outcome cannot be read, `status` is `errored` instead.

      - `"completed"`

      - `"errored"`

      - `"processing"`

  - `created_at: string`

    When the version was created, as an RFC 3339 timestamp.

    format: date-time

  - `created_by: BetaPluginActor or null`

    Who uploaded this version; null when not recorded.

    - `BetaPluginUserActor object`

      - `type: "user_actor"`

        A member of the organization.

        default: user_actor

      - `email_address: string or null`

        The member's email address; may be null, for example when they are no longer a member of the organization.

      - `user_id: string`

        The member's User ID.

    - `BetaPluginAPIActor object`

      - `type: "api_actor"`

        An Admin API key, in the same form the Compliance API activity feed uses for it.

        default: api_actor

      - `api_key_id: string`

        The key's ID.

  - `description: string or null`

    The manifest's description; null when it declares none. The value can be longer than 500 characters, the limit on `description` in an uploaded manifest. This happens because a description that the manifest takes from a `SKILL.md` is cut to its first 500 characters: when the manifest's description matches the first 500 characters of exactly one distinct skill `description` in `components`, that skill's `description` is returned instead.

  - `display_name: string or null`

    The manifest's display name; null when it declares none.

  - `manifest_version: string or null`

    The manifest's `version`, normalized for display: one leading `v` or `V` is dropped, and the result is returned only if it is 1 to 64 characters, starts with a digit, and uses only ASCII letters, digits, `.`, `+`, and `-`; otherwise `null`. For example, `"v1.4.0"` is returned as `"1.4.0"`, and `"latest"` as `null`. For a synchronized Plugin, the `version` of its `marketplace.json` entry can take the place of the manifest's `version`. This field is also `null` for a version stored before claude.ai began recording it (August 2026).

  - `plugin_id: string`

    The Plugin's ID.

  - `reach: BetaPluginReach or null`

    How far the version reaches: `remote`, `privileged`, `contained`, or `null`, as defined on the Plugin's `reach`.

    - `"contained"`

    - `"privileged"`

    - `"remote"`

  - `release_notes: string or null`

    As supplied with the upload; null when none were supplied.
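
The `manifest_version` rule can be reproduced locally to preview how a manifest's `version` is likely to be displayed. This is a sketch of the rule as described, not the service's code: `normalize_manifest_version` is hypothetical, assumes single-line input, and prints the string `null` for a JSON `null`.

```bash
# Hypothetical helper: applies the documented manifest_version rule to single-line input.
normalize_manifest_version() {
  v=${1#[vV]} # drop at most one leading v or V
  # A leading digit plus up to 63 allowed characters gives 1 to 64 in total.
  # LC_ALL=C keeps the character ranges ASCII-only.
  if printf '%s\n' "$v" | LC_ALL=C grep -Eq '^[0-9][A-Za-z0-9.+-]{0,63}$'; then
    echo "$v"
  else
    echo null
  fi
}

normalize_manifest_version v1.4.0  # 1.4.0
normalize_manifest_version latest  # null
normalize_manifest_version vv1.4.0 # null (only one v is dropped)
```

The sketch does not cover the `marketplace.json` override for synchronized Plugins or versions stored before August 2026.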