---
title: Webhooks
url: https://platform.claude.com/docs/en/api/beta/organization/webhooks
---

# Webhooks

## Create Organization Webhook Endpoint

**POST** `/v1/organizations/webhooks`

Create an organization webhook endpoint.

An organization webhook endpoint belongs to the organization rather than to one of its workspaces. An organization can have at most 32 organization webhook endpoints, counting both enabled and disabled ones.

The response includes the endpoint's signing secret. No read request returns the secret, so store it when you receive it.

Every request must include the beta header `anthropic-beta: webhooks-2026-10-07`. A request without it returns `404`, exactly as if this API did not exist. Anthropic enables organization webhook endpoints per organization; until they are enabled for yours, requests also return `404`. Organization webhook endpoints are in beta and are not available to organizations with HIPAA readiness enabled.
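
Because a `404` has two documented causes, it can help to rule one out before creating anything. The following is a minimal sketch that probes the list endpoint with the beta header set, so a `404` most likely means the feature is not yet enabled for the organization. The function name `check_webhooks_access` and its output strings are hypothetical.

```bash
# Hypothetical helper: probe access with a one-item list request.
check_webhooks_access() {
  local code
  # Discard the body and keep only the HTTP status code.
  code=$(curl -s -o /dev/null -w '%{http_code}' \
      'https://api.anthropic.com/v1/organizations/webhooks?limit=1' \
      -H 'anthropic-version: 2026-10-21' \
      -H 'anthropic-beta: webhooks-2026-10-07' \
      -H "Authorization: Bearer $ANTHROPIC_API_KEY")
  case "$code" in
    200) echo "available" ;;
    # Assumption: with the beta header sent, 404 means "not enabled yet".
    404) echo "not enabled for this organization"; return 1 ;;
    *)   echo "unexpected HTTP status $code"; return 1 ;;
  esac
}
```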

### Headers

- `"anthropic-version": optional string`

  The version of the Claude API you want to use.

  Read more about [versioning and our version history](https://platform.claude.com/docs/en/api/versioning?sdk=http).

- `"anthropic-beta": array of AnthropicBeta`

  This endpoint is in beta: requests must send `webhooks-2026-10-07` in this header.

  - `string`

  - `"computer-use-2024-10-22"`

  - `"computer-use-2025-01-24"`

  - `"output-128k-2025-02-19"`

  - `"mcp-client-2025-04-04"`

  - `"mcp-client-2025-11-20"`

  - `"dev-full-thinking-2025-05-14"`

  - `"interleaved-thinking-2025-05-14"`

  - `"code-execution-2025-05-22"`

  - `"context-1m-2025-08-07"`

  - `"context-management-2025-06-27"`

  - `"model-context-window-exceeded-2025-08-26"`

  - `"fast-mode-2026-02-01"`

  - `"output-300k-2026-03-24"`

  - `"user-profiles-2026-03-24"`

  - `"user-profiles-2026-08-18"`

  - `"user-profiles-2026-09-04"`

  - `"advisor-tool-2026-03-01"`

  - `"managed-agents-2026-04-01"`

  - `"dreaming-2026-04-21"`

  - `"thinking-token-count-2026-05-13"`

  - `"server-side-fallback-2026-06-01"`

  - `"server-side-fallback-2026-07-01"`

  - `"fallback-credit-2026-06-01"`

  - `"fallback-credit-2026-07-01"`

  - `"agent-memory-2026-07-22"`

  - `"mid-conversation-tool-changes-2026-07-01"`

  - `"compact-2026-01-12"`

  - `"computer-use-2025-11-24"`

  - `"mcp-tunnels-2026-06-22"`

  - `"structured-outputs-2025-11-13"`

  - `"task-budgets-2026-03-13"`

  - `"thinking-display-updates-2026-08-18"`

  - `"mid-conversation-output-config-2026-07-01"`

  - `"thinking-binding-controls-2026-08-01"`

  - `"mid-conversation-system-clear-at-2026-08-21"`

  - `"compact-2026-09-04"`

  - `"inline-tools-2026-09-15"`

  - `"mcp-client-2026-09-15"`

  - `"ce-plugins-2026-09-01"`

  - `"spend-limit-reads-2026-09-26"`

  - `"telemetry-destinations-2026-08-11"`

  - `"webhooks-2026-10-07"`

  - `"admin-user-sign-out-2026-10-08"`

  - `"message-threads-2026-08-12"`

  - `"analytics-usage-cost-2026-08-24"`

  - `"experimental-claude-tag-2026-10-21"`

  - `"admin-ip-allowlist-2026-10-22"`

  - `"ce-claude-code-managed-settings-2026-10-06"`

  - `"ce-connectors-2026-09-16"`

  - `"ce-project-tags-2026-10-09"`

  - `"efs-2026-10-01"`

  - `"google-managed-data-controls-2026-09-01"`

  - `"mcp-client-2026-11-21"`

  - `"platform-efs-attestation-2026-11-05"`

  - `"resumption-2026-10-08"`

  - `"thinking-display-titles-2026-12-01"`

  - `"user-profiles-billing-2026-10-01"`

### Body parameters

- `enabled_events: array of "external_key.failed" or "external_key.recovered" or "external_storage.failed" or 4 more`

  The event types to deliver to the endpoint. Must list at least one.

  - `"external_key.failed"`

  - `"external_key.recovered"`

  - `"external_storage.failed"`

  - `"external_storage.recovered"`

  - `"user_profile.enforcement_action_opened"`

  - `"user_profile.enforcement_action_resolved"`

  - `"user_profile.program_status_updated"`

- `url: string`

  The HTTPS URL that deliveries are sent to.

  minLength: 1

- `description: optional string`

  Notes about the endpoint.

- `name: optional string`

  A short label for the endpoint.

### Returns

- `BetaNewOrganizationWebhookEndpoint object`

  A new organization webhook endpoint, with its signing secret.

  - `id: string`

    ID of the webhook endpoint.

  - `created_at: string`

    When the endpoint was created, in RFC 3339 format.

    format: date-time

  - `description: string`

    Notes about the endpoint. An empty string when none were given.

  - `disabled_reason: string`

    Why Anthropic disabled the endpoint automatically. An empty string when the endpoint is enabled, or when you disabled it.

  - `enabled_events: array of "external_key.failed" or "external_key.recovered" or "external_storage.failed" or 4 more`

    The event types delivered to the endpoint.

    - `"external_key.failed"`

    - `"external_key.recovered"`

    - `"external_storage.failed"`

    - `"external_storage.recovered"`

    - `"user_profile.enforcement_action_opened"`

    - `"user_profile.enforcement_action_resolved"`

    - `"user_profile.program_status_updated"`

  - `name: string`

    A short label for the endpoint. An empty string when none was given.

  - `signing_secret: string`

    The secret Anthropic signs deliveries to the endpoint with (prefix `whsec_`). No other response returns it, so store it now. To replace it, regenerate the signing secret.

  - `state: BetaOrganizationWebhookEndpointState`

    Whether deliveries are sent to the endpoint.

    - `"disabled"`

    - `"enabled"`

  - `updated_at: string`

    When the endpoint was last changed, in RFC 3339 format.

    format: date-time

  - `url: string`

    The HTTPS URL that deliveries are sent to.

### Example

```bash
curl https://api.anthropic.com/v1/organizations/webhooks \
    -H 'Content-Type: application/json' \
    -H 'anthropic-version: 2026-10-21' \
    -H 'anthropic-beta: webhooks-2026-10-07' \
    -H "Authorization: Bearer $ANTHROPIC_API_KEY" \
    -d '{
          "enabled_events": [
            "user_profile.enforcement_action_opened",
            "user_profile.enforcement_action_resolved"
          ],
          "url": "https://example.com/anthropic-webhooks",
          "name": "Enforcement actions"
        }'
```

#### Response (200)

```json
{
  "id": "id",
  "created_at": "2019-12-27T18:11:19.117Z",
  "description": "description",
  "disabled_reason": "disabled_reason",
  "enabled_events": [
    "external_key.failed"
  ],
  "name": "name",
  "signing_secret": "signing_secret",
  "state": "disabled",
  "updated_at": "2019-12-27T18:11:19.117Z",
  "url": "url"
}
```
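
Since this response is the only chance to read `signing_secret`, a script should save it in the same step that creates the endpoint. The sketch below is one way to do that. The function name `create_webhook_endpoint` and storage in a local file are assumptions for illustration, and the `grep`/`cut` extraction assumes the extracted values and the URL contain no quotes.

```bash
# Hypothetical helper: create an endpoint, save its secret, print its ID.
# Usage: create_webhook_endpoint <https-url> <secret-file>
create_webhook_endpoint() {
  local url="$1" secret_file="$2" response secret
  # --fail makes curl exit non-zero on HTTP errors (400 and above).
  response=$(curl -sS --fail https://api.anthropic.com/v1/organizations/webhooks \
      -H 'Content-Type: application/json' \
      -H 'anthropic-version: 2026-10-21' \
      -H 'anthropic-beta: webhooks-2026-10-07' \
      -H "Authorization: Bearer $ANTHROPIC_API_KEY" \
      -d "{\"enabled_events\": [\"external_key.failed\"], \"url\": \"$url\"}") || return 1

  # Assumption: the values contain no quotes, so field 4 is the whole value.
  secret=$(printf '%s\n' "$response" | grep -o '"signing_secret": *"[^"]*"' | cut -d'"' -f4)
  [ -n "$secret" ] || return 1

  # umask 077 makes a newly created file readable only by its owner.
  (umask 077 && printf '%s\n' "$secret" > "$secret_file") || return 1

  # Print the ID only, so the secret stays out of terminal output.
  printf '%s\n' "$response" | grep -o '"id": *"[^"]*"' | cut -d'"' -f4
}
```

A secrets manager is usually a better destination than a file; the file keeps the sketch self-contained.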

## List Organization Webhook Endpoints

**GET** `/v1/organizations/webhooks`

List the organization's webhook endpoints.

An organization webhook endpoint belongs to the organization rather than to one of its workspaces. The list does not include webhook endpoints that belong to a workspace.

Every request must include the beta header `anthropic-beta: webhooks-2026-10-07`. A request without it returns `404`, exactly as if this API did not exist. Anthropic enables organization webhook endpoints per organization; until they are enabled for yours, requests also return `404`. Organization webhook endpoints are in beta and are not available to organizations with HIPAA readiness enabled.

### Query parameters

- `after_id: optional string`

  ID of a webhook endpoint to use as a cursor. Returns the page of endpoints that come immediately after it in list order.

- `before_id: optional string`

  ID of a webhook endpoint to use as a cursor. Of the endpoints that come before it in list order, returns the first `limit`, not the `limit` endpoints closest to the cursor.

- `limit: optional number`

  Number of items to return per page, up to `100`. The default, `0`, means `20`.

  default: 0, minimum: 0, maximum: 100

- `order: optional "asc" or "desc"`

  Sort order by `created_at`. Defaults to `desc`, newest first.

  - `"asc"`

  - `"desc"`

### Headers

- `"anthropic-version": optional string`

  The version of the Claude API you want to use.

  Read more about [versioning and our version history](https://platform.claude.com/docs/en/api/versioning?sdk=http).

- `"anthropic-beta": array of AnthropicBeta`

  This endpoint is in beta: requests must send `webhooks-2026-10-07` in this header.

  - `string`

  - `"computer-use-2024-10-22"`

  - `"computer-use-2025-01-24"`

  - `"output-128k-2025-02-19"`

  - `"mcp-client-2025-04-04"`

  - `"mcp-client-2025-11-20"`

  - `"dev-full-thinking-2025-05-14"`

  - `"interleaved-thinking-2025-05-14"`

  - `"code-execution-2025-05-22"`

  - `"context-1m-2025-08-07"`

  - `"context-management-2025-06-27"`

  - `"model-context-window-exceeded-2025-08-26"`

  - `"fast-mode-2026-02-01"`

  - `"output-300k-2026-03-24"`

  - `"user-profiles-2026-03-24"`

  - `"user-profiles-2026-08-18"`

  - `"user-profiles-2026-09-04"`

  - `"advisor-tool-2026-03-01"`

  - `"managed-agents-2026-04-01"`

  - `"dreaming-2026-04-21"`

  - `"thinking-token-count-2026-05-13"`

  - `"server-side-fallback-2026-06-01"`

  - `"server-side-fallback-2026-07-01"`

  - `"fallback-credit-2026-06-01"`

  - `"fallback-credit-2026-07-01"`

  - `"agent-memory-2026-07-22"`

  - `"mid-conversation-tool-changes-2026-07-01"`

  - `"compact-2026-01-12"`

  - `"computer-use-2025-11-24"`

  - `"mcp-tunnels-2026-06-22"`

  - `"structured-outputs-2025-11-13"`

  - `"task-budgets-2026-03-13"`

  - `"thinking-display-updates-2026-08-18"`

  - `"mid-conversation-output-config-2026-07-01"`

  - `"thinking-binding-controls-2026-08-01"`

  - `"mid-conversation-system-clear-at-2026-08-21"`

  - `"compact-2026-09-04"`

  - `"inline-tools-2026-09-15"`

  - `"mcp-client-2026-09-15"`

  - `"ce-plugins-2026-09-01"`

  - `"spend-limit-reads-2026-09-26"`

  - `"telemetry-destinations-2026-08-11"`

  - `"webhooks-2026-10-07"`

  - `"admin-user-sign-out-2026-10-08"`

  - `"message-threads-2026-08-12"`

  - `"analytics-usage-cost-2026-08-24"`

  - `"experimental-claude-tag-2026-10-21"`

  - `"admin-ip-allowlist-2026-10-22"`

  - `"ce-claude-code-managed-settings-2026-10-06"`

  - `"ce-connectors-2026-09-16"`

  - `"ce-project-tags-2026-10-09"`

  - `"efs-2026-10-01"`

  - `"google-managed-data-controls-2026-09-01"`

  - `"mcp-client-2026-11-21"`

  - `"platform-efs-attestation-2026-11-05"`

  - `"resumption-2026-10-08"`

  - `"thinking-display-titles-2026-12-01"`

  - `"user-profiles-billing-2026-10-01"`

### Returns

- `data: array of BetaOrganizationWebhookEndpoint`

  The organization webhook endpoints on this page.

  - `id: string`

    ID of the webhook endpoint.

  - `created_at: string`

    When the endpoint was created, in RFC 3339 format.

    format: date-time

  - `description: string`

    Notes about the endpoint. An empty string when none were given.

  - `disabled_reason: string`

    Why Anthropic disabled the endpoint automatically. An empty string when the endpoint is enabled, or when you disabled it.

  - `enabled_events: array of "external_key.failed" or "external_key.recovered" or "external_storage.failed" or 4 more`

    The event types delivered to the endpoint.

    - `"external_key.failed"`

    - `"external_key.recovered"`

    - `"external_storage.failed"`

    - `"external_storage.recovered"`

    - `"user_profile.enforcement_action_opened"`

    - `"user_profile.enforcement_action_resolved"`

    - `"user_profile.program_status_updated"`

  - `name: string`

    A short label for the endpoint. An empty string when none was given.

  - `state: BetaOrganizationWebhookEndpointState`

    Whether deliveries are sent to the endpoint.

    - `"disabled"`

    - `"enabled"`

  - `updated_at: string`

    When the endpoint was last changed, in RFC 3339 format.

    format: date-time

  - `url: string`

    The HTTPS URL that deliveries are sent to.

- `has_more: boolean`

  Whether more endpoints follow this page in list order. With `before_id`, only endpoints before the cursor count.

- `first_id: optional string or null`

  First ID in the `data` list.

- `last_id: optional string or null`

  Last ID in the `data` list. Can be used as the `after_id` for the next page.

### Example

```bash
curl https://api.anthropic.com/v1/organizations/webhooks \
    -H 'anthropic-version: 2026-10-21' \
    -H 'anthropic-beta: webhooks-2026-10-07' \
    -H "Authorization: Bearer $ANTHROPIC_API_KEY"
```

#### Response (200)

```json
{
  "data": [
    {
      "id": "id",
      "created_at": "2019-12-27T18:11:19.117Z",
      "description": "description",
      "disabled_reason": "disabled_reason",
      "enabled_events": [
        "external_key.failed"
      ],
      "name": "name",
      "state": "disabled",
      "updated_at": "2019-12-27T18:11:19.117Z",
      "url": "url"
    }
  ],
  "has_more": true,
  "first_id": "first_id",
  "last_id": "last_id"
}
```
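
To collect every endpoint, pass `last_id` as `after_id` until `has_more` is `false`. The following is a minimal sketch of that loop. The function name `list_all_webhook_ids` is hypothetical, and it assumes IDs contain no quotes and need no URL encoding.

```bash
# Hypothetical helper: print every endpoint ID, one per line.
# Usage: list_all_webhook_ids [page-size]
list_all_webhook_ids() {
  local base="https://api.anthropic.com/v1/organizations/webhooks?limit=${1:-20}"
  local url="$base" page cursor
  while :; do
    page=$(curl -sS --fail "$url" \
        -H 'anthropic-version: 2026-10-21' \
        -H 'anthropic-beta: webhooks-2026-10-07' \
        -H "Authorization: Bearer $ANTHROPIC_API_KEY") || return 1

    # The leading quote keeps "first_id" and "last_id" from matching.
    printf '%s\n' "$page" | grep -o '"id": *"[^"]*"' | cut -d'"' -f4

    # Stop once no endpoints follow this page.
    printf '%s\n' "$page" | grep -q '"has_more": *true' || break

    # Assumption: the ID is safe to place in a query string as-is.
    cursor=$(printf '%s\n' "$page" | grep -o '"last_id": *"[^"]*"' | cut -d'"' -f4)
    [ -n "$cursor" ] || return 1
    url="$base&after_id=$cursor"
  done
}
```

An organization has at most 32 endpoints, so `limit=100` fits them all on one page; the loop matters at smaller page sizes such as the default of 20.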

## Get Organization Webhook Endpoint

**GET** `/v1/organizations/webhooks/{webhook_endpoint_id}`

Retrieve an organization webhook endpoint by ID.

Every request must include the beta header `anthropic-beta: webhooks-2026-10-07`. A request without it returns `404`, exactly as if this API did not exist. Anthropic enables organization webhook endpoints per organization; until they are enabled for yours, requests also return `404`. Organization webhook endpoints are in beta and are not available to organizations with HIPAA readiness enabled.

### Path parameters

- `webhook_endpoint_id: string`

  ID of the webhook endpoint.

  maxLength: 2048

### Headers

- `"anthropic-version": optional string`

  The version of the Claude API you want to use.

  Read more about [versioning and our version history](https://platform.claude.com/docs/en/api/versioning?sdk=http).

- `"anthropic-beta": array of AnthropicBeta`

  This endpoint is in beta: requests must send `webhooks-2026-10-07` in this header.

  - `string`

  - `"computer-use-2024-10-22"`

  - `"computer-use-2025-01-24"`

  - `"output-128k-2025-02-19"`

  - `"mcp-client-2025-04-04"`

  - `"mcp-client-2025-11-20"`

  - `"dev-full-thinking-2025-05-14"`

  - `"interleaved-thinking-2025-05-14"`

  - `"code-execution-2025-05-22"`

  - `"context-1m-2025-08-07"`

  - `"context-management-2025-06-27"`

  - `"model-context-window-exceeded-2025-08-26"`

  - `"fast-mode-2026-02-01"`

  - `"output-300k-2026-03-24"`

  - `"user-profiles-2026-03-24"`

  - `"user-profiles-2026-08-18"`

  - `"user-profiles-2026-09-04"`

  - `"advisor-tool-2026-03-01"`

  - `"managed-agents-2026-04-01"`

  - `"dreaming-2026-04-21"`

  - `"thinking-token-count-2026-05-13"`

  - `"server-side-fallback-2026-06-01"`

  - `"server-side-fallback-2026-07-01"`

  - `"fallback-credit-2026-06-01"`

  - `"fallback-credit-2026-07-01"`

  - `"agent-memory-2026-07-22"`

  - `"mid-conversation-tool-changes-2026-07-01"`

  - `"compact-2026-01-12"`

  - `"computer-use-2025-11-24"`

  - `"mcp-tunnels-2026-06-22"`

  - `"structured-outputs-2025-11-13"`

  - `"task-budgets-2026-03-13"`

  - `"thinking-display-updates-2026-08-18"`

  - `"mid-conversation-output-config-2026-07-01"`

  - `"thinking-binding-controls-2026-08-01"`

  - `"mid-conversation-system-clear-at-2026-08-21"`

  - `"compact-2026-09-04"`

  - `"inline-tools-2026-09-15"`

  - `"mcp-client-2026-09-15"`

  - `"ce-plugins-2026-09-01"`

  - `"spend-limit-reads-2026-09-26"`

  - `"telemetry-destinations-2026-08-11"`

  - `"webhooks-2026-10-07"`

  - `"admin-user-sign-out-2026-10-08"`

  - `"message-threads-2026-08-12"`

  - `"analytics-usage-cost-2026-08-24"`

  - `"experimental-claude-tag-2026-10-21"`

  - `"admin-ip-allowlist-2026-10-22"`

  - `"ce-claude-code-managed-settings-2026-10-06"`

  - `"ce-connectors-2026-09-16"`

  - `"ce-project-tags-2026-10-09"`

  - `"efs-2026-10-01"`

  - `"google-managed-data-controls-2026-09-01"`

  - `"mcp-client-2026-11-21"`

  - `"platform-efs-attestation-2026-11-05"`

  - `"resumption-2026-10-08"`

  - `"thinking-display-titles-2026-12-01"`

  - `"user-profiles-billing-2026-10-01"`

### Returns

- `BetaOrganizationWebhookEndpoint object`

  A webhook endpoint that belongs to the organization rather than to one of
  its workspaces.

  - `id: string`

    ID of the webhook endpoint.

  - `created_at: string`

    When the endpoint was created, in RFC 3339 format.

    format: date-time

  - `description: string`

    Notes about the endpoint. An empty string when none were given.

  - `disabled_reason: string`

    Why Anthropic disabled the endpoint automatically. An empty string when the endpoint is enabled, or when you disabled it.

  - `enabled_events: array of "external_key.failed" or "external_key.recovered" or "external_storage.failed" or 4 more`

    The event types delivered to the endpoint.

    - `"external_key.failed"`

    - `"external_key.recovered"`

    - `"external_storage.failed"`

    - `"external_storage.recovered"`

    - `"user_profile.enforcement_action_opened"`

    - `"user_profile.enforcement_action_resolved"`

    - `"user_profile.program_status_updated"`

  - `name: string`

    A short label for the endpoint. An empty string when none was given.

  - `state: BetaOrganizationWebhookEndpointState`

    Whether deliveries are sent to the endpoint.

    - `"disabled"`

    - `"enabled"`

  - `updated_at: string`

    When the endpoint was last changed, in RFC 3339 format.

    format: date-time

  - `url: string`

    The HTTPS URL that deliveries are sent to.

### Example

```bash
curl "https://api.anthropic.com/v1/organizations/webhooks/$WEBHOOK_ENDPOINT_ID" \
    -H 'anthropic-version: 2026-10-21' \
    -H 'anthropic-beta: webhooks-2026-10-07' \
    -H "Authorization: Bearer $ANTHROPIC_API_KEY"
```

#### Response (200)

```json
{
  "id": "id",
  "created_at": "2019-12-27T18:11:19.117Z",
  "description": "description",
  "disabled_reason": "disabled_reason",
  "enabled_events": [
    "external_key.failed"
  ],
  "name": "name",
  "state": "disabled",
  "updated_at": "2019-12-27T18:11:19.117Z",
  "url": "url"
}
```
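
Read together, `state` and `disabled_reason` distinguish three cases: enabled, disabled automatically by Anthropic, and disabled by you. The sketch below shows one way to tell them apart. The function name `webhook_status` and its output strings are hypothetical, and the extraction assumes the reason text contains no quotes.

```bash
# Hypothetical helper: summarize whether and why an endpoint is disabled.
# Usage: webhook_status <webhook-endpoint-id>
webhook_status() {
  local body state reason
  body=$(curl -sS --fail "https://api.anthropic.com/v1/organizations/webhooks/$1" \
      -H 'anthropic-version: 2026-10-21' \
      -H 'anthropic-beta: webhooks-2026-10-07' \
      -H "Authorization: Bearer $ANTHROPIC_API_KEY") || return 1

  # Assumption: neither value contains a quote character.
  state=$(printf '%s\n' "$body" | grep -o '"state": *"[^"]*"' | cut -d'"' -f4)
  reason=$(printf '%s\n' "$body" | grep -o '"disabled_reason": *"[^"]*"' | cut -d'"' -f4)

  if [ "$state" = "enabled" ]; then
    echo "enabled"
  elif [ -n "$reason" ]; then
    # A non-empty reason is set only for automatic disabling.
    echo "disabled by Anthropic: $reason"
  else
    echo "disabled manually"
  fi
}
```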

## Update Organization Webhook Endpoint

**POST** `/v1/organizations/webhooks/{webhook_endpoint_id}`

Update an organization webhook endpoint. Only the fields you send are changed.

Every request must include the beta header `anthropic-beta: webhooks-2026-10-07`. A request without it returns `404`, exactly as if this API did not exist. Anthropic enables organization webhook endpoints per organization; until they are enabled for yours, requests also return `404`. Organization webhook endpoints are in beta and are not available to organizations with HIPAA readiness enabled.

### Path parameters

- `webhook_endpoint_id: string`

  ID of the webhook endpoint.

  maxLength: 2048

### Headers

- `"anthropic-version": optional string`

  The version of the Claude API you want to use.

  Read more about [versioning and our version history](https://platform.claude.com/docs/en/api/versioning?sdk=http).

- `"anthropic-beta": array of AnthropicBeta`

  This endpoint is in beta: requests must send `webhooks-2026-10-07` in this header.

  - `string`

  - `"computer-use-2024-10-22"`

  - `"computer-use-2025-01-24"`

  - `"output-128k-2025-02-19"`

  - `"mcp-client-2025-04-04"`

  - `"mcp-client-2025-11-20"`

  - `"dev-full-thinking-2025-05-14"`

  - `"interleaved-thinking-2025-05-14"`

  - `"code-execution-2025-05-22"`

  - `"context-1m-2025-08-07"`

  - `"context-management-2025-06-27"`

  - `"model-context-window-exceeded-2025-08-26"`

  - `"fast-mode-2026-02-01"`

  - `"output-300k-2026-03-24"`

  - `"user-profiles-2026-03-24"`

  - `"user-profiles-2026-08-18"`

  - `"user-profiles-2026-09-04"`

  - `"advisor-tool-2026-03-01"`

  - `"managed-agents-2026-04-01"`

  - `"dreaming-2026-04-21"`

  - `"thinking-token-count-2026-05-13"`

  - `"server-side-fallback-2026-06-01"`

  - `"server-side-fallback-2026-07-01"`

  - `"fallback-credit-2026-06-01"`

  - `"fallback-credit-2026-07-01"`

  - `"agent-memory-2026-07-22"`

  - `"mid-conversation-tool-changes-2026-07-01"`

  - `"compact-2026-01-12"`

  - `"computer-use-2025-11-24"`

  - `"mcp-tunnels-2026-06-22"`

  - `"structured-outputs-2025-11-13"`

  - `"task-budgets-2026-03-13"`

  - `"thinking-display-updates-2026-08-18"`

  - `"mid-conversation-output-config-2026-07-01"`

  - `"thinking-binding-controls-2026-08-01"`

  - `"mid-conversation-system-clear-at-2026-08-21"`

  - `"compact-2026-09-04"`

  - `"inline-tools-2026-09-15"`

  - `"mcp-client-2026-09-15"`

  - `"ce-plugins-2026-09-01"`

  - `"spend-limit-reads-2026-09-26"`

  - `"telemetry-destinations-2026-08-11"`

  - `"webhooks-2026-10-07"`

  - `"admin-user-sign-out-2026-10-08"`

  - `"message-threads-2026-08-12"`

  - `"analytics-usage-cost-2026-08-24"`

  - `"experimental-claude-tag-2026-10-21"`

  - `"admin-ip-allowlist-2026-10-22"`

  - `"ce-claude-code-managed-settings-2026-10-06"`

  - `"ce-connectors-2026-09-16"`

  - `"ce-project-tags-2026-10-09"`

  - `"efs-2026-10-01"`

  - `"google-managed-data-controls-2026-09-01"`

  - `"mcp-client-2026-11-21"`

  - `"platform-efs-attestation-2026-11-05"`

  - `"resumption-2026-10-08"`

  - `"thinking-display-titles-2026-12-01"`

  - `"user-profiles-billing-2026-10-01"`

### Body parameters

- `description: optional string`

  Notes about the endpoint.

- `enabled_events: optional array of "external_key.failed" or "external_key.recovered" or "external_storage.failed" or 4 more`

  The event types to deliver to the endpoint. Replaces the whole set; an empty list leaves it unchanged.

  - `"external_key.failed"`

  - `"external_key.recovered"`

  - `"external_storage.failed"`

  - `"external_storage.recovered"`

  - `"user_profile.enforcement_action_opened"`

  - `"user_profile.enforcement_action_resolved"`

  - `"user_profile.program_status_updated"`

- `name: optional string`

  A short label for the endpoint.

- `state: optional "disabled" or "enabled"`

  `disabled` stops deliveries. `enabled` resumes them and clears `disabled_reason`. Events that happen while the endpoint is disabled are never delivered.

  - `"disabled"`

  - `"enabled"`

- `url: optional string`

  The HTTPS URL that deliveries are sent to.

  minLength: 1

### Returns

- `BetaOrganizationWebhookEndpoint object`

  A webhook endpoint that belongs to the organization rather than to one of
  its workspaces.

  - `id: string`

    ID of the webhook endpoint.

  - `created_at: string`

    When the endpoint was created, in RFC 3339 format.

    format: date-time

  - `description: string`

    Notes about the endpoint. An empty string when none were given.

  - `disabled_reason: string`

    Why Anthropic disabled the endpoint automatically. An empty string when the endpoint is enabled, or when you disabled it.

  - `enabled_events: array of "external_key.failed" or "external_key.recovered" or "external_storage.failed" or 4 more`

    The event types delivered to the endpoint.

    - `"external_key.failed"`

    - `"external_key.recovered"`

    - `"external_storage.failed"`

    - `"external_storage.recovered"`

    - `"user_profile.enforcement_action_opened"`

    - `"user_profile.enforcement_action_resolved"`

    - `"user_profile.program_status_updated"`

  - `name: string`

    A short label for the endpoint. An empty string when none was given.

  - `state: BetaOrganizationWebhookEndpointState`

    Whether deliveries are sent to the endpoint.

    - `"disabled"`

    - `"enabled"`

  - `updated_at: string`

    When the endpoint was last changed, in RFC 3339 format.

    format: date-time

  - `url: string`

    The HTTPS URL that deliveries are sent to.

### Example

```bash
curl https://api.anthropic.com/v1/organizations/webhooks/$WEBHOOK_ENDPOINT_ID \
    -H 'Content-Type: application/json' \
    -H 'anthropic-version: 2026-10-21' \
    -H 'anthropic-beta: webhooks-2026-10-07' \
    -H "Authorization: Bearer $ANTHROPIC_API_KEY" \
    -d '{}'
```

#### Response (200)

```json
{
  "id": "id",
  "created_at": "2019-12-27T18:11:19.117Z",
  "description": "description",
  "disabled_reason": "disabled_reason",
  "enabled_events": [
    "external_key.failed"
  ],
  "name": "name",
  "state": "disabled",
  "updated_at": "2019-12-27T18:11:19.117Z",
  "url": "url"
}
```
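
Because `enabled_events` replaces the whole set, an update must list every event type to keep, not only the new ones. The following minimal sketch builds that list from its arguments and rejects an empty one, which the API would treat as no change. The function name `set_webhook_events` is hypothetical.

```bash
# Hypothetical helper: replace an endpoint's full set of event types.
# Usage: set_webhook_events <webhook-endpoint-id> <event> [<event> ...]
set_webhook_events() {
  local id="$1" events="" event
  shift
  # An empty list would leave the set unchanged, so treat it as a mistake.
  if [ "$#" -eq 0 ]; then
    echo "list at least one event type" >&2
    return 1
  fi
  # Join the event names into the elements of a JSON array.
  for event in "$@"; do
    events="$events${events:+, }\"$event\""
  done
  # Only enabled_events is sent, so the other fields are not changed.
  curl -sS --fail "https://api.anthropic.com/v1/organizations/webhooks/$id" \
      -H 'Content-Type: application/json' \
      -H 'anthropic-version: 2026-10-21' \
      -H 'anthropic-beta: webhooks-2026-10-07' \
      -H "Authorization: Bearer $ANTHROPIC_API_KEY" \
      -d "{\"enabled_events\": [$events]}"
}
```

For example, to add `external_key.recovered` to an endpoint that already receives `external_key.failed`, pass both names. To stop all deliveries, set `state` to `disabled` instead.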

## Delete Organization Webhook Endpoint

**DELETE** `/v1/organizations/webhooks/{webhook_endpoint_id}`

Delete an organization webhook endpoint.

Every request must include the beta header `anthropic-beta: webhooks-2026-10-07`. A request without it returns `404`, exactly as if this API did not exist. Anthropic enables organization webhook endpoints per organization; until they are enabled for yours, requests also return `404`. Organization webhook endpoints are in beta and are not available to organizations with HIPAA readiness enabled.

### Path parameters

- `webhook_endpoint_id: string`

  ID of the webhook endpoint.

  maxLength: 2048

### Headers

- `"anthropic-version": optional string`

  The version of the Claude API you want to use.

  Read more about [versioning and our version history](https://platform.claude.com/docs/en/api/versioning?sdk=http).

- `"anthropic-beta": array of AnthropicBeta`

  This endpoint is in beta: requests must send `webhooks-2026-10-07` in this header.

  - `string`

  - `"computer-use-2024-10-22"`

  - `"computer-use-2025-01-24"`

  - `"output-128k-2025-02-19"`

  - `"mcp-client-2025-04-04"`

  - `"mcp-client-2025-11-20"`

  - `"dev-full-thinking-2025-05-14"`

  - `"interleaved-thinking-2025-05-14"`

  - `"code-execution-2025-05-22"`

  - `"context-1m-2025-08-07"`

  - `"context-management-2025-06-27"`

  - `"model-context-window-exceeded-2025-08-26"`

  - `"fast-mode-2026-02-01"`

  - `"output-300k-2026-03-24"`

  - `"user-profiles-2026-03-24"`

  - `"user-profiles-2026-08-18"`

  - `"user-profiles-2026-09-04"`

  - `"advisor-tool-2026-03-01"`

  - `"managed-agents-2026-04-01"`

  - `"dreaming-2026-04-21"`

  - `"thinking-token-count-2026-05-13"`

  - `"server-side-fallback-2026-06-01"`

  - `"server-side-fallback-2026-07-01"`

  - `"fallback-credit-2026-06-01"`

  - `"fallback-credit-2026-07-01"`

  - `"agent-memory-2026-07-22"`

  - `"mid-conversation-tool-changes-2026-07-01"`

  - `"compact-2026-01-12"`

  - `"computer-use-2025-11-24"`

  - `"mcp-tunnels-2026-06-22"`

  - `"structured-outputs-2025-11-13"`

  - `"task-budgets-2026-03-13"`

  - `"thinking-display-updates-2026-08-18"`

  - `"mid-conversation-output-config-2026-07-01"`

  - `"thinking-binding-controls-2026-08-01"`

  - `"mid-conversation-system-clear-at-2026-08-21"`

  - `"compact-2026-09-04"`

  - `"inline-tools-2026-09-15"`

  - `"mcp-client-2026-09-15"`

  - `"ce-plugins-2026-09-01"`

  - `"spend-limit-reads-2026-09-26"`

  - `"telemetry-destinations-2026-08-11"`

  - `"webhooks-2026-10-07"`

  - `"admin-user-sign-out-2026-10-08"`

  - `"message-threads-2026-08-12"`

  - `"analytics-usage-cost-2026-08-24"`

  - `"experimental-claude-tag-2026-10-21"`

  - `"admin-ip-allowlist-2026-10-22"`

  - `"ce-claude-code-managed-settings-2026-10-06"`

  - `"ce-connectors-2026-09-16"`

  - `"ce-project-tags-2026-10-09"`

  - `"efs-2026-10-01"`

  - `"google-managed-data-controls-2026-09-01"`

  - `"mcp-client-2026-11-21"`

  - `"platform-efs-attestation-2026-11-05"`

  - `"resumption-2026-10-08"`

  - `"thinking-display-titles-2026-12-01"`

  - `"user-profiles-billing-2026-10-01"`

### Returns

- `BetaDeletedOrganizationWebhookEndpoint object`

  A deleted organization webhook endpoint.

  - `type: "webhook_endpoint_deleted"`

    Always `webhook_endpoint_deleted`.

    default: webhook_endpoint_deleted

  - `webhook_endpoint_id: string`

    ID of the deleted webhook endpoint.

  - `id: string`

    **Deprecated**: Use `webhook_endpoint_id` instead; `id` always has the same value.

    ID of the deleted webhook endpoint.

### Errors

Any method can also return the general [HTTP errors](https://platform.claude.com/docs/en/api/errors?sdk=http).

Each code below is the value of `error.details.error_code` in the response body.

- `sandbox_egress_restricted` (HTTP status 403)

  The request came from a Claude sandbox with restricted network access, and such sandboxes cannot make this request. Send it from outside the sandbox, or from a sandbox with unrestricted network access.

### Example

```bash
curl "https://api.anthropic.com/v1/organizations/webhooks/$WEBHOOK_ENDPOINT_ID" \
    -X DELETE \
    -H 'anthropic-version: 2026-10-21' \
    -H 'anthropic-beta: webhooks-2026-10-07' \
    -H "Authorization: Bearer $ANTHROPIC_API_KEY"
```

#### Response (200)

```json
{
  "id": "id",
  "type": "webhook_endpoint_deleted",
  "webhook_endpoint_id": "webhook_endpoint_id"
}
```
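
A caller can check both the HTTP status and `error.details.error_code` to separate the sandbox restriction from other failures. The sketch below does that and reads `webhook_endpoint_id` rather than the deprecated `id`. The function name `delete_webhook_endpoint`, its messages, and its exit codes are hypothetical.

```bash
# Hypothetical helper: delete an endpoint and print the deleted ID.
# Exit codes (an assumption of this sketch): 2 = sandbox restriction, 1 = other failure.
delete_webhook_endpoint() {
  local response code body
  # -w appends the HTTP status on its own line after the body.
  response=$(curl -sS -X DELETE -w '\n%{http_code}' \
      "https://api.anthropic.com/v1/organizations/webhooks/$1" \
      -H 'anthropic-version: 2026-10-21' \
      -H 'anthropic-beta: webhooks-2026-10-07' \
      -H "Authorization: Bearer $ANTHROPIC_API_KEY") || return 1
  code=$(printf '%s\n' "$response" | tail -n 1)
  body=$(printf '%s\n' "$response" | sed '$d')

  if [ "$code" = "200" ]; then
    printf '%s\n' "$body" | grep -o '"webhook_endpoint_id": *"[^"]*"' | cut -d'"' -f4
  elif [ "$code" = "403" ] &&
       printf '%s\n' "$body" | grep -q '"error_code": *"sandbox_egress_restricted"'; then
    echo "retry from outside the restricted sandbox" >&2
    return 2
  else
    echo "delete failed with HTTP status $code" >&2
    return 1
  fi
}
```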

## Regenerate Organization Webhook Endpoint Signing Secret

**POST** `/v1/organizations/webhooks/{webhook_endpoint_id}/regenerate_signing_secret`

Replace an organization webhook endpoint's signing secret. The old secret stops working immediately. The new secret is returned only in this response.

Every request must include the beta header `anthropic-beta: webhooks-2026-10-07`. A request without it returns `404`, exactly as if this API did not exist. Anthropic enables organization webhook endpoints per organization; until they are enabled for yours, requests also return `404`. Organization webhook endpoints are in beta and are not available to organizations with HIPAA readiness enabled.

### Path parameters

- `webhook_endpoint_id: string`

  ID of the webhook endpoint.

  maxLength: 2048

### Headers

- `"anthropic-version": optional string`

  The version of the Claude API you want to use.

  Read more about [versioning and our version history](https://platform.claude.com/docs/en/api/versioning?sdk=http).

- `"anthropic-beta": array of AnthropicBeta`

  This endpoint is in beta: requests must send `webhooks-2026-10-07` in this header.

  - `string`

  - `"computer-use-2024-10-22"`

  - `"computer-use-2025-01-24"`

  - `"output-128k-2025-02-19"`

  - `"mcp-client-2025-04-04"`

  - `"mcp-client-2025-11-20"`

  - `"dev-full-thinking-2025-05-14"`

  - `"interleaved-thinking-2025-05-14"`

  - `"code-execution-2025-05-22"`

  - `"context-1m-2025-08-07"`

  - `"context-management-2025-06-27"`

  - `"model-context-window-exceeded-2025-08-26"`

  - `"fast-mode-2026-02-01"`

  - `"output-300k-2026-03-24"`

  - `"user-profiles-2026-03-24"`

  - `"user-profiles-2026-08-18"`

  - `"user-profiles-2026-09-04"`

  - `"advisor-tool-2026-03-01"`

  - `"managed-agents-2026-04-01"`

  - `"dreaming-2026-04-21"`

  - `"thinking-token-count-2026-05-13"`

  - `"server-side-fallback-2026-06-01"`

  - `"server-side-fallback-2026-07-01"`

  - `"fallback-credit-2026-06-01"`

  - `"fallback-credit-2026-07-01"`

  - `"agent-memory-2026-07-22"`

  - `"mid-conversation-tool-changes-2026-07-01"`

  - `"compact-2026-01-12"`

  - `"computer-use-2025-11-24"`

  - `"mcp-tunnels-2026-06-22"`

  - `"structured-outputs-2025-11-13"`

  - `"task-budgets-2026-03-13"`

  - `"thinking-display-updates-2026-08-18"`

  - `"mid-conversation-output-config-2026-07-01"`

  - `"thinking-binding-controls-2026-08-01"`

  - `"mid-conversation-system-clear-at-2026-08-21"`

  - `"compact-2026-09-04"`

  - `"inline-tools-2026-09-15"`

  - `"mcp-client-2026-09-15"`

  - `"ce-plugins-2026-09-01"`

  - `"spend-limit-reads-2026-09-26"`

  - `"telemetry-destinations-2026-08-11"`

  - `"webhooks-2026-10-07"`

  - `"admin-user-sign-out-2026-10-08"`

  - `"message-threads-2026-08-12"`

  - `"analytics-usage-cost-2026-08-24"`

  - `"experimental-claude-tag-2026-10-21"`

  - `"admin-ip-allowlist-2026-10-22"`

  - `"ce-claude-code-managed-settings-2026-10-06"`

  - `"ce-connectors-2026-09-16"`

  - `"ce-project-tags-2026-10-09"`

  - `"efs-2026-10-01"`

  - `"google-managed-data-controls-2026-09-01"`

  - `"mcp-client-2026-11-21"`

  - `"platform-efs-attestation-2026-11-05"`

  - `"resumption-2026-10-08"`

  - `"thinking-display-titles-2026-12-01"`

  - `"user-profiles-billing-2026-10-01"`

### Returns

- `BetaOrganizationWebhookEndpointSigningSecret object`

  An organization webhook endpoint's new signing secret.

  - `signing_secret: string`

    The new signing secret. Deliveries are signed with it from now on. No other response returns it, so store it when you receive it.

### Errors

In addition to the codes listed here, any method can return the general [HTTP errors](https://platform.claude.com/docs/en/api/errors?sdk=http).

Each code below is the value of `error.details.error_code` in the response body.

- `sandbox_egress_restricted` (HTTP status 403)

  The request came from a Claude sandbox with restricted network access, and such a sandbox is not allowed to make this request. Send it from outside the sandbox, or from a sandbox with unrestricted network access.
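
A client can branch on the HTTP status together with `error.details.error_code`. The following is a minimal sketch, assuming `jq` is installed and the error body was saved to a file. The helper names `read_error_code` and `explain_error` are hypothetical.

```bash
# Hypothetical helper: print error.details.error_code from a saved JSON body,
# or nothing when the field is absent. Assumes jq is installed.
read_error_code() {
  jq -r '.error.details.error_code // empty' "$1"
}

# Hypothetical helper: map an HTTP status ($1) and error code ($2) to a next step.
explain_error() {
  case "$1:$2" in
    403:sandbox_egress_restricted)
      echo "retry outside the sandbox or with unrestricted network access"
      ;;
    *)
      # Anything else is treated as a general HTTP error.
      echo "general HTTP error $1"
      ;;
  esac
}
```

For example, with a hypothetical `response.json`, run `explain_error 403 "$(read_error_code response.json)"`. Matching on the code as well as the status avoids mistaking an unrelated `403` for the sandbox restriction.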

### Example

```bash
curl "https://api.anthropic.com/v1/organizations/webhooks/$WEBHOOK_ENDPOINT_ID/regenerate_signing_secret" \
    -X POST \
    -H 'Content-Length: 0' \
    -H 'anthropic-version: 2026-10-21' \
    -H 'anthropic-beta: webhooks-2026-10-07' \
    -H "Authorization: Bearer $ANTHROPIC_API_KEY"
```

#### Response (200)

```json
{
  "signing_secret": "signing_secret"
}
```
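
Because no other response returns the secret, a script should store it as soon as the request succeeds. This is a minimal sketch, assuming `jq` is installed and a local file is an acceptable store. The helper names `save_secret` and `regenerate_and_save` are hypothetical, and a secrets manager would usually replace the file.

```bash
# Hypothetical helper: write a secret ($1) to a file ($2).
# An empty secret is rejected so the previous value is not overwritten.
save_secret() {
  if [ -z "$1" ]; then
    echo "no signing secret to save" >&2
    return 1
  fi
  # mktemp creates the file readable and writable only by its owner;
  # mv then renames it over the destination.
  tmp=$(mktemp "$2.XXXXXX") || return 1
  printf '%s\n' "$1" > "$tmp" && mv "$tmp" "$2"
}

# Hypothetical helper: regenerate the secret and save it to a file ($1).
# Assumes jq is installed and both environment variables are set.
regenerate_and_save() {
  # --fail makes curl exit nonzero on an HTTP error status.
  response=$(curl --fail --silent --show-error \
    "https://api.anthropic.com/v1/organizations/webhooks/$WEBHOOK_ENDPOINT_ID/regenerate_signing_secret" \
    -X POST \
    -H 'Content-Length: 0' \
    -H 'anthropic-version: 2026-10-21' \
    -H 'anthropic-beta: webhooks-2026-10-07' \
    -H "Authorization: Bearer $ANTHROPIC_API_KEY") || return 1
  secret=$(printf '%s' "$response" | jq -r '.signing_secret // empty')
  save_secret "$secret" "$1"
}
```

For example, run `regenerate_and_save ./webhook_secret` (a hypothetical path). If the write fails after the request succeeds, the new secret cannot be read back, so regenerate it again.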

## Domain types

### Beta Deleted Organization Webhook Endpoint

- `BetaDeletedOrganizationWebhookEndpoint object`

  A deleted organization webhook endpoint.

  - `type: "webhook_endpoint_deleted"`

    Always `webhook_endpoint_deleted`.

    default: webhook_endpoint_deleted

  - `webhook_endpoint_id: string`

    ID of the deleted webhook endpoint.

  - `id: string`

    **Deprecated**: Use `webhook_endpoint_id` instead; `id` always has the same value.

    ID of the deleted webhook endpoint.
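
To confirm a deletion without relying on the deprecated `id` field, a script can check `type` and read `webhook_endpoint_id`. This is a minimal sketch, assuming `jq` is installed; the helper name `deleted_endpoint_id` is hypothetical.

```bash
# Hypothetical helper: read a response on stdin and print webhook_endpoint_id.
# Assumes jq is installed. With -e, jq exits nonzero when select() produces
# no output, so an object with a different type makes the helper fail.
deleted_endpoint_id() {
  jq -er 'select(.type == "webhook_endpoint_deleted") | .webhook_endpoint_id'
}
```

For example, run `deleted_endpoint_id < deleted.json`, where `deleted.json` is a hypothetical file holding the response body.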

### Beta New Organization Webhook Endpoint

- `BetaNewOrganizationWebhookEndpoint object`

  A new organization webhook endpoint, with its signing secret.

  - `id: string`

    ID of the webhook endpoint.

  - `created_at: string`

    When the endpoint was created, in RFC 3339 format.

    format: date-time

  - `description: string`

    Notes about the endpoint. An empty string when none were given.

  - `disabled_reason: string`

    Why Anthropic disabled the endpoint automatically. An empty string when the endpoint is enabled, or when you disabled it.

  - `enabled_events: array of "external_key.failed" or "external_key.recovered" or "external_storage.failed" or 4 more`

    The event types delivered to the endpoint.

    - `"external_key.failed"`

    - `"external_key.recovered"`

    - `"external_storage.failed"`

    - `"external_storage.recovered"`

    - `"user_profile.enforcement_action_opened"`

    - `"user_profile.enforcement_action_resolved"`

    - `"user_profile.program_status_updated"`

  - `name: string`

    A short label for the endpoint. An empty string when none was given.

  - `signing_secret: string`

    The secret (prefix `whsec_`) that Anthropic uses to sign deliveries to the endpoint. No other response returns it, so store it when you receive it. To replace it, regenerate the signing secret.

  - `state: BetaOrganizationWebhookEndpointState`

    Whether deliveries are sent to the endpoint.

    - `"disabled"`

    - `"enabled"`

  - `updated_at: string`

    When the endpoint was last changed, in RFC 3339 format.

    format: date-time

  - `url: string`

    The HTTPS URL that deliveries are sent to.
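
Since this object carries the secret alongside ordinary metadata, it can help to separate the two before logging anything. The following is a minimal sketch, assuming `jq` is installed and the object was saved to a file. The helper names `has_secret_prefix` and `split_new_endpoint` are hypothetical.

```bash
# Hypothetical helper: succeed when $1 starts with whsec_ and has more after it.
has_secret_prefix() {
  case "$1" in
    whsec_?*) return 0 ;;
    *) return 1 ;;
  esac
}

# Hypothetical helper: write the secret from a JSON file ($1) to a file ($2),
# then print the remaining fields. Assumes jq is installed.
split_new_endpoint() {
  secret=$(jq -r '.signing_secret // empty' "$1") || return 1
  if ! has_secret_prefix "$secret"; then
    echo "missing or unexpected signing_secret" >&2
    return 1
  fi
  # umask 077 limits a newly created file to its owner.
  (umask 077 && printf '%s\n' "$secret" > "$2") || return 1
  jq 'del(.signing_secret)' "$1"
}
```

With `signing_secret` removed, the output has the same fields as a `BetaOrganizationWebhookEndpoint`. The input file still contains the secret, so delete it afterward.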

### Beta Organization Webhook Endpoint

- `BetaOrganizationWebhookEndpoint object`

  A webhook endpoint that belongs to the organization rather than to one of its workspaces.

  - `id: string`

    ID of the webhook endpoint.

  - `created_at: string`

    When the endpoint was created, in RFC 3339 format.

    format: date-time

  - `description: string`

    Notes about the endpoint. An empty string when none were given.

  - `disabled_reason: string`

    Why Anthropic disabled the endpoint automatically. An empty string when the endpoint is enabled, or when you disabled it.

  - `enabled_events: array of "external_key.failed" or "external_key.recovered" or "external_storage.failed" or 4 more`

    The event types delivered to the endpoint.

    - `"external_key.failed"`

    - `"external_key.recovered"`

    - `"external_storage.failed"`

    - `"external_storage.recovered"`

    - `"user_profile.enforcement_action_opened"`

    - `"user_profile.enforcement_action_resolved"`

    - `"user_profile.program_status_updated"`

  - `name: string`

    A short label for the endpoint. An empty string when none was given.

  - `state: BetaOrganizationWebhookEndpointState`

    Whether deliveries are sent to the endpoint.

    - `"disabled"`

    - `"enabled"`

  - `updated_at: string`

    When the endpoint was last changed, in RFC 3339 format.

    format: date-time

  - `url: string`

    The HTTPS URL that deliveries are sent to.
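
Read together, `state` and `disabled_reason` show who disabled an endpoint: the reason is empty when the endpoint is enabled or when you disabled it. This is a minimal sketch of that logic, assuming `jq` is installed. The helper names `describe_state` and `describe_endpoint_file` are hypothetical.

```bash
# Hypothetical helper: summarize a state ($1) and disabled_reason ($2).
describe_state() {
  case "$1" in
    enabled)
      echo "enabled"
      ;;
    disabled)
      if [ -n "$2" ]; then
        # A nonempty reason means Anthropic disabled the endpoint automatically.
        echo "disabled by Anthropic: $2"
      else
        echo "disabled by you"
      fi
      ;;
    *)
      echo "unknown state: $1" >&2
      return 1
      ;;
  esac
}

# Hypothetical helper: read both fields from a JSON file ($1). Assumes jq is installed.
describe_endpoint_file() {
  describe_state "$(jq -r '.state' "$1")" "$(jq -r '.disabled_reason' "$1")"
}
```

Checking `state` first matters because an empty `disabled_reason` alone does not distinguish an enabled endpoint from one you disabled.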

### Beta Organization Webhook Endpoint Signing Secret

- `BetaOrganizationWebhookEndpointSigningSecret object`

  An organization webhook endpoint's new signing secret.

  - `signing_secret: string`

    The new signing secret. Deliveries are signed with it from now on. No other response returns it, so store it when you receive it.

### Beta Organization Webhook Endpoint State

- `BetaOrganizationWebhookEndpointState = "disabled" or "enabled"`

  Whether deliveries are sent to an organization webhook endpoint.

  - `"disabled"`

  - `"enabled"`