---
title: Webhooks
url: https://platform.claude.com/docs/en/api/beta/webhooks
---

# Webhooks

## Domain types

### Beta Webhook Agent Archived Event Data

- `BetaWebhookAgentArchivedEventData object`

  - `type: "agent.archived"`

  - `agent_id: string`

    ID of the agent that triggered the event.

  - `organization_id: string`

  - `workspace_id: string`

  - `id: string`

    **Deprecated**: Use the field named for the event's resource instead, such as `session_id` on a session event.

    ID of the resource named by the prefix of `type`.
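
The deprecation note implies a simple migration: the resource-specific field is the prefix of `type` followed by `_id`. The following is a minimal sketch of that lookup, assuming the naming pattern holds for the event you receive. The helper name `resource_id` and all ID values are hypothetical.

```python
from typing import Mapping


def resource_id(data: Mapping[str, str]) -> str:
    """Hypothetical helper: read the resource-specific ID instead of `id`."""
    # "agent.archived" -> "agent"; "deployment_run.failed" -> "deployment_run"
    prefix = data["type"].split(".", 1)[0]
    # Assumption: the replacement field is always named "<prefix>_id".
    return data[f"{prefix}_id"]


# Placeholder values; real ID formats may differ.
archived = {
    "type": "agent.archived",
    "agent_id": "agent_example",
    "organization_id": "org_example",
    "workspace_id": "workspace_example",
    "id": "agent_example",
}

print(resource_id(archived))  # agent_example
```

The helper never reads `id`, so it should keep working if the deprecated field is removed.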

### Beta Webhook Agent Created Event Data

- `BetaWebhookAgentCreatedEventData object`

  - `type: "agent.created"`

  - `agent_id: string`

    ID of the agent that triggered the event.

  - `organization_id: string`

  - `workspace_id: string`

  - `id: string`

    **Deprecated**: Use the field named for the event's resource instead, such as `session_id` on a session event.

    ID of the resource named by the prefix of `type`.

### Beta Webhook Agent Deleted Event Data

- `BetaWebhookAgentDeletedEventData object`

  - `type: "agent.deleted"`

  - `agent_id: string`

    ID of the agent that triggered the event.

  - `organization_id: string`

  - `workspace_id: string`

  - `id: string`

    **Deprecated**: Use the field named for the event's resource instead, such as `session_id` on a session event.

    ID of the resource named by the prefix of `type`.

### Beta Webhook Agent Updated Event Data

- `BetaWebhookAgentUpdatedEventData object`

  - `type: "agent.updated"`

  - `agent_id: string`

    ID of the agent that triggered the event.

  - `organization_id: string`

  - `workspace_id: string`

  - `id: string`

    **Deprecated**: Use the field named for the event's resource instead, such as `session_id` on a session event.

    ID of the resource named by the prefix of `type`.
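
The four `agent.*` payloads share one shape and carry identifiers only, not the agent itself. A minimal sketch of how a consumer might use them, assuming it keeps a local copy of agent records and refetches changed ones separately. `AgentEventData`, `AgentCache`, and the ID values are hypothetical.

```python
from typing import Dict, Literal, Set, TypedDict


class AgentEventData(TypedDict):
    """Hypothetical type covering the four agent events (deprecated `id` omitted)."""

    type: Literal["agent.created", "agent.updated", "agent.archived", "agent.deleted"]
    agent_id: str
    organization_id: str
    workspace_id: str


class AgentCache:
    """Hypothetical local cache of agent records, keyed by agent ID."""

    def __init__(self) -> None:
        self.records: Dict[str, dict] = {}
        self.stale: Set[str] = set()

    def apply(self, data: AgentEventData) -> None:
        agent_id = data["agent_id"]
        if data["type"] == "agent.deleted":
            # Nothing is left to refetch, so drop every trace of the agent.
            self.records.pop(agent_id, None)
            self.stale.discard(agent_id)
        else:
            # The payload has no agent fields, so flag the record for a refetch.
            self.stale.add(agent_id)


cache = AgentCache()
cache.apply(
    {
        "type": "agent.updated",
        "agent_id": "agent_example",  # placeholder values
        "organization_id": "org_example",
        "workspace_id": "workspace_example",
    }
)
print(cache.stale)  # {'agent_example'}
```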

### Beta Webhook Deployment Archived Event Data

- `BetaWebhookDeploymentArchivedEventData object`

  - `type: "deployment.archived"`

  - `deployment_id: string`

    ID of the deployment that triggered the event.

  - `organization_id: string`

  - `workspace_id: string`

  - `id: string`

    **Deprecated**: Use the field named for the event's resource instead, such as `session_id` on a session event.

    ID of the resource named by the prefix of `type`.

### Beta Webhook Deployment Created Event Data

- `BetaWebhookDeploymentCreatedEventData object`

  - `type: "deployment.created"`

  - `deployment_id: string`

    ID of the deployment that triggered the event.

  - `organization_id: string`

  - `workspace_id: string`

  - `id: string`

    **Deprecated**: Use the field named for the event's resource instead, such as `session_id` on a session event.

    ID of the resource named by the prefix of `type`.

### Beta Webhook Deployment Deleted Event Data

- `BetaWebhookDeploymentDeletedEventData object`

  - `type: "deployment.deleted"`

  - `deployment_id: string`

    ID of the deployment that triggered the event.

  - `organization_id: string`

  - `workspace_id: string`

  - `id: string`

    **Deprecated**: Use the field named for the event's resource instead, such as `session_id` on a session event.

    ID of the resource named by the prefix of `type`.

### Beta Webhook Deployment Paused Event Data

- `BetaWebhookDeploymentPausedEventData object`

  - `type: "deployment.paused"`

  - `deployment_id: string`

    ID of the deployment that triggered the event.

  - `organization_id: string`

  - `workspace_id: string`

  - `id: string`

    **Deprecated**: Use the field named for the event's resource instead, such as `session_id` on a session event.

    ID of the resource named by the prefix of `type`.

### Beta Webhook Deployment Run Failed Event Data

- `BetaWebhookDeploymentRunFailedEventData object`

  - `type: "deployment_run.failed"`

  - `deployment_run_id: string`

    ID of the deployment run that triggered the event.

  - `organization_id: string`

  - `workspace_id: string`

  - `id: string`

    **Deprecated**: Use the field named for the event's resource instead, such as `session_id` on a session event.

    ID of the resource named by the prefix of `type`.

### Beta Webhook Deployment Run Started Event Data

- `BetaWebhookDeploymentRunStartedEventData object`

  - `type: "deployment_run.started"`

  - `deployment_run_id: string`

    ID of the deployment run that triggered the event.

  - `organization_id: string`

  - `workspace_id: string`

  - `id: string`

    **Deprecated**: Use the field named for the event's resource instead, such as `session_id` on a session event.

    ID of the resource named by the prefix of `type`.

### Beta Webhook Deployment Run Succeeded Event Data

- `BetaWebhookDeploymentRunSucceededEventData object`

  - `type: "deployment_run.succeeded"`

  - `deployment_run_id: string`

    ID of the deployment run that triggered the event.

  - `organization_id: string`

  - `workspace_id: string`

  - `id: string`

    **Deprecated**: Use the field named for the event's resource instead, such as `session_id` on a session event.

    ID of the resource named by the prefix of `type`.
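
The three `deployment_run.*` events can be folded into one status per `deployment_run_id`. The sketch below makes two assumptions that this page does not state: `failed` and `succeeded` are final, and deliveries may arrive out of order. `record_run_event` and the run ID are hypothetical.

```python
from typing import Dict, Mapping

# Assumption: a run does not leave these states once it reaches them.
TERMINAL_STATES = {"failed", "succeeded"}


def record_run_event(statuses: Dict[str, str], data: Mapping[str, str]) -> str:
    """Hypothetical helper: update a run's status and return the stored value."""
    run_id = data["deployment_run_id"]
    # "deployment_run.started" -> "started"
    action = data["type"].split(".", 1)[1]
    # Assumption: a late "started" delivery must not overwrite a final result.
    if statuses.get(run_id) not in TERMINAL_STATES:
        statuses[run_id] = action
    return statuses[run_id]


statuses: Dict[str, str] = {}
for event_type in ("deployment_run.succeeded", "deployment_run.started"):
    record_run_event(statuses, {"type": event_type, "deployment_run_id": "run_example"})

print(statuses)  # {'run_example': 'succeeded'}
```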

### Beta Webhook Deployment Unpaused Event Data

- `BetaWebhookDeploymentUnpausedEventData object`

  - `type: "deployment.unpaused"`

  - `deployment_id: string`

    ID of the deployment that triggered the event.

  - `organization_id: string`

  - `workspace_id: string`

  - `id: string`

    **Deprecated**: Use the field named for the event's resource instead, such as `session_id` on a session event.

    ID of the resource named by the prefix of `type`.

### Beta Webhook Deployment Updated Event Data

- `BetaWebhookDeploymentUpdatedEventData object`

  - `type: "deployment.updated"`

  - `deployment_id: string`

    ID of the deployment that triggered the event.

  - `organization_id: string`

  - `workspace_id: string`

  - `id: string`

    **Deprecated**: Use the field named for the event's resource instead, such as `session_id` on a session event.

    ID of the resource named by the prefix of `type`.
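
`deployment.*` and `deployment_run.*` events begin with the same word but carry different ID fields, so a check such as `startswith("deployment")` matches both. A minimal sketch that compares the full prefix instead, assuming a consumer that tracks which deployments are paused. `update_paused`, the choice to forget archived or deleted deployments, and the ID values are hypothetical.

```python
from typing import Mapping, Set


def update_paused(paused: Set[str], data: Mapping[str, str]) -> None:
    """Hypothetical helper: track paused deployments from `deployment.*` events."""
    resource, _, action = data["type"].partition(".")
    if resource != "deployment":
        # Skips deployment_run.* events, which have no `deployment_id` field.
        return
    deployment_id = data["deployment_id"]
    if action == "paused":
        paused.add(deployment_id)
    elif action in ("unpaused", "archived", "deleted"):
        # Assumption: archived and deleted deployments need no further tracking.
        paused.discard(deployment_id)


paused: Set[str] = set()
update_paused(paused, {"type": "deployment.paused", "deployment_id": "deploy_example"})
update_paused(paused, {"type": "deployment_run.failed", "deployment_run_id": "run_example"})
print(paused)  # {'deploy_example'}
```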

### Beta Webhook Environment Archived Event Data

- `BetaWebhookEnvironmentArchivedEventData object`

  - `type: "environment.archived"`

  - `environment_id: string`

    ID of the environment that triggered the event.

  - `organization_id: string`

  - `workspace_id: string`

  - `id: string`

    **Deprecated**: Use the field named for the event's resource instead, such as `session_id` on a session event.

    ID of the resource named by the prefix of `type`.

### Beta Webhook Environment Created Event Data

- `BetaWebhookEnvironmentCreatedEventData object`

  - `type: "environment.created"`

  - `environment_id: string`

    ID of the environment that triggered the event.

  - `organization_id: string`

  - `workspace_id: string`

  - `id: string`

    **Deprecated**: Use the field named for the event's resource instead, such as `session_id` on a session event.

    ID of the resource named by the prefix of `type`.

### Beta Webhook Environment Deleted Event Data

- `BetaWebhookEnvironmentDeletedEventData object`

  - `type: "environment.deleted"`

  - `environment_id: string`

    ID of the environment that triggered the event.

  - `organization_id: string`

  - `workspace_id: string`

  - `id: string`

    **Deprecated**: Use the field named for the event's resource instead, such as `session_id` on a session event.

    ID of the resource named by the prefix of `type`.

### Beta Webhook Environment Updated Event Data

- `BetaWebhookEnvironmentUpdatedEventData object`

  - `type: "environment.updated"`

  - `environment_id: string`

    ID of the environment that triggered the event.

  - `organization_id: string`

  - `workspace_id: string`

  - `id: string`

    **Deprecated**: Use the field named for the event's resource instead, such as `session_id` on a session event.

    ID of the resource named by the prefix of `type`.
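
Every `environment.*` payload lists the same string fields, so one check can cover all four event types. A minimal validation sketch, assuming the listed fields other than the deprecated `id` are always present. `environment_event_problems` and the ID values are hypothetical.

```python
from typing import Any, List, Mapping

ENVIRONMENT_TYPES = {
    "environment.created",
    "environment.updated",
    "environment.archived",
    "environment.deleted",
}
# The deprecated `id` field is deliberately not required.
REQUIRED_FIELDS = ("environment_id", "organization_id", "workspace_id")


def environment_event_problems(data: Mapping[str, Any]) -> List[str]:
    """Hypothetical helper: list the fields that do not match the schema."""
    problems = []
    if data.get("type") not in ENVIRONMENT_TYPES:
        problems.append("type")
    # A field counts as a problem if it is absent or not a string.
    problems.extend(name for name in REQUIRED_FIELDS if not isinstance(data.get(name), str))
    return problems


incomplete = {
    "type": "environment.updated",
    "environment_id": "env_example",  # placeholder values
    "organization_id": "org_example",
}
print(environment_event_problems(incomplete))  # ['workspace_id']
```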

### Beta Webhook Event

- `BetaWebhookEvent object`

  - `type: "event"`

    Object type. Always `event` for webhook payloads.

  - `id: string`

    Unique event identifier. Use it as an idempotency key so that each event is processed only once.

  - `created_at: string`

    RFC 3339 timestamp of when the event occurred.

    format: date-time

  - `data: BetaWebhookEventData`

    - `BetaWebhookSessionCreatedEventData object`

      - `type: "session.created"`

      - `organization_id: string`

      - `session_id: string`

        ID of the session that triggered the event.

      - `workspace_id: string`

      - `id: string`

        **Deprecated**: Use the field named for the event's resource instead, such as `session_id` on a session event.

        ID of the resource named by the prefix of `type`.

    - `BetaWebhookSessionPendingEventData object`

      - `type: "session.pending"`

      - `organization_id: string`

      - `session_id: string`

        ID of the session that triggered the event.

      - `workspace_id: string`

      - `id: string`

        **Deprecated**: Use the field named for the event's resource instead, such as `session_id` on a session event.

        ID of the resource named by the prefix of `type`.

    - `BetaWebhookSessionRunningEventData object`

      - `type: "session.running"`

      - `organization_id: string`

      - `session_id: string`

        ID of the session that triggered the event.

      - `workspace_id: string`

      - `id: string`

        **Deprecated**: Use the field named for the event's resource instead, such as `session_id` on a session event.

        ID of the resource named by the prefix of `type`.

    - `BetaWebhookSessionIdledEventData object`

      - `type: "session.idled"`

      - `organization_id: string`

      - `session_id: string`

        ID of the session that triggered the event.

      - `workspace_id: string`

      - `id: string`

        **Deprecated**: Use the field named for the event's resource instead, such as `session_id` on a session event.

        ID of the resource named by the prefix of `type`.

    - `BetaWebhookSessionRequiresActionEventData object`

      - `type: "session.requires_action"`

      - `organization_id: string`

      - `session_id: string`

        ID of the session that triggered the event.

      - `workspace_id: string`

      - `id: string`

        **Deprecated**: Use the field named for the event's resource instead, such as `session_id` on a session event.

        ID of the resource named by the prefix of `type`.

    - `BetaWebhookSessionArchivedEventData object`

      - `type: "session.archived"`

      - `organization_id: string`

      - `session_id: string`

        ID of the session that triggered the event.

      - `workspace_id: string`

      - `id: string`

        **Deprecated**: Use the field named for the event's resource instead, such as `session_id` on a session event.

        ID of the resource named by the prefix of `type`.

    - `BetaWebhookSessionDeletedEventData object`

      - `type: "session.deleted"`

      - `organization_id: string`

      - `session_id: string`

        ID of the session that triggered the event.

      - `workspace_id: string`

      - `id: string`

        **Deprecated**: Use the field named for the event's resource instead, such as `session_id` on a session event.

        ID of the resource named by the prefix of `type`.

    - `BetaWebhookSessionStatusRescheduledEventData object`

      - `type: "session.status_rescheduled"`

      - `organization_id: string`

      - `session_id: string`

        ID of the session that triggered the event.

      - `workspace_id: string`

      - `id: string`

        **Deprecated**: Use the field named for the event's resource instead, such as `session_id` on a session event.

        ID of the resource named by the prefix of `type`.

    - `BetaWebhookSessionStatusRunStartedEventData object`

      - `type: "session.status_run_started"`

      - `organization_id: string`

      - `session_id: string`

        ID of the session that triggered the event.

      - `workspace_id: string`

      - `id: string`

        **Deprecated**: Use the field named for the event's resource instead, such as `session_id` on a session event.

        ID of the resource named by the prefix of `type`.

    - `BetaWebhookSessionStatusIdledEventData object`

      - `type: "session.status_idled"`

      - `organization_id: string`

      - `session_id: string`

        ID of the session that triggered the event.

      - `workspace_id: string`

      - `id: string`

        **Deprecated**: Use the field named for the event's resource instead, such as `session_id` on a session event.

        ID of the resource named by the prefix of `type`.

    - `BetaWebhookSessionStatusTerminatedEventData object`

      - `type: "session.status_terminated"`

      - `organization_id: string`

      - `session_id: string`

        ID of the session that triggered the event.

      - `workspace_id: string`

      - `id: string`

        **Deprecated**: Use the field named for the event's resource instead, such as `session_id` on a session event.

        ID of the resource named by the prefix of `type`.

    - `BetaWebhookSessionThreadCreatedEventData object`

      - `type: "session.thread_created"`

      - `organization_id: string`

      - `session_id: string`

        ID of the session that triggered the event.

      - `session_thread_id: string`

        ID of the session thread this event refers to.

      - `workspace_id: string`

      - `id: string`

        **Deprecated**: Use the field named for the event's resource instead, such as `session_id` on a session event.

        ID of the resource named by the prefix of `type`.

    - `BetaWebhookSessionThreadIdledEventData object`

      - `type: "session.thread_idled"`

      - `organization_id: string`

      - `session_id: string`

        ID of the session that triggered the event.

      - `session_thread_id: string`

        ID of the session thread this event refers to.

      - `workspace_id: string`

      - `id: string`

        **Deprecated**: Use the field named for the event's resource instead, such as `session_id` on a session event.

        ID of the resource named by the prefix of `type`.

    - `BetaWebhookSessionThreadTerminatedEventData object`

      - `type: "session.thread_terminated"`

      - `organization_id: string`

      - `session_id: string`

        ID of the session that triggered the event.

      - `session_thread_id: string`

        ID of the session thread this event refers to.

      - `workspace_id: string`

      - `id: string`

        **Deprecated**: Use the field named for the event's resource instead, such as `session_id` on a session event.

        ID of the resource named by the prefix of `type`.

    - `BetaWebhookSessionOutcomeEvaluationEndedEventData object`

      - `type: "session.outcome_evaluation_ended"`

      - `organization_id: string`

      - `session_id: string`

        ID of the session that triggered the event.

      - `workspace_id: string`

      - `id: string`

        **Deprecated**: Use the field named for the event's resource instead, such as `session_id` on a session event.

        ID of the resource named by the prefix of `type`.

    - `BetaWebhookVaultCreatedEventData object`

      - `type: "vault.created"`

      - `organization_id: string`

      - `vault_id: string`

        ID of the vault that triggered the event.

      - `workspace_id: string`

      - `id: string`

        **Deprecated**: Use the field named for the event's resource instead, such as `session_id` on a session event.

        ID of the resource named by the prefix of `type`.

    - `BetaWebhookVaultArchivedEventData object`

      - `type: "vault.archived"`

      - `organization_id: string`

      - `vault_id: string`

        ID of the vault that triggered the event.

      - `workspace_id: string`

      - `id: string`

        **Deprecated**: Use the field named for the event's resource instead, such as `session_id` on a session event.

        ID of the resource named by the prefix of `type`.

    - `BetaWebhookVaultDeletedEventData object`

      - `type: "vault.deleted"`

      - `organization_id: string`

      - `vault_id: string`

        ID of the vault that triggered the event.

      - `workspace_id: string`

      - `id: string`

        **Deprecated**: Use the field named for the event's resource instead, such as `session_id` on a session event.

        ID of the resource named by the prefix of `type`.

    - `BetaWebhookVaultCredentialCreatedEventData object`

      - `type: "vault_credential.created"`

      - `organization_id: string`

      - `vault_credential_id: string`

        ID of the vault credential that triggered the event.

      - `vault_id: string`

        ID of the vault that owns this credential.

      - `workspace_id: string`

      - `id: string`

        **Deprecated**: Use the field named for the event's resource instead, such as `session_id` on a session event.

        ID of the resource named by the prefix of `type`.

    - `BetaWebhookVaultCredentialArchivedEventData object`

      - `type: "vault_credential.archived"`

      - `organization_id: string`

      - `vault_credential_id: string`

        ID of the vault credential that triggered the event.

      - `vault_id: string`

        ID of the vault that owns this credential.

      - `workspace_id: string`

      - `id: string`

        **Deprecated**: Use the field named for the event's resource instead, such as `session_id` on a session event.

        ID of the resource named by the prefix of `type`.

    - `BetaWebhookVaultCredentialDeletedEventData object`

      - `type: "vault_credential.deleted"`

      - `organization_id: string`

      - `vault_credential_id: string`

        ID of the vault credential that triggered the event.

      - `vault_id: string`

        ID of the vault that owns this credential.

      - `workspace_id: string`

      - `id: string`

        **Deprecated**: Use the field named for the event's resource instead, such as `session_id` on a session event.

        ID of the resource named by the prefix of `type`.

    - `BetaWebhookVaultCredentialRefreshFailedEventData object`

      - `type: "vault_credential.refresh_failed"`

      - `organization_id: string`

      - `vault_credential_id: string`

        ID of the vault credential that triggered the event.

      - `vault_id: string`

        ID of the vault that owns this credential.

      - `workspace_id: string`

      - `id: string`

        **Deprecated**: Use the field named for the event's resource instead, such as `session_id` on a session event.

        ID of the resource named by the prefix of `type`.

    - `BetaWebhookSessionUpdatedEventData object`

      - `type: "session.updated"`

      - `organization_id: string`

      - `session_id: string`

        ID of the session that triggered the event.

      - `workspace_id: string`

      - `id: string`

        **Deprecated**: Use the field named for the event's resource instead, such as `session_id` on a session event.

        ID of the resource named by the prefix of `type`.

    - `BetaWebhookAgentCreatedEventData object`

      - `type: "agent.created"`

      - `agent_id: string`

        ID of the agent that triggered the event.

      - `organization_id: string`

      - `workspace_id: string`

      - `id: string`

        **Deprecated**: Use the field named for the event's resource instead, such as `session_id` on a session event.

        ID of the resource named by the prefix of `type`.

    - `BetaWebhookAgentArchivedEventData object`

      - `type: "agent.archived"`

      - `agent_id: string`

        ID of the agent that triggered the event.

      - `organization_id: string`

      - `workspace_id: string`

      - `id: string`

        **Deprecated**: Use the field named for the event's resource instead, such as `session_id` on a session event.

        ID of the resource named by the prefix of `type`.

    - `BetaWebhookAgentDeletedEventData object`

      - `type: "agent.deleted"`

      - `agent_id: string`

        ID of the agent that triggered the event.

      - `organization_id: string`

      - `workspace_id: string`

      - `id: string`

        **Deprecated**: Use the field named for the event's resource instead, such as `session_id` on a session event.

        ID of the resource named by the prefix of `type`.

    - `BetaWebhookDeploymentPausedEventData object`

      - `type: "deployment.paused"`

      - `deployment_id: string`

        ID of the deployment that triggered the event.

      - `organization_id: string`

      - `workspace_id: string`

      - `id: string`

        **Deprecated**: Use the field named for the event's resource instead, such as `session_id` on a session event.

        ID of the resource named by the prefix of `type`.

    - `BetaWebhookDeploymentRunFailedEventData object`

      - `type: "deployment_run.failed"`

      - `deployment_run_id: string`

        ID of the deployment run that triggered the event.

      - `organization_id: string`

      - `workspace_id: string`

      - `id: string`

        **Deprecated**: Use the field named for the event's resource instead, such as `session_id` on a session event.

        ID of the resource named by the prefix of `type`.

    - `BetaWebhookDeploymentCreatedEventData object`

      - `type: "deployment.created"`

      - `deployment_id: string`

        ID of the deployment that triggered the event.

      - `organization_id: string`

      - `workspace_id: string`

      - `id: string`

        **Deprecated**: Use the field named for the event's resource instead, such as `session_id` on a session event.

        ID of the resource named by the prefix of `type`.

    - `BetaWebhookDeploymentUpdatedEventData object`

      - `type: "deployment.updated"`

      - `deployment_id: string`

        ID of the deployment that triggered the event.

      - `organization_id: string`

      - `workspace_id: string`

      - `id: string`

        **Deprecated**: Use the field named for the event's resource instead, such as `session_id` on a session event.

        ID of the resource named by the prefix of `type`.

    - `BetaWebhookDeploymentUnpausedEventData object`

      - `type: "deployment.unpaused"`

      - `deployment_id: string`

        ID of the deployment that triggered the event.

      - `organization_id: string`

      - `workspace_id: string`

      - `id: string`

        **Deprecated**: Use the field named for the event's resource instead, such as `session_id` on a session event.

        ID of the resource named by the prefix of `type`.

    - `BetaWebhookAgentUpdatedEventData object`

      - `type: "agent.updated"`

      - `agent_id: string`

        ID of the agent that triggered the event.

      - `organization_id: string`

      - `workspace_id: string`

      - `id: string`

        **Deprecated**: Use the field named for the event's resource instead, such as `session_id` on a session event.

        ID of the resource named by the prefix of `type`.

    - `BetaWebhookDeploymentArchivedEventData object`

      - `type: "deployment.archived"`

      - `deployment_id: string`

        ID of the deployment that triggered the event.

      - `organization_id: string`

      - `workspace_id: string`

      - `id: string`

        **Deprecated**: Use the field named for the event's resource instead, such as `session_id` on a session event.

        ID of the resource named by the prefix of `type`.

    - `BetaWebhookDeploymentRunStartedEventData object`

      - `type: "deployment_run.started"`

      - `deployment_run_id: string`

        ID of the deployment run that triggered the event.

      - `organization_id: string`

      - `workspace_id: string`

      - `id: string`

        **Deprecated**: Use the field named for the event's resource instead, such as `session_id` on a session event.

        ID of the resource named by the prefix of `type`.

    - `BetaWebhookDeploymentDeletedEventData object`

      - `type: "deployment.deleted"`

      - `deployment_id: string`

        ID of the deployment that triggered the event.

      - `organization_id: string`

      - `workspace_id: string`

      - `id: string`

        **Deprecated**: Use the field named for the event's resource instead, such as `session_id` on a session event.

        ID of the resource named by the prefix of `type`.

    - `BetaWebhookDeploymentRunSucceededEventData object`

      - `type: "deployment_run.succeeded"`

      - `deployment_run_id: string`

        ID of the deployment run that triggered the event.

      - `organization_id: string`

      - `workspace_id: string`

      - `id: string`

        **Deprecated**: Use the field named for the event's resource instead, such as `session_id` on a session event.

        ID of the resource named by the prefix of `type`.

    - `BetaWebhookEnvironmentCreatedEventData object`

      - `type: "environment.created"`

      - `environment_id: string`

        ID of the environment that triggered the event.

      - `organization_id: string`

      - `workspace_id: string`

      - `id: string`

        **Deprecated**: Use the field named for the event's resource instead, such as `session_id` on a session event.

        ID of the resource named by the prefix of `type`.

    - `BetaWebhookEnvironmentUpdatedEventData object`

      - `type: "environment.updated"`

      - `environment_id: string`

        ID of the environment that triggered the event.

      - `organization_id: string`

      - `workspace_id: string`

      - `id: string`

        **Deprecated**: Use the field named for the event's resource instead, such as `session_id` on a session event.

        ID of the resource named by the prefix of `type`.

    - `BetaWebhookEnvironmentArchivedEventData object`

      - `type: "environment.archived"`

      - `environment_id: string`

        ID of the environment that triggered the event.

      - `organization_id: string`

      - `workspace_id: string`

      - `id: string`

        **Deprecated**: Use the field named for the event's resource instead, such as `session_id` on a session event.

        ID of the resource named by the prefix of `type`.

    - `BetaWebhookEnvironmentDeletedEventData object`

      - `type: "environment.deleted"`

      - `environment_id: string`

        ID of the environment that triggered the event.

      - `organization_id: string`

      - `workspace_id: string`

      - `id: string`

        **Deprecated**: Use the field named for the event's resource instead, such as `session_id` on a session event.

        ID of the resource named by the prefix of `type`.

    - `BetaWebhookMemoryStoreCreatedEventData object`

      - `type: "memory_store.created"`

      - `memory_store_id: string`

        ID of the memory store that triggered the event.

      - `organization_id: string`

      - `workspace_id: string`

      - `id: string`

        **Deprecated**: Use the field named for the event's resource instead, such as `session_id` on a session event.

        ID of the resource named by the prefix of `type`.

    - `BetaWebhookMemoryStoreArchivedEventData object`

      - `type: "memory_store.archived"`

      - `memory_store_id: string`

        ID of the memory store that triggered the event.

      - `organization_id: string`

      - `workspace_id: string`

      - `id: string`

        **Deprecated**: Use the field named for the event's resource instead, such as `session_id` on a session event.

        ID of the resource named by the prefix of `type`.

    - `BetaWebhookMemoryStoreDeletedEventData object`

      - `type: "memory_store.deleted"`

      - `memory_store_id: string`

        ID of the memory store that triggered the event.

      - `organization_id: string`

      - `workspace_id: string`

      - `id: string`

        **Deprecated**: Use the field named for the event's resource instead, such as `session_id` on a session event.

        ID of the resource named by the prefix of `type`.

    - `BetaWebhookSessionBudgetReachedEventData object`

      - `type: "session.budget_reached"`

      - `organization_id: string`

      - `session_id: string`

        ID of the session that triggered the event.

      - `workspace_id: string`

      - `id: string`

        **Deprecated**: Use the field named for the event's resource instead, such as `session_id` on a session event.

        ID of the resource named by the prefix of `type`.

    - `BetaWebhookUserProfileEnforcementActionOpenedEventData object`

      - `type: "user_profile.enforcement_action_opened"`

      - `enforcement_action_id: string`

        ID (`enac_...`) of the enforcement action that was opened.

      - `organization_id: string`

      - `user_profile_id: string`

        ID of the user profile that the enforcement action applies to.

      - `id: string`

        **Deprecated**: Use the field named for the event's resource instead, such as `session_id` on a session event.

        ID of the resource named by the prefix of `type`.

    - `BetaWebhookUserProfileEnforcementActionResolvedEventData object`

      - `type: "user_profile.enforcement_action_resolved"`

      - `enforcement_action_id: string`

        ID (`enac_...`) of the enforcement action that was resolved.

      - `organization_id: string`

      - `user_profile_id: string`

        ID of the user profile that the enforcement action applies to.

      - `id: string`

        **Deprecated**: Use the field named for the event's resource instead, such as `session_id` on a session event.

        ID of the resource named by the prefix of `type`.

    - `BetaWebhookUserProfileProgramStatusUpdatedEventData object`

      - `type: "user_profile.program_status_updated"`

      - `organization_id: string`

      - `user_profile_id: string`

        ID of the user profile that triggered the event.

      - `id: string`

        **Deprecated**: Use the field named for the event's resource instead, such as `session_id` on a session event.

        ID of the resource named by the prefix of `type`.

    - `BetaWebhookExternalKeyFailedEventData object`

      - `type: "external_key.failed"`

      - `external_key_id: string`

        ID (`ekey_...`) of the external key that stopped working.

      - `organization_id: string`

      - `id: string`

        **Deprecated**: Use the field named for the event's resource instead, such as `session_id` on a session event.

        ID of the resource named by the prefix of `type`.

    - `BetaWebhookExternalKeyRecoveredEventData object`

      - `type: "external_key.recovered"`

      - `external_key_id: string`

        ID (`ekey_...`) of the external key that is working again.

      - `organization_id: string`

      - `id: string`

        **Deprecated**: Use the field named for the event's resource instead, such as `session_id` on a session event.

        ID of the resource named by the prefix of `type`.

    - `BetaWebhookExternalStorageFailedEventData object`

      - `type: "external_storage.failed"`

      - `external_storage_id: string`

        ID (`estrg_...`) of the External Storage whose bucket failed Anthropic's check.

      - `organization_id: string`

      - `id: string`

        **Deprecated**: Use the field named for the event's resource instead, such as `session_id` on a session event.

        ID of the resource named by the prefix of `type`.

    - `BetaWebhookExternalStorageRecoveredEventData object`

      - `type: "external_storage.recovered"`

      - `external_storage_id: string`

        ID (`estrg_...`) of the External Storage whose bucket passes Anthropic's check again.

      - `organization_id: string`

      - `id: string`

        **Deprecated**: Use the field named for the event's resource instead, such as `session_id` on a session event.

        ID of the resource named by the prefix of `type`.
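
Each variant carries a distinct literal `type`, so a receiver can route on that field alone. The following is a minimal sketch, assuming the request has already been verified and the event data object decoded into a dictionary. The handler names, the `dispatch` helper, and the ID values are hypothetical; only the `type` values and field names come from this reference.

```python
from typing import Callable

# Every field in the event data variants is a string.
EventData = dict[str, str]


def on_session_idled(data: EventData) -> str:
    # Hypothetical handler for "session.idled".
    return f"session {data['session_id']} idled"


def on_external_key_failed(data: EventData) -> str:
    # Hypothetical handler for "external_key.failed".
    return f"external key {data['external_key_id']} failed"


HANDLERS: dict[str, Callable[[EventData], str]] = {
    "session.idled": on_session_idled,
    "external_key.failed": on_external_key_failed,
}


def dispatch(data: EventData) -> str:
    """Hypothetical router: run the handler registered for data["type"]."""
    handler = HANDLERS.get(data["type"])
    if handler is None:
        # Skip event types that have no registered handler.
        return f"ignored {data['type']}"
    return handler(data)


# Placeholder ID values, for illustration only.
result = dispatch({
    "type": "session.idled",
    "organization_id": "org-placeholder",
    "session_id": "session-placeholder",
    "workspace_id": "workspace-placeholder",
})
print(result)
```

Ignoring unregistered types instead of raising keeps the receiver working when it gets an event it does not handle.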

### Beta Webhook Event Data

- `BetaWebhookEventData = BetaWebhookSessionCreatedEventData or BetaWebhookSessionPendingEventData or BetaWebhookSessionRunningEventData or 48 more`

  - `BetaWebhookSessionCreatedEventData object`

    - `type: "session.created"`

    - `organization_id: string`

    - `session_id: string`

      ID of the session that triggered the event.

    - `workspace_id: string`

    - `id: string`

      **Deprecated**: Use the field named for the event's resource instead, such as `session_id` on a session event.

      ID of the resource named by the prefix of `type`.

  - `BetaWebhookSessionPendingEventData object`

    - `type: "session.pending"`

    - `organization_id: string`

    - `session_id: string`

      ID of the session that triggered the event.

    - `workspace_id: string`

    - `id: string`

      **Deprecated**: Use the field named for the event's resource instead, such as `session_id` on a session event.

      ID of the resource named by the prefix of `type`.

  - `BetaWebhookSessionRunningEventData object`

    - `type: "session.running"`

    - `organization_id: string`

    - `session_id: string`

      ID of the session that triggered the event.

    - `workspace_id: string`

    - `id: string`

      **Deprecated**: Use the field named for the event's resource instead, such as `session_id` on a session event.

      ID of the resource named by the prefix of `type`.

  - `BetaWebhookSessionIdledEventData object`

    - `type: "session.idled"`

    - `organization_id: string`

    - `session_id: string`

      ID of the session that triggered the event.

    - `workspace_id: string`

    - `id: string`

      **Deprecated**: Use the field named for the event's resource instead, such as `session_id` on a session event.

      ID of the resource named by the prefix of `type`.

  - `BetaWebhookSessionRequiresActionEventData object`

    - `type: "session.requires_action"`

    - `organization_id: string`

    - `session_id: string`

      ID of the session that triggered the event.

    - `workspace_id: string`

    - `id: string`

      **Deprecated**: Use the field named for the event's resource instead, such as `session_id` on a session event.

      ID of the resource named by the prefix of `type`.

  - `BetaWebhookSessionArchivedEventData object`

    - `type: "session.archived"`

    - `organization_id: string`

    - `session_id: string`

      ID of the session that triggered the event.

    - `workspace_id: string`

    - `id: string`

      **Deprecated**: Use the field named for the event's resource instead, such as `session_id` on a session event.

      ID of the resource named by the prefix of `type`.

  - `BetaWebhookSessionDeletedEventData object`

    - `type: "session.deleted"`

    - `organization_id: string`

    - `session_id: string`

      ID of the session that triggered the event.

    - `workspace_id: string`

    - `id: string`

      **Deprecated**: Use the field named for the event's resource instead, such as `session_id` on a session event.

      ID of the resource named by the prefix of `type`.

  - `BetaWebhookSessionStatusRescheduledEventData object`

    - `type: "session.status_rescheduled"`

    - `organization_id: string`

    - `session_id: string`

      ID of the session that triggered the event.

    - `workspace_id: string`

    - `id: string`

      **Deprecated**: Use the field named for the event's resource instead, such as `session_id` on a session event.

      ID of the resource named by the prefix of `type`.

  - `BetaWebhookSessionStatusRunStartedEventData object`

    - `type: "session.status_run_started"`

    - `organization_id: string`

    - `session_id: string`

      ID of the session that triggered the event.

    - `workspace_id: string`

    - `id: string`

      **Deprecated**: Use the field named for the event's resource instead, such as `session_id` on a session event.

      ID of the resource named by the prefix of `type`.

  - `BetaWebhookSessionStatusIdledEventData object`

    - `type: "session.status_idled"`

    - `organization_id: string`

    - `session_id: string`

      ID of the session that triggered the event.

    - `workspace_id: string`

    - `id: string`

      **Deprecated**: Use the field named for the event's resource instead, such as `session_id` on a session event.

      ID of the resource named by the prefix of `type`.

  - `BetaWebhookSessionStatusTerminatedEventData object`

    - `type: "session.status_terminated"`

    - `organization_id: string`

    - `session_id: string`

      ID of the session that triggered the event.

    - `workspace_id: string`

    - `id: string`

      **Deprecated**: Use the field named for the event's resource instead, such as `session_id` on a session event.

      ID of the resource named by the prefix of `type`.

  - `BetaWebhookSessionThreadCreatedEventData object`

    - `type: "session.thread_created"`

    - `organization_id: string`

    - `session_id: string`

      ID of the session that triggered the event.

    - `session_thread_id: string`

      ID of the session thread this event refers to.

    - `workspace_id: string`

    - `id: string`

      **Deprecated**: Use the field named for the event's resource instead, such as `session_id` on a session event.

      ID of the resource named by the prefix of `type`.

  - `BetaWebhookSessionThreadIdledEventData object`

    - `type: "session.thread_idled"`

    - `organization_id: string`

    - `session_id: string`

      ID of the session that triggered the event.

    - `session_thread_id: string`

      ID of the session thread this event refers to.

    - `workspace_id: string`

    - `id: string`

      **Deprecated**: Use the field named for the event's resource instead, such as `session_id` on a session event.

      ID of the resource named by the prefix of `type`.

  - `BetaWebhookSessionThreadTerminatedEventData object`

    - `type: "session.thread_terminated"`

    - `organization_id: string`

    - `session_id: string`

      ID of the session that triggered the event.

    - `session_thread_id: string`

      ID of the session thread this event refers to.

    - `workspace_id: string`

    - `id: string`

      **Deprecated**: Use the field named for the event's resource instead, such as `session_id` on a session event.

      ID of the resource named by the prefix of `type`.

  - `BetaWebhookSessionOutcomeEvaluationEndedEventData object`

    - `type: "session.outcome_evaluation_ended"`

    - `organization_id: string`

    - `session_id: string`

      ID of the session that triggered the event.

    - `workspace_id: string`

    - `id: string`

      **Deprecated**: Use the field named for the event's resource instead, such as `session_id` on a session event.

      ID of the resource named by the prefix of `type`.

  - `BetaWebhookVaultCreatedEventData object`

    - `type: "vault.created"`

    - `organization_id: string`

    - `vault_id: string`

      ID of the vault that triggered the event.

    - `workspace_id: string`

    - `id: string`

      **Deprecated**: Use the field named for the event's resource instead, such as `session_id` on a session event.

      ID of the resource named by the prefix of `type`.

  - `BetaWebhookVaultArchivedEventData object`

    - `type: "vault.archived"`

    - `organization_id: string`

    - `vault_id: string`

      ID of the vault that triggered the event.

    - `workspace_id: string`

    - `id: string`

      **Deprecated**: Use the field named for the event's resource instead, such as `session_id` on a session event.

      ID of the resource named by the prefix of `type`.

  - `BetaWebhookVaultDeletedEventData object`

    - `type: "vault.deleted"`

    - `organization_id: string`

    - `vault_id: string`

      ID of the vault that triggered the event.

    - `workspace_id: string`

    - `id: string`

      **Deprecated**: Use the field named for the event's resource instead, such as `session_id` on a session event.

      ID of the resource named by the prefix of `type`.

  - `BetaWebhookVaultCredentialCreatedEventData object`

    - `type: "vault_credential.created"`

    - `organization_id: string`

    - `vault_credential_id: string`

      ID of the vault credential that triggered the event.

    - `vault_id: string`

      ID of the vault that owns this credential.

    - `workspace_id: string`

    - `id: string`

      **Deprecated**: Use the field named for the event's resource instead, such as `session_id` on a session event.

      ID of the resource named by the prefix of `type`.

  - `BetaWebhookVaultCredentialArchivedEventData object`

    - `type: "vault_credential.archived"`

    - `organization_id: string`

    - `vault_credential_id: string`

      ID of the vault credential that triggered the event.

    - `vault_id: string`

      ID of the vault that owns this credential.

    - `workspace_id: string`

    - `id: string`

      **Deprecated**: Use the field named for the event's resource instead, such as `session_id` on a session event.

      ID of the resource named by the prefix of `type`.

  - `BetaWebhookVaultCredentialDeletedEventData object`

    - `type: "vault_credential.deleted"`

    - `organization_id: string`

    - `vault_credential_id: string`

      ID of the vault credential that triggered the event.

    - `vault_id: string`

      ID of the vault that owns this credential.

    - `workspace_id: string`

    - `id: string`

      **Deprecated**: Use the field named for the event's resource instead, such as `session_id` on a session event.

      ID of the resource named by the prefix of `type`.

  - `BetaWebhookVaultCredentialRefreshFailedEventData object`

    - `type: "vault_credential.refresh_failed"`

    - `organization_id: string`

    - `vault_credential_id: string`

      ID of the vault credential that triggered the event.

    - `vault_id: string`

      ID of the vault that owns this credential.

    - `workspace_id: string`

    - `id: string`

      **Deprecated**: Use the field named for the event's resource instead, such as `session_id` on a session event.

      ID of the resource named by the prefix of `type`.

  - `BetaWebhookSessionUpdatedEventData object`

    - `type: "session.updated"`

    - `organization_id: string`

    - `session_id: string`

      ID of the session that triggered the event.

    - `workspace_id: string`

    - `id: string`

      **Deprecated**: Use the field named for the event's resource instead, such as `session_id` on a session event.

      ID of the resource named by the prefix of `type`.

  - `BetaWebhookAgentCreatedEventData object`

    - `type: "agent.created"`

    - `agent_id: string`

      ID of the agent that triggered the event.

    - `organization_id: string`

    - `workspace_id: string`

    - `id: string`

      **Deprecated**: Use the field named for the event's resource instead, such as `session_id` on a session event.

      ID of the resource named by the prefix of `type`.

  - `BetaWebhookAgentArchivedEventData object`

    - `type: "agent.archived"`

    - `agent_id: string`

      ID of the agent that triggered the event.

    - `organization_id: string`

    - `workspace_id: string`

    - `id: string`

      **Deprecated**: Use the field named for the event's resource instead, such as `session_id` on a session event.

      ID of the resource named by the prefix of `type`.

  - `BetaWebhookAgentDeletedEventData object`

    - `type: "agent.deleted"`

    - `agent_id: string`

      ID of the agent that triggered the event.

    - `organization_id: string`

    - `workspace_id: string`

    - `id: string`

      **Deprecated**: Use the field named for the event's resource instead, such as `session_id` on a session event.

      ID of the resource named by the prefix of `type`.

  - `BetaWebhookDeploymentPausedEventData object`

    - `type: "deployment.paused"`

    - `deployment_id: string`

      ID of the deployment that triggered the event.

    - `organization_id: string`

    - `workspace_id: string`

    - `id: string`

      **Deprecated**: Use the field named for the event's resource instead, such as `session_id` on a session event.

      ID of the resource named by the prefix of `type`.

  - `BetaWebhookDeploymentRunFailedEventData object`

    - `type: "deployment_run.failed"`

    - `deployment_run_id: string`

      ID of the deployment run that triggered the event.

    - `organization_id: string`

    - `workspace_id: string`

    - `id: string`

      **Deprecated**: Use the field named for the event's resource instead, such as `session_id` on a session event.

      ID of the resource named by the prefix of `type`.

  - `BetaWebhookDeploymentCreatedEventData object`

    - `type: "deployment.created"`

    - `deployment_id: string`

      ID of the deployment that triggered the event.

    - `organization_id: string`

    - `workspace_id: string`

    - `id: string`

      **Deprecated**: Use the field named for the event's resource instead, such as `session_id` on a session event.

      ID of the resource named by the prefix of `type`.

  - `BetaWebhookDeploymentUpdatedEventData object`

    - `type: "deployment.updated"`

    - `deployment_id: string`

      ID of the deployment that triggered the event.

    - `organization_id: string`

    - `workspace_id: string`

    - `id: string`

      **Deprecated**: Use the field named for the event's resource instead, such as `session_id` on a session event.

      ID of the resource named by the prefix of `type`.

  - `BetaWebhookDeploymentUnpausedEventData object`

    - `type: "deployment.unpaused"`

    - `deployment_id: string`

      ID of the deployment that triggered the event.

    - `organization_id: string`

    - `workspace_id: string`

    - `id: string`

      **Deprecated**: Use the field named for the event's resource instead, such as `session_id` on a session event.

      ID of the resource named by the prefix of `type`.

  - `BetaWebhookAgentUpdatedEventData object`

    - `type: "agent.updated"`

    - `agent_id: string`

      ID of the agent that triggered the event.

    - `organization_id: string`

    - `workspace_id: string`

    - `id: string`

      **Deprecated**: Use the field named for the event's resource instead, such as `session_id` on a session event.

      ID of the resource named by the prefix of `type`.

  - `BetaWebhookDeploymentArchivedEventData object`

    - `type: "deployment.archived"`

    - `deployment_id: string`

      ID of the deployment that triggered the event.

    - `organization_id: string`

    - `workspace_id: string`

    - `id: string`

      **Deprecated**: Use the field named for the event's resource instead, such as `session_id` on a session event.

      ID of the resource named by the prefix of `type`.

  - `BetaWebhookDeploymentRunStartedEventData object`

    - `type: "deployment_run.started"`

    - `deployment_run_id: string`

      ID of the deployment run that triggered the event.

    - `organization_id: string`

    - `workspace_id: string`

    - `id: string`

      **Deprecated**: Use the field named for the event's resource instead, such as `session_id` on a session event.

      ID of the resource named by the prefix of `type`.

  - `BetaWebhookDeploymentDeletedEventData object`

    - `type: "deployment.deleted"`

    - `deployment_id: string`

      ID of the deployment that triggered the event.

    - `organization_id: string`

    - `workspace_id: string`

    - `id: string`

      **Deprecated**: Use the field named for the event's resource instead, such as `session_id` on a session event.

      ID of the resource named by the prefix of `type`.

  - `BetaWebhookDeploymentRunSucceededEventData object`

    - `type: "deployment_run.succeeded"`

    - `deployment_run_id: string`

      ID of the deployment run that triggered the event.

    - `organization_id: string`

    - `workspace_id: string`

    - `id: string`

      **Deprecated**: Use the field named for the event's resource instead, such as `session_id` on a session event.

      ID of the resource named by the prefix of `type`.

  - `BetaWebhookEnvironmentCreatedEventData object`

    - `type: "environment.created"`

    - `environment_id: string`

      ID of the environment that triggered the event.

    - `organization_id: string`

    - `workspace_id: string`

    - `id: string`

      **Deprecated**: Use the field named for the event's resource instead, such as `session_id` on a session event.

      ID of the resource named by the prefix of `type`.

  - `BetaWebhookEnvironmentUpdatedEventData object`

    - `type: "environment.updated"`

    - `environment_id: string`

      ID of the environment that triggered the event.

    - `organization_id: string`

    - `workspace_id: string`

    - `id: string`

      **Deprecated**: Use the field named for the event's resource instead, such as `session_id` on a session event.

      ID of the resource named by the prefix of `type`.

  - `BetaWebhookEnvironmentArchivedEventData object`

    - `type: "environment.archived"`

    - `environment_id: string`

      ID of the environment that triggered the event.

    - `organization_id: string`

    - `workspace_id: string`

    - `id: string`

      **Deprecated**: Use the field named for the event's resource instead, such as `session_id` on a session event.

      ID of the resource named by the prefix of `type`.

  - `BetaWebhookEnvironmentDeletedEventData object`

    - `type: "environment.deleted"`

    - `environment_id: string`

      ID of the environment that triggered the event.

    - `organization_id: string`

    - `workspace_id: string`

    - `id: string`

      **Deprecated**: Use the field named for the event's resource instead, such as `session_id` on a session event.

      ID of the resource named by the prefix of `type`.

  - `BetaWebhookMemoryStoreCreatedEventData object`

    - `type: "memory_store.created"`

    - `memory_store_id: string`

      ID of the memory store that triggered the event.

    - `organization_id: string`

    - `workspace_id: string`

    - `id: string`

      **Deprecated**: Use the field named for the event's resource instead, such as `session_id` on a session event.

      ID of the resource named by the prefix of `type`.

  - `BetaWebhookMemoryStoreArchivedEventData object`

    - `type: "memory_store.archived"`

    - `memory_store_id: string`

      ID of the memory store that triggered the event.

    - `organization_id: string`

    - `workspace_id: string`

    - `id: string`

      **Deprecated**: Use the field named for the event's resource instead, such as `session_id` on a session event.

      ID of the resource named by the prefix of `type`.

  - `BetaWebhookMemoryStoreDeletedEventData object`

    - `type: "memory_store.deleted"`

    - `memory_store_id: string`

      ID of the memory store that triggered the event.

    - `organization_id: string`

    - `workspace_id: string`

    - `id: string`

      **Deprecated**: Use the field named for the event's resource instead, such as `session_id` on a session event.

      ID of the resource named by the prefix of `type`.

  - `BetaWebhookSessionBudgetReachedEventData object`

    - `type: "session.budget_reached"`

    - `organization_id: string`

    - `session_id: string`

      ID of the session that triggered the event.

    - `workspace_id: string`

    - `id: string`

      **Deprecated**: Use the field named for the event's resource instead, such as `session_id` on a session event.

      ID of the resource named by the prefix of `type`.

  - `BetaWebhookUserProfileEnforcementActionOpenedEventData object`

    - `type: "user_profile.enforcement_action_opened"`

    - `enforcement_action_id: string`

      ID (`enac_...`) of the enforcement action that was opened.

    - `organization_id: string`

    - `user_profile_id: string`

      ID of the user profile that the enforcement action applies to.

    - `id: string`

      **Deprecated**: Use the field named for the event's resource instead, such as `session_id` on a session event.

      ID of the resource named by the prefix of `type`.

  - `BetaWebhookUserProfileEnforcementActionResolvedEventData object`

    - `type: "user_profile.enforcement_action_resolved"`

    - `enforcement_action_id: string`

      ID (`enac_...`) of the enforcement action that was resolved.

    - `organization_id: string`

    - `user_profile_id: string`

      ID of the user profile that the enforcement action applies to.

    - `id: string`

      **Deprecated**: Use the field named for the event's resource instead, such as `session_id` on a session event.

      ID of the resource named by the prefix of `type`.

  - `BetaWebhookUserProfileProgramStatusUpdatedEventData object`

    - `type: "user_profile.program_status_updated"`

    - `organization_id: string`

    - `user_profile_id: string`

      ID of the user profile that triggered the event.

    - `id: string`

      **Deprecated**: Use the field named for the event's resource instead, such as `session_id` on a session event.

      ID of the resource named by the prefix of `type`.

  - `BetaWebhookExternalKeyFailedEventData object`

    - `type: "external_key.failed"`

    - `external_key_id: string`

      ID (`ekey_...`) of the external key that stopped working.

    - `organization_id: string`

    - `id: string`

      **Deprecated**: Use the field named for the event's resource instead, such as `session_id` on a session event.

      ID of the resource named by the prefix of `type`.

  - `BetaWebhookExternalKeyRecoveredEventData object`

    - `type: "external_key.recovered"`

    - `external_key_id: string`

      ID (`ekey_...`) of the external key that is working again.

    - `organization_id: string`

    - `id: string`

      **Deprecated**: Use the field named for the event's resource instead, such as `session_id` on a session event.

      ID of the resource named by the prefix of `type`.

  - `BetaWebhookExternalStorageFailedEventData object`

    - `type: "external_storage.failed"`

    - `external_storage_id: string`

      ID (`estrg_...`) of the External Storage whose bucket failed Anthropic's check.

    - `organization_id: string`

    - `id: string`

      **Deprecated**: Use the field named for the event's resource instead, such as `session_id` on a session event.

      ID of the resource named by the prefix of `type`.

  - `BetaWebhookExternalStorageRecoveredEventData object`

    - `type: "external_storage.recovered"`

    - `external_storage_id: string`

      ID (`estrg_...`) of the External Storage whose bucket passes Anthropic's check again.

    - `organization_id: string`

    - `id: string`

      **Deprecated**: Use the field named for the event's resource instead, such as `session_id` on a session event.

      ID of the resource named by the prefix of `type`.
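
In every variant listed above, the field that replaces the deprecated `id` is the prefix of `type` followed by `_id` (for example, `vault_credential_id` for `vault_credential.refresh_failed`). The sketch below uses that pattern to read the resource ID without touching `id`. `resource_ref` and the ID values are hypothetical.

```python
def resource_ref(data: dict[str, str]) -> tuple[str, str]:
    """Hypothetical helper: return (resource name, resource ID)."""
    # The resource name is the part of `type` before the first dot.
    resource, _, _ = data["type"].partition(".")
    # In the variants listed above, the ID field is named "<resource>_id".
    return resource, data[f"{resource}_id"]


# Placeholder ID values, for illustration only.
ref = resource_ref({
    "type": "vault_credential.refresh_failed",
    "organization_id": "org-placeholder",
    "vault_credential_id": "credential-placeholder",
    "vault_id": "vault-placeholder",
    "workspace_id": "workspace-placeholder",
})
print(ref)  # ('vault_credential', 'credential-placeholder')
```

Secondary IDs such as `vault_id` on credential events, `session_thread_id`, and `enforcement_action_id` are not returned by this helper and must be read by name.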

### Beta Webhook External Key Failed Event Data

- `BetaWebhookExternalKeyFailedEventData object`

  - `type: "external_key.failed"`

  - `external_key_id: string`

    ID (`ekey_...`) of the external key that stopped working.

  - `organization_id: string`

  - `id: string`

    **Deprecated**: Use the field named for the event's resource instead, such as `session_id` on a session event.

    ID of the resource named by the prefix of `type`.
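
This type lists `organization_id` but no `workspace_id`, as do the other `external_key`, `external_storage`, and `user_profile` types. Code shared across event types should therefore treat `workspace_id` as optional. A minimal sketch follows; `routing_key`, its output format, and the ID values are hypothetical.

```python
def routing_key(data: dict[str, str]) -> str:
    """Hypothetical helper: build a key for the scope an event belongs to."""
    organization_id = data["organization_id"]  # Listed on every variant.
    workspace_id = data.get("workspace_id")  # Not listed on some variants.
    if workspace_id is None:
        return organization_id
    return f"{organization_id}/{workspace_id}"


# Placeholder ID values, for illustration only.
key = routing_key({
    "type": "external_key.failed",
    "external_key_id": "ekey_placeholder",
    "organization_id": "org-placeholder",
})
print(key)  # org-placeholder
```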

### Beta Webhook External Key Recovered Event Data

- `BetaWebhookExternalKeyRecoveredEventData object`

  - `type: "external_key.recovered"`

  - `external_key_id: string`

    ID (`ekey_...`) of the external key that is working again.

  - `organization_id: string`

  - `id: string`

    **Deprecated**: Use the field named for the event's resource instead, such as `session_id` on a session event.

    ID of the resource named by the prefix of `type`.

### Beta Webhook External Storage Failed Event Data

- `BetaWebhookExternalStorageFailedEventData object`

  - `type: "external_storage.failed"`

  - `external_storage_id: string`

    ID (`estrg_...`) of the External Storage whose bucket failed Anthropic's check.

  - `organization_id: string`

  - `id: string`

    **Deprecated**: Use the field named for the event's resource instead, such as `session_id` on a session event.

    ID of the resource named by the prefix of `type`.

### Beta Webhook External Storage Recovered Event Data

- `BetaWebhookExternalStorageRecoveredEventData object`

  - `type: "external_storage.recovered"`

  - `external_storage_id: string`

    ID (`estrg_...`) of the External Storage whose bucket passes Anthropic's check again.

  - `organization_id: string`

  - `id: string`

    **Deprecated**: Use the field named for the event's resource instead, such as `session_id` on a session event.

    ID of the resource named by the prefix of `type`.
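
External keys and External Storage each report health through a `failed`/`recovered` pair, so a receiver can track which resources are currently failing. This is a minimal sketch that assumes events are processed in the order they occurred, which this reference does not state. `HealthTracker` and the ID values are hypothetical.

```python
ID_FIELDS = {
    "external_key": "external_key_id",
    "external_storage": "external_storage_id",
}


class HealthTracker:
    """Hypothetical in-memory set of resources last reported as failed."""

    def __init__(self) -> None:
        self.failing: set[str] = set()

    def apply(self, data: dict[str, str]) -> None:
        resource, _, action = data["type"].partition(".")
        id_field = ID_FIELDS.get(resource)
        if id_field is None:
            return  # Not an external key or External Storage event.
        # Assumption: events are applied in the order they occurred.
        if action == "failed":
            self.failing.add(data[id_field])
        elif action == "recovered":
            # discard() does nothing if the failure was never recorded.
            self.failing.discard(data[id_field])


# Placeholder IDs; organization_id is omitted because it is not used here.
tracker = HealthTracker()
tracker.apply({"type": "external_key.failed", "external_key_id": "ekey_a"})
tracker.apply({"type": "external_storage.failed", "external_storage_id": "estrg_b"})
tracker.apply({"type": "external_key.recovered", "external_key_id": "ekey_a"})
print(tracker.failing)  # {'estrg_b'}
```

Because the state is a set, applying the same event twice in a row leaves it unchanged.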

### Beta Webhook Memory Store Archived Event Data

- `BetaWebhookMemoryStoreArchivedEventData object`

  - `type: "memory_store.archived"`

  - `memory_store_id: string`

    ID of the memory store that triggered the event.

  - `organization_id: string`

  - `workspace_id: string`

  - `id: string`

    **Deprecated**: Use the field named for the event's resource instead, such as `session_id` on a session event.

    ID of the resource named by the prefix of `type`.

### Beta Webhook Memory Store Created Event Data

- `BetaWebhookMemoryStoreCreatedEventData object`

  - `type: "memory_store.created"`

  - `memory_store_id: string`

    ID of the memory store that triggered the event.

  - `organization_id: string`

  - `workspace_id: string`

  - `id: string`

    **Deprecated**: Use the field named for the event's resource instead, such as `session_id` on a session event.

    ID of the resource named by the prefix of `type`.

### Beta Webhook Memory Store Deleted Event Data

- `BetaWebhookMemoryStoreDeletedEventData object`

  - `type: "memory_store.deleted"`

  - `memory_store_id: string`

    ID of the memory store that triggered the event.

  - `organization_id: string`

  - `workspace_id: string`

  - `id: string`

    **Deprecated**: Use the field named for the event's resource instead, such as `session_id` on a session event.

    ID of the resource named by the prefix of `type`.
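
The three memory store events can keep a local index of stores up to date. The sketch below assumes events are applied in the order they occurred; the `"active"` and `"archived"` labels, `apply_memory_store_event`, and the ID values are hypothetical rather than part of the API.

```python
def apply_memory_store_event(index: dict[str, str], data: dict[str, str]) -> None:
    """Hypothetical helper: update a memory_store_id -> state index in place."""
    # Assumption: events are applied in the order they occurred.
    event_type = data["type"]
    if event_type == "memory_store.created":
        index[data["memory_store_id"]] = "active"  # Hypothetical local label.
    elif event_type == "memory_store.archived":
        index[data["memory_store_id"]] = "archived"  # Hypothetical local label.
    elif event_type == "memory_store.deleted":
        # The default avoids a KeyError for a store that was never indexed.
        index.pop(data["memory_store_id"], None)


# Placeholder IDs; unused fields are omitted.
stores: dict[str, str] = {}
for event in [
    {"type": "memory_store.created", "memory_store_id": "store-a"},
    {"type": "memory_store.created", "memory_store_id": "store-b"},
    {"type": "memory_store.archived", "memory_store_id": "store-a"},
    {"type": "memory_store.deleted", "memory_store_id": "store-b"},
]:
    apply_memory_store_event(stores, event)

print(stores)  # {'store-a': 'archived'}
```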

### Beta Webhook Session Archived Event Data

- `BetaWebhookSessionArchivedEventData object`

  - `type: "session.archived"`

  - `organization_id: string`

  - `session_id: string`

    ID of the session that triggered the event.

  - `workspace_id: string`

  - `id: string`

    **Deprecated**: Use the field named for the event's resource instead, such as `session_id` on a session event.

    ID of the resource named by the prefix of `type`.

### Beta Webhook Session Budget Reached Event Data

- `BetaWebhookSessionBudgetReachedEventData object`

  - `type: "session.budget_reached"`

  - `organization_id: string`

  - `session_id: string`

    ID of the session that triggered the event.

  - `workspace_id: string`

  - `id: string`

    **Deprecated**: Use the field named for the event's resource instead, such as `session_id` on a session event.

    ID of the resource named by the prefix of `type`.

### Beta Webhook Session Created Event Data

- `BetaWebhookSessionCreatedEventData object`

  - `type: "session.created"`

  - `organization_id: string`

  - `session_id: string`

    ID of the session that triggered the event.

  - `workspace_id: string`

  - `id: string`

    **Deprecated**: Use the field named for the event's resource instead, such as `session_id` on a session event.

    ID of the resource named by the prefix of `type`.
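
To work with typed values instead of raw JSON, a receiver can validate this shape on arrival. The following minimal sketch assumes the input is the JSON text of the event data object on its own. `SessionCreated`, `parse_session_created`, and the ID values are hypothetical, and the deprecated `id` field is deliberately not read.

```python
import json
from dataclasses import dataclass, fields


@dataclass(frozen=True)
class SessionCreated:
    """Hypothetical local model of the non-deprecated ID fields."""

    organization_id: str
    session_id: str
    workspace_id: str


def parse_session_created(raw: str) -> SessionCreated:
    # Assumption: `raw` holds only the event data object.
    data = json.loads(raw)
    if data.get("type") != "session.created":
        raise ValueError(f"unexpected type: {data.get('type')!r}")
    values = {}
    for field in fields(SessionCreated):
        value = data.get(field.name)
        if not isinstance(value, str):
            raise ValueError(f"{field.name} must be a string")
        values[field.name] = value
    # Fields not declared on the dataclass, including `id`, are dropped.
    return SessionCreated(**values)


# Placeholder ID values, for illustration only.
event = parse_session_created(json.dumps({
    "type": "session.created",
    "organization_id": "org-placeholder",
    "session_id": "session-placeholder",
    "workspace_id": "workspace-placeholder",
    "id": "session-placeholder",
}))
print(event.session_id)  # session-placeholder
```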

### Beta Webhook Session Deleted Event Data

- `BetaWebhookSessionDeletedEventData object`

  - `type: "session.deleted"`

  - `organization_id: string`

  - `session_id: string`

    ID of the session that triggered the event.

  - `workspace_id: string`

  - `id: string`

    **Deprecated**: Use the field named for the event's resource instead, such as `session_id` on a session event.

    ID of the resource named by the prefix of `type`.

### Beta Webhook Session Idled Event Data

- `BetaWebhookSessionIdledEventData object`

  - `type: "session.idled"`

  - `organization_id: string`

  - `session_id: string`

    ID of the session that triggered the event.

  - `workspace_id: string`

  - `id: string`

    **Deprecated**: Use the field named for the event's resource instead, such as `session_id` on a session event.

    ID of the resource named by the prefix of `type`.

### Beta Webhook Session Outcome Evaluation Ended Event Data

- `BetaWebhookSessionOutcomeEvaluationEndedEventData object`

  - `type: "session.outcome_evaluation_ended"`

  - `organization_id: string`

  - `session_id: string`

    ID of the session that triggered the event.

  - `workspace_id: string`

  - `id: string`

    **Deprecated**: Use the field named for the event's resource instead, such as `session_id` on a session event.

    ID of the resource named by the prefix of `type`.

### Beta Webhook Session Pending Event Data

- `BetaWebhookSessionPendingEventData object`

  - `type: "session.pending"`

  - `organization_id: string`

  - `session_id: string`

    ID of the session that triggered the event.

  - `workspace_id: string`

  - `id: string`

    **Deprecated**: Use the field named for the event's resource instead, such as `session_id` on a session event.

    ID of the resource named by the prefix of `type`.

### Beta Webhook Session Requires Action Event Data

- `BetaWebhookSessionRequiresActionEventData object`

  - `type: "session.requires_action"`

  - `organization_id: string`

  - `session_id: string`

    ID of the session that triggered the event.

  - `workspace_id: string`

  - `id: string`

    **Deprecated**: Use the field named for the event's resource instead, such as `session_id` on a session event.

    ID of the resource named by the prefix of `type`.
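
This type carries only IDs, not details of the action required, so one option is to queue the `session_id` and look up the session separately. A minimal sketch of such a queue follows; `ActionQueue` and the ID values are hypothetical, and de-duplicating repeated IDs is a design choice made here rather than a documented requirement.

```python
from collections import deque
from typing import Optional


class ActionQueue:
    """Hypothetical FIFO of session IDs awaiting follow-up."""

    def __init__(self) -> None:
        self._order: deque[str] = deque()
        self._queued: set[str] = set()

    def offer(self, data: dict[str, str]) -> bool:
        """Queue the session; return False if the event was skipped."""
        if data["type"] != "session.requires_action":
            return False
        session_id = data["session_id"]
        if session_id in self._queued:
            return False  # Already waiting in the queue.
        self._queued.add(session_id)
        self._order.append(session_id)
        return True

    def take(self) -> Optional[str]:
        """Remove and return the oldest session ID, or None if empty."""
        if not self._order:
            return None
        session_id = self._order.popleft()
        self._queued.remove(session_id)
        return session_id


# Placeholder IDs; unused fields are omitted.
pending = ActionQueue()
for sid in ["session-a", "session-b", "session-a"]:
    pending.offer({"type": "session.requires_action", "session_id": sid})

first = pending.take()
print(first)  # session-a
```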

### Beta Webhook Session Running Event Data

- `BetaWebhookSessionRunningEventData object`

  - `type: "session.running"`

  - `organization_id: string`

  - `session_id: string`

    ID of the session that triggered the event.

  - `workspace_id: string`

  - `id: string`

    **Deprecated**: Use the field named for the event's resource instead, such as `session_id` on a session event.

    ID of the resource named by the prefix of `type`.

### Beta Webhook Session Status Idled Event Data

- `BetaWebhookSessionStatusIdledEventData object`

  - `type: "session.status_idled"`

  - `organization_id: string`

  - `session_id: string`

    ID of the session that triggered the event.

  - `workspace_id: string`

  - `id: string`

    **Deprecated**: Use the field named for the event's resource instead, such as `session_id` on a session event.

    ID of the resource named by the prefix of `type`.

### Beta Webhook Session Status Rescheduled Event Data

- `BetaWebhookSessionStatusRescheduledEventData object`

  - `type: "session.status_rescheduled"`

  - `organization_id: string`

  - `session_id: string`

    ID of the session that triggered the event.

  - `workspace_id: string`

  - `id: string`

    **Deprecated**: Use the field named for the event's resource instead, such as `session_id` on a session event.

    ID of the resource named by the prefix of `type`.

### Beta Webhook Session Status Run Started Event Data

- `BetaWebhookSessionStatusRunStartedEventData object`

  - `type: "session.status_run_started"`

  - `organization_id: string`

  - `session_id: string`

    ID of the session that triggered the event.

  - `workspace_id: string`

  - `id: string`

    **Deprecated**: Use the field named for the event's resource instead, such as `session_id` on a session event.

    ID of the resource named by the prefix of `type`.

### Beta Webhook Session Status Terminated Event Data

- `BetaWebhookSessionStatusTerminatedEventData object`

  - `type: "session.status_terminated"`

  - `organization_id: string`

  - `session_id: string`

    ID of the session that triggered the event.

  - `workspace_id: string`

  - `id: string`

    **Deprecated**: Use the field named for the event's resource instead, such as `session_id` on a session event.

    ID of the resource named by the prefix of `type`.
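
The four `session.status_*` types list the same fields, so one handler can derive the status from the suffix of `type`. This is a sketch under two assumptions that this reference does not state: events are applied in arrival order, and `terminated` is final. `record_status` is a hypothetical helper and the IDs are placeholders.

```python
STATUS_PREFIX = "session.status_"
KNOWN_STATUSES = {"idled", "rescheduled", "run_started", "terminated"}


def record_status(statuses: dict, data: dict) -> bool:
    """Hypothetical helper: store the latest status, return True if stored."""
    event_type = data["type"]
    if not event_type.startswith(STATUS_PREFIX):
        return False
    status = event_type[len(STATUS_PREFIX):]
    if status not in KNOWN_STATUSES:
        return False
    session_id = data["session_id"]
    # Assumption: a terminated session does not change status again.
    if statuses.get(session_id) == "terminated":
        return False
    statuses[session_id] = status
    return True


# Only the fields the helper reads are shown; the ID is a placeholder.
statuses = {}
for suffix in ("run_started", "idled", "terminated", "idled"):
    record_status(statuses, {"type": STATUS_PREFIX + suffix, "session_id": "session-1"})
print(statuses)  # {'session-1': 'terminated'}
```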

### Beta Webhook Session Thread Created Event Data

- `BetaWebhookSessionThreadCreatedEventData object`

  - `type: "session.thread_created"`

  - `organization_id: string`

  - `session_id: string`

    ID of the session that triggered the event.

  - `session_thread_id: string`

    ID of the session thread this event refers to.

  - `workspace_id: string`

  - `id: string`

    **Deprecated**: Use the field named for the event's resource instead; for this event, `session_id`.

    ID of the resource named by the prefix of `type`.

### Beta Webhook Session Thread Idled Event Data

- `BetaWebhookSessionThreadIdledEventData object`

  - `type: "session.thread_idled"`

  - `organization_id: string`

  - `session_id: string`

    ID of the session that triggered the event.

  - `session_thread_id: string`

    ID of the session thread this event refers to.

  - `workspace_id: string`

  - `id: string`

    **Deprecated**: Use the field named for the event's resource instead; for this event, `session_id`.

    ID of the resource named by the prefix of `type`.

### Beta Webhook Session Thread Terminated Event Data

- `BetaWebhookSessionThreadTerminatedEventData object`

  - `type: "session.thread_terminated"`

  - `organization_id: string`

  - `session_id: string`

    ID of the session that triggered the event.

  - `session_thread_id: string`

    ID of the session thread this event refers to.

  - `workspace_id: string`

  - `id: string`

    **Deprecated**: Use the field named for the event's resource instead; for this event, `session_id`.

    ID of the resource named by the prefix of `type`.
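
The `session.thread_*` types carry both `session_id` and `session_thread_id`, so thread state can be grouped by session. A minimal sketch, assuming events are applied in arrival order and that any thread not yet terminated counts as live. The helper names, local state labels, and IDs are hypothetical.

```python
# Hypothetical local labels for each thread event type.
THREAD_STATES = {
    "session.thread_created": "created",
    "session.thread_idled": "idled",
    "session.thread_terminated": "terminated",
}


def apply_thread_event(threads: dict, data: dict) -> None:
    """Hypothetical helper: threads[session_id][session_thread_id] = state."""
    state = THREAD_STATES.get(data["type"])
    if state is None:
        return  # Not a thread event.
    threads.setdefault(data["session_id"], {})[data["session_thread_id"]] = state


def live_threads(threads: dict, session_id: str) -> list:
    """Assumption: every thread not marked terminated is live."""
    states = threads.get(session_id, {})
    return sorted(tid for tid, state in states.items() if state != "terminated")


# Only the fields the helpers read are shown; IDs are placeholders.
threads = {}
for event_type, thread_id in [
    ("session.thread_created", "thread-1"),
    ("session.thread_created", "thread-2"),
    ("session.thread_idled", "thread-2"),
    ("session.thread_terminated", "thread-1"),
]:
    apply_thread_event(
        threads,
        {"type": event_type, "session_id": "session-1", "session_thread_id": thread_id},
    )
print(live_threads(threads, "session-1"))  # ['thread-2']
```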

### Beta Webhook Session Updated Event Data

- `BetaWebhookSessionUpdatedEventData object`

  - `type: "session.updated"`

  - `organization_id: string`

  - `session_id: string`

    ID of the session that triggered the event.

  - `workspace_id: string`

  - `id: string`

    **Deprecated**: Use the field named for the event's resource instead, such as `session_id` on a session event.

    ID of the resource named by the prefix of `type`.
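
The fields listed for `session.updated` identify the session but do not describe what changed. One way to handle it, sketched here, is to evict a cached copy and reload it on the next read. `SessionCache` and its `fetch` callback are hypothetical; `fetch` stands in for whatever call retrieves the session.

```python
from typing import Callable


class SessionCache:
    """Hypothetical read-through cache keyed by `session_id`."""

    def __init__(self, fetch: Callable[[str], dict]) -> None:
        self._fetch = fetch  # Assumption: the caller supplies the lookup.
        self._items = {}

    def get(self, session_id: str) -> dict:
        if session_id not in self._items:
            self._items[session_id] = self._fetch(session_id)
        return self._items[session_id]

    def handle(self, data: dict) -> None:
        """Evict the cached session when a `session.updated` event arrives."""
        if data["type"] == "session.updated":
            self._items.pop(data["session_id"], None)


calls = []


def fake_fetch(session_id: str) -> dict:
    """Stand-in lookup that records each call."""
    calls.append(session_id)
    return {"session_id": session_id}


cache = SessionCache(fake_fetch)
cache.get("session-1")  # Miss: fetches.
cache.get("session-1")  # Hit: no fetch.
cache.handle({"type": "session.updated", "session_id": "session-1"})
cache.get("session-1")  # Evicted, so it fetches again.
print(len(calls))  # 2
```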

### Beta Webhook User Profile Enforcement Action Opened Event Data

- `BetaWebhookUserProfileEnforcementActionOpenedEventData object`

  - `type: "user_profile.enforcement_action_opened"`

  - `enforcement_action_id: string`

    ID (`enac_...`) of the enforcement action that was opened.

  - `organization_id: string`

  - `user_profile_id: string`

    ID of the user profile the enforcement action applies to.

  - `id: string`

    **Deprecated**: Use the field named for the event's resource instead, such as `session_id` on a session event.

    ID of the resource named by the prefix of `type`.

### Beta Webhook User Profile Enforcement Action Resolved Event Data

- `BetaWebhookUserProfileEnforcementActionResolvedEventData object`

  - `type: "user_profile.enforcement_action_resolved"`

  - `enforcement_action_id: string`

    ID (`enac_...`) of the enforcement action that was opened or resolved.

  - `organization_id: string`

  - `user_profile_id: string`

    ID of the user profile the enforcement action applies to.

  - `id: string`

    **Deprecated**: Use the field named for the event's resource instead, such as `session_id` on a session event.

    ID of the resource named by the prefix of `type`.

### Beta Webhook User Profile Program Status Updated Event Data

- `BetaWebhookUserProfileProgramStatusUpdatedEventData object`

  - `type: "user_profile.program_status_updated"`

  - `organization_id: string`

  - `user_profile_id: string`

    ID of the user profile that triggered the event.

  - `id: string`

    **Deprecated**: Use the field named for the event's resource instead, such as `session_id` on a session event.

    ID of the resource named by the prefix of `type`.
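
The three `user_profile.*` types above list `organization_id` but no `workspace_id`, so a handler shared across event types should not require it. A minimal sketch of a routing key that falls back to organization scope; `routing_key`, the key format, and the IDs are hypothetical.

```python
def routing_key(data: dict) -> str:
    """Hypothetical helper: build `org/workspace`, or `org` alone."""
    workspace_id = data.get("workspace_id")  # Not listed on user_profile.* types.
    if workspace_id is None:
        return data["organization_id"]
    return f"{data['organization_id']}/{workspace_id}"


# Placeholder IDs, not real ID formats.
profile_event = {
    "type": "user_profile.program_status_updated",
    "organization_id": "org-1",
    "user_profile_id": "profile-1",
}
session_event = {
    "type": "session.updated",
    "organization_id": "org-1",
    "session_id": "session-1",
    "workspace_id": "workspace-1",
}
print(routing_key(profile_event))  # org-1
print(routing_key(session_event))  # org-1/workspace-1
```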

### Beta Webhook Vault Archived Event Data

- `BetaWebhookVaultArchivedEventData object`

  - `type: "vault.archived"`

  - `organization_id: string`

  - `vault_id: string`

    ID of the vault that triggered the event.

  - `workspace_id: string`

  - `id: string`

    **Deprecated**: Use the field named for the event's resource instead, such as `session_id` on a session event.

    ID of the resource named by the prefix of `type`.

### Beta Webhook Vault Created Event Data

- `BetaWebhookVaultCreatedEventData object`

  - `type: "vault.created"`

  - `organization_id: string`

  - `vault_id: string`

    ID of the vault that triggered the event.

  - `workspace_id: string`

  - `id: string`

    **Deprecated**: Use the field named for the event's resource instead, such as `session_id` on a session event.

    ID of the resource named by the prefix of `type`.

### Beta Webhook Vault Credential Archived Event Data

- `BetaWebhookVaultCredentialArchivedEventData object`

  - `type: "vault_credential.archived"`

  - `organization_id: string`

  - `vault_credential_id: string`

    ID of the vault credential that triggered the event.

  - `vault_id: string`

    ID of the vault that owns this credential.

  - `workspace_id: string`

  - `id: string`

    **Deprecated**: Use the field named for the event's resource instead, such as `session_id` on a session event.

    ID of the resource named by the prefix of `type`.
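
This type carries both `vault_credential_id` and `vault_id`, so replacing the deprecated `id` means picking the field named for the prefix of `type`. A minimal sketch, assuming the prefix is the text before the first `.` and the replacement field is that prefix plus `_id`. `resource_id` is a hypothetical helper and the IDs are placeholders.

```python
def resource_id(data: dict) -> str:
    """Hypothetical replacement for reading the deprecated `id` field."""
    # Assumption: "<prefix>.<action>" maps to the field "<prefix>_id".
    prefix = data["type"].split(".", 1)[0]
    return data[f"{prefix}_id"]


# Only the fields relevant to the lookup are shown.
credential_event = {
    "type": "vault_credential.archived",
    "vault_credential_id": "credential-1",
    "vault_id": "vault-1",
}
vault_event = {"type": "vault.archived", "vault_id": "vault-1"}
print(resource_id(credential_event))  # credential-1
print(resource_id(vault_event))  # vault-1
```

Splitting on `.` avoids the mistake a `startswith("vault")` check would make, since that check matches both `vault.*` and `vault_credential.*` types.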

### Beta Webhook Vault Credential Created Event Data

- `BetaWebhookVaultCredentialCreatedEventData object`

  - `type: "vault_credential.created"`

  - `organization_id: string`

  - `vault_credential_id: string`

    ID of the vault credential that triggered the event.

  - `vault_id: string`

    ID of the vault that owns this credential.

  - `workspace_id: string`

  - `id: string`

    **Deprecated**: Use the field named for the event's resource instead, such as `session_id` on a session event.

    ID of the resource named by the prefix of `type`.

### Beta Webhook Vault Credential Deleted Event Data

- `BetaWebhookVaultCredentialDeletedEventData object`

  - `type: "vault_credential.deleted"`

  - `organization_id: string`

  - `vault_credential_id: string`

    ID of the vault credential that triggered the event.

  - `vault_id: string`

    ID of the vault that owns this credential.

  - `workspace_id: string`

  - `id: string`

    **Deprecated**: Use the field named for the event's resource instead, such as `session_id` on a session event.

    ID of the resource named by the prefix of `type`.
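
Because each credential event names its owning vault in `vault_id`, the created, archived, and deleted events can maintain a per-vault index. This sketch assumes events are applied in arrival order and treats archived and deleted credentials alike, as no longer active. `update_index` and the IDs are hypothetical.

```python
# Assumption: both of these remove a credential from the active set.
REMOVING_TYPES = {"vault_credential.archived", "vault_credential.deleted"}


def update_index(index: dict, data: dict) -> None:
    """Hypothetical helper: index[vault_id] is the set of active credential IDs."""
    if data["type"] == "vault_credential.created":
        index.setdefault(data["vault_id"], set()).add(data["vault_credential_id"])
    elif data["type"] in REMOVING_TYPES:
        index.get(data["vault_id"], set()).discard(data["vault_credential_id"])


# Only the fields the helper reads are shown; IDs are placeholders.
index = {}
for action, credential_id in [
    ("created", "credential-1"),
    ("created", "credential-2"),
    ("archived", "credential-1"),
]:
    update_index(index, {
        "type": f"vault_credential.{action}",
        "vault_credential_id": credential_id,
        "vault_id": "vault-1",
    })
print(index)  # {'vault-1': {'credential-2'}}
```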

### Beta Webhook Vault Credential Refresh Failed Event Data

- `BetaWebhookVaultCredentialRefreshFailedEventData object`

  - `type: "vault_credential.refresh_failed"`

  - `organization_id: string`

  - `vault_credential_id: string`

    ID of the vault credential that triggered the event.

  - `vault_id: string`

    ID of the vault that owns this credential.

  - `workspace_id: string`

  - `id: string`

    **Deprecated**: Use the field named for the event's resource instead, such as `session_id` on a session event.

    ID of the resource named by the prefix of `type`.
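
The listed fields identify the failing credential but include no failure reason. To diagnose why a refresh failed, call `POST /v1/vaults/{vault_id}/credentials/{credential_id}/mcp_oauth_validate`. A minimal sketch that alerts once per credential, assuming this event may arrive more than once for the same credential. `alert_once`, the `notify` callback, and the IDs are hypothetical.

```python
from typing import Callable


def alert_once(seen: set, data: dict, notify: Callable[[str], None]) -> bool:
    """Hypothetical helper: notify on the first failure per credential."""
    if data["type"] != "vault_credential.refresh_failed":
        return False
    credential_id = data["vault_credential_id"]
    # Assumption: repeats are possible and should not alert again.
    if credential_id in seen:
        return False
    seen.add(credential_id)
    notify(f"refresh failed: {credential_id} in vault {data['vault_id']}")
    return True


# Only the fields the helper reads are shown; IDs are placeholders.
failure = {
    "type": "vault_credential.refresh_failed",
    "vault_credential_id": "credential-1",
    "vault_id": "vault-1",
}
seen, messages = set(), []
alert_once(seen, failure, messages.append)
alert_once(seen, failure, messages.append)
print(messages)  # ['refresh failed: credential-1 in vault vault-1']
```

Remove an ID from `seen` once the credential is fixed so that a later failure alerts again.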

### Beta Webhook Vault Deleted Event Data

- `BetaWebhookVaultDeletedEventData object`

  - `type: "vault.deleted"`

  - `organization_id: string`

  - `vault_id: string`

    ID of the vault that triggered the event.

  - `workspace_id: string`

  - `id: string`

    **Deprecated**: Use the field named for the event's resource instead, such as `session_id` on a session event.

    ID of the resource named by the prefix of `type`.
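
`vault.created`, `vault.archived`, and `vault.deleted` list the same fields and can drive a local mirror of vault state. A sketch assuming arrival-order processing, where an archived vault is kept and a deleted vault is dropped; that distinction, `mirror_vault`, the state labels, and the IDs are assumptions for illustration.

```python
def mirror_vault(vaults: dict, data: dict) -> None:
    """Hypothetical helper: vaults[vault_id] holds a local state label."""
    event_type = data["type"]
    if event_type == "vault.created":
        vaults[data["vault_id"]] = "active"
    elif event_type == "vault.archived":
        vaults[data["vault_id"]] = "archived"  # Assumption: keep the record.
    elif event_type == "vault.deleted":
        vaults.pop(data["vault_id"], None)  # Assumption: drop the record.


# Only the fields the helper reads are shown; IDs are placeholders.
vaults = {}
for action, vault_id in [
    ("created", "vault-1"),
    ("created", "vault-2"),
    ("archived", "vault-1"),
    ("deleted", "vault-2"),
]:
    mirror_vault(vaults, {"type": f"vault.{action}", "vault_id": vault_id})
print(vaults)  # {'vault-1': 'archived'}
```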