---
title: Work
url: https://platform.claude.com/docs/en/api/beta/environments/work
---

# Work

## Get Work Item

**GET** `/v1/environments/{environment_id}/work/{work_id}`

Retrieve detailed information about a specific work item.

This endpoint accepts a Claude API key. It rejects the environment key and the work item's `secret`. On [Claude Platform on AWS](https://platform.claude.com/docs/en/build-with-claude/claude-platform-on-aws?sdk=http) or [Claude Models on Google Cloud (Anthropic managed)](https://platform.claude.com/docs/en/build-with-claude/claude-models-on-google-cloud/anthropic-managed?sdk=http), use that platform's credentials instead.

### Path parameters

- `environment_id: string`

- `work_id: string`

### Headers

- `"anthropic-version": optional string`

  The version of the Claude API you want to use.

  Read more about [versioning and our version history](https://platform.claude.com/docs/en/api/versioning?sdk=http).

- `"anthropic-beta": optional array of AnthropicBeta`

  Optional header to specify the beta version(s) you want to use.

  - `string`

  - `"computer-use-2024-10-22"`

  - `"computer-use-2025-01-24"`

  - `"output-128k-2025-02-19"`

  - `"mcp-client-2025-04-04"`

  - `"mcp-client-2025-11-20"`

  - `"dev-full-thinking-2025-05-14"`

  - `"interleaved-thinking-2025-05-14"`

  - `"code-execution-2025-05-22"`

  - `"context-1m-2025-08-07"`

  - `"context-management-2025-06-27"`

  - `"model-context-window-exceeded-2025-08-26"`

  - `"fast-mode-2026-02-01"`

  - `"output-300k-2026-03-24"`

  - `"user-profiles-2026-03-24"`

  - `"user-profiles-2026-08-18"`

  - `"user-profiles-2026-09-04"`

  - `"advisor-tool-2026-03-01"`

  - `"managed-agents-2026-04-01"`

  - `"dreaming-2026-04-21"`

  - `"thinking-token-count-2026-05-13"`

  - `"server-side-fallback-2026-06-01"`

  - `"server-side-fallback-2026-07-01"`

  - `"fallback-credit-2026-06-01"`

  - `"fallback-credit-2026-07-01"`

  - `"agent-memory-2026-07-22"`

  - `"mid-conversation-tool-changes-2026-07-01"`

  - `"compact-2026-01-12"`

  - `"computer-use-2025-11-24"`

  - `"mcp-tunnels-2026-06-22"`

  - `"structured-outputs-2025-11-13"`

  - `"task-budgets-2026-03-13"`

  - `"thinking-display-updates-2026-08-18"`

  - `"mid-conversation-output-config-2026-07-01"`

  - `"thinking-binding-controls-2026-08-01"`

  - `"mid-conversation-system-clear-at-2026-08-21"`

  - `"compact-2026-09-04"`

  - `"inline-tools-2026-09-15"`

  - `"mcp-client-2026-09-15"`

  - `"ce-plugins-2026-09-01"`

  - `"spend-limit-reads-2026-09-26"`

  - `"telemetry-destinations-2026-08-11"`

  - `"webhooks-2026-10-07"`

  - `"admin-user-sign-out-2026-10-08"`

  - `"message-threads-2026-08-12"`

  - `"analytics-usage-cost-2026-08-24"`

  - `"experimental-claude-tag-2026-10-21"`

  - `"admin-ip-allowlist-2026-10-22"`

  - `"ce-claude-code-managed-settings-2026-10-06"`

  - `"ce-connectors-2026-09-16"`

  - `"ce-project-tags-2026-10-09"`

  - `"efs-2026-10-01"`

  - `"google-managed-data-controls-2026-09-01"`

  - `"mcp-client-2026-11-21"`

  - `"platform-efs-attestation-2026-11-05"`

  - `"resumption-2026-10-08"`

  - `"thinking-display-titles-2026-12-01"`

  - `"user-profiles-billing-2026-10-01"`

- `"anthropic-workspace-id": optional string`

  Optional header to select the Workspace for this request. The value is a Workspace ID (for example, `wrkspc_011CZkZaBF1tNoB5wlCeusgy`).

  Only needed for credentials that can act on more than one Workspace. A credential that belongs to a specific Workspace may omit it; if sent, it must match that Workspace.
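
A minimal sketch of sending `anthropic-workspace-id` only when it is needed. The function `get_work` and the variable `ANTHROPIC_WORKSPACE_ID` are hypothetical names; the URL and the other headers match the curl example for this endpoint.

```bash
# Hypothetical helper: fetch one work item.
get_work() {
  # Collect the headers that every request sends.
  set -- -H 'anthropic-version: 2026-10-21' \
    -H 'anthropic-beta: managed-agents-2026-04-01' \
    -H "Authorization: Bearer $ANTHROPIC_API_KEY"

  # ANTHROPIC_WORKSPACE_ID is an assumed variable name; skip the header when it is unset or empty.
  if [ -n "${ANTHROPIC_WORKSPACE_ID:-}" ]; then
    set -- "$@" -H "anthropic-workspace-id: $ANTHROPIC_WORKSPACE_ID"
  fi

  curl -sS "$@" "https://api.anthropic.com/v1/environments/$ENVIRONMENT_ID/work/$WORK_ID"
}
```

Leaving the variable unset suits a credential tied to one Workspace, since a mismatched value is not allowed.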

### Returns

- `BetaSelfHostedWork object`

  Work resource representing a unit of work in a self-hosted environment.

  Work items are queued when sessions are created or when long-dormant sessions
  receive new messages. The environment worker polls for work to execute in a
  self-hosted sandbox.

  - `type: "work"`

    The type of object (always `work`)

    default: work

  - `id: string`

    Work identifier (e.g., `work_...`)

  - `acknowledged_at: string or null`

    RFC 3339 timestamp when the work item was acknowledged and assigned to a self-hosted sandbox

  - `created_at: string`

    RFC 3339 timestamp when work was created

  - `data: BetaSessionWorkData`

    The actual work to be performed

    - `type: "session"`

      Type of work data

    - `id: string`

      Session identifier (e.g., `session_...`)

  - `environment_id: string`

    Identifier of the environment this work item belongs to (e.g., `env_...`)

  - `latest_heartbeat_at: string or null`

    RFC 3339 timestamp of the most recent heartbeat

  - `metadata: map[string]`

    User-provided metadata key-value pairs associated with this work item

  - `secret: string or null`

    Credential payload used by the environment worker to execute this work item. May be populated when polling for work; null on all other retrieval paths.

  - `started_at: string or null`

    RFC 3339 timestamp when work execution started

  - `state: "queued" or "starting" or "active" or 2 more`

    Current state of the work item

    - `"queued"`

    - `"starting"`

    - `"active"`

    - `"stopping"`

    - `"stopped"`

  - `stop_requested_at: string or null`

    RFC 3339 timestamp when a stop was requested

  - `stopped_at: string or null`

    RFC 3339 timestamp when work execution stopped
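
The `state` field can be watched by re-fetching the item. This is a rough sketch: `work_state` and `wait_until_stopped` are hypothetical helpers, the two-second delay is an arbitrary choice, and the `sed` extraction assumes no `metadata` key is also named `state`.

```bash
# Hypothetical helper: print the current state of the work item.
work_state() {
  # Assumption: "state" appears only once in the body. A JSON parser is safer in production.
  curl -sS "https://api.anthropic.com/v1/environments/$ENVIRONMENT_ID/work/$WORK_ID" \
    -H 'anthropic-version: 2026-10-21' \
    -H 'anthropic-beta: managed-agents-2026-04-01' \
    -H "Authorization: Bearer $ANTHROPIC_API_KEY" |
    sed -n 's/.*"state": *"\([a-z]*\)".*/\1/p'
}

# Hypothetical helper: check up to $1 times; succeed once the state is "stopped".
wait_until_stopped() {
  attempts=$1
  while [ "$attempts" -gt 0 ]; do
    if [ "$(work_state)" = "stopped" ]; then
      return 0
    fi
    attempts=$((attempts - 1))
    sleep 2  # Arbitrary delay between checks.
  done
  return 1
}
```

For example, `wait_until_stopped 30` checks for roughly a minute before giving up.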

### Errors

Each code below is the value of `error.details.error_code` in the response body. Like any method, this one can also return the general [HTTP errors](https://platform.claude.com/docs/en/api/errors?sdk=http).

- `claude_code_key_creator_not_member` (HTTP status 400)

  The API key belongs to the Claude Code workspace, and the user who created it is no longer a member of the organization or of that workspace.

- `organization_on_hold` (HTTP status 400)

  Anthropic has disabled the organization for trust and safety reasons. An organization disabled for any other reason, such as billing, does not get this code. `appeal_url`, when present, is where the organization can appeal.
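
Both codes share HTTP status 400, so a client has to branch on `error_code` rather than the status. A small sketch follows; `explain_error` and its messages are hypothetical, and the sample body is trimmed to the one documented field.

```bash
# Hypothetical helper: summarize an error body passed as $1.
explain_error() {
  # Extract error.details.error_code (assumes the key appears once in the body).
  code=$(printf '%s\n' "$1" | sed -n 's/.*"error_code": *"\([^"]*\)".*/\1/p')
  case "$code" in
    claude_code_key_creator_not_member)
      echo "key creator is no longer a member" ;;
    organization_on_hold)
      echo "organization disabled; check appeal_url if present" ;;
    *)
      echo "general HTTP error" ;;  # No code, or one not listed for this endpoint.
  esac
}

# Trimmed, illustrative body.
explain_error '{"error": {"details": {"error_code": "organization_on_hold"}}}'
```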

### Example

```bash
curl https://api.anthropic.com/v1/environments/$ENVIRONMENT_ID/work/$WORK_ID \
    -H 'anthropic-version: 2026-10-21' \
    -H 'anthropic-beta: managed-agents-2026-04-01' \
    -H "Authorization: Bearer $ANTHROPIC_API_KEY"
```

#### Response (200)

```json
{
  "id": "id",
  "acknowledged_at": "acknowledged_at",
  "created_at": "created_at",
  "data": {
    "id": "id",
    "type": "session"
  },
  "environment_id": "environment_id",
  "latest_heartbeat_at": "latest_heartbeat_at",
  "metadata": {
    "foo": "string"
  },
  "secret": "secret",
  "started_at": "started_at",
  "state": "queued",
  "stop_requested_at": "stop_requested_at",
  "stopped_at": "stopped_at",
  "type": "work"
}
```

### Example (Claude Platform on AWS)

```bash
curl https://aws-external-anthropic.$AWS_REGION.api.aws/v1/environments/$ENVIRONMENT_ID/work/$WORK_ID \
    -H 'anthropic-version: 2026-10-21' \
    -H 'anthropic-beta: managed-agents-2026-04-01' \
    --aws-sigv4 "aws:amz:$AWS_REGION:aws-external-anthropic" \
    --user "$AWS_ACCESS_KEY_ID:$AWS_SECRET_ACCESS_KEY" \
    -H "x-amz-security-token: $AWS_SESSION_TOKEN" \
    -H "anthropic-workspace-id: $ANTHROPIC_AWS_WORKSPACE_ID"
```

### Example (Google Cloud, Anthropic managed)

```bash
curl https://claude.googleapis.com/v1/projects/$ANTHROPIC_GOOGLE_CLOUD_PROJECT/locations/global/workspaces/$ANTHROPIC_GOOGLE_CLOUD_WORKSPACE_ID/invoke/v1/environments/$ENVIRONMENT_ID/work/$WORK_ID \
    -H 'anthropic-version: 2026-10-21' \
    -H 'anthropic-beta: managed-agents-2026-04-01' \
    -H "Authorization: Bearer $(gcloud auth application-default print-access-token)"
```

## Poll for Work

**GET** `/v1/environments/{environment_id}/work/poll`

Note: the pre-built environment worker in the SDKs and CLI calls this endpoint automatically to orchestrate sessions in self-hosted sandbox environments. It is documented here for reference; you do not need to call it directly.

Long-poll the queue for work items.

### Path parameters

- `environment_id: string`

### Query parameters

- `block_ms: optional number`

  How long to wait for work to arrive before returning, in milliseconds. Must be between 1 and 999. If omitted, the call is non-blocking and returns immediately when no work is available.

  minimum: 1

- `reclaim_older_than_ms: optional number`

  Reclaim unacknowledged work items older than this many milliseconds. Defaults to 5000 ms.

  minimum: 1
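
The limits on these parameters can be checked before the request is sent. A minimal sketch, assuming integer arguments; `poll_url` is a hypothetical helper.

```bash
# Hypothetical helper: build the poll URL. $1 = block_ms, $2 = reclaim_older_than_ms.
# Assumption: both arguments are integers.
poll_url() {
  if [ "$1" -lt 1 ] || [ "$1" -gt 999 ]; then
    echo "block_ms must be between 1 and 999" >&2
    return 1
  fi
  if [ "$2" -lt 1 ]; then
    echo "reclaim_older_than_ms must be at least 1" >&2
    return 1
  fi
  printf 'https://api.anthropic.com/v1/environments/%s/work/poll?block_ms=%s&reclaim_older_than_ms=%s\n' \
    "$ENVIRONMENT_ID" "$1" "$2"
}
```

Quote the result when passing it to curl, as in `curl "$(poll_url 999 5000)"`, so the shell treats the URL as a single literal argument.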

### Headers

- `"anthropic-version": optional string`

  The version of the Claude API you want to use.

  Read more about [versioning and our version history](https://platform.claude.com/docs/en/api/versioning?sdk=http).

- `"anthropic-beta": optional array of AnthropicBeta`

  Optional header to specify the beta version(s) you want to use.

  - `string`

  - `"computer-use-2024-10-22"`

  - `"computer-use-2025-01-24"`

  - `"output-128k-2025-02-19"`

  - `"mcp-client-2025-04-04"`

  - `"mcp-client-2025-11-20"`

  - `"dev-full-thinking-2025-05-14"`

  - `"interleaved-thinking-2025-05-14"`

  - `"code-execution-2025-05-22"`

  - `"context-1m-2025-08-07"`

  - `"context-management-2025-06-27"`

  - `"model-context-window-exceeded-2025-08-26"`

  - `"fast-mode-2026-02-01"`

  - `"output-300k-2026-03-24"`

  - `"user-profiles-2026-03-24"`

  - `"user-profiles-2026-08-18"`

  - `"user-profiles-2026-09-04"`

  - `"advisor-tool-2026-03-01"`

  - `"managed-agents-2026-04-01"`

  - `"dreaming-2026-04-21"`

  - `"thinking-token-count-2026-05-13"`

  - `"server-side-fallback-2026-06-01"`

  - `"server-side-fallback-2026-07-01"`

  - `"fallback-credit-2026-06-01"`

  - `"fallback-credit-2026-07-01"`

  - `"agent-memory-2026-07-22"`

  - `"mid-conversation-tool-changes-2026-07-01"`

  - `"compact-2026-01-12"`

  - `"computer-use-2025-11-24"`

  - `"mcp-tunnels-2026-06-22"`

  - `"structured-outputs-2025-11-13"`

  - `"task-budgets-2026-03-13"`

  - `"thinking-display-updates-2026-08-18"`

  - `"mid-conversation-output-config-2026-07-01"`

  - `"thinking-binding-controls-2026-08-01"`

  - `"mid-conversation-system-clear-at-2026-08-21"`

  - `"compact-2026-09-04"`

  - `"inline-tools-2026-09-15"`

  - `"mcp-client-2026-09-15"`

  - `"ce-plugins-2026-09-01"`

  - `"spend-limit-reads-2026-09-26"`

  - `"telemetry-destinations-2026-08-11"`

  - `"webhooks-2026-10-07"`

  - `"admin-user-sign-out-2026-10-08"`

  - `"message-threads-2026-08-12"`

  - `"analytics-usage-cost-2026-08-24"`

  - `"experimental-claude-tag-2026-10-21"`

  - `"admin-ip-allowlist-2026-10-22"`

  - `"ce-claude-code-managed-settings-2026-10-06"`

  - `"ce-connectors-2026-09-16"`

  - `"ce-project-tags-2026-10-09"`

  - `"efs-2026-10-01"`

  - `"google-managed-data-controls-2026-09-01"`

  - `"mcp-client-2026-11-21"`

  - `"platform-efs-attestation-2026-11-05"`

  - `"resumption-2026-10-08"`

  - `"thinking-display-titles-2026-12-01"`

  - `"user-profiles-billing-2026-10-01"`

- `"Anthropic-Worker-ID": optional string`

  Unique identifier for the polling worker, used to track aggregated environment-level work metrics in Console.
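
One way to keep `Anthropic-Worker-ID` unique is to compute it once per process and reuse it on every poll. The hostname-plus-PID format, `WORKER_ID`, and `poll_as_worker` below are assumptions for illustration, not a required scheme.

```bash
# Assumed format: hostname plus process ID, computed once so every poll reports the same worker.
WORKER_ID="${WORKER_ID:-$(uname -n)-$$}"

# Hypothetical helper: long-poll while identifying this worker.
poll_as_worker() {
  curl -sS "https://api.anthropic.com/v1/environments/$ENVIRONMENT_ID/work/poll?block_ms=999" \
    -H 'anthropic-version: 2026-10-21' \
    -H 'anthropic-beta: managed-agents-2026-04-01' \
    -H "Anthropic-Worker-ID: $WORKER_ID" \
    -H "Authorization: Bearer $ANTHROPIC_API_KEY"
}
```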

### Returns

- `BetaSelfHostedWork object`

  Work resource representing a unit of work in a self-hosted environment.

  Work items are queued when sessions are created or when long-dormant sessions
  receive new messages. The environment worker polls for work to execute in a
  self-hosted sandbox.

  - `type: "work"`

    The type of object (always `work`)

    default: work

  - `id: string`

    Work identifier (e.g., `work_...`)

  - `acknowledged_at: string or null`

    RFC 3339 timestamp when the work item was acknowledged and assigned to a self-hosted sandbox

  - `created_at: string`

    RFC 3339 timestamp when work was created

  - `data: BetaSessionWorkData`

    The actual work to be performed

    - `type: "session"`

      Type of work data

    - `id: string`

      Session identifier (e.g., `session_...`)

  - `environment_id: string`

    Identifier of the environment this work item belongs to (e.g., `env_...`)

  - `latest_heartbeat_at: string or null`

    RFC 3339 timestamp of the most recent heartbeat

  - `metadata: map[string]`

    User-provided metadata key-value pairs associated with this work item

  - `secret: string or null`

    Credential payload used by the environment worker to execute this work item. May be populated when polling for work; null on all other retrieval paths.

  - `started_at: string or null`

    RFC 3339 timestamp when work execution started

  - `state: "queued" or "starting" or "active" or 2 more`

    Current state of the work item

    - `"queued"`

    - `"starting"`

    - `"active"`

    - `"stopping"`

    - `"stopped"`

  - `stop_requested_at: string or null`

    RFC 3339 timestamp when a stop was requested

  - `stopped_at: string or null`

    RFC 3339 timestamp when work execution stopped
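
Because the poll response is the one place `secret` may be populated, a worker that logs responses may want to mask it first. A minimal sketch; `redact_secret` and the sample values are hypothetical.

```bash
# Hypothetical filter: replace a string-valued "secret" with a marker; null is left unchanged.
redact_secret() {
  # The group matches any character except a quote or backslash, or an escaped character.
  sed -E 's/"secret": *"([^"\\]|\\.)*"/"secret": "[redacted]"/'
}

# Illustrative, trimmed poll response.
printf '%s\n' '{"id": "work_1", "secret": "abc"}' | redact_secret
# prints {"id": "work_1", "secret": "[redacted]"}
```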

### Example

```bash
curl https://api.anthropic.com/v1/environments/$ENVIRONMENT_ID/work/poll \
    -H 'anthropic-version: 2026-10-21' \
    -H 'anthropic-beta: managed-agents-2026-04-01' \
    -H "Authorization: Bearer $ANTHROPIC_API_KEY"
```

#### Response (200)

```json
{
  "id": "id",
  "acknowledged_at": "acknowledged_at",
  "created_at": "created_at",
  "data": {
    "id": "id",
    "type": "session"
  },
  "environment_id": "environment_id",
  "latest_heartbeat_at": "latest_heartbeat_at",
  "metadata": {
    "foo": "string"
  },
  "secret": "secret",
  "started_at": "started_at",
  "state": "queued",
  "stop_requested_at": "stop_requested_at",
  "stopped_at": "stopped_at",
  "type": "work"
}
```

### Example (Claude Platform on AWS)

```bash
curl https://aws-external-anthropic.$AWS_REGION.api.aws/v1/environments/$ENVIRONMENT_ID/work/poll \
    -H 'anthropic-version: 2026-10-21' \
    -H 'anthropic-beta: managed-agents-2026-04-01' \
    --aws-sigv4 "aws:amz:$AWS_REGION:aws-external-anthropic" \
    --user "$AWS_ACCESS_KEY_ID:$AWS_SECRET_ACCESS_KEY" \
    -H "x-amz-security-token: $AWS_SESSION_TOKEN" \
    -H "anthropic-workspace-id: $ANTHROPIC_AWS_WORKSPACE_ID"
```

### Example (Google Cloud, Anthropic managed)

```bash
curl https://claude.googleapis.com/v1/projects/$ANTHROPIC_GOOGLE_CLOUD_PROJECT/locations/global/workspaces/$ANTHROPIC_GOOGLE_CLOUD_WORKSPACE_ID/invoke/v1/environments/$ENVIRONMENT_ID/work/poll \
    -H 'anthropic-version: 2026-10-21' \
    -H 'anthropic-beta: managed-agents-2026-04-01' \
    -H "Authorization: Bearer $(gcloud auth application-default print-access-token)"
```

## Acknowledge Work

**POST** `/v1/environments/{environment_id}/work/{work_id}/ack`

Note: the pre-built environment worker in the SDKs and CLI calls this endpoint automatically to orchestrate sessions in self-hosted sandbox environments. It is documented here for reference; you do not need to call it directly.

Acknowledge receipt of a work item. This removes it from the queue and moves it from `queued` to `starting`.
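
A rough sketch of how polling and acknowledging fit together, not the pre-built worker's implementation. `api` and `claim_work` are hypothetical helpers.

```bash
# Hypothetical wrapper: add the shared headers; -f makes curl fail on HTTP errors.
api() {
  curl -sSf "$@" \
    -H 'anthropic-version: 2026-10-21' \
    -H 'anthropic-beta: managed-agents-2026-04-01' \
    -H "Authorization: Bearer $ANTHROPIC_API_KEY"
}

# Hypothetical helper: poll once, acknowledge the item, and print the poll response.
claim_work() {
  base="https://api.anthropic.com/v1/environments/$ENVIRONMENT_ID/work"
  work=$(api "$base/poll?block_ms=999") || return 1

  # Extract the work ID (e.g., "work_..."); return 1 if none is found.
  work_id=$(printf '%s\n' "$work" | sed -n 's/.*"id": *"\(work_[^"]*\)".*/\1/p' | head -n 1)
  [ -n "$work_id" ] || return 1

  api "$base/$work_id/ack" -X POST -H 'Content-Length: 0' > /dev/null || return 1
  printf '%s\n' "$work"
}
```

The helper returns the poll body rather than the acknowledgment body because `secret` is only populated when polling. Acknowledging right away also avoids having the item reclaimed as unacknowledged.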

### Path parameters

- `environment_id: string`

- `work_id: string`

### Headers

- `"anthropic-version": optional string`

  The version of the Claude API you want to use.

  Read more about [versioning and our version history](https://platform.claude.com/docs/en/api/versioning?sdk=http).

- `"anthropic-beta": optional array of AnthropicBeta`

  Optional header to specify the beta version(s) you want to use.

  - `string`

  - `"computer-use-2024-10-22"`

  - `"computer-use-2025-01-24"`

  - `"output-128k-2025-02-19"`

  - `"mcp-client-2025-04-04"`

  - `"mcp-client-2025-11-20"`

  - `"dev-full-thinking-2025-05-14"`

  - `"interleaved-thinking-2025-05-14"`

  - `"code-execution-2025-05-22"`

  - `"context-1m-2025-08-07"`

  - `"context-management-2025-06-27"`

  - `"model-context-window-exceeded-2025-08-26"`

  - `"fast-mode-2026-02-01"`

  - `"output-300k-2026-03-24"`

  - `"user-profiles-2026-03-24"`

  - `"user-profiles-2026-08-18"`

  - `"user-profiles-2026-09-04"`

  - `"advisor-tool-2026-03-01"`

  - `"managed-agents-2026-04-01"`

  - `"dreaming-2026-04-21"`

  - `"thinking-token-count-2026-05-13"`

  - `"server-side-fallback-2026-06-01"`

  - `"server-side-fallback-2026-07-01"`

  - `"fallback-credit-2026-06-01"`

  - `"fallback-credit-2026-07-01"`

  - `"agent-memory-2026-07-22"`

  - `"mid-conversation-tool-changes-2026-07-01"`

  - `"compact-2026-01-12"`

  - `"computer-use-2025-11-24"`

  - `"mcp-tunnels-2026-06-22"`

  - `"structured-outputs-2025-11-13"`

  - `"task-budgets-2026-03-13"`

  - `"thinking-display-updates-2026-08-18"`

  - `"mid-conversation-output-config-2026-07-01"`

  - `"thinking-binding-controls-2026-08-01"`

  - `"mid-conversation-system-clear-at-2026-08-21"`

  - `"compact-2026-09-04"`

  - `"inline-tools-2026-09-15"`

  - `"mcp-client-2026-09-15"`

  - `"ce-plugins-2026-09-01"`

  - `"spend-limit-reads-2026-09-26"`

  - `"telemetry-destinations-2026-08-11"`

  - `"webhooks-2026-10-07"`

  - `"admin-user-sign-out-2026-10-08"`

  - `"message-threads-2026-08-12"`

  - `"analytics-usage-cost-2026-08-24"`

  - `"experimental-claude-tag-2026-10-21"`

  - `"admin-ip-allowlist-2026-10-22"`

  - `"ce-claude-code-managed-settings-2026-10-06"`

  - `"ce-connectors-2026-09-16"`

  - `"ce-project-tags-2026-10-09"`

  - `"efs-2026-10-01"`

  - `"google-managed-data-controls-2026-09-01"`

  - `"mcp-client-2026-11-21"`

  - `"platform-efs-attestation-2026-11-05"`

  - `"resumption-2026-10-08"`

  - `"thinking-display-titles-2026-12-01"`

  - `"user-profiles-billing-2026-10-01"`

### Returns

- `BetaSelfHostedWork object`

  Work resource representing a unit of work in a self-hosted environment.

  Work items are queued when sessions are created or when long-dormant sessions
  receive new messages. The environment worker polls for work to execute in a
  self-hosted sandbox.

  - `type: "work"`

    The type of object (always `work`)

    default: work

  - `id: string`

    Work identifier (e.g., `work_...`)

  - `acknowledged_at: string or null`

    RFC 3339 timestamp when the work item was acknowledged and assigned to a self-hosted sandbox

  - `created_at: string`

    RFC 3339 timestamp when work was created

  - `data: BetaSessionWorkData`

    The actual work to be performed

    - `type: "session"`

      Type of work data

    - `id: string`

      Session identifier (e.g., `session_...`)

  - `environment_id: string`

    Identifier of the environment this work item belongs to (e.g., `env_...`)

  - `latest_heartbeat_at: string or null`

    RFC 3339 timestamp of the most recent heartbeat

  - `metadata: map[string]`

    User-provided metadata key-value pairs associated with this work item

  - `secret: string or null`

    Credential payload used by the environment worker to execute this work item. May be populated when polling for work; null on all other retrieval paths.

  - `started_at: string or null`

    RFC 3339 timestamp when work execution started

  - `state: "queued" or "starting" or "active" or 2 more`

    Current state of the work item

    - `"queued"`

    - `"starting"`

    - `"active"`

    - `"stopping"`

    - `"stopped"`

  - `stop_requested_at: string or null`

    RFC 3339 timestamp when a stop was requested

  - `stopped_at: string or null`

    RFC 3339 timestamp when work execution stopped

### Example

```bash
curl https://api.anthropic.com/v1/environments/$ENVIRONMENT_ID/work/$WORK_ID/ack \
    -X POST \
    -H 'Content-Length: 0' \
    -H 'anthropic-version: 2026-10-21' \
    -H 'anthropic-beta: managed-agents-2026-04-01' \
    -H "Authorization: Bearer $ANTHROPIC_API_KEY"
```

#### Response (200)

```json
{
  "id": "id",
  "acknowledged_at": "acknowledged_at",
  "created_at": "created_at",
  "data": {
    "id": "id",
    "type": "session"
  },
  "environment_id": "environment_id",
  "latest_heartbeat_at": "latest_heartbeat_at",
  "metadata": {
    "foo": "string"
  },
  "secret": "secret",
  "started_at": "started_at",
  "state": "queued",
  "stop_requested_at": "stop_requested_at",
  "stopped_at": "stopped_at",
  "type": "work"
}
```

### Example (Claude Platform on AWS)

```bash
curl https://aws-external-anthropic.$AWS_REGION.api.aws/v1/environments/$ENVIRONMENT_ID/work/$WORK_ID/ack \
    -X POST \
    -H 'anthropic-version: 2026-10-21' \
    -H 'anthropic-beta: managed-agents-2026-04-01' \
    --aws-sigv4 "aws:amz:$AWS_REGION:aws-external-anthropic" \
    --user "$AWS_ACCESS_KEY_ID:$AWS_SECRET_ACCESS_KEY" \
    -H "x-amz-security-token: $AWS_SESSION_TOKEN" \
    -H "anthropic-workspace-id: $ANTHROPIC_AWS_WORKSPACE_ID"
```

### Example (Google Cloud, Anthropic managed)

```bash
curl https://claude.googleapis.com/v1/projects/$ANTHROPIC_GOOGLE_CLOUD_PROJECT/locations/global/workspaces/$ANTHROPIC_GOOGLE_CLOUD_WORKSPACE_ID/invoke/v1/environments/$ENVIRONMENT_ID/work/$WORK_ID/ack \
    -X POST \
    -H 'Content-Length: 0' \
    -H 'anthropic-version: 2026-10-21' \
    -H 'anthropic-beta: managed-agents-2026-04-01' \
    -H "Authorization: Bearer $(gcloud auth application-default print-access-token)"
```

## Record Heartbeat

**POST** `/v1/environments/{environment_id}/work/{work_id}/heartbeat`

Note: the pre-built environment worker in the SDKs and CLI calls this endpoint automatically to orchestrate sessions in self-hosted sandbox environments. It is documented here for reference; you do not need to call it directly.

Record a heartbeat to maintain the lease on a work item.

### Path parameters

- `environment_id: string`

- `work_id: string`

### Query parameters

- `desired_ttl_seconds: optional number`

  Desired time to live (TTL) of the lease, in seconds

- `expected_last_heartbeat: optional string`

  Expected `last_heartbeat` value for a conditional update (optimistic concurrency). For the first heartbeat, send the literal `NO_HEARTBEAT` to claim an unclaimed lease. For subsequent heartbeats, echo the server's previous `last_heartbeat` value exactly. The server returns 412 Precondition Failed if the stored value does not match. It does not compare the value when the work item is `stopping` or `stopped`.
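
The conditional update chains each heartbeat to the previous response. A minimal sketch, where `send_heartbeat` is a hypothetical helper and the 60-second TTL is an arbitrary choice.

```bash
# Hypothetical helper: $1 is NO_HEARTBEAT or the previous last_heartbeat value.
# Prints the new last_heartbeat; fails on any HTTP error, including 412.
send_heartbeat() {
  # -G moves the encoded data into the query string; -X POST keeps the method as POST.
  body=$(curl -sSf -G -X POST \
    "https://api.anthropic.com/v1/environments/$ENVIRONMENT_ID/work/$WORK_ID/heartbeat" \
    --data-urlencode "expected_last_heartbeat=$1" \
    --data-urlencode "desired_ttl_seconds=60" \
    -H 'Content-Length: 0' \
    -H 'anthropic-version: 2026-10-21' \
    -H 'anthropic-beta: managed-agents-2026-04-01' \
    -H "Authorization: Bearer $ANTHROPIC_API_KEY") || return 1
  printf '%s\n' "$body" | sed -n 's/.*"last_heartbeat": *"\([^"]*\)".*/\1/p'
}
```

Claim the lease with `last=$(send_heartbeat NO_HEARTBEAT)`, then renew it with `last=$(send_heartbeat "$last")`. URL encoding matters because an RFC 3339 offset can contain `+`, which many servers decode as a space in a query string.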

### Headers

- `"anthropic-version": optional string`

  The version of the Claude API you want to use.

  Read more about [versioning and our version history](https://platform.claude.com/docs/en/api/versioning?sdk=http).

- `"anthropic-beta": optional array of AnthropicBeta`

  Optional header to specify the beta version(s) you want to use.

  - `string`

  - `"computer-use-2024-10-22"`

  - `"computer-use-2025-01-24"`

  - `"output-128k-2025-02-19"`

  - `"mcp-client-2025-04-04"`

  - `"mcp-client-2025-11-20"`

  - `"dev-full-thinking-2025-05-14"`

  - `"interleaved-thinking-2025-05-14"`

  - `"code-execution-2025-05-22"`

  - `"context-1m-2025-08-07"`

  - `"context-management-2025-06-27"`

  - `"model-context-window-exceeded-2025-08-26"`

  - `"fast-mode-2026-02-01"`

  - `"output-300k-2026-03-24"`

  - `"user-profiles-2026-03-24"`

  - `"user-profiles-2026-08-18"`

  - `"user-profiles-2026-09-04"`

  - `"advisor-tool-2026-03-01"`

  - `"managed-agents-2026-04-01"`

  - `"dreaming-2026-04-21"`

  - `"thinking-token-count-2026-05-13"`

  - `"server-side-fallback-2026-06-01"`

  - `"server-side-fallback-2026-07-01"`

  - `"fallback-credit-2026-06-01"`

  - `"fallback-credit-2026-07-01"`

  - `"agent-memory-2026-07-22"`

  - `"mid-conversation-tool-changes-2026-07-01"`

  - `"compact-2026-01-12"`

  - `"computer-use-2025-11-24"`

  - `"mcp-tunnels-2026-06-22"`

  - `"structured-outputs-2025-11-13"`

  - `"task-budgets-2026-03-13"`

  - `"thinking-display-updates-2026-08-18"`

  - `"mid-conversation-output-config-2026-07-01"`

  - `"thinking-binding-controls-2026-08-01"`

  - `"mid-conversation-system-clear-at-2026-08-21"`

  - `"compact-2026-09-04"`

  - `"inline-tools-2026-09-15"`

  - `"mcp-client-2026-09-15"`

  - `"ce-plugins-2026-09-01"`

  - `"spend-limit-reads-2026-09-26"`

  - `"telemetry-destinations-2026-08-11"`

  - `"webhooks-2026-10-07"`

  - `"admin-user-sign-out-2026-10-08"`

  - `"message-threads-2026-08-12"`

  - `"analytics-usage-cost-2026-08-24"`

  - `"experimental-claude-tag-2026-10-21"`

  - `"admin-ip-allowlist-2026-10-22"`

  - `"ce-claude-code-managed-settings-2026-10-06"`

  - `"ce-connectors-2026-09-16"`

  - `"ce-project-tags-2026-10-09"`

  - `"efs-2026-10-01"`

  - `"google-managed-data-controls-2026-09-01"`

  - `"mcp-client-2026-11-21"`

  - `"platform-efs-attestation-2026-11-05"`

  - `"resumption-2026-10-08"`

  - `"thinking-display-titles-2026-12-01"`

  - `"user-profiles-billing-2026-10-01"`

### Returns

- `BetaSelfHostedWorkHeartbeatResponse object`

  Response after recording a heartbeat for a work item.

  - `type: "work_heartbeat"`

    The type of response

    default: work_heartbeat

  - `last_heartbeat: string`

    RFC 3339 timestamp of the most recent heartbeat recorded for this work item, or an empty string if none has been recorded

  - `lease_extended: boolean`

    Whether the heartbeat succeeded in extending the lease

  - `state: "queued" or "starting" or "active" or 2 more`

    Current state of the work item

    - `"queued"`

    - `"starting"`

    - `"active"`

    - `"stopping"`

    - `"stopped"`

  - `ttl_seconds: number`

    Effective TTL applied to the lease, in seconds
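
These fields give a worker enough to decide what to do next. The policy below is an assumption for illustration: `next_action` is a hypothetical helper that shuts down when a stop is underway or the lease was not extended, and otherwise waits one third of the effective TTL.

```bash
# Hypothetical helper: $1 is a heartbeat response body.
next_action() {
  state=$(printf '%s\n' "$1" | sed -n 's/.*"state": *"\([a-z]*\)".*/\1/p')
  extended=$(printf '%s\n' "$1" | sed -n 's/.*"lease_extended": *\([a-z]*\).*/\1/p')
  ttl=$(printf '%s\n' "$1" | sed -n 's/.*"ttl_seconds": *\([0-9]*\).*/\1/p')

  # Assumed policy: wind down if a stop is underway or the lease was not extended.
  if [ "$state" = "stopping" ] || [ "$state" = "stopped" ] || [ "$extended" != "true" ]; then
    echo "shutdown"
    return 0
  fi

  # Assumed policy: renew at a third of the effective TTL, waiting at least one second.
  interval=$(( ${ttl:-0} / 3 ))
  [ "$interval" -ge 1 ] || interval=1
  echo "sleep $interval"
}

next_action '{"lease_extended": true, "state": "active", "ttl_seconds": 60}'
# prints sleep 20
```

The interval uses the returned `ttl_seconds` rather than `desired_ttl_seconds`, since the returned value is the one applied to the lease.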

### Errors

Each code below is the value of `error.details.error_code` in the response body. Like any method, this one can also return the general [HTTP errors](https://platform.claude.com/docs/en/api/errors?sdk=http).

- `heartbeat_precondition_failed` (HTTP status 412)

  `expected_last_heartbeat` does not match the stored heartbeat, so another worker may hold the lease.
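
A 412 is worth separating from other failures, because resending the same stale value is unlikely to help. A minimal sketch; `heartbeat_outcome` and its labels are hypothetical.

```bash
# Hypothetical helper: $1 = expected last heartbeat, $2 = file that receives the response body.
heartbeat_outcome() {
  # -w prints the HTTP status code; -o writes the body to the given file.
  status=$(curl -sS -o "$2" -w '%{http_code}' -G -X POST \
    "https://api.anthropic.com/v1/environments/$ENVIRONMENT_ID/work/$WORK_ID/heartbeat" \
    --data-urlencode "expected_last_heartbeat=$1" \
    -H 'Content-Length: 0' \
    -H 'anthropic-version: 2026-10-21' \
    -H 'anthropic-beta: managed-agents-2026-04-01' \
    -H "Authorization: Bearer $ANTHROPIC_API_KEY")
  case "$status" in
    200) echo "recorded" ;;
    412) echo "lease-conflict" ;;  # Another worker may hold the lease.
    *) echo "other-error" ;;       # General HTTP or network error.
  esac
}
```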

### Example

```bash
curl https://api.anthropic.com/v1/environments/$ENVIRONMENT_ID/work/$WORK_ID/heartbeat \
    -X POST \
    -H 'Content-Length: 0' \
    -H 'anthropic-version: 2026-10-21' \
    -H 'anthropic-beta: managed-agents-2026-04-01' \
    -H "Authorization: Bearer $ANTHROPIC_API_KEY"
```

#### Response (200)

```json
{
  "last_heartbeat": "last_heartbeat",
  "lease_extended": true,
  "state": "queued",
  "ttl_seconds": 0,
  "type": "work_heartbeat"
}
```

### Example (Claude Platform on AWS)

```bash
curl https://aws-external-anthropic.$AWS_REGION.api.aws/v1/environments/$ENVIRONMENT_ID/work/$WORK_ID/heartbeat \
    -X POST \
    -H 'anthropic-version: 2026-10-21' \
    -H 'anthropic-beta: managed-agents-2026-04-01' \
    --aws-sigv4 "aws:amz:$AWS_REGION:aws-external-anthropic" \
    --user "$AWS_ACCESS_KEY_ID:$AWS_SECRET_ACCESS_KEY" \
    -H "x-amz-security-token: $AWS_SESSION_TOKEN" \
    -H "anthropic-workspace-id: $ANTHROPIC_AWS_WORKSPACE_ID"
```

### Example (Google Cloud, Anthropic managed)

```bash
curl https://claude.googleapis.com/v1/projects/$ANTHROPIC_GOOGLE_CLOUD_PROJECT/locations/global/workspaces/$ANTHROPIC_GOOGLE_CLOUD_WORKSPACE_ID/invoke/v1/environments/$ENVIRONMENT_ID/work/$WORK_ID/heartbeat \
    -X POST \
    -H 'Content-Length: 0' \
    -H 'anthropic-version: 2026-10-21' \
    -H 'anthropic-beta: managed-agents-2026-04-01' \
    -H "Authorization: Bearer $(gcloud auth application-default print-access-token)"
```

## Stop Work

**POST** `/v1/environments/{environment_id}/work/{work_id}/stop`

Stop a work item. Shutdown is graceful by default, or immediate when `force` is `true`.

### Path parameters

- `environment_id: string`

- `work_id: string`

### Headers

- `"anthropic-version": optional string`

  The version of the Claude API you want to use.

  Read more about [versioning and our version history](https://platform.claude.com/docs/en/api/versioning?sdk=http).

- `"anthropic-beta": optional array of AnthropicBeta`

  Optional header to specify the beta version(s) you want to use.

  - `string`

  - `"computer-use-2024-10-22"`

  - `"computer-use-2025-01-24"`

  - `"output-128k-2025-02-19"`

  - `"mcp-client-2025-04-04"`

  - `"mcp-client-2025-11-20"`

  - `"dev-full-thinking-2025-05-14"`

  - `"interleaved-thinking-2025-05-14"`

  - `"code-execution-2025-05-22"`

  - `"context-1m-2025-08-07"`

  - `"context-management-2025-06-27"`

  - `"model-context-window-exceeded-2025-08-26"`

  - `"fast-mode-2026-02-01"`

  - `"output-300k-2026-03-24"`

  - `"user-profiles-2026-03-24"`

  - `"user-profiles-2026-08-18"`

  - `"user-profiles-2026-09-04"`

  - `"advisor-tool-2026-03-01"`

  - `"managed-agents-2026-04-01"`

  - `"dreaming-2026-04-21"`

  - `"thinking-token-count-2026-05-13"`

  - `"server-side-fallback-2026-06-01"`

  - `"server-side-fallback-2026-07-01"`

  - `"fallback-credit-2026-06-01"`

  - `"fallback-credit-2026-07-01"`

  - `"agent-memory-2026-07-22"`

  - `"mid-conversation-tool-changes-2026-07-01"`

  - `"compact-2026-01-12"`

  - `"computer-use-2025-11-24"`

  - `"mcp-tunnels-2026-06-22"`

  - `"structured-outputs-2025-11-13"`

  - `"task-budgets-2026-03-13"`

  - `"thinking-display-updates-2026-08-18"`

  - `"mid-conversation-output-config-2026-07-01"`

  - `"thinking-binding-controls-2026-08-01"`

  - `"mid-conversation-system-clear-at-2026-08-21"`

  - `"compact-2026-09-04"`

  - `"inline-tools-2026-09-15"`

  - `"mcp-client-2026-09-15"`

  - `"ce-plugins-2026-09-01"`

  - `"spend-limit-reads-2026-09-26"`

  - `"telemetry-destinations-2026-08-11"`

  - `"webhooks-2026-10-07"`

  - `"admin-user-sign-out-2026-10-08"`

  - `"message-threads-2026-08-12"`

  - `"analytics-usage-cost-2026-08-24"`

  - `"experimental-claude-tag-2026-10-21"`

  - `"admin-ip-allowlist-2026-10-22"`

  - `"ce-claude-code-managed-settings-2026-10-06"`

  - `"ce-connectors-2026-09-16"`

  - `"ce-project-tags-2026-10-09"`

  - `"efs-2026-10-01"`

  - `"google-managed-data-controls-2026-09-01"`

  - `"mcp-client-2026-11-21"`

  - `"platform-efs-attestation-2026-11-05"`

  - `"resumption-2026-10-08"`

  - `"thinking-display-titles-2026-12-01"`

  - `"user-profiles-billing-2026-10-01"`

- `"anthropic-workspace-id": optional string`

  Optional header to select the Workspace for this request. The value is a Workspace ID (for example, `wrkspc_011CZkZaBF1tNoB5wlCeusgy`).

  Only needed for credentials that can act on more than one Workspace. A credential that belongs to a specific Workspace may omit it; if sent, it must match that Workspace.

### Body parameters

- `force: optional boolean`

  If `true`, stop the work immediately without a graceful shutdown

  default: false
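
Graceful and forced stops differ only in the request body. A minimal sketch, where `stop_work` and its `force` argument are hypothetical.

```bash
# Hypothetical helper: pass "force" as $1 to skip graceful shutdown.
stop_work() {
  if [ "${1:-}" = "force" ]; then
    body='{"force": true}'
  else
    body='{}'  # force defaults to false, so the stop is graceful.
  fi
  # -d makes curl send a POST request.
  curl -sS "https://api.anthropic.com/v1/environments/$ENVIRONMENT_ID/work/$WORK_ID/stop" \
    -H 'Content-Type: application/json' \
    -H 'anthropic-version: 2026-10-21' \
    -H 'anthropic-beta: managed-agents-2026-04-01' \
    -H "Authorization: Bearer $ANTHROPIC_API_KEY" \
    -d "$body"
}
```

Call `stop_work` for a graceful shutdown or `stop_work force` for an immediate one.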

### Returns

- `BetaSelfHostedWork object`

  Work resource representing a unit of work in a self-hosted environment.

  Work items are queued when sessions are created or when long-dormant sessions
  receive new messages. The environment worker polls for work to execute in a
  self-hosted sandbox.

  - `type: "work"`

    The type of object (always `work`)

    default: work

  - `id: string`

    Work identifier (e.g., `work_...`)

  - `acknowledged_at: string or null`

    RFC 3339 timestamp when the work item was acknowledged and assigned to a self-hosted sandbox

  - `created_at: string`

    RFC 3339 timestamp when work was created

  - `data: BetaSessionWorkData`

    The actual work to be performed

    - `type: "session"`

      Type of work data

    - `id: string`

      Session identifier (e.g., `session_...`)

  - `environment_id: string`

    Identifier of the environment this work item belongs to (e.g., `env_...`)

  - `latest_heartbeat_at: string or null`

    RFC 3339 timestamp of the most recent heartbeat

  - `metadata: map[string]`

    User-provided metadata key-value pairs associated with this work item

  - `secret: string or null`

    Credential payload used by the environment worker to execute this work item. May be populated when polling for work; null on all other retrieval paths.

  - `started_at: string or null`

    RFC 3339 timestamp when work execution started

  - `state: "queued" or "starting" or "active" or 2 more`

    Current state of the work item

    - `"queued"`

    - `"starting"`

    - `"active"`

    - `"stopping"`

    - `"stopped"`

  - `stop_requested_at: string or null`

    RFC 3339 timestamp when a stop was requested

  - `stopped_at: string or null`

    RFC 3339 timestamp when work execution stopped

### Errors

Any method can also return the general [HTTP errors](https://platform.claude.com/docs/en/api/errors?sdk=http).

Each code below is the value of `error.details.error_code` in the response body.

- `claude_code_key_creator_not_member` (HTTP status 400)

  The API key belongs to the Claude Code workspace, and the user who created it is no longer a member of the organization or of that workspace.

- `organization_on_hold` (HTTP status 400)

  Anthropic has disabled the organization for trust and safety reasons. An organization disabled for any other reason, such as billing, does not get this code. `appeal_url`, when present, is where the organization can appeal.

### Example

```bash
curl https://api.anthropic.com/v1/environments/$ENVIRONMENT_ID/work/$WORK_ID/stop \
    -H 'Content-Type: application/json' \
    -H 'anthropic-version: 2026-10-21' \
    -H 'anthropic-beta: managed-agents-2026-04-01' \
    -H "Authorization: Bearer $ANTHROPIC_API_KEY" \
    -d '{}'
```

#### Response (200)

```json
{
  "id": "id",
  "acknowledged_at": "acknowledged_at",
  "created_at": "created_at",
  "data": {
    "id": "id",
    "type": "session"
  },
  "environment_id": "environment_id",
  "latest_heartbeat_at": "latest_heartbeat_at",
  "metadata": {
    "foo": "string"
  },
  "secret": "secret",
  "started_at": "started_at",
  "state": "queued",
  "stop_requested_at": "stop_requested_at",
  "stopped_at": "stopped_at",
  "type": "work"
}
```
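
To skip the graceful shutdown, send `force` in the request body. The sketch below wraps both cases in one function; the name `stop_work` and its `force` argument are hypothetical, while the URL and headers mirror the request above.

```bash
# stop_work is a hypothetical helper, not part of the API.
# Usage: stop_work ENVIRONMENT_ID WORK_ID [force]
stop_work() {
  local body='{}' # omitting "force" falls back to its default, false
  if [ "${3:-}" = force ]; then
    body='{"force": true}' # stop immediately, without a graceful shutdown
  fi
  curl -sS "https://api.anthropic.com/v1/environments/$1/work/$2/stop" \
      -H 'Content-Type: application/json' \
      -H 'anthropic-version: 2026-10-21' \
      -H 'anthropic-beta: managed-agents-2026-04-01' \
      -H "Authorization: Bearer $ANTHROPIC_API_KEY" \
      -d "$body"
}
```

For example, `stop_work "$ENVIRONMENT_ID" "$WORK_ID" force` sends `{"force": true}`.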

### Example (Claude Platform on AWS)

```bash
curl https://aws-external-anthropic.$AWS_REGION.api.aws/v1/environments/$ENVIRONMENT_ID/work/$WORK_ID/stop \
    -H 'Content-Type: application/json' \
    -H 'anthropic-version: 2026-10-21' \
    -H 'anthropic-beta: managed-agents-2026-04-01' \
    --aws-sigv4 "aws:amz:$AWS_REGION:aws-external-anthropic" \
    --user "$AWS_ACCESS_KEY_ID:$AWS_SECRET_ACCESS_KEY" \
    -H "x-amz-security-token: $AWS_SESSION_TOKEN" \
    -H "anthropic-workspace-id: $ANTHROPIC_AWS_WORKSPACE_ID" \
    -d '{}'
```

### Example (Google Cloud, Anthropic managed)

```bash
curl https://claude.googleapis.com/v1/projects/$ANTHROPIC_GOOGLE_CLOUD_PROJECT/locations/global/workspaces/$ANTHROPIC_GOOGLE_CLOUD_WORKSPACE_ID/invoke/v1/environments/$ENVIRONMENT_ID/work/$WORK_ID/stop \
    -H 'Content-Type: application/json' \
    -H 'anthropic-version: 2026-10-21' \
    -H 'anthropic-beta: managed-agents-2026-04-01' \
    -H "Authorization: Bearer $(gcloud auth application-default print-access-token)" \
    -d '{}'
```

## List Work Items

**GET** `/v1/environments/{environment_id}/work`

List work items in an environment.

This endpoint accepts the environment key as a bearer token. It rejects a Claude API key. On [Claude Platform on AWS](https://platform.claude.com/docs/en/build-with-claude/claude-platform-on-aws?sdk=http) or [Claude Models on Google Cloud (Anthropic managed)](https://platform.claude.com/docs/en/build-with-claude/claude-models-on-google-cloud/anthropic-managed?sdk=http), use that platform's credentials instead.

### Path parameters

- `environment_id: string`

### Query parameters

- `limit: optional number`

  Maximum number of work items to return

  default: 20, minimum: 1, maximum: 1000

- `page: optional string`

  Opaque pagination cursor, taken from the `next_page` field of the previous response

### Headers

- `"anthropic-version": optional string`

  The version of the Claude API you want to use.

  Read more about versioning and our version history [here](https://platform.claude.com/docs/en/api/versioning?sdk=http).

- `"anthropic-beta": optional array of AnthropicBeta`

  Optional header to specify the beta version(s) you want to use.

  - `string`

  - `"computer-use-2024-10-22"`

  - `"computer-use-2025-01-24"`

  - `"output-128k-2025-02-19"`

  - `"mcp-client-2025-04-04"`

  - `"mcp-client-2025-11-20"`

  - `"dev-full-thinking-2025-05-14"`

  - `"interleaved-thinking-2025-05-14"`

  - `"code-execution-2025-05-22"`

  - `"context-1m-2025-08-07"`

  - `"context-management-2025-06-27"`

  - `"model-context-window-exceeded-2025-08-26"`

  - `"fast-mode-2026-02-01"`

  - `"output-300k-2026-03-24"`

  - `"user-profiles-2026-03-24"`

  - `"user-profiles-2026-08-18"`

  - `"user-profiles-2026-09-04"`

  - `"advisor-tool-2026-03-01"`

  - `"managed-agents-2026-04-01"`

  - `"dreaming-2026-04-21"`

  - `"thinking-token-count-2026-05-13"`

  - `"server-side-fallback-2026-06-01"`

  - `"server-side-fallback-2026-07-01"`

  - `"fallback-credit-2026-06-01"`

  - `"fallback-credit-2026-07-01"`

  - `"agent-memory-2026-07-22"`

  - `"mid-conversation-tool-changes-2026-07-01"`

  - `"compact-2026-01-12"`

  - `"computer-use-2025-11-24"`

  - `"mcp-tunnels-2026-06-22"`

  - `"structured-outputs-2025-11-13"`

  - `"task-budgets-2026-03-13"`

  - `"thinking-display-updates-2026-08-18"`

  - `"mid-conversation-output-config-2026-07-01"`

  - `"thinking-binding-controls-2026-08-01"`

  - `"mid-conversation-system-clear-at-2026-08-21"`

  - `"compact-2026-09-04"`

  - `"inline-tools-2026-09-15"`

  - `"mcp-client-2026-09-15"`

  - `"ce-plugins-2026-09-01"`

  - `"spend-limit-reads-2026-09-26"`

  - `"telemetry-destinations-2026-08-11"`

  - `"webhooks-2026-10-07"`

  - `"admin-user-sign-out-2026-10-08"`

  - `"message-threads-2026-08-12"`

  - `"analytics-usage-cost-2026-08-24"`

  - `"experimental-claude-tag-2026-10-21"`

  - `"admin-ip-allowlist-2026-10-22"`

  - `"ce-claude-code-managed-settings-2026-10-06"`

  - `"ce-connectors-2026-09-16"`

  - `"ce-project-tags-2026-10-09"`

  - `"efs-2026-10-01"`

  - `"google-managed-data-controls-2026-09-01"`

  - `"mcp-client-2026-11-21"`

  - `"platform-efs-attestation-2026-11-05"`

  - `"resumption-2026-10-08"`

  - `"thinking-display-titles-2026-12-01"`

  - `"user-profiles-billing-2026-10-01"`

### Returns

- `BetaSelfHostedWorkListResponse object`

  Response when listing work items with cursor-based pagination.

  - `data: array of BetaSelfHostedWork`

    List of work items

    - `type: "work"`

      The type of object (always `work`)

      default: work

    - `id: string`

      Work identifier (e.g., `work_...`)

    - `acknowledged_at: string or null`

      RFC 3339 timestamp when the work item was acknowledged and assigned to a self-hosted sandbox

    - `created_at: string`

      RFC 3339 timestamp when the work item was created

    - `data: BetaSessionWorkData`

      The actual work to be performed

      - `type: "session"`

        Type of work data

      - `id: string`

        Session identifier (e.g., `session_...`)

    - `environment_id: string`

      Environment identifier this work belongs to (e.g., `env_...`)

    - `latest_heartbeat_at: string or null`

      RFC 3339 timestamp of the most recent heartbeat

    - `metadata: map[string]`

      User-provided metadata key-value pairs associated with this work item

    - `secret: string or null`

      Credential payload used by the environment worker to execute this work item. May be populated when polling for work; null on all other retrieval paths.

    - `started_at: string or null`

      RFC 3339 timestamp when work execution started

    - `state: "queued" or "starting" or "active" or 2 more`

      Current state of the work item

      - `"queued"`

      - `"starting"`

      - `"active"`

      - `"stopping"`

      - `"stopped"`

    - `stop_requested_at: string or null`

      RFC 3339 timestamp when a stop was requested

    - `stopped_at: string or null`

      RFC 3339 timestamp when work execution stopped

  - `next_page: string or null`

    Opaque cursor for fetching the next page of results

### Example

```bash
curl https://api.anthropic.com/v1/environments/$ENVIRONMENT_ID/work \
    -H 'anthropic-version: 2026-10-21' \
    -H 'anthropic-beta: managed-agents-2026-04-01' \
    -H "Authorization: Bearer $ANTHROPIC_API_KEY"
```

#### Response (200)

```json
{
  "data": [
    {
      "id": "id",
      "acknowledged_at": "acknowledged_at",
      "created_at": "created_at",
      "data": {
        "id": "id",
        "type": "session"
      },
      "environment_id": "environment_id",
      "latest_heartbeat_at": "latest_heartbeat_at",
      "metadata": {
        "foo": "string"
      },
      "secret": "secret",
      "started_at": "started_at",
      "state": "queued",
      "stop_requested_at": "stop_requested_at",
      "stopped_at": "stopped_at",
      "type": "work"
    }
  ],
  "next_page": "next_page"
}
```
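
To read every page, pass each response's `next_page` value back as the `page` query parameter. A minimal sketch, assuming that a null `next_page` marks the last page and that the last `next_page` key in the body is the top-level one, as in the sample response. The function name `list_all_work`, the variable `ANTHROPIC_ENVIRONMENT_KEY`, and the page size of 100 are hypothetical.

```bash
# list_all_work is a hypothetical helper that prints each page of results.
# ANTHROPIC_ENVIRONMENT_KEY is an assumed variable holding the environment key.
# Usage: list_all_work ENVIRONMENT_ID
list_all_work() {
  local page='' response
  while :; do
    # -G sends the --data-urlencode values as query parameters.
    response=$(curl -sS --fail -G "https://api.anthropic.com/v1/environments/$1/work" \
        --data-urlencode 'limit=100' \
        ${page:+--data-urlencode "page=$page"} \
        -H 'anthropic-version: 2026-10-21' \
        -H 'anthropic-beta: managed-agents-2026-04-01' \
        -H "Authorization: Bearer $ANTHROPIC_ENVIRONMENT_KEY") || return 1
    printf '%s\n' "$response"
    # Assumption: the last "next_page" match is the cursor; null yields ''.
    page=$(printf '%s\n' "$response" \
        | grep -oE '"next_page": *("[^"]*"|null)' | tail -n 1 | cut -d'"' -f4)
    [ -n "$page" ] || break
  done
}
```

The cursor is opaque, so the sketch URL-encodes it and sends it back unchanged. Text matching keeps the example dependency-free; a JSON parser such as `jq` is more robust.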

### Example (Claude Platform on AWS)

```bash
curl https://aws-external-anthropic.$AWS_REGION.api.aws/v1/environments/$ENVIRONMENT_ID/work \
    -H 'anthropic-version: 2026-10-21' \
    -H 'anthropic-beta: managed-agents-2026-04-01' \
    --aws-sigv4 "aws:amz:$AWS_REGION:aws-external-anthropic" \
    --user "$AWS_ACCESS_KEY_ID:$AWS_SECRET_ACCESS_KEY" \
    -H "x-amz-security-token: $AWS_SESSION_TOKEN" \
    -H "anthropic-workspace-id: $ANTHROPIC_AWS_WORKSPACE_ID"
```

### Example (Google Cloud, Anthropic managed)

```bash
curl https://claude.googleapis.com/v1/projects/$ANTHROPIC_GOOGLE_CLOUD_PROJECT/locations/global/workspaces/$ANTHROPIC_GOOGLE_CLOUD_WORKSPACE_ID/invoke/v1/environments/$ENVIRONMENT_ID/work \
    -H 'anthropic-version: 2026-10-21' \
    -H 'anthropic-beta: managed-agents-2026-04-01' \
    -H "Authorization: Bearer $(gcloud auth application-default print-access-token)"
```

## Update Work Item

**POST** `/v1/environments/{environment_id}/work/{work_id}`

Update work item metadata with merge semantics: keys in the request are upserted or deleted, and all other keys are left unchanged.

This endpoint accepts a Claude API key. It rejects the environment key and the work item's `secret`. On [Claude Platform on AWS](https://platform.claude.com/docs/en/build-with-claude/claude-platform-on-aws?sdk=http) or [Claude Models on Google Cloud (Anthropic managed)](https://platform.claude.com/docs/en/build-with-claude/claude-models-on-google-cloud/anthropic-managed?sdk=http), use that platform's credentials instead.

### Path parameters

- `environment_id: string`

- `work_id: string`

### Headers

- `"anthropic-version": optional string`

  The version of the Claude API you want to use.

  Read more about versioning and our version history [here](https://platform.claude.com/docs/en/api/versioning?sdk=http).

- `"anthropic-beta": optional array of AnthropicBeta`

  Optional header to specify the beta version(s) you want to use.

  - `string`

  - `"computer-use-2024-10-22"`

  - `"computer-use-2025-01-24"`

  - `"output-128k-2025-02-19"`

  - `"mcp-client-2025-04-04"`

  - `"mcp-client-2025-11-20"`

  - `"dev-full-thinking-2025-05-14"`

  - `"interleaved-thinking-2025-05-14"`

  - `"code-execution-2025-05-22"`

  - `"context-1m-2025-08-07"`

  - `"context-management-2025-06-27"`

  - `"model-context-window-exceeded-2025-08-26"`

  - `"fast-mode-2026-02-01"`

  - `"output-300k-2026-03-24"`

  - `"user-profiles-2026-03-24"`

  - `"user-profiles-2026-08-18"`

  - `"user-profiles-2026-09-04"`

  - `"advisor-tool-2026-03-01"`

  - `"managed-agents-2026-04-01"`

  - `"dreaming-2026-04-21"`

  - `"thinking-token-count-2026-05-13"`

  - `"server-side-fallback-2026-06-01"`

  - `"server-side-fallback-2026-07-01"`

  - `"fallback-credit-2026-06-01"`

  - `"fallback-credit-2026-07-01"`

  - `"agent-memory-2026-07-22"`

  - `"mid-conversation-tool-changes-2026-07-01"`

  - `"compact-2026-01-12"`

  - `"computer-use-2025-11-24"`

  - `"mcp-tunnels-2026-06-22"`

  - `"structured-outputs-2025-11-13"`

  - `"task-budgets-2026-03-13"`

  - `"thinking-display-updates-2026-08-18"`

  - `"mid-conversation-output-config-2026-07-01"`

  - `"thinking-binding-controls-2026-08-01"`

  - `"mid-conversation-system-clear-at-2026-08-21"`

  - `"compact-2026-09-04"`

  - `"inline-tools-2026-09-15"`

  - `"mcp-client-2026-09-15"`

  - `"ce-plugins-2026-09-01"`

  - `"spend-limit-reads-2026-09-26"`

  - `"telemetry-destinations-2026-08-11"`

  - `"webhooks-2026-10-07"`

  - `"admin-user-sign-out-2026-10-08"`

  - `"message-threads-2026-08-12"`

  - `"analytics-usage-cost-2026-08-24"`

  - `"experimental-claude-tag-2026-10-21"`

  - `"admin-ip-allowlist-2026-10-22"`

  - `"ce-claude-code-managed-settings-2026-10-06"`

  - `"ce-connectors-2026-09-16"`

  - `"ce-project-tags-2026-10-09"`

  - `"efs-2026-10-01"`

  - `"google-managed-data-controls-2026-09-01"`

  - `"mcp-client-2026-11-21"`

  - `"platform-efs-attestation-2026-11-05"`

  - `"resumption-2026-10-08"`

  - `"thinking-display-titles-2026-12-01"`

  - `"user-profiles-billing-2026-10-01"`

- `"anthropic-workspace-id": optional string`

  Optional header to select the Workspace for this request. The value is a Workspace ID (for example, `wrkspc_011CZkZaBF1tNoB5wlCeusgy`).

  Only needed for credentials that can act on more than one Workspace. A credential that belongs to a specific Workspace may omit it; if sent, it must match that Workspace.

### Body parameters

- `metadata: map[string]`

  Metadata patch. Set a key to a string to upsert it, or to null to delete it. Omit the field to preserve existing metadata.

### Returns

- `BetaSelfHostedWork object`

  Work resource representing a unit of work in a self-hosted environment.

  Work items are queued when sessions are created or when long-dormant sessions
  receive new messages. The environment worker polls for work to execute in a
  self-hosted sandbox.

  - `type: "work"`

    The type of object (always `work`)

    default: work

  - `id: string`

    Work identifier (e.g., `work_...`)

  - `acknowledged_at: string or null`

    RFC 3339 timestamp when the work item was acknowledged and assigned to a self-hosted sandbox

  - `created_at: string`

    RFC 3339 timestamp when the work item was created

  - `data: BetaSessionWorkData`

    The actual work to be performed

    - `type: "session"`

      Type of work data

    - `id: string`

      Session identifier (e.g., `session_...`)

  - `environment_id: string`

    Environment identifier this work belongs to (e.g., `env_...`)

  - `latest_heartbeat_at: string or null`

    RFC 3339 timestamp of the most recent heartbeat

  - `metadata: map[string]`

    User-provided metadata key-value pairs associated with this work item

  - `secret: string or null`

    Credential payload used by the environment worker to execute this work item. May be populated when polling for work; null on all other retrieval paths.

  - `started_at: string or null`

    RFC 3339 timestamp when work execution started

  - `state: "queued" or "starting" or "active" or 2 more`

    Current state of the work item

    - `"queued"`

    - `"starting"`

    - `"active"`

    - `"stopping"`

    - `"stopped"`

  - `stop_requested_at: string or null`

    RFC 3339 timestamp when a stop was requested

  - `stopped_at: string or null`

    RFC 3339 timestamp when work execution stopped

### Errors

Any method can also return the general [HTTP errors](https://platform.claude.com/docs/en/api/errors?sdk=http).

Each code below is the value of `error.details.error_code` in the response body.

- `claude_code_key_creator_not_member` (HTTP status 400)

  The API key belongs to the Claude Code workspace, and the user who created it is no longer a member of the organization or of that workspace.

- `invalid_metadata` (HTTP status 400)

  `metadata` has too many keys, a key or value that is too long, or a reserved key. The message names each problem.

- `organization_on_hold` (HTTP status 400)

  Anthropic has disabled the organization for trust and safety reasons. An organization disabled for any other reason, such as billing, does not get this code. `appeal_url`, when present, is where the organization can appeal.
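
All three codes share HTTP status 400, so a client has to read `error_code` to tell them apart. A minimal sketch, assuming the first `error_code` key found is the one under `error.details`; the function name `explain_error` and its messages are hypothetical.

```bash
# explain_error is a hypothetical helper. It reads an error body on stdin.
explain_error() {
  local code
  # Assumption: the matched "error_code" is error.details.error_code.
  code=$(sed -n 's/.*"error_code": *"\([^"]*\)".*/\1/p' | head -n 1)
  case "$code" in
    invalid_metadata)
      echo 'fix the metadata problems named in the message' ;;
    claude_code_key_creator_not_member)
      echo 'the key creator is no longer a member' ;;
    organization_on_hold)
      echo 'organization disabled; check appeal_url' ;;
    *)
      echo 'see the general HTTP errors' ;; # missing or unrecognized code
  esac
}
```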

### Example

```bash
curl https://api.anthropic.com/v1/environments/$ENVIRONMENT_ID/work/$WORK_ID \
    -H 'Content-Type: application/json' \
    -H 'anthropic-version: 2026-10-21' \
    -H 'anthropic-beta: managed-agents-2026-04-01' \
    -H "Authorization: Bearer $ANTHROPIC_API_KEY" \
    -d '{
          "metadata": {
            "foo": "string"
          }
        }'
```

#### Response (200)

```json
{
  "id": "id",
  "acknowledged_at": "acknowledged_at",
  "created_at": "created_at",
  "data": {
    "id": "id",
    "type": "session"
  },
  "environment_id": "environment_id",
  "latest_heartbeat_at": "latest_heartbeat_at",
  "metadata": {
    "foo": "string"
  },
  "secret": "secret",
  "started_at": "started_at",
  "state": "queued",
  "stop_requested_at": "stop_requested_at",
  "stopped_at": "stopped_at",
  "type": "work"
}
```
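
One patch can upsert some keys and delete others. The sketch below wraps the request so the caller supplies only the patch object; the name `patch_work_metadata` and the key `owner` are hypothetical.

```bash
# patch_work_metadata is a hypothetical helper, not part of the API.
# Usage: patch_work_metadata ENVIRONMENT_ID WORK_ID PATCH_JSON
patch_work_metadata() {
  curl -sS "https://api.anthropic.com/v1/environments/$1/work/$2" \
      -H 'Content-Type: application/json' \
      -H 'anthropic-version: 2026-10-21' \
      -H 'anthropic-beta: managed-agents-2026-04-01' \
      -H "Authorization: Bearer $ANTHROPIC_API_KEY" \
      -d "{\"metadata\": $3}"
}

# Upsert the hypothetical key "owner" and delete "foo" in one request:
#   patch_work_metadata "$ENVIRONMENT_ID" "$WORK_ID" '{"owner": "team-a", "foo": null}'
```

The third argument is inserted into the body verbatim, so it must already be a valid JSON object.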

### Example (Claude Platform on AWS)

```bash
curl https://aws-external-anthropic.$AWS_REGION.api.aws/v1/environments/$ENVIRONMENT_ID/work/$WORK_ID \
    -H 'Content-Type: application/json' \
    -H 'anthropic-version: 2026-10-21' \
    -H 'anthropic-beta: managed-agents-2026-04-01' \
    --aws-sigv4 "aws:amz:$AWS_REGION:aws-external-anthropic" \
    --user "$AWS_ACCESS_KEY_ID:$AWS_SECRET_ACCESS_KEY" \
    -H "x-amz-security-token: $AWS_SESSION_TOKEN" \
    -H "anthropic-workspace-id: $ANTHROPIC_AWS_WORKSPACE_ID" \
    -d '{
          "metadata": {
            "foo": "string"
          }
        }'
```

### Example (Google Cloud, Anthropic managed)

```bash
curl https://claude.googleapis.com/v1/projects/$ANTHROPIC_GOOGLE_CLOUD_PROJECT/locations/global/workspaces/$ANTHROPIC_GOOGLE_CLOUD_WORKSPACE_ID/invoke/v1/environments/$ENVIRONMENT_ID/work/$WORK_ID \
    -H 'Content-Type: application/json' \
    -H 'anthropic-version: 2026-10-21' \
    -H 'anthropic-beta: managed-agents-2026-04-01' \
    -H "Authorization: Bearer $(gcloud auth application-default print-access-token)" \
    -d '{
          "metadata": {
            "foo": "string"
          }
        }'
```

## Get Queue Statistics

**GET** `/v1/environments/{environment_id}/work/stats`

Get statistics about the work queue for an environment.

### Path parameters

- `environment_id: string`

### Headers

- `"anthropic-version": optional string`

  The version of the Claude API you want to use.

  Read more about versioning and our version history [here](https://platform.claude.com/docs/en/api/versioning?sdk=http).

- `"anthropic-beta": optional array of AnthropicBeta`

  Optional header to specify the beta version(s) you want to use.

  - `string`

  - `"computer-use-2024-10-22"`

  - `"computer-use-2025-01-24"`

  - `"output-128k-2025-02-19"`

  - `"mcp-client-2025-04-04"`

  - `"mcp-client-2025-11-20"`

  - `"dev-full-thinking-2025-05-14"`

  - `"interleaved-thinking-2025-05-14"`

  - `"code-execution-2025-05-22"`

  - `"context-1m-2025-08-07"`

  - `"context-management-2025-06-27"`

  - `"model-context-window-exceeded-2025-08-26"`

  - `"fast-mode-2026-02-01"`

  - `"output-300k-2026-03-24"`

  - `"user-profiles-2026-03-24"`

  - `"user-profiles-2026-08-18"`

  - `"user-profiles-2026-09-04"`

  - `"advisor-tool-2026-03-01"`

  - `"managed-agents-2026-04-01"`

  - `"dreaming-2026-04-21"`

  - `"thinking-token-count-2026-05-13"`

  - `"server-side-fallback-2026-06-01"`

  - `"server-side-fallback-2026-07-01"`

  - `"fallback-credit-2026-06-01"`

  - `"fallback-credit-2026-07-01"`

  - `"agent-memory-2026-07-22"`

  - `"mid-conversation-tool-changes-2026-07-01"`

  - `"compact-2026-01-12"`

  - `"computer-use-2025-11-24"`

  - `"mcp-tunnels-2026-06-22"`

  - `"structured-outputs-2025-11-13"`

  - `"task-budgets-2026-03-13"`

  - `"thinking-display-updates-2026-08-18"`

  - `"mid-conversation-output-config-2026-07-01"`

  - `"thinking-binding-controls-2026-08-01"`

  - `"mid-conversation-system-clear-at-2026-08-21"`

  - `"compact-2026-09-04"`

  - `"inline-tools-2026-09-15"`

  - `"mcp-client-2026-09-15"`

  - `"ce-plugins-2026-09-01"`

  - `"spend-limit-reads-2026-09-26"`

  - `"telemetry-destinations-2026-08-11"`

  - `"webhooks-2026-10-07"`

  - `"admin-user-sign-out-2026-10-08"`

  - `"message-threads-2026-08-12"`

  - `"analytics-usage-cost-2026-08-24"`

  - `"experimental-claude-tag-2026-10-21"`

  - `"admin-ip-allowlist-2026-10-22"`

  - `"ce-claude-code-managed-settings-2026-10-06"`

  - `"ce-connectors-2026-09-16"`

  - `"ce-project-tags-2026-10-09"`

  - `"efs-2026-10-01"`

  - `"google-managed-data-controls-2026-09-01"`

  - `"mcp-client-2026-11-21"`

  - `"platform-efs-attestation-2026-11-05"`

  - `"resumption-2026-10-08"`

  - `"thinking-display-titles-2026-12-01"`

  - `"user-profiles-billing-2026-10-01"`

- `"anthropic-workspace-id": optional string`

  Optional header to select the Workspace for this request. The value is a Workspace ID (for example, `wrkspc_011CZkZaBF1tNoB5wlCeusgy`).

  Only needed for credentials that can act on more than one Workspace. A credential that belongs to a specific Workspace may omit it; if sent, it must match that Workspace.

### Returns

- `BetaSelfHostedWorkQueueStats object`

  Statistics about the work queue for an environment.

  - `type: "work_queue_stats"`

    The type of object

    default: work_queue_stats

  - `depth: number`

    Number of work items waiting to be picked up

  - `oldest_queued_at: string or null`

    RFC 3339 timestamp of the oldest item in the work stream (counting both queued and pending items), or null if the stream is empty

  - `pending: number`

    Number of work items being processed (polled but not yet acknowledged)

    default: 0

  - `workers_polling: number or null`

    Number of workers that have polled for work in the last 30 seconds. Requires `worker_id` to be sent with poll requests.

### Errors

Any method can also return the general [HTTP errors](https://platform.claude.com/docs/en/api/errors?sdk=http).

Each code below is the value of `error.details.error_code` in the response body.

- `claude_code_key_creator_not_member` (HTTP status 400)

  The API key belongs to the Claude Code workspace, and the user who created it is no longer a member of the organization or of that workspace.

- `organization_on_hold` (HTTP status 400)

  Anthropic has disabled the organization for trust and safety reasons. An organization disabled for any other reason, such as billing, does not get this code. `appeal_url`, when present, is where the organization can appeal.

### Example

```bash
curl https://api.anthropic.com/v1/environments/$ENVIRONMENT_ID/work/stats \
    -H 'anthropic-version: 2026-10-21' \
    -H 'anthropic-beta: managed-agents-2026-04-01' \
    -H "Authorization: Bearer $ANTHROPIC_API_KEY"
```

#### Response (200)

```json
{
  "depth": 0,
  "oldest_queued_at": "oldest_queued_at",
  "pending": 0,
  "type": "work_queue_stats",
  "workers_polling": 0
}
```
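
Read together, `depth` and `workers_polling` can suggest whether a backlog is being served. A minimal sketch, assuming whole-number values and handling a null `workers_polling` separately; the function name `queue_status` and its messages are hypothetical.

```bash
# queue_status is a hypothetical helper. It reads the stats response on stdin.
queue_status() {
  local stats depth workers
  stats=$(cat)
  depth=$(printf '%s\n' "$stats" | sed -n 's/.*"depth": *\([0-9]*\).*/\1/p')
  # Captures either a number or the literal null.
  workers=$(printf '%s\n' "$stats" | sed -n 's/.*"workers_polling": *\([0-9a-z]*\).*/\1/p')
  if [ "$depth" -eq 0 ]; then
    echo 'no backlog'
  elif [ "$workers" = null ]; then
    echo 'backlog, workers_polling is null'
  elif [ "$workers" -eq 0 ]; then
    echo 'backlog, no recent workers'
  else
    echo 'backlog, workers polling'
  fi
}
```

Because `workers_polling` depends on `worker_id` being sent with poll requests, a low count may also mean that workers omit it.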

### Example (Claude Platform on AWS)

```bash
curl https://aws-external-anthropic.$AWS_REGION.api.aws/v1/environments/$ENVIRONMENT_ID/work/stats \
    -H 'anthropic-version: 2026-10-21' \
    -H 'anthropic-beta: managed-agents-2026-04-01' \
    --aws-sigv4 "aws:amz:$AWS_REGION:aws-external-anthropic" \
    --user "$AWS_ACCESS_KEY_ID:$AWS_SECRET_ACCESS_KEY" \
    -H "x-amz-security-token: $AWS_SESSION_TOKEN" \
    -H "anthropic-workspace-id: $ANTHROPIC_AWS_WORKSPACE_ID"
```

### Example (Google Cloud, Anthropic managed)

```bash
curl https://claude.googleapis.com/v1/projects/$ANTHROPIC_GOOGLE_CLOUD_PROJECT/locations/global/workspaces/$ANTHROPIC_GOOGLE_CLOUD_WORKSPACE_ID/invoke/v1/environments/$ENVIRONMENT_ID/work/stats \
    -H 'anthropic-version: 2026-10-21' \
    -H 'anthropic-beta: managed-agents-2026-04-01' \
    -H "Authorization: Bearer $(gcloud auth application-default print-access-token)"
```

## Domain types

### Beta Heartbeat Precondition Failed Error Details

- `BetaHeartbeatPreconditionFailedErrorDetails object`

  - `current_state: BetaWorkLeaseState`

    The lease as the server holds it.

    - `last_heartbeat: string or null`

      RFC 3339 timestamp of the stored heartbeat, or null if there has been none

    - `lease_extended: boolean`

      Always false: a refused heartbeat does not extend the lease

    - `state: "queued" or "starting" or "active" or 2 more`

      Current state of the work item

      - `"queued"`

      - `"starting"`

      - `"active"`

      - `"stopping"`

      - `"stopped"`

    - `ttl_seconds: number`

      TTL of the lease, in seconds

  - `error_code: "heartbeat_precondition_failed"`

### Beta Self Hosted Work

- `BetaSelfHostedWork object`

  Work resource representing a unit of work in a self-hosted environment.

  Work items are queued when sessions are created or when long-dormant sessions
  receive new messages. The environment worker polls for work to execute in a
  self-hosted sandbox.

  - `type: "work"`

    The type of object (always `work`)

    default: work

  - `id: string`

    Work identifier (e.g., `work_...`)

  - `acknowledged_at: string or null`

    RFC 3339 timestamp when the work item was acknowledged and assigned to a self-hosted sandbox

  - `created_at: string`

    RFC 3339 timestamp when the work item was created

  - `data: BetaSessionWorkData`

    The actual work to be performed

    - `type: "session"`

      Type of work data

    - `id: string`

      Session identifier (e.g., `session_...`)

  - `environment_id: string`

    Environment identifier this work belongs to (e.g., `env_...`)

  - `latest_heartbeat_at: string or null`

    RFC 3339 timestamp of the most recent heartbeat

  - `metadata: map[string]`

    User-provided metadata key-value pairs associated with this work item

  - `secret: string or null`

    Credential payload used by the environment worker to execute this work item. May be populated when polling for work; null on all other retrieval paths.

  - `started_at: string or null`

    RFC 3339 timestamp when work execution started

  - `state: "queued" or "starting" or "active" or 2 more`

    Current state of the work item

    - `"queued"`

    - `"starting"`

    - `"active"`

    - `"stopping"`

    - `"stopped"`

  - `stop_requested_at: string or null`

    RFC 3339 timestamp when a stop was requested

  - `stopped_at: string or null`

    RFC 3339 timestamp when work execution stopped
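
A client can watch `state` through the Get Work Item endpoint to learn when a work item has stopped. A minimal sketch, assuming that the last `state` key in the body is the top-level one; the name `wait_until_stopped`, the 2-second interval, and the default of 30 attempts are hypothetical.

```bash
# wait_until_stopped is a hypothetical helper. It returns 0 once the work item
# reports "stopped", or 1 after MAX_ATTEMPTS (assumed default: 30) checks.
# Usage: wait_until_stopped ENVIRONMENT_ID WORK_ID [MAX_ATTEMPTS]
wait_until_stopped() {
  local attempts=0 state
  while [ "$attempts" -lt "${3:-30}" ]; do
    # Assumption: the last "state" match is the work item's own state.
    state=$(curl -sS "https://api.anthropic.com/v1/environments/$1/work/$2" \
        -H 'anthropic-version: 2026-10-21' \
        -H 'anthropic-beta: managed-agents-2026-04-01' \
        -H "Authorization: Bearer $ANTHROPIC_API_KEY" \
        | sed -n 's/.*"state": *"\([a-z]*\)".*/\1/p' | tail -n 1)
    if [ "$state" = stopped ]; then
      return 0
    fi
    attempts=$((attempts + 1))
    sleep 2 # assumed polling interval
  done
  return 1
}
```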

### Beta Self Hosted Work Heartbeat Response

- `BetaSelfHostedWorkHeartbeatResponse object`

  Response after recording a heartbeat for a work item.

  - `type: "work_heartbeat"`

    The type of response

    default: work_heartbeat

  - `last_heartbeat: string`

    RFC 3339 timestamp of the most recent heartbeat recorded for this work item, or an empty string if none has been recorded

  - `lease_extended: boolean`

    Whether the heartbeat succeeded in extending the lease

  - `state: "queued" or "starting" or "active" or 2 more`

    Current state of the work item

    - `"queued"`

    - `"starting"`

    - `"active"`

    - `"stopping"`

    - `"stopped"`

  - `ttl_seconds: number`

    Effective TTL applied to the lease, in seconds
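
A worker can use `state`, `lease_extended`, and `ttl_seconds` to decide what to do after each heartbeat. The sketch below is one possible policy, not the API's prescribed behavior: the name `next_step`, its messages, a whole-number TTL, and the interval of one third of the TTL are all assumptions.

```bash
# next_step is a hypothetical helper fed with fields from the response.
# Usage: next_step STATE LEASE_EXTENDED TTL_SECONDS
next_step() {
  local state=$1 lease_extended=$2 ttl_seconds=$3
  case "$state" in
    stopping | stopped)
      echo 'shut down'
      return ;;
  esac
  if [ "$lease_extended" != true ]; then
    echo 'lease not extended'
    return
  fi
  # Assumption: heartbeat at a third of the TTL (integer division).
  echo "sleep $((ttl_seconds / 3))"
}

next_step active true 90 # prints "sleep 30" (90 is a hypothetical TTL)
```

Sending heartbeats well inside the TTL leaves room for a retry before the lease runs out.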

### Beta Self Hosted Work List Response

- `BetaSelfHostedWorkListResponse object`

  Response when listing work items with cursor-based pagination.

  - `data: array of BetaSelfHostedWork`

    List of work items

    - `type: "work"`

      The type of object (always `work`)

      default: work

    - `id: string`

      Work identifier (e.g., `work_...`)

    - `acknowledged_at: string or null`

      RFC 3339 timestamp when the work item was acknowledged and assigned to a self-hosted sandbox

    - `created_at: string`

      RFC 3339 timestamp when the work item was created

    - `data: BetaSessionWorkData`

      The actual work to be performed

      - `type: "session"`

        Type of work data

      - `id: string`

        Session identifier (e.g., `session_...`)

    - `environment_id: string`

      Environment identifier this work belongs to (e.g., `env_...`)

    - `latest_heartbeat_at: string or null`

      RFC 3339 timestamp of the most recent heartbeat

    - `metadata: map[string]`

      User-provided metadata key-value pairs associated with this work item

    - `secret: string or null`

      Credential payload used by the environment worker to execute this work item. May be populated when polling for work; null on all other retrieval paths.

    - `started_at: string or null`

      RFC 3339 timestamp when work execution started

    - `state: "queued" or "starting" or "active" or 2 more`

      Current state of the work item

      - `"queued"`

      - `"starting"`

      - `"active"`

      - `"stopping"`

      - `"stopped"`

    - `stop_requested_at: string or null`

      RFC 3339 timestamp when a stop was requested

    - `stopped_at: string or null`

      RFC 3339 timestamp when work execution stopped

  - `next_page: string or null`

    Opaque cursor for fetching the next page of results

### Beta Self Hosted Work Queue Stats

- `BetaSelfHostedWorkQueueStats object`

  Statistics about the work queue for an environment.

  - `type: "work_queue_stats"`

    The type of object

    default: work_queue_stats

  - `depth: number`

    Number of work items waiting to be picked up

  - `oldest_queued_at: string or null`

    RFC 3339 timestamp of the oldest item in the work stream (counting both queued and pending items), or null if the stream is empty

  - `pending: number`

    Number of work items being processed (polled but not yet acknowledged)

    default: 0

  - `workers_polling: number or null`

    Number of workers that have polled for work in the last 30 seconds. Requires `worker_id` to be sent with poll requests.

### Beta Self Hosted Work Stop Request

- `BetaSelfHostedWorkStopRequest object`

  Request to stop a work item.

  - `force: optional boolean`

    If `true`, stop the work item immediately, without a graceful shutdown

    default: false

### Beta Self Hosted Work Update Request

- `BetaSelfHostedWorkUpdateRequest object`

  Request to update work item metadata.

  - `metadata: map[string]`

    Metadata patch. Set a key to a string to upsert it, or to null to delete it. Omit the field to preserve existing metadata.

### Beta Session Work Data

- `BetaSessionWorkData object`

  Work data for session work items.

  This resource type is used when work represents a session that needs to be executed
  in a self-hosted environment.

  - `type: "session"`

    Type of work data

  - `id: string`

    Session identifier (e.g., `session_...`)

### Beta Work Lease State

- `BetaWorkLeaseState object`

  A work item's lease as the server holds it.

  - `last_heartbeat: string or null`

    RFC 3339 timestamp of the stored heartbeat, or null if there has been none

  - `lease_extended: boolean`

    Always false: a refused heartbeat does not extend the lease

  - `state: "queued" or "starting" or "active" or 2 more`

    Current state of the work item

    - `"queued"`

    - `"starting"`

    - `"active"`

    - `"stopping"`

    - `"stopped"`

  - `ttl_seconds: number`

    TTL of the lease, in seconds

## Errors

### heartbeat_precondition_failed

HTTP status 412

- `error_code: "heartbeat_precondition_failed"`

  `expected_last_heartbeat` does not match the stored heartbeat, so another worker may hold the lease.

  - `details: BetaHeartbeatPreconditionFailedErrorDetails`

    - `current_state: BetaWorkLeaseState`

      The lease as the server holds it.

      - `last_heartbeat: string or null`

        RFC 3339 timestamp of the stored heartbeat, or null if there has been none

      - `lease_extended: boolean`

        Always false: a refused heartbeat does not extend the lease

      - `state: "queued" or "starting" or "active" or 2 more`

        Current state of the work item

        - `"queued"`

        - `"starting"`

        - `"active"`

        - `"stopping"`

        - `"stopped"`

      - `ttl_seconds: number`

        TTL of the lease, in seconds

    - `error_code: "heartbeat_precondition_failed"`
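
Since another worker may hold the lease, a worker that receives this error might report the stored heartbeat and back off rather than retry blindly. A minimal sketch under that assumed policy; the name `check_heartbeat_error`, its message, and its return codes are hypothetical.

```bash
# check_heartbeat_error is a hypothetical helper. It reads the response body
# on stdin and returns 1 only for heartbeat_precondition_failed.
# Usage: check_heartbeat_error HTTP_STATUS
check_heartbeat_error() {
  local body code last
  body=$(cat)
  code=$(printf '%s\n' "$body" \
      | sed -n 's/.*"error_code": *"\([^"]*\)".*/\1/p' | head -n 1)
  if [ "$1" = 412 ] && [ "$code" = heartbeat_precondition_failed ]; then
    # current_state.last_heartbeat; stays empty when the value is null.
    last=$(printf '%s\n' "$body" \
        | sed -n 's/.*"last_heartbeat": *"\([^"]*\)".*/\1/p' | head -n 1)
    echo "lease may be held elsewhere; stored heartbeat: ${last:-none}"
    return 1 # assumed policy: the caller backs off
  fi
  return 0
}
```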