---
title: Workspaces
url: https://platform.claude.com/docs/en/api/beta/organization/federation/rules/workspaces
---

# Workspaces

## Add Federation Rule Workspace

**POST** `/v1/organizations/federation_rules/{federation_rule_id}/workspaces`

**Requires an OAuth access token with the `org:admin` scope**, obtained from `ant auth login --scope org:admin` or a workload identity federation (WIF) rule; Admin API keys are not accepted. See [Manage WIF with the Admin API](https://platform.claude.com/docs/en/manage-claude/wif-admin-api?sdk=http).

Enable a federation rule for a workspace.

This call is idempotent: re-enabling returns the existing enablement. The
rule and the workspace must both belong to your organization, and archived
rules are rejected with HTTP 400.

Enabling a rule does not check whether the rule's target service account is
a member of the workspace. That check happens at token exchange, which is
rejected for this workspace unless the target is a member (it is implicitly
a member of the default workspace).

With an OAuth token, you can manage rules whose `oauth_scope` is
`workspace:developer` or `workspace:inference`. For other scopes, you may
need a Console session. See [Permissions and
constraints](https://platform.claude.com/docs/en/manage-claude/wif-admin-api?sdk=http#permissions-and-constraints).
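
A minimal sketch of how a script might act on these outcomes, branching on the HTTP status code alone. The function name `enable_rule_workspace` and the variable `ORG_ADMIN_TOKEN` (holding an `org:admin` OAuth access token) are hypothetical, and a 400 may have causes other than an archived rule.

```bash
# Hypothetical helper: enable a rule for a workspace and report the outcome.
# ORG_ADMIN_TOKEN is an assumed name for an org:admin OAuth access token.
enable_rule_workspace() {
  rule_id=$1
  workspace_id=$2

  # Discard the response body and keep only the HTTP status code.
  http_code=$(curl -sS -o /dev/null -w '%{http_code}' \
    "https://api.anthropic.com/v1/organizations/federation_rules/$rule_id/workspaces" \
    -H 'Content-Type: application/json' \
    -H 'anthropic-version: 2026-10-21' \
    -H "Authorization: Bearer $ORG_ADMIN_TOKEN" \
    -d "{\"workspace_id\": \"$workspace_id\"}") || return 1

  case $http_code in
    200) echo "enabled" ;; # new and existing enablements are treated alike
    400) echo "rejected (400): check whether the rule is archived" >&2; return 1 ;;
    *)   echo "unexpected status $http_code" >&2; return 1 ;;
  esac
}
```

A successful result confirms only the enablement, not the target service account's membership in the workspace.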

### Path parameters

- `federation_rule_id: string`

  ID of the federation rule.

### Headers

- `"anthropic-version": optional string`

  The version of the Claude API you want to use.

  See [versioning and version history](https://platform.claude.com/docs/en/api/versioning?sdk=http) for details.

- `"anthropic-beta": optional array of AnthropicBeta`

  Optional header to specify the beta version(s) you want to use.

  - `string`

  - `"computer-use-2024-10-22"`

  - `"computer-use-2025-01-24"`

  - `"output-128k-2025-02-19"`

  - `"mcp-client-2025-04-04"`

  - `"mcp-client-2025-11-20"`

  - `"dev-full-thinking-2025-05-14"`

  - `"interleaved-thinking-2025-05-14"`

  - `"code-execution-2025-05-22"`

  - `"context-1m-2025-08-07"`

  - `"context-management-2025-06-27"`

  - `"model-context-window-exceeded-2025-08-26"`

  - `"fast-mode-2026-02-01"`

  - `"output-300k-2026-03-24"`

  - `"user-profiles-2026-03-24"`

  - `"user-profiles-2026-08-18"`

  - `"user-profiles-2026-09-04"`

  - `"advisor-tool-2026-03-01"`

  - `"managed-agents-2026-04-01"`

  - `"dreaming-2026-04-21"`

  - `"thinking-token-count-2026-05-13"`

  - `"server-side-fallback-2026-06-01"`

  - `"server-side-fallback-2026-07-01"`

  - `"fallback-credit-2026-06-01"`

  - `"fallback-credit-2026-07-01"`

  - `"agent-memory-2026-07-22"`

  - `"mid-conversation-tool-changes-2026-07-01"`

  - `"compact-2026-01-12"`

  - `"computer-use-2025-11-24"`

  - `"mcp-tunnels-2026-06-22"`

  - `"structured-outputs-2025-11-13"`

  - `"task-budgets-2026-03-13"`

  - `"thinking-display-updates-2026-08-18"`

  - `"mid-conversation-output-config-2026-07-01"`

  - `"thinking-binding-controls-2026-08-01"`

  - `"mid-conversation-system-clear-at-2026-08-21"`

  - `"compact-2026-09-04"`

  - `"inline-tools-2026-09-15"`

  - `"mcp-client-2026-09-15"`

  - `"ce-plugins-2026-09-01"`

  - `"spend-limit-reads-2026-09-26"`

  - `"telemetry-destinations-2026-08-11"`

  - `"webhooks-2026-10-07"`

  - `"admin-user-sign-out-2026-10-08"`

  - `"message-threads-2026-08-12"`

  - `"analytics-usage-cost-2026-08-24"`

  - `"experimental-claude-tag-2026-10-21"`

  - `"admin-ip-allowlist-2026-10-22"`

  - `"ce-claude-code-managed-settings-2026-10-06"`

  - `"ce-connectors-2026-09-16"`

  - `"ce-project-tags-2026-10-09"`

  - `"efs-2026-10-01"`

  - `"google-managed-data-controls-2026-09-01"`

  - `"mcp-client-2026-11-21"`

  - `"platform-efs-attestation-2026-11-05"`

  - `"resumption-2026-10-08"`

  - `"thinking-display-titles-2026-12-01"`

  - `"user-profiles-billing-2026-10-01"`

### Body parameters

- `workspace_id: string`

  Tagged ID of the workspace to enable this rule for.

### Returns

- `BetaFederationRuleWorkspace object`

  - `type: "federation_rule_workspace"`

    default: federation_rule_workspace

  - `created_at: string`

    When this workspace was enabled for the rule.

    format: date-time

  - `created_by_actor_id: string or null`

    Tagged ID (`user_...` or `svac_...`) of the actor that enabled this workspace for the rule, if known.

  - `federation_rule_id: string`

    Tagged ID of the federation rule.

  - `workspace_id: string`

    Tagged ID of the workspace this rule is enabled for.

  - `workspace_name: string or null`

    Workspace display name. Populated when listing; null in the enable response.

### Errors

Any method can also return the general [HTTP errors](https://platform.claude.com/docs/en/api/errors?sdk=http).

Each code below is the value of `error.details.error_code` in the response body.

- `sandbox_egress_restricted` (HTTP status 403)

  The request came from a Claude sandbox with restricted network access, and such sandboxes are not allowed to make this request. Send it from outside the sandbox, or from a sandbox with unrestricted network access.
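
One way to branch on the error code, sketched with `sed` so it needs no extra tools. The helper name `explain_error` is hypothetical, the sample body is illustrative and trimmed to the `error.details.error_code` path, and the pattern assumes the key and its value sit on the same line.

```bash
# Hypothetical helper: read an error response body on stdin and print advice.
explain_error() {
  # Assumption: "error_code" and its string value appear on one line.
  code=$(sed -n 's/.*"error_code"[[:space:]]*:[[:space:]]*"\([^"]*\)".*/\1/p' | head -n 1)

  case $code in
    sandbox_egress_restricted) echo "resend from outside the restricted sandbox" ;;
    '')                        echo "no error_code: see the general HTTP errors" ;;
    *)                         echo "unrecognized error_code: $code" ;;
  esac
}

# Illustrative body, reduced to the field the helper reads.
printf '%s\n' '{"error": {"details": {"error_code": "sandbox_egress_restricted"}}}' | explain_error
# prints: resend from outside the restricted sandbox
```

Where `jq` is available, `jq -r '.error.details.error_code'` is a more robust way to read the field.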

### Example

```bash
curl https://api.anthropic.com/v1/organizations/federation_rules/$FEDERATION_RULE_ID/workspaces \
    -H 'Content-Type: application/json' \
    -H 'anthropic-version: 2026-10-21' \
    -H "Authorization: Bearer $ANTHROPIC_API_KEY" \
    -d '{
          "workspace_id": "wrkspc_01AbCdEfGhJkLmNpQrStUvWx"
        }'
```

#### Response (200)

```json
{
  "created_at": "2024-10-30T23:58:27.427722Z",
  "created_by_actor_id": "created_by_actor_id",
  "federation_rule_id": "federation_rule_id",
  "type": "federation_rule_workspace",
  "workspace_id": "workspace_id",
  "workspace_name": "workspace_name"
}
```

## List Federation Rule Workspaces

**GET** `/v1/organizations/federation_rules/{federation_rule_id}/workspaces`

**Requires an OAuth access token with the `org:admin` scope**, obtained from `ant auth login --scope org:admin` or a workload identity federation (WIF) rule; Admin API keys are not accepted. See [Manage WIF with the Admin API](https://platform.claude.com/docs/en/manage-claude/wif-admin-api?sdk=http).

List workspaces where this federation rule is enabled.

All workspace enablements are returned in a single response: the `limit`
and `page` parameters are accepted but have no effect, and `next_page` is
always `null`. The list contains explicit per-workspace enablements only.
For rules that use `applies_to_all_workspaces` or a legacy single
`workspace_id`, check those fields on the rule itself.
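
Because this list alone can miss a workspace, a coverage check has to consult the rule's own fields as well. The sketch below assumes that any one of the three sources is enough to count the rule as enabled, and that the caller has already read the two rule fields; the helper name `rule_covers_workspace` and the workspace IDs are hypothetical.

```bash
# Hypothetical helper: succeed if the rule appears to cover the target workspace.
# Explicit enablement IDs are read from stdin, one per line.
# Assumption: any one of the three sources below is sufficient.
rule_covers_workspace() {
  target=$1         # workspace ID to check
  applies_to_all=$2 # the rule's applies_to_all_workspaces value
  legacy_id=$3      # the rule's legacy workspace_id, or an empty string

  if [ "$applies_to_all" = "true" ]; then return 0; fi
  if [ "$legacy_id" = "$target" ]; then return 0; fi

  # Fall back to an exact whole-line match against the explicit enablements.
  grep -Fxq -- "$target"
}

# Illustrative IDs: wrkspc_b is covered by an explicit enablement.
if printf '%s\n' wrkspc_a wrkspc_b | rule_covers_workspace wrkspc_b false ''; then
  echo "covered"
fi
# prints: covered
```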

### Path parameters

- `federation_rule_id: string`

  ID of the federation rule.

### Query parameters

- `limit: optional number`

  Number of results per page. Accepted, but has no effect on this endpoint.

  default: 20, minimum: 1, maximum: 100

- `page: optional string`

  Opaque cursor from a previous response's `next_page`. Accepted, but has no effect on this endpoint.

### Headers

- `"anthropic-version": optional string`

  The version of the Claude API you want to use.

  See [versioning and version history](https://platform.claude.com/docs/en/api/versioning?sdk=http) for details.

- `"anthropic-beta": optional array of AnthropicBeta`

  Optional header to specify the beta version(s) you want to use.

  - `string`

  - `"computer-use-2024-10-22"`

  - `"computer-use-2025-01-24"`

  - `"output-128k-2025-02-19"`

  - `"mcp-client-2025-04-04"`

  - `"mcp-client-2025-11-20"`

  - `"dev-full-thinking-2025-05-14"`

  - `"interleaved-thinking-2025-05-14"`

  - `"code-execution-2025-05-22"`

  - `"context-1m-2025-08-07"`

  - `"context-management-2025-06-27"`

  - `"model-context-window-exceeded-2025-08-26"`

  - `"fast-mode-2026-02-01"`

  - `"output-300k-2026-03-24"`

  - `"user-profiles-2026-03-24"`

  - `"user-profiles-2026-08-18"`

  - `"user-profiles-2026-09-04"`

  - `"advisor-tool-2026-03-01"`

  - `"managed-agents-2026-04-01"`

  - `"dreaming-2026-04-21"`

  - `"thinking-token-count-2026-05-13"`

  - `"server-side-fallback-2026-06-01"`

  - `"server-side-fallback-2026-07-01"`

  - `"fallback-credit-2026-06-01"`

  - `"fallback-credit-2026-07-01"`

  - `"agent-memory-2026-07-22"`

  - `"mid-conversation-tool-changes-2026-07-01"`

  - `"compact-2026-01-12"`

  - `"computer-use-2025-11-24"`

  - `"mcp-tunnels-2026-06-22"`

  - `"structured-outputs-2025-11-13"`

  - `"task-budgets-2026-03-13"`

  - `"thinking-display-updates-2026-08-18"`

  - `"mid-conversation-output-config-2026-07-01"`

  - `"thinking-binding-controls-2026-08-01"`

  - `"mid-conversation-system-clear-at-2026-08-21"`

  - `"compact-2026-09-04"`

  - `"inline-tools-2026-09-15"`

  - `"mcp-client-2026-09-15"`

  - `"ce-plugins-2026-09-01"`

  - `"spend-limit-reads-2026-09-26"`

  - `"telemetry-destinations-2026-08-11"`

  - `"webhooks-2026-10-07"`

  - `"admin-user-sign-out-2026-10-08"`

  - `"message-threads-2026-08-12"`

  - `"analytics-usage-cost-2026-08-24"`

  - `"experimental-claude-tag-2026-10-21"`

  - `"admin-ip-allowlist-2026-10-22"`

  - `"ce-claude-code-managed-settings-2026-10-06"`

  - `"ce-connectors-2026-09-16"`

  - `"ce-project-tags-2026-10-09"`

  - `"efs-2026-10-01"`

  - `"google-managed-data-controls-2026-09-01"`

  - `"mcp-client-2026-11-21"`

  - `"platform-efs-attestation-2026-11-05"`

  - `"resumption-2026-10-08"`

  - `"thinking-display-titles-2026-12-01"`

  - `"user-profiles-billing-2026-10-01"`

### Returns

- `data: array of BetaFederationRuleWorkspace`

  - `type: "federation_rule_workspace"`

    default: federation_rule_workspace

  - `created_at: string`

    When this workspace was enabled for the rule.

    format: date-time

  - `created_by_actor_id: string or null`

    Tagged ID (`user_...` or `svac_...`) of the actor that enabled this workspace for the rule, if known.

  - `federation_rule_id: string`

    Tagged ID of the federation rule.

  - `workspace_id: string`

    Tagged ID of the workspace this rule is enabled for.

  - `workspace_name: string or null`

    Workspace display name. Populated when listing; null in the enable response.

- `next_page: string or null`

  Opaque cursor for the next page. Always null on this endpoint, since all results are returned in one response.

### Example

```bash
curl https://api.anthropic.com/v1/organizations/federation_rules/$FEDERATION_RULE_ID/workspaces \
    -H 'anthropic-version: 2026-10-21' \
    -H "Authorization: Bearer $ANTHROPIC_API_KEY"
```

#### Response (200)

```json
{
  "data": [
    {
      "created_at": "2024-10-30T23:58:27.427722Z",
      "created_by_actor_id": "created_by_actor_id",
      "federation_rule_id": "federation_rule_id",
      "type": "federation_rule_workspace",
      "workspace_id": "workspace_id",
      "workspace_name": "workspace_name"
    }
  ],
  "next_page": "next_page"
}
```
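
To pull just the workspace IDs out of this response, a single request is enough, with no pagination loop. This is a sketch: `list_rule_workspace_ids` and `ORG_ADMIN_TOKEN` are hypothetical names, and the text matching assumes each `workspace_id` key sits on the same line as its value.

```bash
# Hypothetical helper: print each explicitly enabled workspace ID, one per line.
# ORG_ADMIN_TOKEN is an assumed name for an org:admin OAuth access token.
list_rule_workspace_ids() {
  rule_id=$1

  # -f makes curl exit non-zero on HTTP error statuses.
  body=$(curl -fsS \
    "https://api.anthropic.com/v1/organizations/federation_rules/$rule_id/workspaces" \
    -H 'anthropic-version: 2026-10-21' \
    -H "Authorization: Bearer $ORG_ADMIN_TOKEN") || return 1

  # Emit each "workspace_id": "..." pair, then keep only the quoted value.
  printf '%s\n' "$body" |
    grep -o '"workspace_id"[[:space:]]*:[[:space:]]*"[^"]*"' |
    sed 's/.*"\([^"]*\)"$/\1/'
}
```

With `jq` installed, `jq -r '.data[].workspace_id'` can replace the `grep` and `sed` steps.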

## Remove Federation Rule Workspace

**DELETE** `/v1/organizations/federation_rules/{federation_rule_id}/workspaces/{workspace_id}`

**Requires an OAuth access token with the `org:admin` scope**, obtained from `ant auth login --scope org:admin` or a workload identity federation (WIF) rule; Admin API keys are not accepted. See [Manage WIF with the Admin API](https://platform.claude.com/docs/en/manage-claude/wif-admin-api?sdk=http).

Disable a federation rule for a workspace.

This call is idempotent: it succeeds even if the enablement was already
removed. With an OAuth token, you can manage rules whose `oauth_scope` is
`workspace:developer` or `workspace:inference`. For other scopes, you may
need a Console session. See [Permissions and
constraints](https://platform.claude.com/docs/en/manage-claude/wif-admin-api?sdk=http#permissions-and-constraints).
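
Since removal is idempotent, a client can retry it after a transient failure without first checking whether the earlier attempt landed. The sketch below adds a conservative client-side scope check before the call; `disable_rule_workspace`, `ORG_ADMIN_TOKEN`, the exit code 2, and the retry count are all assumptions, and the caller is expected to supply the rule's `oauth_scope`.

```bash
# Hypothetical helper: disable a rule for a workspace, retrying transient errors.
# ORG_ADMIN_TOKEN is an assumed name for an org:admin OAuth access token.
disable_rule_workspace() {
  rule_id=$1
  workspace_id=$2
  oauth_scope=$3 # the rule's oauth_scope, looked up by the caller

  # Assumption: skip the call for scopes that may need a Console session.
  case $oauth_scope in
    workspace:developer | workspace:inference) ;;
    *) echo "scope $oauth_scope may need a Console session" >&2; return 2 ;;
  esac

  # --retry repeats the request on transient failures; 3 is an arbitrary count.
  curl -fsS --retry 3 -X DELETE \
    "https://api.anthropic.com/v1/organizations/federation_rules/$rule_id/workspaces/$workspace_id" \
    -H 'anthropic-version: 2026-10-21' \
    -H "Authorization: Bearer $ORG_ADMIN_TOKEN"
}
```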

### Path parameters

- `federation_rule_id: string`

  ID of the federation rule.

- `workspace_id: string`

  ID of the workspace to disable the rule for.

### Headers

- `"anthropic-version": optional string`

  The version of the Claude API you want to use.

  See [versioning and version history](https://platform.claude.com/docs/en/api/versioning?sdk=http) for details.

- `"anthropic-beta": optional array of AnthropicBeta`

  Optional header to specify the beta version(s) you want to use.

  - `string`

  - `"computer-use-2024-10-22"`

  - `"computer-use-2025-01-24"`

  - `"output-128k-2025-02-19"`

  - `"mcp-client-2025-04-04"`

  - `"mcp-client-2025-11-20"`

  - `"dev-full-thinking-2025-05-14"`

  - `"interleaved-thinking-2025-05-14"`

  - `"code-execution-2025-05-22"`

  - `"context-1m-2025-08-07"`

  - `"context-management-2025-06-27"`

  - `"model-context-window-exceeded-2025-08-26"`

  - `"fast-mode-2026-02-01"`

  - `"output-300k-2026-03-24"`

  - `"user-profiles-2026-03-24"`

  - `"user-profiles-2026-08-18"`

  - `"user-profiles-2026-09-04"`

  - `"advisor-tool-2026-03-01"`

  - `"managed-agents-2026-04-01"`

  - `"dreaming-2026-04-21"`

  - `"thinking-token-count-2026-05-13"`

  - `"server-side-fallback-2026-06-01"`

  - `"server-side-fallback-2026-07-01"`

  - `"fallback-credit-2026-06-01"`

  - `"fallback-credit-2026-07-01"`

  - `"agent-memory-2026-07-22"`

  - `"mid-conversation-tool-changes-2026-07-01"`

  - `"compact-2026-01-12"`

  - `"computer-use-2025-11-24"`

  - `"mcp-tunnels-2026-06-22"`

  - `"structured-outputs-2025-11-13"`

  - `"task-budgets-2026-03-13"`

  - `"thinking-display-updates-2026-08-18"`

  - `"mid-conversation-output-config-2026-07-01"`

  - `"thinking-binding-controls-2026-08-01"`

  - `"mid-conversation-system-clear-at-2026-08-21"`

  - `"compact-2026-09-04"`

  - `"inline-tools-2026-09-15"`

  - `"mcp-client-2026-09-15"`

  - `"ce-plugins-2026-09-01"`

  - `"spend-limit-reads-2026-09-26"`

  - `"telemetry-destinations-2026-08-11"`

  - `"webhooks-2026-10-07"`

  - `"admin-user-sign-out-2026-10-08"`

  - `"message-threads-2026-08-12"`

  - `"analytics-usage-cost-2026-08-24"`

  - `"experimental-claude-tag-2026-10-21"`

  - `"admin-ip-allowlist-2026-10-22"`

  - `"ce-claude-code-managed-settings-2026-10-06"`

  - `"ce-connectors-2026-09-16"`

  - `"ce-project-tags-2026-10-09"`

  - `"efs-2026-10-01"`

  - `"google-managed-data-controls-2026-09-01"`

  - `"mcp-client-2026-11-21"`

  - `"platform-efs-attestation-2026-11-05"`

  - `"resumption-2026-10-08"`

  - `"thinking-display-titles-2026-12-01"`

  - `"user-profiles-billing-2026-10-01"`

### Returns

- `type: "federation_rule_workspace_deleted"`

  default: federation_rule_workspace_deleted

- `federation_rule_id: string`

  Tagged ID of the federation rule.

- `workspace_id: string`

  Tagged ID of the workspace named in the delete request. Removal is idempotent.

### Errors

Any method can also return the general [HTTP errors](https://platform.claude.com/docs/en/api/errors?sdk=http).

Each code below is the value of `error.details.error_code` in the response body.

- `sandbox_egress_restricted` (HTTP status 403)

  The request came from a Claude sandbox with restricted network access, and such sandboxes are not allowed to make this request. Send it from outside the sandbox, or from a sandbox with unrestricted network access.

### Example

```bash
curl https://api.anthropic.com/v1/organizations/federation_rules/$FEDERATION_RULE_ID/workspaces/$WORKSPACE_ID \
    -X DELETE \
    -H 'anthropic-version: 2026-10-21' \
    -H "Authorization: Bearer $ANTHROPIC_API_KEY"
```

#### Response (200)

```json
{
  "federation_rule_id": "federation_rule_id",
  "type": "federation_rule_workspace_deleted",
  "workspace_id": "workspace_id"
}
```

## Domain types

### Workspace Remove Response

- `WorkspaceRemoveResponse object`

  - `type: "federation_rule_workspace_deleted"`

    default: federation_rule_workspace_deleted

  - `federation_rule_id: string`

    Tagged ID of the federation rule.

  - `workspace_id: string`

    Tagged ID of the workspace named in the delete request. Removal is idempotent.