---
title: Workspaces
url: https://platform.claude.com/docs/en/api/beta/organization/service_accounts/workspaces
---

# Workspaces

## Add Workspace To Service Account

**POST** `/v1/organizations/service_accounts/{service_account_id}/workspaces`

**Requires an OAuth access token with the `org:admin` scope**, from `ant auth login --scope org:admin` or a workload identity federation rule; Admin API keys are not accepted. See [Manage WIF with the Admin API](https://platform.claude.com/docs/en/manage-claude/wif-admin-api?sdk=http).

Add a service account to a workspace with the given `workspace_role`.

Mirror of `POST /workspaces/{workspace_id}/service_accounts`, addressed
from the service-account side; both create the same membership. If the
service account is already an explicit member of the workspace, its
`workspace_role` is replaced with the value supplied here. Requests that
target an archived workspace return 400, and requests to add an archived
service account are rejected.
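
Because a repeated request replaces the existing role, one call can cover both adding a member and changing its role. A minimal sketch of that pattern follows; the helper name `set_workspace_role` is hypothetical, and `ANTHROPIC_AUTH_TOKEN` is an assumed variable name for an OAuth access token with the `org:admin` scope.

```bash
# Hypothetical helper: add the service account, or replace its role if it is
# already an explicit member of the workspace.
# Assumption: ANTHROPIC_AUTH_TOKEN holds an OAuth token with the org:admin scope.
set_workspace_role() {
  local service_account_id="$1" workspace_id="$2" role="$3" body

  # Accept only the roles listed for the request body (no workspace_billing).
  case "$role" in
    workspace_admin|workspace_developer|workspace_restricted_developer|workspace_user) ;;
    *) echo "unsupported role: $role" >&2; return 2 ;;
  esac

  # Assumption: tagged IDs contain no characters that need JSON escaping.
  body=$(printf '{"workspace_id":"%s","workspace_role":"%s"}' "$workspace_id" "$role")

  # --fail makes curl exit non-zero on HTTP 400 and above.
  curl --silent --show-error --fail \
    "https://api.anthropic.com/v1/organizations/service_accounts/${service_account_id}/workspaces" \
    -H 'Content-Type: application/json' \
    -H 'anthropic-version: 2026-10-21' \
    -H "Authorization: Bearer $ANTHROPIC_AUTH_TOKEN" \
    -d "$body"
}
```

Calling `set_workspace_role "$SERVICE_ACCOUNT_ID" "$WORKSPACE_ID" workspace_user` and then repeating it with `workspace_developer` should leave a single membership holding the second role.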

### Path parameters

- `service_account_id: string`

  ID of the service account.

### Headers

- `"anthropic-version": optional string`

  The version of the Claude API you want to use.

  Read more about [versioning and our version history](https://platform.claude.com/docs/en/api/versioning?sdk=http).

- `"anthropic-beta": optional array of AnthropicBeta`

  Optional header to specify the beta version(s) you want to use.

  - `string`

  - `"computer-use-2024-10-22"`

  - `"computer-use-2025-01-24"`

  - `"output-128k-2025-02-19"`

  - `"mcp-client-2025-04-04"`

  - `"mcp-client-2025-11-20"`

  - `"dev-full-thinking-2025-05-14"`

  - `"interleaved-thinking-2025-05-14"`

  - `"code-execution-2025-05-22"`

  - `"context-1m-2025-08-07"`

  - `"context-management-2025-06-27"`

  - `"model-context-window-exceeded-2025-08-26"`

  - `"fast-mode-2026-02-01"`

  - `"output-300k-2026-03-24"`

  - `"user-profiles-2026-03-24"`

  - `"user-profiles-2026-08-18"`

  - `"user-profiles-2026-09-04"`

  - `"advisor-tool-2026-03-01"`

  - `"managed-agents-2026-04-01"`

  - `"dreaming-2026-04-21"`

  - `"thinking-token-count-2026-05-13"`

  - `"server-side-fallback-2026-06-01"`

  - `"server-side-fallback-2026-07-01"`

  - `"fallback-credit-2026-06-01"`

  - `"fallback-credit-2026-07-01"`

  - `"agent-memory-2026-07-22"`

  - `"mid-conversation-tool-changes-2026-07-01"`

  - `"compact-2026-01-12"`

  - `"computer-use-2025-11-24"`

  - `"mcp-tunnels-2026-06-22"`

  - `"structured-outputs-2025-11-13"`

  - `"task-budgets-2026-03-13"`

  - `"thinking-display-updates-2026-08-18"`

  - `"mid-conversation-output-config-2026-07-01"`

  - `"thinking-binding-controls-2026-08-01"`

  - `"mid-conversation-system-clear-at-2026-08-21"`

  - `"compact-2026-09-04"`

  - `"inline-tools-2026-09-15"`

  - `"mcp-client-2026-09-15"`

  - `"ce-plugins-2026-09-01"`

  - `"spend-limit-reads-2026-09-26"`

  - `"telemetry-destinations-2026-08-11"`

  - `"webhooks-2026-10-07"`

  - `"admin-user-sign-out-2026-10-08"`

  - `"message-threads-2026-08-12"`

  - `"analytics-usage-cost-2026-08-24"`

  - `"experimental-claude-tag-2026-10-21"`

  - `"admin-ip-allowlist-2026-10-22"`

  - `"ce-claude-code-managed-settings-2026-10-06"`

  - `"ce-connectors-2026-09-16"`

  - `"ce-project-tags-2026-10-09"`

  - `"efs-2026-10-01"`

  - `"google-managed-data-controls-2026-09-01"`

  - `"mcp-client-2026-11-21"`

  - `"platform-efs-attestation-2026-11-05"`

  - `"resumption-2026-10-08"`

  - `"thinking-display-titles-2026-12-01"`

  - `"user-profiles-billing-2026-10-01"`

### Body parameters

- `workspace_id: string`

  Tagged workspace ID to add the service account to.

- `workspace_role: BetaNoBillingWorkspaceRole`

  Role to assign to the service account in this workspace.

  - `"workspace_admin"`

  - `"workspace_developer"`

  - `"workspace_restricted_developer"`

  - `"workspace_user"`

### Returns

- `BetaServiceAccountWorkspaceMember object`

  - `type: "service_account_workspace_member"`

    default: service_account_workspace_member

  - `created_by_actor_id: string or null`

    Tagged ID (`user_...`/`svac_...`) of the actor who created this membership.

  - `implicit: boolean or null`

    True for the implicit default-workspace membership, which every service account has when it has no explicit default-workspace membership. Implicit memberships have the role `workspace_user` and cannot be removed.

  - `service_account_id: string`

    Tagged service account ID (`svac_...`).

  - `workspace_id: string`

    Tagged workspace ID (`wrkspc_...`).

  - `workspace_role: BetaWorkspaceRole`

    Role of the service account in this workspace. Service accounts cannot hold the `workspace_billing` role.

    - `"workspace_admin"`

    - `"workspace_billing"`

    - `"workspace_developer"`

    - `"workspace_restricted_developer"`

    - `"workspace_user"`

### Errors

Any method can also return the general [HTTP errors](https://platform.claude.com/docs/en/api/errors?sdk=http).

Each code below is the value of `error.details.error_code` in the response body.

- `sandbox_egress_restricted` (HTTP status 403)

  The request came from a Claude sandbox with restricted network access, and such sandboxes are not allowed to make this request. Send it from outside the sandbox, or from a sandbox with unrestricted network access.
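
A script can tell this case apart from other failures by checking both the HTTP status and `error.details.error_code`. The sketch below is one way to do that; `describe_error` and its messages are hypothetical, and it assumes `error_code` appears only once in the response body so a simple `sed` match is enough.

```bash
# Hypothetical helper: map an HTTP status and response body to a short message.
describe_error() {
  local status="$1" body="$2" code

  # Assumption: the body holds a single "error_code" string with no escaped quotes.
  code=$(printf '%s\n' "$body" \
    | sed -n 's/.*"error_code"[[:space:]]*:[[:space:]]*"\([^"]*\)".*/\1/p' \
    | head -n 1)

  if [ "$status" = "403" ] && [ "$code" = "sandbox_egress_restricted" ]; then
    echo "blocked: send the request from outside the restricted sandbox"
  else
    # Any other failure falls under the general HTTP errors.
    echo "HTTP $status (error_code: ${code:-none})"
  fi
}
```

The status can be captured with curl's `-w '%{http_code}'` option and the body with `-o`. A JSON parser such as `jq` is the sturdier choice where one is available.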

### Example

```bash
curl https://api.anthropic.com/v1/organizations/service_accounts/$SERVICE_ACCOUNT_ID/workspaces \
    -H 'Content-Type: application/json' \
    -H 'anthropic-version: 2026-10-21' \
    -H "Authorization: Bearer $ANTHROPIC_API_KEY" \
    -d '{
          "workspace_id": "workspace_id",
          "workspace_role": "workspace_admin"
        }'
```

#### Response (200)

```json
{
  "created_by_actor_id": "created_by_actor_id",
  "implicit": true,
  "service_account_id": "service_account_id",
  "type": "service_account_workspace_member",
  "workspace_id": "workspace_id",
  "workspace_role": "workspace_admin"
}
```

## List Workspaces For Service Account

**GET** `/v1/organizations/service_accounts/{service_account_id}/workspaces`

**Requires an OAuth access token with the `org:admin` scope**, from `ant auth login --scope org:admin` or a workload identity federation rule; Admin API keys are not accepted. See [Manage WIF with the Admin API](https://platform.claude.com/docs/en/manage-claude/wif-admin-api?sdk=http).

List the workspaces a service account is a member of.

Each entry includes the service account's `workspace_role` in that
workspace. To paginate, set `limit` and pass the `next_page` cursor from
one response as `page` in the next request.

When the service account has no explicit default-workspace membership, the
implicit (`implicit: true`) membership is returned as the first entry on
the first page. With `limit=1`, the first page may return up to 2 entries
(the implicit entry plus one explicit membership) so that a pagination
cursor can be derived.

Memberships are returned only while the service account is active. Without
a `page` cursor, an archived service account returns an empty list.

A `page` cursor that does not match an active membership returns a 400
invalid-request error. A cursor stops matching when the membership is
removed, the workspace is deleted, or the service account is archived.
Restart pagination from the first page to recover.
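
The pagination and recovery rules can be sketched as a loop that follows `next_page` and starts over when a cursor goes stale. The helper name `list_memberships` and the limit of 3 restarts are hypothetical, `ANTHROPIC_AUTH_TOKEN` is an assumed variable name for the `org:admin` OAuth token, and the sketch assumes that any 400 on a request carrying a cursor means the cursor is stale.

```bash
# Hypothetical helper: print the response body of every page, in order.
# Assumption: ANTHROPIC_AUTH_TOKEN holds an OAuth token with the org:admin scope.
list_memberships() {
  local url page="" pages="" restarts=0 response status body
  url="https://api.anthropic.com/v1/organizations/service_accounts/$1/workspaces"

  while :; do
    # Send the page parameter only when a cursor is available.
    if [ -n "$page" ]; then
      set -- --data-urlencode "page=$page"
    else
      set --
    fi

    # -w appends the HTTP status on its own final line.
    response=$(curl --silent --show-error --get "$url" \
      --data-urlencode 'limit=100' "$@" \
      -H 'anthropic-version: 2026-10-21' \
      -H "Authorization: Bearer $ANTHROPIC_AUTH_TOKEN" \
      -w '\n%{http_code}') || return 1
    status=$(printf '%s\n' "$response" | tail -n 1)
    body=$(printf '%s\n' "$response" | sed '$d')

    # Assumption: a 400 with a cursor means it is stale. Discard partial
    # results and restart from the first page (hypothetical cap of 3).
    if [ "$status" = "400" ] && [ -n "$page" ] && [ "$restarts" -lt 3 ]; then
      page="" pages="" restarts=$((restarts + 1))
      continue
    fi
    if [ "$status" != "200" ]; then
      echo "HTTP $status: $body" >&2
      return 1
    fi

    pages="${pages}${body}
"
    # Assumption: the cursor has no escaped quotes. A null next_page yields "".
    page=$(printf '%s\n' "$body" \
      | sed -n 's/.*"next_page"[[:space:]]*:[[:space:]]*"\([^"]*\)".*/\1/p')
    [ -n "$page" ] || break
  done

  printf '%s' "$pages"
}
```

Pages are buffered rather than printed as they arrive, so a restart does not emit the same memberships twice.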

### Path parameters

- `service_account_id: string`

  ID of the service account.

### Query parameters

- `limit: optional number`

  Number of results per page.

  default: 20, minimum: 1, maximum: 100

- `page: optional string`

  Opaque cursor from a previous response's `next_page`.

### Headers

- `"anthropic-version": optional string`

  The version of the Claude API you want to use.

  Read more about [versioning and our version history](https://platform.claude.com/docs/en/api/versioning?sdk=http).

- `"anthropic-beta": optional array of AnthropicBeta`

  Optional header to specify the beta version(s) you want to use.

  - `string`

  - `"computer-use-2024-10-22"`

  - `"computer-use-2025-01-24"`

  - `"output-128k-2025-02-19"`

  - `"mcp-client-2025-04-04"`

  - `"mcp-client-2025-11-20"`

  - `"dev-full-thinking-2025-05-14"`

  - `"interleaved-thinking-2025-05-14"`

  - `"code-execution-2025-05-22"`

  - `"context-1m-2025-08-07"`

  - `"context-management-2025-06-27"`

  - `"model-context-window-exceeded-2025-08-26"`

  - `"fast-mode-2026-02-01"`

  - `"output-300k-2026-03-24"`

  - `"user-profiles-2026-03-24"`

  - `"user-profiles-2026-08-18"`

  - `"user-profiles-2026-09-04"`

  - `"advisor-tool-2026-03-01"`

  - `"managed-agents-2026-04-01"`

  - `"dreaming-2026-04-21"`

  - `"thinking-token-count-2026-05-13"`

  - `"server-side-fallback-2026-06-01"`

  - `"server-side-fallback-2026-07-01"`

  - `"fallback-credit-2026-06-01"`

  - `"fallback-credit-2026-07-01"`

  - `"agent-memory-2026-07-22"`

  - `"mid-conversation-tool-changes-2026-07-01"`

  - `"compact-2026-01-12"`

  - `"computer-use-2025-11-24"`

  - `"mcp-tunnels-2026-06-22"`

  - `"structured-outputs-2025-11-13"`

  - `"task-budgets-2026-03-13"`

  - `"thinking-display-updates-2026-08-18"`

  - `"mid-conversation-output-config-2026-07-01"`

  - `"thinking-binding-controls-2026-08-01"`

  - `"mid-conversation-system-clear-at-2026-08-21"`

  - `"compact-2026-09-04"`

  - `"inline-tools-2026-09-15"`

  - `"mcp-client-2026-09-15"`

  - `"ce-plugins-2026-09-01"`

  - `"spend-limit-reads-2026-09-26"`

  - `"telemetry-destinations-2026-08-11"`

  - `"webhooks-2026-10-07"`

  - `"admin-user-sign-out-2026-10-08"`

  - `"message-threads-2026-08-12"`

  - `"analytics-usage-cost-2026-08-24"`

  - `"experimental-claude-tag-2026-10-21"`

  - `"admin-ip-allowlist-2026-10-22"`

  - `"ce-claude-code-managed-settings-2026-10-06"`

  - `"ce-connectors-2026-09-16"`

  - `"ce-project-tags-2026-10-09"`

  - `"efs-2026-10-01"`

  - `"google-managed-data-controls-2026-09-01"`

  - `"mcp-client-2026-11-21"`

  - `"platform-efs-attestation-2026-11-05"`

  - `"resumption-2026-10-08"`

  - `"thinking-display-titles-2026-12-01"`

  - `"user-profiles-billing-2026-10-01"`

### Returns

- `data: array of BetaServiceAccountWorkspaceMember`

  - `type: "service_account_workspace_member"`

    default: service_account_workspace_member

  - `created_by_actor_id: string or null`

    Tagged ID (`user_...`/`svac_...`) of the actor who created this membership.

  - `implicit: boolean or null`

    True for the implicit default-workspace membership, which every service account has when it has no explicit default-workspace membership. Implicit memberships have the role `workspace_user` and cannot be removed.

  - `service_account_id: string`

    Tagged service account ID (`svac_...`).

  - `workspace_id: string`

    Tagged workspace ID (`wrkspc_...`).

  - `workspace_role: BetaWorkspaceRole`

    Role of the service account in this workspace. Service accounts cannot hold the `workspace_billing` role.

    - `"workspace_admin"`

    - `"workspace_billing"`

    - `"workspace_developer"`

    - `"workspace_restricted_developer"`

    - `"workspace_user"`

- `next_page: string or null`

  Opaque cursor for the next page, or null if there are no more results.

### Example

```bash
curl https://api.anthropic.com/v1/organizations/service_accounts/$SERVICE_ACCOUNT_ID/workspaces \
    -H 'anthropic-version: 2026-10-21' \
    -H "Authorization: Bearer $ANTHROPIC_API_KEY"
```

#### Response (200)

```json
{
  "data": [
    {
      "created_by_actor_id": "created_by_actor_id",
      "implicit": true,
      "service_account_id": "service_account_id",
      "type": "service_account_workspace_member",
      "workspace_id": "workspace_id",
      "workspace_role": "workspace_admin"
    }
  ],
  "next_page": "next_page"
}
```

## Remove Workspace From Service Account

**DELETE** `/v1/organizations/service_accounts/{service_account_id}/workspaces/{workspace_id}`

**Requires an OAuth access token with the `org:admin` scope**, from `ant auth login --scope org:admin` or a workload identity federation rule; Admin API keys are not accepted. See [Manage WIF with the Admin API](https://platform.claude.com/docs/en/manage-claude/wif-admin-api?sdk=http).

Remove a service account from a workspace.

Mirror of `DELETE /workspaces/{workspace_id}/service_accounts/{service_account_id}`,
addressed from the service-account side. Removal is idempotent: it returns
200 even if the membership was already removed. A DELETE against the
implicit default-workspace membership returns 200 but is a no-op, so the
membership persists. Deleting an explicit default-workspace membership
reverts the service account to the implicit `workspace_user` membership.
Requests that target an archived workspace return 400.
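
A 200 response alone does not show whether access ended, since the default workspace keeps its implicit membership. One way to check, sketched below, is to list memberships after the delete: the implicit entry is always first on the first page, so `limit=1` is enough. The helper name `remove_and_check` and its messages are hypothetical, and `ANTHROPIC_AUTH_TOKEN` holds the `org:admin` OAuth token.

```bash
# Hypothetical helper: delete the membership, then report whether it persists.
# ANTHROPIC_AUTH_TOKEN holds an OAuth token with the org:admin scope.
remove_and_check() {
  local workspace_id="$2" base first_page
  base="https://api.anthropic.com/v1/organizations/service_accounts/$1/workspaces"

  # The delete is idempotent, so repeating it is safe.
  curl --silent --show-error --fail -X DELETE "$base/$workspace_id" \
    -H 'anthropic-version: 2026-10-21' \
    -H "Authorization: Bearer $ANTHROPIC_AUTH_TOKEN" > /dev/null || return 1

  # Any implicit membership is the first entry on the first page.
  first_page=$(curl --silent --show-error --fail "$base?limit=1" \
    -H 'anthropic-version: 2026-10-21' \
    -H "Authorization: Bearer $ANTHROPIC_AUTH_TOKEN") || return 1

  if printf '%s\n' "$first_page" \
    | grep -q "\"workspace_id\"[[:space:]]*:[[:space:]]*\"${workspace_id}\""; then
    echo "still a member (implicit default-workspace membership)"
  else
    echo "removed"
  fi
}
```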

### Path parameters

- `service_account_id: string`

  ID of the service account.

- `workspace_id: string`

  ID of the workspace.

### Headers

- `"anthropic-version": optional string`

  The version of the Claude API you want to use.

  Read more about [versioning and our version history](https://platform.claude.com/docs/en/api/versioning?sdk=http).

- `"anthropic-beta": optional array of AnthropicBeta`

  Optional header to specify the beta version(s) you want to use.

  - `string`

  - `"computer-use-2024-10-22"`

  - `"computer-use-2025-01-24"`

  - `"output-128k-2025-02-19"`

  - `"mcp-client-2025-04-04"`

  - `"mcp-client-2025-11-20"`

  - `"dev-full-thinking-2025-05-14"`

  - `"interleaved-thinking-2025-05-14"`

  - `"code-execution-2025-05-22"`

  - `"context-1m-2025-08-07"`

  - `"context-management-2025-06-27"`

  - `"model-context-window-exceeded-2025-08-26"`

  - `"fast-mode-2026-02-01"`

  - `"output-300k-2026-03-24"`

  - `"user-profiles-2026-03-24"`

  - `"user-profiles-2026-08-18"`

  - `"user-profiles-2026-09-04"`

  - `"advisor-tool-2026-03-01"`

  - `"managed-agents-2026-04-01"`

  - `"dreaming-2026-04-21"`

  - `"thinking-token-count-2026-05-13"`

  - `"server-side-fallback-2026-06-01"`

  - `"server-side-fallback-2026-07-01"`

  - `"fallback-credit-2026-06-01"`

  - `"fallback-credit-2026-07-01"`

  - `"agent-memory-2026-07-22"`

  - `"mid-conversation-tool-changes-2026-07-01"`

  - `"compact-2026-01-12"`

  - `"computer-use-2025-11-24"`

  - `"mcp-tunnels-2026-06-22"`

  - `"structured-outputs-2025-11-13"`

  - `"task-budgets-2026-03-13"`

  - `"thinking-display-updates-2026-08-18"`

  - `"mid-conversation-output-config-2026-07-01"`

  - `"thinking-binding-controls-2026-08-01"`

  - `"mid-conversation-system-clear-at-2026-08-21"`

  - `"compact-2026-09-04"`

  - `"inline-tools-2026-09-15"`

  - `"mcp-client-2026-09-15"`

  - `"ce-plugins-2026-09-01"`

  - `"spend-limit-reads-2026-09-26"`

  - `"telemetry-destinations-2026-08-11"`

  - `"webhooks-2026-10-07"`

  - `"admin-user-sign-out-2026-10-08"`

  - `"message-threads-2026-08-12"`

  - `"analytics-usage-cost-2026-08-24"`

  - `"experimental-claude-tag-2026-10-21"`

  - `"admin-ip-allowlist-2026-10-22"`

  - `"ce-claude-code-managed-settings-2026-10-06"`

  - `"ce-connectors-2026-09-16"`

  - `"ce-project-tags-2026-10-09"`

  - `"efs-2026-10-01"`

  - `"google-managed-data-controls-2026-09-01"`

  - `"mcp-client-2026-11-21"`

  - `"platform-efs-attestation-2026-11-05"`

  - `"resumption-2026-10-08"`

  - `"thinking-display-titles-2026-12-01"`

  - `"user-profiles-billing-2026-10-01"`

### Returns

- `type: "service_account_workspace_member_deleted"`

  default: service_account_workspace_member_deleted

- `service_account_id: string`

  Tagged service account ID (`svac_...`) named in the delete request. Removal is idempotent; see the endpoint description for the implicit-membership no-op.

- `workspace_id: string`

  Tagged workspace ID (`wrkspc_...`) named in the delete request.

### Errors

Any method can also return the general [HTTP errors](https://platform.claude.com/docs/en/api/errors?sdk=http).

Each code below is the value of `error.details.error_code` in the response body.

- `sandbox_egress_restricted` (HTTP status 403)

  The request came from a Claude sandbox with restricted network access, and such sandboxes are not allowed to make this request. Send it from outside the sandbox, or from a sandbox with unrestricted network access.

### Example

```bash
curl https://api.anthropic.com/v1/organizations/service_accounts/$SERVICE_ACCOUNT_ID/workspaces/$WORKSPACE_ID \
    -X DELETE \
    -H 'anthropic-version: 2026-10-21' \
    -H "Authorization: Bearer $ANTHROPIC_API_KEY"
```

#### Response (200)

```json
{
  "service_account_id": "service_account_id",
  "type": "service_account_workspace_member_deleted",
  "workspace_id": "workspace_id"
}
```

## Domain types

### Workspace Remove Response

- `WorkspaceRemoveResponse object`

  - `type: "service_account_workspace_member_deleted"`

    default: service_account_workspace_member_deleted

  - `service_account_id: string`

    Tagged service account ID (`svac_...`) named in the delete request. Removal is idempotent; see the endpoint description for the implicit-membership no-op.

  - `workspace_id: string`

    Tagged workspace ID (`wrkspc_...`) named in the delete request.