---
title: Workspaces
url: https://platform.claude.com/docs/en/api/beta/organization/workspaces
---

# Workspaces

## List Workspaces

**GET** `/v1/organizations/workspaces`

Lists the Workspaces in your organization, one page at a time.

### Query parameters

- `after_id: optional string`

  ID of the object to use as a cursor for pagination. When provided, returns the page of results immediately after this object.

- `before_id: optional string`

  ID of the object to use as a cursor for pagination. When provided, returns the page of results immediately before this object.

- `"ids[]": optional array of string`

  Return only the Workspaces with these IDs. At most 100 IDs. `include_archived` and `include_default` still apply, and Workspaces the caller can't list are omitted from the results.

- `include_archived: optional boolean`

  Whether to include archived Workspaces in the response.

  default: false

- `include_default: optional boolean`

  Whether to include the organization's default Workspace in the response.

  default: false

- `limit: optional number`

  Number of items to return per page.

  Defaults to `20`. Ranges from `1` to `1000`.

  default: 20, minimum: 1, maximum: 1000

- `"user_profile_ids[]": optional array of string`

  Return only the Workspaces that have one of these user profiles (`uprof_...`) attached. At most 10 IDs. `before_id` isn't accepted with this filter; page forward with `after_id`.

  maxItems: 10
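
As a minimal sketch of the `ids[]` filter, the hypothetical helper `list_workspaces_by_id` below requests a set of Workspaces by ID. It assumes that array filters are sent by repeating the key and that IDs contain only URL-safe characters.

```bash
# Hypothetical helper: list only the Workspaces whose IDs are passed as arguments.
# Assumption: array filters repeat the key (ids[]=a&ids[]=b) and IDs are URL-safe.
list_workspaces_by_id() {
    if [ "$#" -lt 1 ] || [ "$#" -gt 100 ]; then
        echo "expected 1 to 100 Workspace IDs" >&2
        return 1
    fi
    local id query="include_archived=true&include_default=true&limit=100"
    for id in "$@"; do
        # %5B%5D is the URL-encoded form of [].
        query="$query&ids%5B%5D=$id"
    done
    curl "https://api.anthropic.com/v1/organizations/workspaces?$query" \
        -H 'anthropic-version: 2026-10-21' \
        -H "Authorization: Bearer $ANTHROPIC_API_KEY"
}
```

The helper sets both `include_*` flags to `true` because they still apply to this filter, and raises `limit` from its default of 20 so that up to 100 matches fit on one page.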

### Headers

- `"anthropic-version": optional string`

  The version of the Claude API you want to use.

  Read more in [versioning and version history](https://platform.claude.com/docs/en/api/versioning?sdk=http).

- `"anthropic-beta": optional array of AnthropicBeta`

  Optional. Send `efs-2026-10-01` in this header to use this endpoint's beta features: additional parameters, accepted values and response fields.

  - `string`

  - `"computer-use-2024-10-22"`

  - `"computer-use-2025-01-24"`

  - `"output-128k-2025-02-19"`

  - `"mcp-client-2025-04-04"`

  - `"mcp-client-2025-11-20"`

  - `"dev-full-thinking-2025-05-14"`

  - `"interleaved-thinking-2025-05-14"`

  - `"code-execution-2025-05-22"`

  - `"context-1m-2025-08-07"`

  - `"context-management-2025-06-27"`

  - `"model-context-window-exceeded-2025-08-26"`

  - `"fast-mode-2026-02-01"`

  - `"output-300k-2026-03-24"`

  - `"user-profiles-2026-03-24"`

  - `"user-profiles-2026-08-18"`

  - `"user-profiles-2026-09-04"`

  - `"advisor-tool-2026-03-01"`

  - `"managed-agents-2026-04-01"`

  - `"dreaming-2026-04-21"`

  - `"thinking-token-count-2026-05-13"`

  - `"server-side-fallback-2026-06-01"`

  - `"server-side-fallback-2026-07-01"`

  - `"fallback-credit-2026-06-01"`

  - `"fallback-credit-2026-07-01"`

  - `"agent-memory-2026-07-22"`

  - `"mid-conversation-tool-changes-2026-07-01"`

  - `"compact-2026-01-12"`

  - `"computer-use-2025-11-24"`

  - `"mcp-tunnels-2026-06-22"`

  - `"structured-outputs-2025-11-13"`

  - `"task-budgets-2026-03-13"`

  - `"thinking-display-updates-2026-08-18"`

  - `"mid-conversation-output-config-2026-07-01"`

  - `"thinking-binding-controls-2026-08-01"`

  - `"mid-conversation-system-clear-at-2026-08-21"`

  - `"compact-2026-09-04"`

  - `"inline-tools-2026-09-15"`

  - `"mcp-client-2026-09-15"`

  - `"ce-plugins-2026-09-01"`

  - `"spend-limit-reads-2026-09-26"`

  - `"telemetry-destinations-2026-08-11"`

  - `"webhooks-2026-10-07"`

  - `"admin-user-sign-out-2026-10-08"`

  - `"message-threads-2026-08-12"`

  - `"analytics-usage-cost-2026-08-24"`

  - `"experimental-claude-tag-2026-10-21"`

  - `"admin-ip-allowlist-2026-10-22"`

  - `"ce-claude-code-managed-settings-2026-10-06"`

  - `"ce-connectors-2026-09-16"`

  - `"ce-project-tags-2026-10-09"`

  - `"efs-2026-10-01"`

  - `"google-managed-data-controls-2026-09-01"`

  - `"mcp-client-2026-11-21"`

  - `"platform-efs-attestation-2026-11-05"`

  - `"resumption-2026-10-08"`

  - `"thinking-display-titles-2026-12-01"`

  - `"user-profiles-billing-2026-10-01"`
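
To illustrate opting in to beta features, here is a minimal sketch. The helper name `list_workspaces_with_betas` is hypothetical, and it assumes that several beta values can be joined with commas in a single `anthropic-beta` header.

```bash
# Hypothetical helper: list Workspaces with the given beta values enabled.
# Assumption: multiple betas are comma-separated in one header.
list_workspaces_with_betas() {
    local betas
    # "$*" joins the arguments with the first character of IFS.
    betas=$(IFS=,; echo "$*")
    curl https://api.anthropic.com/v1/organizations/workspaces \
        -H 'anthropic-version: 2026-10-21' \
        -H "anthropic-beta: $betas" \
        -H "Authorization: Bearer $ANTHROPIC_API_KEY"
}
```

For example, `list_workspaces_with_betas efs-2026-10-01` sends the value this endpoint needs in order to return `inference_data_privacy`.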

### Returns

- `data: array of BetaWorkspace`

  - `type: "workspace"`

    Object type.

    For Workspaces, this is always `"workspace"`.

    default: workspace

  - `id: string`

    ID of the Workspace.

  - `archived_at: string or null`

    RFC 3339 datetime string indicating when the Workspace was archived, or `null` if the Workspace is not archived.

    format: date-time

  - `compartment_id: string`

    Identifier for this Workspace's encryption compartment. When you configure an
    AWS KMS customer-managed encryption key (CMEK) that isn't bound to a user
    profile, reference this value in your KMS key-policy condition so the key is
    scoped to this compartment. On GCP and Azure, Anthropic enforces the compartment
    binding automatically, so you do not need to reference this value in your key
    configuration.

    See the CMEK integration guide for the required key configuration. Unless your
    organization is on Claude Platform on AWS, that configuration includes a
    separate value used during key validation. On Claude Platform on AWS there is no
    separate validation value: your organization's own key is validated against this
    Workspace's own value when the key is attached. If the key policy uses the
    compartment condition, add this value to the policy before attaching the key.

  - `created_at: string`

    RFC 3339 datetime string indicating when the Workspace was created.

    format: date-time

  - `data_residency: BetaDataResidency`

    Data residency configuration.

    - `allowed_inference_geos: array of BetaAllowedInferenceGeo or "unrestricted"`

      Permitted inference geo values. `"unrestricted"` means all geos are allowed.

      - `Geos = array of BetaAllowedInferenceGeo`

        - `"global"`

        - `"us"`

      - `"unrestricted"`

    - `default_inference_geo: "global" or "us"`

      Default inference geo applied when requests omit the parameter.

      - `"global"`

      - `"us"`

    - `workspace_geo: "us"`

      Geographic region for Workspace data storage. Immutable after creation.

  - `display_color: string`

    Hex color code representing the Workspace in the Anthropic Console.

  - `external_key_id: string or null`

    ID of the customer-managed encryption key (CMEK) configuration to use for this
    Workspace. Setting this field requires CMEK to be enabled for your
    organization. When set, data stored for this Workspace is encrypted with the
    referenced key. Create key configurations with the External Keys API.

    On Claude Platform on AWS, the value for an AWS KMS key is the key's ARN, and
    your organization's own key must be a single-Region key in the same Region as
    the Workspace. If that key is outside the Workspace's AWS account, it can be
    attached only by updating an active Workspace. On that platform the key is
    validated against the Workspace when it is attached, so a key-policy problem is
    reported as an error on the request that attaches it.

    This field is write-once: once a key is attached to a Workspace, it cannot be
    detached or replaced. To rotate key material, rotate the underlying key in your
    cloud KMS; the `external_key_id` stays the same.

  - `name: string`

    Name of the Workspace.

  - `tags: map[string]`

    User-defined tags as string key-value pairs. Keys may not begin with `anthropic`.

  - `user_profile_id: string or null`

    ID of the user profile attached to the Workspace, or `null` if it has none. Every inference request through a Workspace that has a user profile must name that profile.

  - `inference_data_privacy: optional BetaInferenceDataPrivacy`

    Where the Workspace's retained inference data and transcript copies go, and whether Anthropic's human review applies. The API returns this object only if you send `efs-2026-10-01` in the `anthropic-beta` header. The object includes `safeguards_storage` even if your organization doesn't have External Storage enabled. Each of the object's other fields appears only if the corresponding feature is enabled.

    - `human_review: optional BetaAnthropicHumanReview`

      The Workspace's human review setting. Human review is off only while this is `disabled` and Anthropic's approval stands.

      - `type: "disabled" or "enabled"`

        - `"disabled"`

        - `"enabled"`

    - `safeguards_storage: optional BetaStorageMember`

      Destination for the data that Anthropic's safeguards systems retain for the Workspace. `external` sends it to the External Storage that `external_storage_id` names. `internal` means no External Storage: the data goes to Anthropic's storage or, on a cloud provider's platform, to that provider's storage. `none` means that the organization's zero data retention applies, even if External Storage is still attached. A recent change may not have taken effect yet.

      - `BetaInternalStorage object`

        No External Storage for this purpose.

        - `type: "internal"`

          default: internal

      - `BetaExternalStorageMember object`

        The organization's External Storage that `external_storage_id` names.

        - `type: "external"`

          default: external

        - `external_storage_id: string`

          The External Storage ID, which starts with `estrg_`. Through Claude Platform on AWS, storage whose `provider_config.type` is `aws` has its bucket ARN as its ID instead: `arn:<partition>:s3:::<bucket_name>`, where `<partition>` is the partition of the bucket's region.

      - `BetaNoStorage object`

        The organization's zero data retention applies. For `safeguards_storage` only.

        - `type: "none"`

          default: none

    - `transcripts_storage: optional BetaStorageMember`

      Destination for copies of the Workspace's transcripts and cases (Anthropic's safety findings about those transcripts). `external` sends them to the External Storage that `external_storage_id` names. `internal` means no External Storage, so no copies are made. A recent change may not have taken effect yet.

- `first_id: string or null`

  First ID in the `data` list. Can be used as the `before_id` for the previous page.

- `has_more: boolean`

  Indicates if there are more results in the requested page direction.

- `last_id: string or null`

  Last ID in the `data` list. Can be used as the `after_id` for the next page.
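
The `has_more` and `last_id` fields can drive forward pagination. The hypothetical `list_all_workspaces` below is a minimal sketch; it reads those two fields with text matching rather than a JSON parser, which assumes the top-level `last_id` is the last such key in the body, as in the sample response.

```bash
# Hypothetical helper: print every page of Workspaces, following after_id.
list_all_workspaces() {
    local url='https://api.anthropic.com/v1/organizations/workspaces?limit=1000'
    local cursor='' page
    while :; do
        # after_id is appended only once a cursor exists.
        page=$(curl --silent --show-error --fail "$url${cursor:+&after_id=$cursor}" \
            -H 'anthropic-version: 2026-10-21' \
            -H "Authorization: Bearer $ANTHROPIC_API_KEY") || return 1
        printf '%s\n' "$page"

        # Stop when the response no longer reports more results.
        case "$page" in
            *'"has_more": true'* | *'"has_more":true'*) ;;
            *) break ;;
        esac

        # Assumption: the top-level last_id is the final "last_id" key in the body.
        cursor=$(printf '%s\n' "$page" | grep -Eo '"last_id": *"[^"]*"' | tail -n 1 | cut -d'"' -f4)
        [ -n "$cursor" ] || return 1
    done
}
```

Paging forward with `after_id` also works with the `user_profile_ids[]` filter, which doesn't accept `before_id`.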

### Example

```bash
curl https://api.anthropic.com/v1/organizations/workspaces \
    -H 'anthropic-version: 2026-10-21' \
    -H 'anthropic-beta: efs-2026-10-01' \
    -H "Authorization: Bearer $ANTHROPIC_API_KEY"
```

#### Response (200)

```json
{
  "data": [
    {
      "id": "wrkspc_01AbCdEfGhJkLmNpQrStUvWx",
      "archived_at": "2024-11-01T23:59:27.427722Z",
      "compartment_id": "f8a7b6c5-4d3e-4f1a-8b9c-0d1e2f3a4b5c",
      "created_at": "2024-10-30T23:58:27.427722Z",
      "data_residency": {
        "allowed_inference_geos": "unrestricted",
        "default_inference_geo": "global",
        "workspace_geo": "us"
      },
      "display_color": "#6C5BB9",
      "external_key_id": "ekey_01SDCCSbTxrXDpWc1phhtcfK",
      "name": "Workspace Name",
      "tags": {
        "env": "prod",
        "team": "platform"
      },
      "type": "workspace",
      "user_profile_id": "uprof_01SDCCSbTxrXDpWc1phhtcfK",
      "inference_data_privacy": {
        "human_review": {
          "type": "disabled"
        },
        "safeguards_storage": {
          "type": "internal"
        },
        "transcripts_storage": {
          "type": "internal"
        }
      }
    }
  ],
  "first_id": "first_id",
  "has_more": true,
  "last_id": "last_id"
}
```

### Example (Claude Platform on AWS)

```bash
curl "https://aws-external-anthropic.$AWS_REGION.api.aws/v1/organizations/workspaces" \
    -H 'anthropic-version: 2026-10-21' \
    --aws-sigv4 "aws:amz:$AWS_REGION:aws-external-anthropic" \
    --user "$AWS_ACCESS_KEY_ID:$AWS_SECRET_ACCESS_KEY" \
    -H "x-amz-security-token: $AWS_SESSION_TOKEN" \
    -H "anthropic-workspace-id: $ANTHROPIC_AWS_WORKSPACE_ID"
```

### Example (Google Cloud, Anthropic managed)

```bash
curl "https://claude.googleapis.com/v1/projects/$ANTHROPIC_GOOGLE_CLOUD_PROJECT/locations/global/claudeOrganization/invoke/v1/organizations/workspaces" \
    -H 'anthropic-version: 2026-10-21' \
    -H "Authorization: Bearer $(gcloud auth application-default print-access-token)"
```

## Create Workspace

**POST** `/v1/organizations/workspaces`

Creates a new Workspace in your organization.

### Headers

- `"anthropic-version": optional string`

  The version of the Claude API you want to use.

  Read more in [versioning and version history](https://platform.claude.com/docs/en/api/versioning?sdk=http).

- `"anthropic-beta": optional array of AnthropicBeta`

  Optional header to specify the beta version(s) you want to use.

  - `string`

  - `"computer-use-2024-10-22"`

  - `"computer-use-2025-01-24"`

  - `"output-128k-2025-02-19"`

  - `"mcp-client-2025-04-04"`

  - `"mcp-client-2025-11-20"`

  - `"dev-full-thinking-2025-05-14"`

  - `"interleaved-thinking-2025-05-14"`

  - `"code-execution-2025-05-22"`

  - `"context-1m-2025-08-07"`

  - `"context-management-2025-06-27"`

  - `"model-context-window-exceeded-2025-08-26"`

  - `"fast-mode-2026-02-01"`

  - `"output-300k-2026-03-24"`

  - `"user-profiles-2026-03-24"`

  - `"user-profiles-2026-08-18"`

  - `"user-profiles-2026-09-04"`

  - `"advisor-tool-2026-03-01"`

  - `"managed-agents-2026-04-01"`

  - `"dreaming-2026-04-21"`

  - `"thinking-token-count-2026-05-13"`

  - `"server-side-fallback-2026-06-01"`

  - `"server-side-fallback-2026-07-01"`

  - `"fallback-credit-2026-06-01"`

  - `"fallback-credit-2026-07-01"`

  - `"agent-memory-2026-07-22"`

  - `"mid-conversation-tool-changes-2026-07-01"`

  - `"compact-2026-01-12"`

  - `"computer-use-2025-11-24"`

  - `"mcp-tunnels-2026-06-22"`

  - `"structured-outputs-2025-11-13"`

  - `"task-budgets-2026-03-13"`

  - `"thinking-display-updates-2026-08-18"`

  - `"mid-conversation-output-config-2026-07-01"`

  - `"thinking-binding-controls-2026-08-01"`

  - `"mid-conversation-system-clear-at-2026-08-21"`

  - `"compact-2026-09-04"`

  - `"inline-tools-2026-09-15"`

  - `"mcp-client-2026-09-15"`

  - `"ce-plugins-2026-09-01"`

  - `"spend-limit-reads-2026-09-26"`

  - `"telemetry-destinations-2026-08-11"`

  - `"webhooks-2026-10-07"`

  - `"admin-user-sign-out-2026-10-08"`

  - `"message-threads-2026-08-12"`

  - `"analytics-usage-cost-2026-08-24"`

  - `"experimental-claude-tag-2026-10-21"`

  - `"admin-ip-allowlist-2026-10-22"`

  - `"ce-claude-code-managed-settings-2026-10-06"`

  - `"ce-connectors-2026-09-16"`

  - `"ce-project-tags-2026-10-09"`

  - `"efs-2026-10-01"`

  - `"google-managed-data-controls-2026-09-01"`

  - `"mcp-client-2026-11-21"`

  - `"platform-efs-attestation-2026-11-05"`

  - `"resumption-2026-10-08"`

  - `"thinking-display-titles-2026-12-01"`

  - `"user-profiles-billing-2026-10-01"`

### Body parameters

- `name: string`

  Name of the Workspace.

  minLength: 1, maxLength: 255

- `data_residency: optional BetaDataResidencyCreateConfig or null`

  Data residency configuration for the Workspace. If omitted, defaults to `workspace_geo: "us"`, `allowed_inference_geos: "unrestricted"`, and `default_inference_geo: "global"`.

  - `allowed_inference_geos: optional array of BetaAllowedInferenceGeo or "unrestricted" or null`

    Permitted inference geo values: either a list of specific geos, or the string `"unrestricted"` to allow all geos. Defaults to `"unrestricted"` if omitted.

    - `Geos = array of BetaAllowedInferenceGeo`

      - `"global"`

      - `"us"`

    - `"unrestricted"`

  - `default_inference_geo: optional "global" or "us" or null`

    Default inference geo applied when requests omit the parameter. Defaults to `"global"` if omitted. Must be a member of `allowed_inference_geos` unless `allowed_inference_geos` is `"unrestricted"`.

    - `"global"`

    - `"us"`

  - `workspace_geo: optional "us" or null`

    Geographic region for Workspace data storage. Immutable after creation. Defaults to `"us"` if omitted.

- `display_color: optional string or null`

  Hex color code representing the Workspace in the Anthropic Console.

  maxLength: 7, pattern: `^#[0-9A-Fa-f]{6}$`

- `external_key_id: optional string or null`

  ID of the customer-managed encryption key (CMEK) configuration to use for this
  Workspace. Setting this field requires CMEK to be enabled for your
  organization. When set, data stored for this Workspace is encrypted with the
  referenced key. Create key configurations with the External Keys API.

  On Claude Platform on AWS, the value for an AWS KMS key is the key's ARN, and
  your organization's own key must be a single-Region key in the same Region as
  the Workspace. If that key is outside the Workspace's AWS account, it can be
  attached only by updating an active Workspace. On that platform the key is
  validated against this Workspace when it is attached, so a key-policy problem is
  reported as an error on this request.

  This field is write-once: once a key is attached to a Workspace, it cannot be
  detached or replaced. To rotate key material, rotate the underlying key in your
  cloud KMS; the `external_key_id` stays the same.

- `inference_data_privacy: optional BetaInferenceDataPrivacyCreateParam`

  Where the Workspace's retained inference data and transcript copies go, and whether Anthropic's human review applies. Requires `efs-2026-10-01` in the `anthropic-beta` header. The field can't be `null`. If you omit it, `human_review` defaults to `enabled`, and both `safeguards_storage` and `transcripts_storage` default to `internal`. With zero data retention, `safeguards_storage` defaults to `none` instead.

  To set this field, use an OAuth token or an API key that belongs to a user or a service account. An Admin API key can only set `safeguards_storage` to `none`, and only if the organization is on zero data retention and the change doesn't detach storage.

  - `human_review: optional BetaAnthropicHumanReviewParam`

    Whether Anthropic's human review applies to the Workspace. Setting it to `disabled` requires Anthropic's approval. Defaults to `enabled` if omitted. Cannot be `null`.

    - `type: "disabled" or "enabled"`

      - `"disabled"`

      - `"enabled"`

  - `safeguards_storage: optional BetaStorageMemberParam`

    Destination for the data that Anthropic's safeguards systems retain for the Workspace. `external` sends it, once the attachment takes effect, to the External Storage that `external_storage_id` names. `internal` means no External Storage: the data goes to Anthropic's storage or, on a cloud provider's platform, to that provider's storage.

    Organizations with zero data retention must use the Console to change to `internal`. For these organizations, `none` turns retention off and detaches this field's External Storage, while changing to `external` turns retention on. If an existing Workspace can't change to `external`, create a new one with that storage.

    Defaults to `internal` if omitted, or to `none` with zero data retention. Cannot be `null`.

    - `BetaInternalStorageParam object`

      No External Storage for this purpose.

      - `type: "internal"`

    - `BetaExternalStorageMemberParam object`

      The organization's External Storage that `external_storage_id` names.

      - `type: "external"`

      - `external_storage_id: string`

        The External Storage ID, which starts with `estrg_`. Through Claude Platform on AWS, storage whose `provider_config.type` is `aws` has its bucket ARN as its ID instead: `arn:<partition>:s3:::<bucket_name>`, where `<partition>` is the partition of the bucket's region.

    - `BetaNoStorageParam object`

      The organization's zero data retention applies. For `safeguards_storage` only.

      - `type: "none"`

  - `transcripts_storage: optional BetaStorageMemberParam`

    Destination for copies of the Workspace's transcripts and cases (Anthropic's safety findings about those transcripts). `external` sends them, once the attachment takes effect, to the External Storage that `external_storage_id` names. `internal` means no External Storage, so no copies are made. Defaults to `internal` if omitted. Cannot be `null`.

- `tags: optional map[string] or null`

  User-defined tags as string key-value pairs. Keys may not begin with `anthropic`.

- `user_profile_id: optional string or null`

  ID of a user profile to attach to the Workspace. Every inference request through the Workspace must then name this user profile; the API rejects a request that names none or a different one. The user profile can't be replaced or removed later, and it can't be deleted until every Workspace that has it is archived.
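
Several of the constraints above can be checked before sending a request. The hypothetical `check_workspace_params` below is a minimal client-side sketch, not the API's own validation. It assumes allowed geos are passed as a comma-separated list.

```bash
# Hypothetical preflight check.
# Usage: check_workspace_params NAME COLOR ALLOWED_GEOS DEFAULT_GEO [TAG_KEY...]
check_workspace_params() {
    local name="$1" color="$2" allowed="$3" default_geo="$4" key
    shift 4

    if [ "${#name}" -lt 1 ] || [ "${#name}" -gt 255 ]; then
        echo "name must be 1 to 255 characters" >&2
        return 1
    fi

    # display_color is optional, so an empty value is skipped.
    if [ -n "$color" ] && ! printf '%s\n' "$color" | grep -Eq '^#[0-9A-Fa-f]{6}$'; then
        echo "display_color must look like #RRGGBB" >&2
        return 1
    fi

    # Assumption: ALLOWED_GEOS is "unrestricted" or a comma-separated list.
    if [ "$allowed" != unrestricted ]; then
        case ",$allowed," in
            *",$default_geo,"*) ;;
            *) echo "default geo is not in the allowed geos" >&2; return 1 ;;
        esac
    fi

    # Tag keys may not begin with "anthropic".
    for key in "$@"; do
        case "$key" in
            anthropic*) echo "tag key $key uses a reserved prefix" >&2; return 1 ;;
        esac
    done
}
```

For example, `check_workspace_params "Workspace Name" "#6C5BB9" us global env` fails, because `global` isn't in the allowed list `us`.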

### Returns

- `BetaWorkspace object`

  - `type: "workspace"`

    Object type.

    For Workspaces, this is always `"workspace"`.

    default: workspace

  - `id: string`

    ID of the Workspace.

  - `archived_at: string or null`

    RFC 3339 datetime string indicating when the Workspace was archived, or `null` if the Workspace is not archived.

    format: date-time

  - `compartment_id: string`

    Identifier for this Workspace's encryption compartment. When you configure an
    AWS KMS customer-managed encryption key (CMEK) that isn't bound to a user
    profile, reference this value in your KMS key-policy condition so the key is
    scoped to this compartment. On GCP and Azure, Anthropic enforces the compartment
    binding automatically, so you do not need to reference this value in your key
    configuration.

    See the CMEK integration guide for the required key configuration. Unless your
    organization is on Claude Platform on AWS, that configuration includes a
    separate value used during key validation. On Claude Platform on AWS there is no
    separate validation value: your organization's own key is validated against this
    Workspace's own value when the key is attached. If the key policy uses the
    compartment condition, add this value to the policy before attaching the key.

  - `created_at: string`

    RFC 3339 datetime string indicating when the Workspace was created.

    format: date-time

  - `data_residency: BetaDataResidency`

    Data residency configuration.

    - `allowed_inference_geos: array of BetaAllowedInferenceGeo or "unrestricted"`

      Permitted inference geo values. `"unrestricted"` means all geos are allowed.

      - `Geos = array of BetaAllowedInferenceGeo`

        - `"global"`

        - `"us"`

      - `"unrestricted"`

    - `default_inference_geo: "global" or "us"`

      Default inference geo applied when requests omit the parameter.

      - `"global"`

      - `"us"`

    - `workspace_geo: "us"`

      Geographic region for Workspace data storage. Immutable after creation.

  - `display_color: string`

    Hex color code representing the Workspace in the Anthropic Console.

  - `external_key_id: string or null`

    ID of the customer-managed encryption key (CMEK) configuration to use for this
    Workspace. Setting this field requires CMEK to be enabled for your
    organization. When set, data stored for this Workspace is encrypted with the
    referenced key. Create key configurations with the External Keys API.

    On Claude Platform on AWS, the value for an AWS KMS key is the key's ARN, and
    your organization's own key must be a single-Region key in the same Region as
    the Workspace. If that key is outside the Workspace's AWS account, it can be
    attached only by updating an active Workspace. On that platform the key is
    validated against the Workspace when it is attached, so a key-policy problem is
    reported as an error on the request that attaches it.

    This field is write-once: once a key is attached to a Workspace, it cannot be
    detached or replaced. To rotate key material, rotate the underlying key in your
    cloud KMS; the `external_key_id` stays the same.

  - `name: string`

    Name of the Workspace.

  - `tags: map[string]`

    User-defined tags as string key-value pairs. Keys may not begin with `anthropic`.

  - `user_profile_id: string or null`

    ID of the user profile attached to the Workspace, or `null` if it has none. Every inference request through a Workspace that has a user profile must name that profile.

  - `inference_data_privacy: optional BetaInferenceDataPrivacy`

    Where the Workspace's retained inference data and transcript copies go, and whether Anthropic's human review applies. The API returns this object only if you send `efs-2026-10-01` in the `anthropic-beta` header. The object includes `safeguards_storage` even if your organization doesn't have External Storage enabled. Each of the object's other fields appears only if the corresponding feature is enabled.

    - `human_review: optional BetaAnthropicHumanReview`

      The Workspace's human review setting. Human review is off only while this is `disabled` and Anthropic's approval stands.

      - `type: "disabled" or "enabled"`

        - `"disabled"`

        - `"enabled"`

    - `safeguards_storage: optional BetaStorageMember`

      Destination for the data that Anthropic's safeguards systems retain for the Workspace. `external` sends it to the External Storage that `external_storage_id` names. `internal` means no External Storage: the data goes to Anthropic's storage or, on a cloud provider's platform, to that provider's storage. `none` means that the organization's zero data retention applies, even if External Storage is still attached. A recent change may not have taken effect yet.

      - `BetaInternalStorage object`

        No External Storage for this purpose.

        - `type: "internal"`

          default: internal

      - `BetaExternalStorageMember object`

        The organization's External Storage that `external_storage_id` names.

        - `type: "external"`

          default: external

        - `external_storage_id: string`

          The External Storage ID, which starts with `estrg_`. Through Claude Platform on AWS, storage whose `provider_config.type` is `aws` has its bucket ARN as its ID instead: `arn:<partition>:s3:::<bucket_name>`, where `<partition>` is the partition of the bucket's region.

      - `BetaNoStorage object`

        The organization's zero data retention applies. For `safeguards_storage` only.

        - `type: "none"`

          default: none

    - `transcripts_storage: optional BetaStorageMember`

      Destination for copies of the Workspace's transcripts and cases (Anthropic's safety findings about those transcripts). `external` sends them to the External Storage that `external_storage_id` names. `internal` means no External Storage, so no copies are made. A recent change may not have taken effect yet.
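
On Claude Platform on AWS, a key policy that uses the compartment condition needs `compartment_id` before the key is attached. One possible ordering, sketched below, is to create the Workspace without a key and read the value from the response. The helpers `json_string` and `create_and_print_compartment` are hypothetical, and they assume the name and returned values need no JSON escaping.

```bash
# Hypothetical helper: print the first string value for key $1 in the JSON on stdin.
# Assumption: the value contains no escaped quotes.
json_string() {
    grep -Eo "\"$1\": *\"[^\"]*\"" | sed -n '1p' | cut -d'"' -f4
}

# Hypothetical helper: create a Workspace with no external key, then print
# its id and compartment_id separated by a space.
# Assumption: the name in $1 needs no JSON escaping.
create_and_print_compartment() {
    local response
    response=$(curl --silent --show-error --fail \
        "https://aws-external-anthropic.$AWS_REGION.api.aws/v1/organizations/workspaces" \
        -H 'Content-Type: application/json' \
        -H 'anthropic-version: 2026-10-21' \
        --aws-sigv4 "aws:amz:$AWS_REGION:aws-external-anthropic" \
        --user "$AWS_ACCESS_KEY_ID:$AWS_SECRET_ACCESS_KEY" \
        -H "x-amz-security-token: $AWS_SESSION_TOKEN" \
        -H "anthropic-workspace-id: $ANTHROPIC_AWS_WORKSPACE_ID" \
        -d "{\"name\": \"$1\"}") || return 1
    printf '%s %s\n' \
        "$(printf '%s\n' "$response" | json_string id)" \
        "$(printf '%s\n' "$response" | json_string compartment_id)"
}
```

You would then add the printed `compartment_id` to the key policy and attach the key by updating the Workspace.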

### Errors

Any method can also return the general [HTTP errors](https://platform.claude.com/docs/en/api/errors?sdk=http).

Each code below is the value of `error.details.error_code` in the response body.

- `access_transparency_required` (HTTP status 400)

  The request needs Access Transparency, which is off, and the request can't turn it on. The error's `message` says what to do next.

- `approval_required` (HTTP status 400)

  Turning human review off needs Anthropic's approval for the organization, and the organization doesn't have it. Contact Anthropic support to request approval.

- `baa_confirmation_required` (HTTP status 400)

  The organization has a Business Associate Agreement (BAA), which does not cover Enterprise Frontier Safeguards, so the request changed nothing. Make the change in the Claude Console and confirm that no protected health information (PHI) will be sent to the Workspace.

- `external_key_validation_failed` (HTTP status 400)

  The External Key failed Anthropic's validation, so the request was refused. The error's `message` gives the reason, if there is one.

- `external_key_validation_timed_out` (HTTP status 400)

  Anthropic's validation of the External Key did not finish in time, so the request was refused. Wait a moment, then send the request again.

- `external_storage_not_available` (HTTP status 400)

  External Storage isn't available for this Workspace, so only `internal` storage is accepted. The error's `message` says why.

- `grant_required` (HTTP status 400)

  Anthropic has not approved External Storage for the organization, for the Workspace or, for storage bound to a user profile, for that user profile. Contact your Anthropic account team.

- `human_review_not_available` (HTTP status 400)

  Human review can't be set as requested on this Workspace, so the request changed nothing. The error's `message` says what to do instead.

- `human_review_on_with_external_storage` (HTTP status 400)

  The request would leave the Workspace with `inference_data_privacy.safeguards_storage` set to External Storage and `inference_data_privacy.human_review` enabled. Anthropic doesn't offer human review of data in a customer's own storage. Set `human_review` to `disabled`, or `safeguards_storage` to `internal`.

- `invalid_storage_arn` (HTTP status 400)

  On Claude Platform on AWS, the External Storage ID in the request is neither a bucket ARN nor an `estrg_` ID, or is the `estrg_` ID of AWS storage. Name AWS storage by its bucket ARN, `arn:<partition>:s3:::<bucket_name>`, which responses return as its `id`.

- `key_profile_mismatch` (HTTP status 400)

  After this request, the External Key and the Workspace would not have the same user profile. A key and its Workspace must have the same user profile, or both have none.

- `organization_not_eligible` (HTTP status 400)

  The feature isn't offered to this organization. The error's `message` names the kind of organization or, when it names none, says to contact your Anthropic account team.

- `storage_capacity_reached` (HTTP status 400)

  Anthropic has no room for this External Storage at the moment. Contact your Anthropic account team.

- `storage_not_attachable` (HTTP status 400)

  This External Storage can't be attached to the setting named in `field`. The error's `message` says why.

- `storage_profile_mismatch` (HTTP status 400)

  The Workspace's storage and its user profile don't match: the Workspace and its storage must have the same user profile, or both have none.

- `storage_verification_failed` (HTTP status 400)

  The External Storage failed verification, so the request changed nothing. `failed_checks` lists what to fix.

- `transcripts_storage_required` (HTTP status 400)

  The request would leave the Workspace with `inference_data_privacy.human_review` disabled and `inference_data_privacy.transcripts_storage` not set to External Storage. With human review disabled, the organization reviews its own flagged requests, and for this Workspace it can receive them only in that storage.

- `user_profile_not_found` (HTTP status 400)

  The request depends on a user profile that does not exist in the organization or is no longer active. The request either names this user profile by ID, or names a resource, such as an External Key, that is bound to it.

- `workspace_policy_violation` (HTTP status 400)

  The request breaks the organization's Workspace Policy. The error's `message` says which rule it broke; an organization admin can see and change the policy in the Console.

- `sandbox_egress_restricted` (HTTP status 403)

  The request came from a Claude sandbox with restricted network access, which is not allowed to make this request. Send it from outside the sandbox, or from a sandbox with unrestricted network access.

- `external_key_changed` (HTTP status 409)

  The External Key changed while the request was validating it. Send the request again.

- `authorization_check_unavailable` (HTTP status 503)

  One of the organization's approvals from Anthropic could not be read, so the request changed nothing. Retry the request, waiting for the `Retry-After` delay if the response gives one.

- `workspace_created_incomplete` (HTTP status 503)

  The Workspace was created, but some of what the request asked for did not, or may not, have taken effect. Don't send the create request again. The error's `message` says what to do with the Workspace at `workspace_id`.
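
Only three of these codes say to resend the request, and two codes share HTTP status 503 with opposite advice, so a retry loop should branch on `error_code` rather than on the status. The hypothetical `create_workspace_with_retry` below is a minimal sketch; the three-attempt cap, the 2-second fallback delay, and reading `Retry-After` as whole seconds are assumptions.

```bash
# Hypothetical helper: POST the JSON body in $1, retrying only retryable error codes.
create_workspace_with_retry() {
    local attempt response status code delay
    # Assumption: three attempts are enough.
    for attempt in 1 2 3; do
        # --include keeps the status line and headers. A transport failure is not
        # retried, because the Workspace may already have been created.
        response=$(curl --silent --show-error --include \
            https://api.anthropic.com/v1/organizations/workspaces \
            -H 'Content-Type: application/json' \
            -H 'anthropic-version: 2026-10-21' \
            -H "Authorization: Bearer $ANTHROPIC_API_KEY" \
            -d "$1") || return 1
        status=$(printf '%s\n' "$response" | sed -n '1s/^HTTP[^ ]* \([0-9]*\).*/\1/p')
        code=$(printf '%s\n' "$response" | sed -n 's/.*"error_code": *"\([^"]*\)".*/\1/p')

        case "$code" in
            external_key_validation_timed_out | external_key_changed | authorization_check_unavailable)
                echo "attempt $attempt failed with $code" >&2
                # Assumption: Retry-After is in seconds; fall back to 2 seconds.
                delay=$(printf '%s\n' "$response" | tr -d '\r' |
                    sed -n 's/^[Rr]etry-[Aa]fter: *\([0-9][0-9]*\)$/\1/p')
                sleep "${delay:-2}"
                ;;
            *)
                # Success, or an error such as workspace_created_incomplete: do not resend.
                printf '%s\n' "$response"
                if [ "$status" = 200 ]; then return 0; fi
                return 1
                ;;
        esac
    done
    return 1
}
```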

### Example

```bash
curl https://api.anthropic.com/v1/organizations/workspaces \
    -H 'Content-Type: application/json' \
    -H 'anthropic-version: 2026-10-21' \
    -H "Authorization: Bearer $ANTHROPIC_API_KEY" \
    -d '{
          "name": "Workspace Name",
          "display_color": "#6C5BB9",
          "external_key_id": "ekey_01SDCCSbTxrXDpWc1phhtcfK",
          "tags": {
            "env": "prod",
            "team": "platform"
          },
          "user_profile_id": "uprof_01SDCCSbTxrXDpWc1phhtcfK"
        }'
```

#### Response (200)

```json
{
  "id": "wrkspc_01AbCdEfGhJkLmNpQrStUvWx",
  "archived_at": "2024-11-01T23:59:27.427722Z",
  "compartment_id": "f8a7b6c5-4d3e-4f1a-8b9c-0d1e2f3a4b5c",
  "created_at": "2024-10-30T23:58:27.427722Z",
  "data_residency": {
    "allowed_inference_geos": "unrestricted",
    "default_inference_geo": "global",
    "workspace_geo": "us"
  },
  "display_color": "#6C5BB9",
  "external_key_id": "ekey_01SDCCSbTxrXDpWc1phhtcfK",
  "name": "Workspace Name",
  "tags": {
    "env": "prod",
    "team": "platform"
  },
  "type": "workspace",
  "user_profile_id": "uprof_01SDCCSbTxrXDpWc1phhtcfK",
  "inference_data_privacy": {
    "human_review": {
      "type": "disabled"
    },
    "safeguards_storage": {
      "type": "internal"
    },
    "transcripts_storage": {
      "type": "internal"
    }
  }
}
```

### Example (Claude Platform on AWS)

```bash
curl https://aws-external-anthropic.$AWS_REGION.api.aws/v1/organizations/workspaces \
    -H 'Content-Type: application/json' \
    -H 'anthropic-version: 2026-10-21' \
    --aws-sigv4 "aws:amz:$AWS_REGION:aws-external-anthropic" \
    --user "$AWS_ACCESS_KEY_ID:$AWS_SECRET_ACCESS_KEY" \
    -H "x-amz-security-token: $AWS_SESSION_TOKEN" \
    -H "anthropic-workspace-id: $ANTHROPIC_AWS_WORKSPACE_ID" \
    -d '{
          "name": "Workspace Name",
          "display_color": "#6C5BB9",
          "external_key_id": "ekey_01SDCCSbTxrXDpWc1phhtcfK",
          "tags": {
            "env": "prod",
            "team": "platform"
          },
          "user_profile_id": "uprof_01SDCCSbTxrXDpWc1phhtcfK"
        }'
```

### Example (Google Cloud, Anthropic managed)

```bash
curl https://claude.googleapis.com/v1/projects/$ANTHROPIC_GOOGLE_CLOUD_PROJECT/locations/global/claudeOrganization/invoke/v1/organizations/workspaces \
    -H 'Content-Type: application/json' \
    -H 'anthropic-version: 2026-10-21' \
    -H "Authorization: Bearer $(gcloud auth application-default print-access-token)" \
    -d '{
          "name": "Workspace Name",
          "display_color": "#6C5BB9",
          "external_key_id": "ekey_01SDCCSbTxrXDpWc1phhtcfK",
          "tags": {
            "env": "prod",
            "team": "platform"
          },
          "user_profile_id": "uprof_01SDCCSbTxrXDpWc1phhtcfK"
        }'
```
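
The three examples above send the same body to the same path and differ only in the URL prefix and the authentication options. One possible way to keep the prefixes in one place is sketched below. The function name and the platform labels (`anthropic`, `aws`, `gcp`) are hypothetical; the prefixes are copied from the examples.

```bash
# Hypothetical helper: print the Workspaces URL for a platform.
# $1: anthropic, aws, or gcp (labels invented for this sketch)
# $2: optional Workspace ID, appended to the path when given
workspaces_url() {
  local path="/v1/organizations/workspaces${2:+/$2}"
  case "$1" in
    anthropic)
      echo "https://api.anthropic.com$path" ;;
    aws)
      echo "https://aws-external-anthropic.${AWS_REGION:?}.api.aws$path" ;;
    gcp)
      echo "https://claude.googleapis.com/v1/projects/${ANTHROPIC_GOOGLE_CLOUD_PROJECT:?}/locations/global/claudeOrganization/invoke$path" ;;
    *)
      echo "unknown platform: $1" >&2
      return 1 ;;
  esac
}

workspaces_url anthropic  # prints https://api.anthropic.com/v1/organizations/workspaces
```

The `${VAR:?}` form stops with an error when the variable is unset or empty, instead of printing a malformed URL.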

## Get Workspace

**GET** `/v1/organizations/workspaces/{workspace_id}`

Retrieve a Workspace by its ID.

### Path parameters

- `workspace_id: string`

  ID of the Workspace.

### Headers

- `"anthropic-version": optional string`

  The version of the Claude API you want to use.

  Read more about [versioning and our version history](https://platform.claude.com/docs/en/api/versioning?sdk=http).

- `"anthropic-beta": optional array of AnthropicBeta`

  Optional. Send `efs-2026-10-01` in this header to use this endpoint's beta features: additional parameters, accepted values and response fields.

  - `string`

  - `"computer-use-2024-10-22"`

  - `"computer-use-2025-01-24"`

  - `"output-128k-2025-02-19"`

  - `"mcp-client-2025-04-04"`

  - `"mcp-client-2025-11-20"`

  - `"dev-full-thinking-2025-05-14"`

  - `"interleaved-thinking-2025-05-14"`

  - `"code-execution-2025-05-22"`

  - `"context-1m-2025-08-07"`

  - `"context-management-2025-06-27"`

  - `"model-context-window-exceeded-2025-08-26"`

  - `"fast-mode-2026-02-01"`

  - `"output-300k-2026-03-24"`

  - `"user-profiles-2026-03-24"`

  - `"user-profiles-2026-08-18"`

  - `"user-profiles-2026-09-04"`

  - `"advisor-tool-2026-03-01"`

  - `"managed-agents-2026-04-01"`

  - `"dreaming-2026-04-21"`

  - `"thinking-token-count-2026-05-13"`

  - `"server-side-fallback-2026-06-01"`

  - `"server-side-fallback-2026-07-01"`

  - `"fallback-credit-2026-06-01"`

  - `"fallback-credit-2026-07-01"`

  - `"agent-memory-2026-07-22"`

  - `"mid-conversation-tool-changes-2026-07-01"`

  - `"compact-2026-01-12"`

  - `"computer-use-2025-11-24"`

  - `"mcp-tunnels-2026-06-22"`

  - `"structured-outputs-2025-11-13"`

  - `"task-budgets-2026-03-13"`

  - `"thinking-display-updates-2026-08-18"`

  - `"mid-conversation-output-config-2026-07-01"`

  - `"thinking-binding-controls-2026-08-01"`

  - `"mid-conversation-system-clear-at-2026-08-21"`

  - `"compact-2026-09-04"`

  - `"inline-tools-2026-09-15"`

  - `"mcp-client-2026-09-15"`

  - `"ce-plugins-2026-09-01"`

  - `"spend-limit-reads-2026-09-26"`

  - `"telemetry-destinations-2026-08-11"`

  - `"webhooks-2026-10-07"`

  - `"admin-user-sign-out-2026-10-08"`

  - `"message-threads-2026-08-12"`

  - `"analytics-usage-cost-2026-08-24"`

  - `"experimental-claude-tag-2026-10-21"`

  - `"admin-ip-allowlist-2026-10-22"`

  - `"ce-claude-code-managed-settings-2026-10-06"`

  - `"ce-connectors-2026-09-16"`

  - `"ce-project-tags-2026-10-09"`

  - `"efs-2026-10-01"`

  - `"google-managed-data-controls-2026-09-01"`

  - `"mcp-client-2026-11-21"`

  - `"platform-efs-attestation-2026-11-05"`

  - `"resumption-2026-10-08"`

  - `"thinking-display-titles-2026-12-01"`

  - `"user-profiles-billing-2026-10-01"`

### Returns

- `BetaWorkspace object`

  - `type: "workspace"`

    Object type.

    For Workspaces, this is always `"workspace"`.

    default: workspace

  - `id: string`

    ID of the Workspace.

  - `archived_at: string or null`

    RFC 3339 datetime string indicating when the Workspace was archived, or `null` if the Workspace is not archived.

    format: date-time

  - `compartment_id: string`

    Identifier for this Workspace's encryption compartment. When you configure an
    AWS KMS customer-managed encryption key (CMEK) that isn't bound to a user
    profile, reference this value in your KMS key-policy condition so the key is
    scoped to this compartment. On GCP and Azure, Anthropic enforces the compartment
    binding automatically; you do not need to reference this value in your key
    configuration.

    See the CMEK integration guide for the required key configuration. Unless your
    organization is on Claude Platform on AWS, that configuration includes a
    separate value used during key validation. On Claude Platform on AWS there is no
    separate validation value: your organization's own key is validated against this
    Workspace's own value when the key is attached. If the key policy uses the
    compartment condition, add this value to the policy before attaching the key.

  - `created_at: string`

    RFC 3339 datetime string indicating when the Workspace was created.

    format: date-time

  - `data_residency: BetaDataResidency`

    Data residency configuration.

    - `allowed_inference_geos: array of BetaAllowedInferenceGeo or "unrestricted"`

      Permitted inference geo values. `"unrestricted"` means all geos are allowed.

      - `Geos = array of BetaAllowedInferenceGeo`

        - `"global"`

        - `"us"`

      - `"unrestricted"`

    - `default_inference_geo: "global" or "us"`

      Default inference geo applied when requests omit the parameter.

      - `"global"`

      - `"us"`

    - `workspace_geo: "us"`

      Geographic region for Workspace data storage. Immutable after creation.

  - `display_color: string`

    Hex color code representing the Workspace in the Anthropic Console.

  - `external_key_id: string or null`

    ID of the customer-managed encryption key (CMEK) configuration to use for this
    Workspace. Setting this field requires CMEK to be enabled for your
    organization. When set, data stored for this Workspace is encrypted with the
    referenced key. Create key configurations with the External Keys API.

    On Claude Platform on AWS, the value for an AWS KMS key is the key's ARN, and
    your organization's own key must be a single-Region key in the same Region as
    the Workspace. If that key is outside the Workspace's AWS account, it can be
    attached only by updating an active Workspace. The key is validated against
    this Workspace when it is attached, so a key-policy problem is reported as an
    error on the request that attaches it.

    This field is write-once: once a key is attached to a Workspace, it cannot be
    detached or replaced. To rotate key material, rotate the underlying key in your
    cloud KMS; the `external_key_id` stays the same.

  - `name: string`

    Name of the Workspace.

  - `tags: map[string]`

    User-defined tags as string key-value pairs. Keys may not begin with `anthropic`.

  - `user_profile_id: string or null`

    ID of the user profile attached to the Workspace, or `null` if it has none. Every inference request through a Workspace that has a user profile must name that profile.

  - `inference_data_privacy: optional BetaInferenceDataPrivacy`

    Where the Workspace's retained inference data and transcript copies go, and whether Anthropic's human review applies. The API returns this object only if you send `efs-2026-10-01` in the `anthropic-beta` header. The object includes `safeguards_storage` even if your organization doesn't have External Storage enabled. Each of the object's other fields appears only if the corresponding feature is enabled.

    - `human_review: optional BetaAnthropicHumanReview`

      The Workspace's human review setting. Human review is off only while this is `disabled` and Anthropic's approval stands.

      - `type: "disabled" or "enabled"`

        - `"disabled"`

        - `"enabled"`

    - `safeguards_storage: optional BetaStorageMember`

      Where the data Anthropic's safeguards systems retain for the Workspace goes. `external` sends it to the External Storage that `external_storage_id` names. `internal` means no External Storage: it goes to Anthropic's storage or, on a cloud provider's platform, to that provider's storage. `none` means that the organization's zero data retention applies, even if External Storage is still attached. A recent change may not have taken effect yet.

      - `BetaInternalStorage object`

        No External Storage for this purpose.

        - `type: "internal"`

          default: internal

      - `BetaExternalStorageMember object`

        The organization's External Storage that `external_storage_id` names.

        - `type: "external"`

          default: external

        - `external_storage_id: string`

          The External Storage ID, which starts with `estrg_`. Through Claude Platform on AWS, storage whose `provider_config.type` is `aws` has its bucket ARN as its ID instead: `arn:<partition>:s3:::<bucket_name>`, where `<partition>` is the partition of the bucket's region.

      - `BetaNoStorage object`

        The organization's zero data retention applies. For `safeguards_storage` only.

        - `type: "none"`

          default: none

    - `transcripts_storage: optional BetaStorageMember`

      Where copies of the Workspace's transcripts and its cases (Anthropic's safety findings about those transcripts) go. `external` sends them to the External Storage that `external_storage_id` names. `internal` means no External Storage, so no copies are made. A recent change may not have taken effect yet.
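
The same `type` value means different things in `safeguards_storage` and `transcripts_storage`, and `none` applies only to `safeguards_storage`. A small sketch of that mapping, based on the descriptions above, follows. The function name and output strings are hypothetical.

```bash
# Hypothetical helper: describe where data goes for a storage setting.
# $1: safeguards_storage or transcripts_storage
# $2: the setting's "type" value
storage_destination() {
  case "$1:$2" in
    safeguards_storage:external|transcripts_storage:external)
      echo "External Storage named by external_storage_id" ;;
    safeguards_storage:internal)
      echo "Anthropic or cloud provider storage" ;;
    safeguards_storage:none)
      echo "zero data retention" ;;
    transcripts_storage:internal)
      echo "no copies made" ;;
    *)
      # Also reached by transcripts_storage:none, which is not a documented pair.
      echo "unexpected pair: $1 $2" >&2
      return 1 ;;
  esac
}

storage_destination transcripts_storage internal  # prints no copies made
```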

### Example

```bash
curl https://api.anthropic.com/v1/organizations/workspaces/$WORKSPACE_ID \
    -H 'anthropic-version: 2026-10-21' \
    -H 'anthropic-beta: efs-2026-10-01' \
    -H "Authorization: Bearer $ANTHROPIC_API_KEY"
```

#### Response (200)

```json
{
  "id": "wrkspc_01AbCdEfGhJkLmNpQrStUvWx",
  "archived_at": "2024-11-01T23:59:27.427722Z",
  "compartment_id": "f8a7b6c5-4d3e-4f1a-8b9c-0d1e2f3a4b5c",
  "created_at": "2024-10-30T23:58:27.427722Z",
  "data_residency": {
    "allowed_inference_geos": "unrestricted",
    "default_inference_geo": "global",
    "workspace_geo": "us"
  },
  "display_color": "#6C5BB9",
  "external_key_id": "ekey_01SDCCSbTxrXDpWc1phhtcfK",
  "name": "Workspace Name",
  "tags": {
    "env": "prod",
    "team": "platform"
  },
  "type": "workspace",
  "user_profile_id": "uprof_01SDCCSbTxrXDpWc1phhtcfK",
  "inference_data_privacy": {
    "human_review": {
      "type": "disabled"
    },
    "safeguards_storage": {
      "type": "internal"
    },
    "transcripts_storage": {
      "type": "internal"
    }
  }
}
```
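
A client reading this response has to allow for a `null` `archived_at` and for `inference_data_privacy` fields that may be missing. A minimal sketch follows, assuming `jq` is installed. Both function names and the `active`, `archived`, and `absent` labels are hypothetical.

```bash
# Hypothetical helper: fetch a Workspace with the beta fields requested.
# $1: Workspace ID
get_workspace() {
  curl -sS --fail "https://api.anthropic.com/v1/organizations/workspaces/$1" \
    -H 'anthropic-version: 2026-10-21' \
    -H 'anthropic-beta: efs-2026-10-01' \
    -H "Authorization: Bearer $ANTHROPIC_API_KEY"
}

# Hypothetical helper (assumes jq): read a Workspace object on stdin and print
# its ID, archive state, compartment ID, and human review setting.
summarize_workspace() {
  jq -r '[
    .id,
    (if .archived_at == null then "active" else "archived" end),
    .compartment_id,
    (.inference_data_privacy.human_review.type // "absent")
  ] | join(" ")'
}
```

Combine them as `get_workspace "$WORKSPACE_ID" | summarize_workspace`. The `absent` label covers both a request without the beta header and an organization without the feature, so it says nothing about whether human review is on.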

### Example (Claude Platform on AWS)

```bash
curl https://aws-external-anthropic.$AWS_REGION.api.aws/v1/organizations/workspaces/$WORKSPACE_ID \
    -H 'anthropic-version: 2026-10-21' \
    --aws-sigv4 "aws:amz:$AWS_REGION:aws-external-anthropic" \
    --user "$AWS_ACCESS_KEY_ID:$AWS_SECRET_ACCESS_KEY" \
    -H "x-amz-security-token: $AWS_SESSION_TOKEN" \
    -H "anthropic-workspace-id: $ANTHROPIC_AWS_WORKSPACE_ID"
```

### Example (Google Cloud, Anthropic managed)

```bash
curl https://claude.googleapis.com/v1/projects/$ANTHROPIC_GOOGLE_CLOUD_PROJECT/locations/global/claudeOrganization/invoke/v1/organizations/workspaces/$WORKSPACE_ID \
    -H 'anthropic-version: 2026-10-21' \
    -H "Authorization: Bearer $(gcloud auth application-default print-access-token)"
```

## Update Workspace

**POST** `/v1/organizations/workspaces/{workspace_id}`

Update a Workspace's settings.

### Path parameters

- `workspace_id: string`

  ID of the Workspace.

### Headers

- `"anthropic-version": optional string`

  The version of the Claude API you want to use.

  Read more about [versioning and our version history](https://platform.claude.com/docs/en/api/versioning?sdk=http).

- `"anthropic-beta": optional array of AnthropicBeta`

  Optional. Send `efs-2026-10-01` in this header to use this endpoint's beta features: additional parameters, accepted values and response fields.

  - `string`

  - `"computer-use-2024-10-22"`

  - `"computer-use-2025-01-24"`

  - `"output-128k-2025-02-19"`

  - `"mcp-client-2025-04-04"`

  - `"mcp-client-2025-11-20"`

  - `"dev-full-thinking-2025-05-14"`

  - `"interleaved-thinking-2025-05-14"`

  - `"code-execution-2025-05-22"`

  - `"context-1m-2025-08-07"`

  - `"context-management-2025-06-27"`

  - `"model-context-window-exceeded-2025-08-26"`

  - `"fast-mode-2026-02-01"`

  - `"output-300k-2026-03-24"`

  - `"user-profiles-2026-03-24"`

  - `"user-profiles-2026-08-18"`

  - `"user-profiles-2026-09-04"`

  - `"advisor-tool-2026-03-01"`

  - `"managed-agents-2026-04-01"`

  - `"dreaming-2026-04-21"`

  - `"thinking-token-count-2026-05-13"`

  - `"server-side-fallback-2026-06-01"`

  - `"server-side-fallback-2026-07-01"`

  - `"fallback-credit-2026-06-01"`

  - `"fallback-credit-2026-07-01"`

  - `"agent-memory-2026-07-22"`

  - `"mid-conversation-tool-changes-2026-07-01"`

  - `"compact-2026-01-12"`

  - `"computer-use-2025-11-24"`

  - `"mcp-tunnels-2026-06-22"`

  - `"structured-outputs-2025-11-13"`

  - `"task-budgets-2026-03-13"`

  - `"thinking-display-updates-2026-08-18"`

  - `"mid-conversation-output-config-2026-07-01"`

  - `"thinking-binding-controls-2026-08-01"`

  - `"mid-conversation-system-clear-at-2026-08-21"`

  - `"compact-2026-09-04"`

  - `"inline-tools-2026-09-15"`

  - `"mcp-client-2026-09-15"`

  - `"ce-plugins-2026-09-01"`

  - `"spend-limit-reads-2026-09-26"`

  - `"telemetry-destinations-2026-08-11"`

  - `"webhooks-2026-10-07"`

  - `"admin-user-sign-out-2026-10-08"`

  - `"message-threads-2026-08-12"`

  - `"analytics-usage-cost-2026-08-24"`

  - `"experimental-claude-tag-2026-10-21"`

  - `"admin-ip-allowlist-2026-10-22"`

  - `"ce-claude-code-managed-settings-2026-10-06"`

  - `"ce-connectors-2026-09-16"`

  - `"ce-project-tags-2026-10-09"`

  - `"efs-2026-10-01"`

  - `"google-managed-data-controls-2026-09-01"`

  - `"mcp-client-2026-11-21"`

  - `"platform-efs-attestation-2026-11-05"`

  - `"resumption-2026-10-08"`

  - `"thinking-display-titles-2026-12-01"`

  - `"user-profiles-billing-2026-10-01"`

### Body parameters

- `data_residency: optional BetaDataResidencyUpdateConfig or null`

  Data residency configuration for the Workspace.

  - `allowed_inference_geos: optional array of BetaAllowedInferenceGeo or "unrestricted" or null`

    Permitted inference geo values. Use `"unrestricted"` to allow all geos, or pass a list of specific geos.

    - `Geos = array of BetaAllowedInferenceGeo`

      - `"global"`

      - `"us"`

    - `"unrestricted"`

  - `default_inference_geo: optional "global" or "us" or null`

    Default inference geo applied when requests omit the parameter. Must be a member of `allowed_inference_geos` unless `allowed_inference_geos` is `"unrestricted"`.

    - `"global"`

    - `"us"`

- `display_color: optional string`

  Hex color code representing the Workspace in the Anthropic Console.

  maxLength: 7, pattern: ^#[0-9A-Fa-f]{6}$

- `external_key_id: optional string`

  ID of the customer-managed encryption key (CMEK) configuration to use for this
  Workspace. Setting this field requires CMEK to be enabled for your
  organization. When set, data stored for this Workspace is encrypted with the
  referenced key. Create key configurations with the External Keys API.

  On Claude Platform on AWS, the value for an AWS KMS key is the key's ARN, and
  your organization's own key must be a single-Region key in the same Region as
  the Workspace. If that key is outside the Workspace's AWS account, it can be
  attached only by updating an active Workspace. The key is validated against
  this Workspace when it is attached, so a key-policy problem is reported as an
  error on this request.

  This field is write-once: once a key is attached to a Workspace, it cannot be
  detached or replaced. To rotate key material, rotate the underlying key in your
  cloud KMS; the `external_key_id` stays the same.

- `inference_data_privacy: optional BetaInferenceDataPrivacyUpdateParam`

  Changes to where the Workspace's retained inference data and transcript copies go, and to whether Anthropic's human review applies. Requires `efs-2026-10-01` in the `anthropic-beta` header. Omitted members are left unchanged. Cannot be null. To set this field, use an OAuth token or an API key that belongs to a user or a service account. An Admin API key can only set `safeguards_storage` to `none`, and only if the organization is on zero data retention and the change doesn't detach storage.

  - `human_review: optional BetaAnthropicHumanReviewParam`

    Whether Anthropic's human review applies to the Workspace from now on. `disabled` needs Anthropic's approval. When omitted, unchanged. Cannot be null.

    - `type: "disabled" or "enabled"`

      - `"disabled"`

      - `"enabled"`

  - `safeguards_storage: optional BetaStorageMemberParam`

    Where the data Anthropic's safeguards systems retain for the Workspace goes once the change takes effect. `external` sends it to the External Storage that `external_storage_id` names. `internal` means no External Storage: it goes to Anthropic's storage or, on a cloud provider's platform, to that provider's storage. Organizations with zero data retention must use the Console to change to `internal`. For these organizations, `none` turns retention off and detaches this field's External Storage, while changing to `external` turns retention on. If an existing Workspace can't change to `external`, create a new one with that storage. When omitted, unchanged. Cannot be null.

    - `BetaInternalStorageParam object`

      No External Storage for this purpose.

      - `type: "internal"`

    - `BetaExternalStorageMemberParam object`

      The organization's External Storage that `external_storage_id` names.

      - `type: "external"`

      - `external_storage_id: string`

        The External Storage ID, which starts with `estrg_`. Through Claude Platform on AWS, storage whose `provider_config.type` is `aws` has its bucket ARN as its ID instead: `arn:<partition>:s3:::<bucket_name>`, where `<partition>` is the partition of the bucket's region.

    - `BetaNoStorageParam object`

      The organization's zero data retention applies. For `safeguards_storage` only.

      - `type: "none"`

  - `transcripts_storage: optional BetaStorageMemberParam`

    Where copies of the Workspace's transcripts and its cases (Anthropic's safety findings about those transcripts) go once the change takes effect. `external` sends them to the External Storage that `external_storage_id` names. `internal` means no External Storage, so no more copies are made. When omitted, unchanged. Cannot be null.

- `name: optional string`

  Name of the Workspace.

  minLength: 1, maxLength: 255

- `tags: optional map[string] or null`

  User-defined tags as string key-value pairs. Keys may not begin with `anthropic`.

- `user_profile_id: optional string`

  ID of a user profile to attach to the Workspace. Every inference request through the Workspace must then name this user profile; the API rejects a request that names none or a different one. Once set, it can't be replaced or removed (sending the same ID again changes nothing), and the user profile can't be deleted until every Workspace that has it is archived. It can't be set on a Workspace whose External Key isn't bound to this user profile. The default Workspace can't have a user profile.
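
Several of the constraints above can be checked before sending the request. The sketch below mirrors the documented rules for `display_color`, `name`, `tags`, and `default_inference_geo`. The function names are hypothetical. The API remains the authority.

```bash
# Hypothetical client-side checks. Each returns 0 when the value looks valid.

# display_color: at most 7 characters, matching ^#[0-9A-Fa-f]{6}$
valid_display_color() {
  [ "${#1}" -le 7 ] && printf '%s\n' "$1" | LC_ALL=C grep -Eq '^#[0-9A-Fa-f]{6}$'
}

# name: 1 to 255 characters
valid_name() {
  [ "${#1}" -ge 1 ] && [ "${#1}" -le 255 ]
}

# tags: keys may not begin with "anthropic"
valid_tag_key() {
  case "$1" in
    anthropic*) return 1 ;;
    *) return 0 ;;
  esac
}

# default_inference_geo must be allowed, unless the allowed value is unrestricted.
# $1: default geo; remaining arguments: allowed geos, or "unrestricted"
valid_default_geo() {
  local wanted="$1" geo
  shift
  for geo in "$@"; do
    if [ "$geo" = "unrestricted" ] || [ "$geo" = "$wanted" ]; then
      return 0
    fi
  done
  return 1
}

valid_default_geo global us || echo "global is not allowed"  # prints global is not allowed
```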

### Returns

- `BetaWorkspace object`

  - `type: "workspace"`

    Object type.

    For Workspaces, this is always `"workspace"`.

    default: workspace

  - `id: string`

    ID of the Workspace.

  - `archived_at: string or null`

    RFC 3339 datetime string indicating when the Workspace was archived, or `null` if the Workspace is not archived.

    format: date-time

  - `compartment_id: string`

    Identifier for this Workspace's encryption compartment. When you configure an
    AWS KMS customer-managed encryption key (CMEK) that isn't bound to a user
    profile, reference this value in your KMS key-policy condition so the key is
    scoped to this compartment. On GCP and Azure, Anthropic enforces the compartment
    binding automatically; you do not need to reference this value in your key
    configuration.

    See the CMEK integration guide for the required key configuration. Unless your
    organization is on Claude Platform on AWS, that configuration includes a
    separate value used during key validation. On Claude Platform on AWS there is no
    separate validation value: your organization's own key is validated against this
    Workspace's own value when the key is attached. If the key policy uses the
    compartment condition, add this value to the policy before attaching the key.

  - `created_at: string`

    RFC 3339 datetime string indicating when the Workspace was created.

    format: date-time

  - `data_residency: BetaDataResidency`

    Data residency configuration.

    - `allowed_inference_geos: array of BetaAllowedInferenceGeo or "unrestricted"`

      Permitted inference geo values. `"unrestricted"` means all geos are allowed.

      - `Geos = array of BetaAllowedInferenceGeo`

        - `"global"`

        - `"us"`

      - `"unrestricted"`

    - `default_inference_geo: "global" or "us"`

      Default inference geo applied when requests omit the parameter.

      - `"global"`

      - `"us"`

    - `workspace_geo: "us"`

      Geographic region for Workspace data storage. Immutable after creation.

  - `display_color: string`

    Hex color code representing the Workspace in the Anthropic Console.

  - `external_key_id: string or null`

    ID of the customer-managed encryption key (CMEK) configuration to use for this
    Workspace. Setting this field requires CMEK to be enabled for your
    organization. When set, data stored for this Workspace is encrypted with the
    referenced key. Create key configurations with the External Keys API.

    On Claude Platform on AWS, the value for an AWS KMS key is the key's ARN, and
    your organization's own key must be a single-Region key in the same Region as
    the Workspace. If that key is outside the Workspace's AWS account, it can be
    attached only by updating an active Workspace. The key is validated against
    this Workspace when it is attached, so a key-policy problem is reported as an
    error on the request that attaches it.

    This field is write-once: once a key is attached to a Workspace, it cannot be
    detached or replaced. To rotate key material, rotate the underlying key in your
    cloud KMS; the `external_key_id` stays the same.

  - `name: string`

    Name of the Workspace.

  - `tags: map[string]`

    User-defined tags as string key-value pairs. Keys may not begin with `anthropic`.

  - `user_profile_id: string or null`

    ID of the user profile attached to the Workspace, or `null` if it has none. Every inference request through a Workspace that has a user profile must name that profile.

  - `inference_data_privacy: optional BetaInferenceDataPrivacy`

    Where the Workspace's retained inference data and transcript copies go, and whether Anthropic's human review applies. The API returns this object only if you send `efs-2026-10-01` in the `anthropic-beta` header. The object includes `safeguards_storage` even if your organization doesn't have External Storage enabled. Each of the object's other fields appears only if the corresponding feature is enabled.

    - `human_review: optional BetaAnthropicHumanReview`

      The Workspace's human review setting. Human review is off only while this is `disabled` and Anthropic's approval stands.

      - `type: "disabled" or "enabled"`

        - `"disabled"`

        - `"enabled"`

    - `safeguards_storage: optional BetaStorageMember`

      Where the data Anthropic's safeguards systems retain for the Workspace goes. `external` sends it to the External Storage that `external_storage_id` names. `internal` means no External Storage: it goes to Anthropic's storage or, on a cloud provider's platform, to that provider's storage. `none` means that the organization's zero data retention applies, even if External Storage is still attached. A recent change may not have taken effect yet.

      - `BetaInternalStorage object`

        No External Storage for this purpose.

        - `type: "internal"`

          default: internal

      - `BetaExternalStorageMember object`

        The organization's External Storage that `external_storage_id` names.

        - `type: "external"`

          default: external

        - `external_storage_id: string`

          The External Storage ID, which starts with `estrg_`. Through Claude Platform on AWS, storage whose `provider_config.type` is `aws` has its bucket ARN as its ID instead: `arn:<partition>:s3:::<bucket_name>`, where `<partition>` is the partition of the bucket's region.

      - `BetaNoStorage object`

        The organization's zero data retention applies. For `safeguards_storage` only.

        - `type: "none"`

          default: none

    - `transcripts_storage: optional BetaStorageMember`

      Where copies of the Workspace's transcripts and its cases (Anthropic's safety findings about those transcripts) go. `external` sends them to the External Storage that `external_storage_id` names. `internal` means no External Storage, so no copies are made. A recent change may not have taken effect yet.
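
An `external_storage_id` is either an `estrg_` ID or, for AWS storage through Claude Platform on AWS, a bucket ARN. The sketch below builds the ARN form and places storage IDs in an update body that moves both settings to External Storage with human review disabled. The function names, bucket names, and region are hypothetical. The region-to-partition mapping covers only three AWS partitions and is an assumption of this sketch, not part of this API.

```bash
# Hypothetical helper: print arn:<partition>:s3:::<bucket_name>.
# $1: bucket region, $2: bucket name
bucket_arn() {
  local partition
  # Assumption: only these three AWS partitions are handled.
  case "$1" in
    cn-*) partition="aws-cn" ;;
    us-gov-*) partition="aws-us-gov" ;;
    *) partition="aws" ;;
  esac
  printf 'arn:%s:s3:::%s\n' "$partition" "$2"
}

# Hypothetical helper: print an update body for External Storage.
# $1: safeguards storage ID, $2: transcripts storage ID
# Assumption: the IDs contain no characters that need JSON escaping.
external_privacy_body() {
  printf '{"inference_data_privacy":{'
  printf '"human_review":{"type":"disabled"},'
  printf '"safeguards_storage":{"type":"external","external_storage_id":"%s"},' "$1"
  printf '"transcripts_storage":{"type":"external","external_storage_id":"%s"}' "$2"
  printf '}}\n'
}

external_privacy_body "$(bucket_arn us-east-1 example-safeguards)" \
  "$(bucket_arn us-east-1 example-transcripts)"
```

The three members are sent together because external `safeguards_storage` is rejected while human review is enabled, and disabling human review can require external `transcripts_storage`. Disabling human review also needs Anthropic's approval.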

### Errors

Any method can also return the general [HTTP errors](https://platform.claude.com/docs/en/api/errors?sdk=http).

Each code below is the value of `error.details.error_code` in the response body.

- `access_transparency_required` (HTTP status 400)

  The request needs Access Transparency, but it is off and the request can't turn it on. The error's `message` says what to do next.

- `approval_required` (HTTP status 400)

  Turning human review off needs Anthropic's approval for the organization, and the organization doesn't have it. Contact Anthropic support to request approval.

- `baa_confirmation_required` (HTTP status 400)

  The organization has a Business Associate Agreement (BAA), which does not cover Enterprise Frontier Safeguards, so the request changed nothing. Make the change in the Claude Console and confirm that no protected health information (PHI) will be sent to the Workspace.

- `external_key_validation_failed` (HTTP status 400)

  The External Key failed Anthropic's validation, so the request was refused. The error's `message` gives the reason, if there is one.

- `external_key_validation_timed_out` (HTTP status 400)

  Anthropic's validation of the External Key did not finish in time, so the request was refused. Wait a moment, then send the request again.

- `external_storage_not_available` (HTTP status 400)

  External Storage isn't available for this Workspace, so only `internal` storage is accepted. The error's `message` says why.

- `grant_required` (HTTP status 400)

  Anthropic has not approved External Storage for the organization, for the Workspace, or (for storage bound to a user profile) for that user profile. Contact your Anthropic account team.

- `human_review_not_available` (HTTP status 400)

  Human review can't be set as requested on this Workspace, so the request changed nothing. The error's `message` says what to do instead.

- `human_review_on_with_external_storage` (HTTP status 400)

  The request would leave the Workspace with `inference_data_privacy.safeguards_storage` set to External Storage and `inference_data_privacy.human_review` enabled. Anthropic doesn't offer human review of data in a customer's own storage. Set `human_review` to `disabled`, or `safeguards_storage` to `internal`.

- `invalid_storage_arn` (HTTP status 400)

  On Claude Platform on AWS, the External Storage ID in the request is neither a bucket ARN nor an `estrg_` ID, or is the `estrg_` ID of AWS storage. Name AWS storage by its bucket ARN, `arn:<partition>:s3:::<bucket_name>`, which responses return as its `id`.

- `key_profile_mismatch` (HTTP status 400)

  After this request, the External Key and the Workspace would not have the same user profile. A key and its Workspace must have the same user profile, or both have none.

- `organization_not_eligible` (HTTP status 400)

  The feature isn't offered to this organization. The error's `message` names the kind of organization or, when it names none, says to contact your Anthropic account team.

- `storage_attach_limit_reached` (HTTP status 400)

  The Workspace has reached its limit of 100 different External Storage resources attached over its lifetime. Detached storage counts toward the limit until it is deleted.

- `storage_capacity_reached` (HTTP status 400)

  Anthropic has no room for this External Storage at the moment. Contact your Anthropic account team.

- `storage_not_attachable` (HTTP status 400)

  This External Storage can't be attached to the setting named in `field`. The error's `message` says why.

- `storage_profile_mismatch` (HTTP status 400)

  The Workspace's storage and its user profile don't match: the Workspace and its storage must have the same user profile, or both have none.

- `storage_profile_still_required` (HTTP status 400)

  This storage is bound to a different user profile than storage the Workspace has attached, or than active or draining storage the Workspace once had for safeguards data. Detaching storage that the Workspace uses only for transcripts clears this error. Detaching safeguards storage doesn't clear it, so use a new Workspace instead.

- `storage_verification_failed` (HTTP status 400)

  The External Storage failed verification, so the request changed nothing. `failed_checks` lists what to fix.

- `transcripts_storage_required` (HTTP status 400)

  The request would leave the Workspace with `inference_data_privacy.human_review` disabled and `inference_data_privacy.transcripts_storage` not set to External Storage. With human review disabled, the organization reviews its own flagged requests, and for this Workspace it can receive them only in that storage.

- `user_profile_cleared` (HTTP status 400)

  An earlier delete of a user profile removed it from the Workspace, and a user profile can't be attached to that Workspace again. Create a new Workspace for the user profile.

- `user_profile_not_found` (HTTP status 400)

  The request depends on a user profile that does not exist in the organization or is no longer active. The request either names this user profile by ID, or names a resource, such as an External Key, that is bound to it.

- `workspace_policy_violation` (HTTP status 400)

  The request violates the organization's Workspace Policy. The error's `message` says which rule it violated; an organization admin can view and change the policy in the Console.

- `sandbox_egress_restricted` (HTTP status 403)

  The request came from a Claude sandbox with restricted network access, and such a sandbox isn't allowed to make this request. Send it from outside the sandbox, or from a sandbox with unrestricted network access.

- `external_key_changed` (HTTP status 409)

  The External Key changed while the request was validating it. Send the request again.

- `storage_changed_concurrently` (HTTP status 409)

  Another request changed this storage setting while this one was running, so this request didn't change it. Read the Workspace, then send the request again if you still want the change.

- `workspace_changed_concurrently` (HTTP status 409)

  Another request changed the Workspace, so this request didn't change the setting named in `field`. The error's `message` says which of this request's other changes are in place. Read the Workspace, then send the request again if you still want the change.

- `authorization_check_unavailable` (HTTP status 503)

  One of the organization's approvals from Anthropic was temporarily unreadable, so the request changed nothing. Retry the request; if the response includes `Retry-After`, wait that long first.

- `change_outcome_unknown` (HTTP status 503)

  Some of the request's changes may have been saved and others not. Send the same request again to finish it; changes already saved aren't repeated.
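
The 409 and 503 codes differ in whether you can resend right away, so a client may want to branch on them. A minimal sketch of that decision follows; the function name `next_step` and its output labels are hypothetical, not part of the API.

```bash
# Hypothetical helper: map error.details.error_code to a suggested next step.
next_step() {
  case "$1" in
    external_key_changed|change_outcome_unknown)
      echo "resend" ;;              # send the same request again
    authorization_check_unavailable)
      echo "wait-then-resend" ;;    # honor Retry-After if the response has it
    storage_changed_concurrently|workspace_changed_concurrently)
      echo "reread-then-decide" ;;  # read the Workspace before resending
    user_profile_cleared)
      echo "new-workspace" ;;       # a profile can't be attached here again
    *)
      echo "read-message" ;;        # other codes: check the error's message
  esac
}

next_step change_outcome_unknown   # prints: resend
```

Unlisted codes fall through to `read-message` rather than `resend`, because most of the 400 codes describe a state that an identical request won't change.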

### Example

```bash
curl https://api.anthropic.com/v1/organizations/workspaces/$WORKSPACE_ID \
    -H 'Content-Type: application/json' \
    -H 'anthropic-version: 2026-10-21' \
    -H "Authorization: Bearer $ANTHROPIC_API_KEY" \
    -d '{
          "display_color": "#6C5BB9",
          "external_key_id": "ekey_01SDCCSbTxrXDpWc1phhtcfK",
          "name": "Workspace Name",
          "tags": {
            "env": "prod",
            "team": "platform"
          },
          "user_profile_id": "uprof_01SDCCSbTxrXDpWc1phhtcfK"
        }'
```

#### Response (200)

```json
{
  "id": "wrkspc_01AbCdEfGhJkLmNpQrStUvWx",
  "archived_at": "2024-11-01T23:59:27.427722Z",
  "compartment_id": "f8a7b6c5-4d3e-4f1a-8b9c-0d1e2f3a4b5c",
  "created_at": "2024-10-30T23:58:27.427722Z",
  "data_residency": {
    "allowed_inference_geos": "unrestricted",
    "default_inference_geo": "global",
    "workspace_geo": "us"
  },
  "display_color": "#6C5BB9",
  "external_key_id": "ekey_01SDCCSbTxrXDpWc1phhtcfK",
  "name": "Workspace Name",
  "tags": {
    "env": "prod",
    "team": "platform"
  },
  "type": "workspace",
  "user_profile_id": "uprof_01SDCCSbTxrXDpWc1phhtcfK",
  "inference_data_privacy": {
    "human_review": {
      "type": "disabled"
    },
    "safeguards_storage": {
      "type": "internal"
    },
    "transcripts_storage": {
      "type": "internal"
    }
  }
}
```

### Example (Claude Platform on AWS)

```bash
curl https://aws-external-anthropic.$AWS_REGION.api.aws/v1/organizations/workspaces/$WORKSPACE_ID \
    -H 'Content-Type: application/json' \
    -H 'anthropic-version: 2026-10-21' \
    --aws-sigv4 "aws:amz:$AWS_REGION:aws-external-anthropic" \
    --user "$AWS_ACCESS_KEY_ID:$AWS_SECRET_ACCESS_KEY" \
    -H "x-amz-security-token: $AWS_SESSION_TOKEN" \
    -H "anthropic-workspace-id: $ANTHROPIC_AWS_WORKSPACE_ID" \
    -d '{
          "display_color": "#6C5BB9",
          "external_key_id": "ekey_01SDCCSbTxrXDpWc1phhtcfK",
          "name": "Workspace Name",
          "tags": {
            "env": "prod",
            "team": "platform"
          },
          "user_profile_id": "uprof_01SDCCSbTxrXDpWc1phhtcfK"
        }'
```

### Example (Google Cloud, Anthropic managed)

```bash
curl https://claude.googleapis.com/v1/projects/$ANTHROPIC_GOOGLE_CLOUD_PROJECT/locations/global/claudeOrganization/invoke/v1/organizations/workspaces/$WORKSPACE_ID \
    -H 'Content-Type: application/json' \
    -H 'anthropic-version: 2026-10-21' \
    -H "Authorization: Bearer $(gcloud auth application-default print-access-token)" \
    -d '{
          "display_color": "#6C5BB9",
          "external_key_id": "ekey_01SDCCSbTxrXDpWc1phhtcfK",
          "name": "Workspace Name",
          "tags": {
            "env": "prod",
            "team": "platform"
          },
          "user_profile_id": "uprof_01SDCCSbTxrXDpWc1phhtcfK"
        }'
```

## Archive Workspace

**POST** `/v1/organizations/workspaces/{workspace_id}/archive`

Archive the Workspace identified by `workspace_id`.

### Path parameters

- `workspace_id: string`

### Headers

- `"anthropic-version": optional string`

  The version of the Claude API you want to use.

  Read more about [versioning and our version history](https://platform.claude.com/docs/en/api/versioning?sdk=http).

- `"anthropic-beta": optional array of AnthropicBeta`

  Optional. Send `efs-2026-10-01` in this header to use this endpoint's beta features: additional parameters, accepted values and response fields.

  - `string`

  - `"computer-use-2024-10-22"`

  - `"computer-use-2025-01-24"`

  - `"output-128k-2025-02-19"`

  - `"mcp-client-2025-04-04"`

  - `"mcp-client-2025-11-20"`

  - `"dev-full-thinking-2025-05-14"`

  - `"interleaved-thinking-2025-05-14"`

  - `"code-execution-2025-05-22"`

  - `"context-1m-2025-08-07"`

  - `"context-management-2025-06-27"`

  - `"model-context-window-exceeded-2025-08-26"`

  - `"fast-mode-2026-02-01"`

  - `"output-300k-2026-03-24"`

  - `"user-profiles-2026-03-24"`

  - `"user-profiles-2026-08-18"`

  - `"user-profiles-2026-09-04"`

  - `"advisor-tool-2026-03-01"`

  - `"managed-agents-2026-04-01"`

  - `"dreaming-2026-04-21"`

  - `"thinking-token-count-2026-05-13"`

  - `"server-side-fallback-2026-06-01"`

  - `"server-side-fallback-2026-07-01"`

  - `"fallback-credit-2026-06-01"`

  - `"fallback-credit-2026-07-01"`

  - `"agent-memory-2026-07-22"`

  - `"mid-conversation-tool-changes-2026-07-01"`

  - `"compact-2026-01-12"`

  - `"computer-use-2025-11-24"`

  - `"mcp-tunnels-2026-06-22"`

  - `"structured-outputs-2025-11-13"`

  - `"task-budgets-2026-03-13"`

  - `"thinking-display-updates-2026-08-18"`

  - `"mid-conversation-output-config-2026-07-01"`

  - `"thinking-binding-controls-2026-08-01"`

  - `"mid-conversation-system-clear-at-2026-08-21"`

  - `"compact-2026-09-04"`

  - `"inline-tools-2026-09-15"`

  - `"mcp-client-2026-09-15"`

  - `"ce-plugins-2026-09-01"`

  - `"spend-limit-reads-2026-09-26"`

  - `"telemetry-destinations-2026-08-11"`

  - `"webhooks-2026-10-07"`

  - `"admin-user-sign-out-2026-10-08"`

  - `"message-threads-2026-08-12"`

  - `"analytics-usage-cost-2026-08-24"`

  - `"experimental-claude-tag-2026-10-21"`

  - `"admin-ip-allowlist-2026-10-22"`

  - `"ce-claude-code-managed-settings-2026-10-06"`

  - `"ce-connectors-2026-09-16"`

  - `"ce-project-tags-2026-10-09"`

  - `"efs-2026-10-01"`

  - `"google-managed-data-controls-2026-09-01"`

  - `"mcp-client-2026-11-21"`

  - `"platform-efs-attestation-2026-11-05"`

  - `"resumption-2026-10-08"`

  - `"thinking-display-titles-2026-12-01"`

  - `"user-profiles-billing-2026-10-01"`

### Returns

- `BetaWorkspace object`

  - `type: "workspace"`

    Object type.

    For Workspaces, this is always `"workspace"`.

    default: workspace

  - `id: string`

    ID of the Workspace.

  - `archived_at: string or null`

    RFC 3339 datetime string indicating when the Workspace was archived, or `null` if the Workspace is not archived.

    format: date-time

  - `compartment_id: string`

    Identifier for this Workspace's encryption compartment. When you configure an
    AWS KMS customer-managed encryption key (CMEK) that isn't bound to a user
    profile, reference this value in your KMS key-policy condition to scope the key
    to this compartment. On GCP and Azure, Anthropic enforces the compartment
    binding automatically, so your key configuration doesn't need this value.

    See the CMEK integration guide for the required key configuration. Unless your
    organization is on Claude Platform on AWS, that configuration includes a
    separate value used during key validation. Claude Platform on AWS has no
    separate validation value: your organization's own key is validated against
    this Workspace's `compartment_id` when it is attached. If the key policy uses
    the compartment condition, add this value to the policy before attaching the key.

  - `created_at: string`

    RFC 3339 datetime string indicating when the Workspace was created.

    format: date-time

  - `data_residency: BetaDataResidency`

    Data residency configuration.

    - `allowed_inference_geos: array of BetaAllowedInferenceGeo or "unrestricted"`

      Permitted inference geo values. `"unrestricted"` means all geos are allowed.

      - `Geos = array of BetaAllowedInferenceGeo`

        - `"global"`

        - `"us"`

      - `"unrestricted"`

    - `default_inference_geo: "global" or "us"`

      Default inference geo applied when requests omit the parameter.

      - `"global"`

      - `"us"`

    - `workspace_geo: "us"`

      Geographic region for Workspace data storage. Immutable after creation.

  - `display_color: string`

    Hex color code representing the Workspace in the Anthropic Console.

  - `external_key_id: string or null`

    ID of the customer-managed encryption key (CMEK) configuration to use for this
    Workspace. Setting this field requires CMEK to be enabled for your
    organization. When set, data stored for this Workspace is encrypted with the
    referenced key. Create key configurations with the External Keys API.

    On Claude Platform on AWS, the value for an AWS KMS key is the key's ARN, and
    your organization's own key must be a single-Region key in the same Region as
    the Workspace. If that key is outside the Workspace's AWS account, you can
    attach it only by updating an active Workspace. The key is validated against
    this Workspace when it is attached, so a key-policy problem is reported as an
    error on the request that attaches it.

    This field is write-once: after a key is attached to a Workspace, it cannot be
    detached or replaced. To rotate key material, rotate the underlying key in your
    cloud KMS; the `external_key_id` stays the same.

  - `name: string`

    Name of the Workspace.

  - `tags: map[string]`

    User-defined tags as string key-value pairs. Keys may not begin with `anthropic`.

  - `user_profile_id: string or null`

    ID of the user profile attached to the Workspace, or `null` if it has none. Every inference request through a Workspace that has a user profile must name that profile.

  - `inference_data_privacy: optional BetaInferenceDataPrivacy`

    Where the Workspace's retained inference data and transcript copies go, and whether Anthropic's human review applies. The API returns this object only if you send `efs-2026-10-01` in the `anthropic-beta` header. The object includes `safeguards_storage` even if your organization doesn't have External Storage enabled. Each of the object's other fields appears only if the corresponding feature is enabled.

    - `human_review: optional BetaAnthropicHumanReview`

      The Workspace's human review setting. Human review is off only while this is `disabled` and Anthropic's approval stands.

      - `type: "disabled" or "enabled"`

        - `"disabled"`

        - `"enabled"`

    - `safeguards_storage: optional BetaStorageMember`

      Destination for the data that Anthropic's safeguards systems retain for the Workspace. `external` sends it to the External Storage that `external_storage_id` names. `internal` means no External Storage: the data goes to Anthropic's storage or, on a cloud provider's platform, to that provider's storage. `none` means that the organization's zero data retention applies, even if External Storage is still attached. A recent change may not have taken effect yet.

      - `BetaInternalStorage object`

        No External Storage for this purpose.

        - `type: "internal"`

          default: internal

      - `BetaExternalStorageMember object`

        The organization's External Storage that `external_storage_id` names.

        - `type: "external"`

          default: external

        - `external_storage_id: string`

          The External Storage ID, which starts with `estrg_`. Through Claude Platform on AWS, storage whose `provider_config.type` is `aws` has its bucket ARN as its ID instead: `arn:<partition>:s3:::<bucket_name>`, where `<partition>` is the partition of the bucket's region.

      - `BetaNoStorage object`

        The organization's zero data retention applies. For `safeguards_storage` only.

        - `type: "none"`

          default: none

    - `transcripts_storage: optional BetaStorageMember`

      Where copies of the Workspace's transcripts and its cases (Anthropic's safety findings about those transcripts) go. `external` sends them to the External Storage that `external_storage_id` names. `internal` means no External Storage, so no copies are made. A recent change may not have taken effect yet.
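
The same `type` value means different things for the two storage fields: `internal` still stores safeguards data, but it makes no transcript copies. This sketch spells out that mapping; `describe_storage`, its output strings, and the ID `estrg_example` are hypothetical.

```bash
# Hypothetical helper: describe where a field's data goes.
# Usage: describe_storage FIELD TYPE [EXTERNAL_STORAGE_ID]
describe_storage() {
  case "$1:$2" in
    safeguards_storage:external|transcripts_storage:external)
      echo "External Storage ${3:-}" ;;
    safeguards_storage:internal)
      echo "Anthropic or cloud provider storage" ;;
    safeguards_storage:none)
      echo "zero data retention" ;;
    transcripts_storage:internal)
      echo "no copies" ;;
    *)
      # For example transcripts_storage:none, which the schema doesn't allow.
      echo "unexpected combination: $1:$2" >&2
      return 1 ;;
  esac
}

describe_storage transcripts_storage internal               # prints: no copies
describe_storage safeguards_storage external estrg_example  # hypothetical ID
```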

### Errors

Any method can also return the general [HTTP errors](https://platform.claude.com/docs/en/api/errors?sdk=http).

Each code below is the value of `error.details.error_code` in the response body.

- `sandbox_egress_restricted` (HTTP status 403)

  The request came from a Claude sandbox with restricted network access, and such a sandbox isn't allowed to make this request. Send it from outside the sandbox, or from a sandbox with unrestricted network access.

- `storage_attached_during_archive` (HTTP status 409)

  The Workspace was archived, but External Storage was attached to it while the archive was in progress and is still attached. To detach it, archive the Workspace again as a caller with the `data-controls:external-storage:attach` permission.
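
A 409 here still means the archive happened, so a script may want to read `error.details.error_code` before treating the call as failed. A minimal sketch, assuming the key and its value appear on one line of the response; both helper names and the trimmed sample body are hypothetical.

```bash
# Hypothetical helper: print the error_code value from a response body.
# Assumes "error_code" and its value are on the same line.
error_code() {
  printf '%s\n' "$1" |
    sed -n 's/.*"error_code"[[:space:]]*:[[:space:]]*"\([a-z_]*\)".*/\1/p'
}

# Hypothetical helper: summarize what an archive error means.
archive_advice() {
  case "$(error_code "$1")" in
    storage_attached_during_archive) echo "archived; archive again to detach storage" ;;
    sandbox_egress_restricted)       echo "blocked; send from outside this sandbox" ;;
    *)                               echo "see the general HTTP errors" ;;
  esac
}

# Trimmed sample body containing only the error.details.error_code path.
body='{"error":{"details":{"error_code":"storage_attached_during_archive"}}}'
archive_advice "$body"   # prints: archived; archive again to detach storage
```

A real JSON parser is more robust than `sed`; it is avoided here only to keep the sketch dependency-free.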

### Example

```bash
curl https://api.anthropic.com/v1/organizations/workspaces/$WORKSPACE_ID/archive \
    -X POST \
    -H 'Content-Length: 0' \
    -H 'anthropic-version: 2026-10-21' \
    -H "Authorization: Bearer $ANTHROPIC_API_KEY"
```

#### Response (200)

```json
{
  "id": "wrkspc_01AbCdEfGhJkLmNpQrStUvWx",
  "archived_at": "2024-11-01T23:59:27.427722Z",
  "compartment_id": "f8a7b6c5-4d3e-4f1a-8b9c-0d1e2f3a4b5c",
  "created_at": "2024-10-30T23:58:27.427722Z",
  "data_residency": {
    "allowed_inference_geos": "unrestricted",
    "default_inference_geo": "global",
    "workspace_geo": "us"
  },
  "display_color": "#6C5BB9",
  "external_key_id": "ekey_01SDCCSbTxrXDpWc1phhtcfK",
  "name": "Workspace Name",
  "tags": {
    "env": "prod",
    "team": "platform"
  },
  "type": "workspace",
  "user_profile_id": "uprof_01SDCCSbTxrXDpWc1phhtcfK",
  "inference_data_privacy": {
    "human_review": {
      "type": "disabled"
    },
    "safeguards_storage": {
      "type": "internal"
    },
    "transcripts_storage": {
      "type": "internal"
    }
  }
}
```
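
The sample response includes `inference_data_privacy`, which the API returns only when the request sends `efs-2026-10-01` in `anthropic-beta`. This sketch is the same request with that header added, wrapped in a hypothetical `archive_workspace` function.

```bash
# Hypothetical wrapper around the archive request, with the beta header added
# so the response can include inference_data_privacy.
# Usage: archive_workspace WORKSPACE_ID (reads ANTHROPIC_API_KEY)
archive_workspace() {
  curl "https://api.anthropic.com/v1/organizations/workspaces/$1/archive" \
      -X POST \
      -H 'Content-Length: 0' \
      -H 'anthropic-version: 2026-10-21' \
      -H 'anthropic-beta: efs-2026-10-01' \
      -H "Authorization: Bearer $ANTHROPIC_API_KEY"
}
```

Call it as `archive_workspace "$WORKSPACE_ID"`.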

### Example (Claude Platform on AWS)

```bash
curl https://aws-external-anthropic.$AWS_REGION.api.aws/v1/organizations/workspaces/$WORKSPACE_ID/archive \
    -X POST \
    -H 'anthropic-version: 2026-10-21' \
    --aws-sigv4 "aws:amz:$AWS_REGION:aws-external-anthropic" \
    --user "$AWS_ACCESS_KEY_ID:$AWS_SECRET_ACCESS_KEY" \
    -H "x-amz-security-token: $AWS_SESSION_TOKEN" \
    -H "anthropic-workspace-id: $ANTHROPIC_AWS_WORKSPACE_ID"
```

### Example (Google Cloud, Anthropic managed)

```bash
curl https://claude.googleapis.com/v1/projects/$ANTHROPIC_GOOGLE_CLOUD_PROJECT/locations/global/claudeOrganization/invoke/v1/organizations/workspaces/$WORKSPACE_ID/archive \
    -X POST \
    -H 'Content-Length: 0' \
    -H 'anthropic-version: 2026-10-21' \
    -H "Authorization: Bearer $(gcloud auth application-default print-access-token)"
```

## Domain types

### Beta Allowed Inference Geo

- `BetaAllowedInferenceGeo = "global" or "us"`

  - `"global"`

  - `"us"`

### Beta Anthropic Human Review

- `BetaAnthropicHumanReview object`

  The Workspace's human review setting.

  - `type: "disabled" or "enabled"`

    - `"disabled"`

    - `"enabled"`

### Beta Anthropic Human Review Param

- `BetaAnthropicHumanReviewParam object`

  Whether Anthropic's human review applies to the Workspace's inference
  data.

  - `type: "disabled" or "enabled"`

    - `"disabled"`

    - `"enabled"`

### Beta Data Residency

- `BetaDataResidency object`

  - `allowed_inference_geos: array of BetaAllowedInferenceGeo or "unrestricted"`

    Permitted inference geo values. `"unrestricted"` means all geos are allowed.

    - `Geos = array of BetaAllowedInferenceGeo`

      - `"global"`

      - `"us"`

    - `"unrestricted"`

  - `default_inference_geo: "global" or "us"`

    Default inference geo applied when requests omit the parameter.

    - `"global"`

    - `"us"`

  - `workspace_geo: "us"`

    Geographic region for Workspace data storage. Immutable after creation.

### Beta Data Residency Create Config

- `BetaDataResidencyCreateConfig object`

  - `allowed_inference_geos: optional array of BetaAllowedInferenceGeo or "unrestricted" or null`

    Permitted inference geo values. Use the string `"unrestricted"` to allow all geos, or a list of specific geos. Defaults to `"unrestricted"` if omitted.

    - `Geos = array of BetaAllowedInferenceGeo`

      - `"global"`

      - `"us"`

    - `"unrestricted"`

  - `default_inference_geo: optional "global" or "us" or null`

    Default inference geo applied when requests omit the parameter. Defaults to `"global"` if omitted. Must be a member of `allowed_inference_geos` unless `allowed_inference_geos` is `"unrestricted"`.

    - `"global"`

    - `"us"`

  - `workspace_geo: optional "us" or null`

    Geographic region for Workspace data storage. Immutable after creation. Defaults to `"us"` if omitted.
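
The defaults and the membership rule interact, so it can help to check a configuration before sending it. A minimal sketch; `geo_config_ok` and its space-separated list argument are hypothetical.

```bash
# Hypothetical pre-check for a create config.
# Usage: geo_config_ok "ALLOWED GEOS" DEFAULT_GEO (empty string = omitted)
geo_config_ok() {
  allowed="${1:-unrestricted}"   # omitted: "unrestricted"
  default_geo="${2:-global}"     # omitted: "global"
  if [ "$allowed" = "unrestricted" ]; then
    return 0
  fi
  for geo in $allowed; do        # unquoted on purpose: split the list
    if [ "$geo" = "$default_geo" ]; then
      return 0
    fi
  done
  return 1
}

geo_config_ok "us" "us" && echo "ok" || echo "breaks rule"   # prints: ok
geo_config_ok "us" ""   && echo "ok" || echo "breaks rule"   # prints: breaks rule
```

Allowing only `"us"` while omitting `default_inference_geo` breaks the rule, because the default `"global"` isn't in the list.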

### Beta Data Residency Update Config

- `BetaDataResidencyUpdateConfig object`

  - `allowed_inference_geos: optional array of BetaAllowedInferenceGeo or "unrestricted" or null`

    Permitted inference geo values. Use `"unrestricted"` to allow all geos, or a list of specific geos.

    - `Geos = array of BetaAllowedInferenceGeo`

      - `"global"`

      - `"us"`

    - `"unrestricted"`

  - `default_inference_geo: optional "global" or "us" or null`

    Default inference geo applied when requests omit the parameter. Must be a member of `allowed_inference_geos` unless `allowed_inference_geos` is `"unrestricted"`.

    - `"global"`

    - `"us"`
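
When narrowing a Workspace to one geo, setting both fields in the same request keeps the default a member of the allowed list. A sketch of such a request body, assuming this object is sent under a `data_residency` key that mirrors the response field; `pin_geo_body` is hypothetical.

```bash
# Hypothetical helper: build an update body that allows only one geo
# and makes that geo the default.
# Assumption: the request key is "data_residency", as in the response.
pin_geo_body() {
  printf '{"data_residency":{"allowed_inference_geos":["%s"],"default_inference_geo":"%s"}}\n' \
    "$1" "$1"
}

pin_geo_body us
```

Pass the result to `curl` with `-d "$(pin_geo_body us)"`.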

### Beta External Storage Member

- `BetaExternalStorageMember object`

  The organization's External Storage that `external_storage_id` names.

  - `type: "external"`

    default: external

  - `external_storage_id: string`

    The External Storage ID, which starts with `estrg_`. Through Claude Platform on AWS, storage whose `provider_config.type` is `aws` has its bucket ARN as its ID instead: `arn:<partition>:s3:::<bucket_name>`, where `<partition>` is the partition of the bucket's region.
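
Code that handles this ID should expect both forms. This sketch builds the ARN form and tells the two apart; the helper names, `example-bucket`, and `estrg_example` are hypothetical, and `aws` is the standard AWS partition.

```bash
# Hypothetical helper: build arn:<partition>:s3:::<bucket_name>.
bucket_arn() {
  printf 'arn:%s:s3:::%s\n' "$1" "$2"
}

# Hypothetical helper: report which ID form a value uses (shape check only).
storage_id_kind() {
  case "$1" in
    estrg_*)       echo "estrg" ;;
    arn:*:s3:::?*) echo "bucket-arn" ;;
    *)             echo "unknown" ;;
  esac
}

bucket_arn aws example-bucket                       # prints: arn:aws:s3:::example-bucket
storage_id_kind "$(bucket_arn aws example-bucket)"  # prints: bucket-arn
storage_id_kind estrg_example                       # prints: estrg
```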

### Beta External Storage Member Param

- `BetaExternalStorageMemberParam object`

  The organization's External Storage that `external_storage_id` names.

  - `type: "external"`

  - `external_storage_id: string`

    The External Storage ID, which starts with `estrg_`. Through Claude Platform on AWS, storage whose `provider_config.type` is `aws` has its bucket ARN as its ID instead: `arn:<partition>:s3:::<bucket_name>`, where `<partition>` is the partition of the bucket's region.

### Beta Human Review On With External Storage Error Details

- `BetaHumanReviewOnWithExternalStorageErrorDetails object`

  - `error_code: "human_review_on_with_external_storage"`

### Beta Inference Data Privacy

- `BetaInferenceDataPrivacy object`

  - `human_review: optional BetaAnthropicHumanReview`

    The Workspace's human review setting. Human review is off only while this is `disabled` and Anthropic's approval stands.

    - `type: "disabled" or "enabled"`

      - `"disabled"`

      - `"enabled"`

  - `safeguards_storage: optional BetaStorageMember`

    Destination for the data that Anthropic's safeguards systems retain for the Workspace. `external` sends it to the External Storage that `external_storage_id` names. `internal` means no External Storage: the data goes to Anthropic's storage or, on a cloud provider's platform, to that provider's storage. `none` means that the organization's zero data retention applies, even if External Storage is still attached. A recent change may not have taken effect yet.

    - `BetaInternalStorage object`

      No External Storage for this purpose.

      - `type: "internal"`

        default: internal

    - `BetaExternalStorageMember object`

      The organization's External Storage that `external_storage_id` names.

      - `type: "external"`

        default: external

      - `external_storage_id: string`

        The External Storage ID, which starts with `estrg_`. Through Claude Platform on AWS, storage whose `provider_config.type` is `aws` has its bucket ARN as its ID instead: `arn:<partition>:s3:::<bucket_name>`, where `<partition>` is the partition of the bucket's region.

    - `BetaNoStorage object`

      The organization's zero data retention applies. For `safeguards_storage` only.

      - `type: "none"`

        default: none

  - `transcripts_storage: optional BetaStorageMember`

    Where copies of the Workspace's transcripts and its cases (Anthropic's safety findings about those transcripts) go. `external` sends them to the External Storage that `external_storage_id` names. `internal` means no External Storage, so no copies are made. A recent change may not have taken effect yet.

### Beta Inference Data Privacy Create Param

- `BetaInferenceDataPrivacyCreateParam object`

  Where the Workspace's retained inference data and transcript copies go, and
  whether Anthropic's human review applies. A member cannot be `null`; omit it
  instead.

  - `human_review: optional BetaAnthropicHumanReviewParam`

    Whether Anthropic's human review applies to the Workspace. `disabled` requires Anthropic's approval. Defaults to `enabled` when omitted. Cannot be `null`.

    - `type: "disabled" or "enabled"`

      - `"disabled"`

      - `"enabled"`

  - `safeguards_storage: optional BetaStorageMemberParam`

    Destination for the data that Anthropic's safeguards systems retain for the Workspace. `external` sends it, once the attach takes effect, to the External Storage that `external_storage_id` names. `internal` means no External Storage: the data goes to Anthropic's storage or, on a cloud provider's platform, to that provider's storage.

    Organizations with zero data retention must use the Console to change to `internal`. For these organizations, `none` turns retention off and detaches this field's External Storage, while changing to `external` turns retention on. If an existing Workspace can't change to `external`, create a new one with that storage.

    Defaults to `internal` when omitted, or to `none` if the organization has zero data retention. Cannot be `null`.

    - `BetaInternalStorageParam object`

      No External Storage for this purpose.

      - `type: "internal"`

    - `BetaExternalStorageMemberParam object`

      The organization's External Storage that `external_storage_id` names.

      - `type: "external"`

      - `external_storage_id: string`

        The External Storage ID, which starts with `estrg_`. Through Claude Platform on AWS, storage whose `provider_config.type` is `aws` has its bucket ARN as its ID instead: `arn:<partition>:s3:::<bucket_name>`, where `<partition>` is the partition of the bucket's region.

    - `BetaNoStorageParam object`

      The organization's zero data retention applies. For `safeguards_storage` only.

      - `type: "none"`

  - `transcripts_storage: optional BetaStorageMemberParam`

    Where copies of the Workspace's transcripts and its cases (Anthropic's safety findings about those transcripts) go. `external` sends them, once the attach takes effect, to the External Storage that `external_storage_id` names. `internal` means no External Storage, so no copies are made. Defaults to `internal` when omitted. Cannot be `null`.
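
Only the `safeguards_storage` default depends on the organization. This sketch resolves the three `type` values a new Workspace would get from the defaults described here; `create_defaults` and its `yes`/`no` flag for zero data retention are hypothetical.

```bash
# Hypothetical helper: resolve omitted members to their create-time defaults.
# Usage: create_defaults ZDR(yes|no) [HUMAN_REVIEW] [SAFEGUARDS] [TRANSCRIPTS]
# A missing or empty argument stands for an omitted member.
create_defaults() {
  if [ "$1" = "yes" ]; then
    safeguards_default="none"      # organization has zero data retention
  else
    safeguards_default="internal"
  fi
  echo "${2:-enabled} ${3:-$safeguards_default} ${4:-internal}"
}

create_defaults no    # prints: enabled internal internal
create_defaults yes   # prints: enabled none internal
```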

### Beta Inference Data Privacy Update Param

- `BetaInferenceDataPrivacyUpdateParam object`

  Changes to where the Workspace's retained inference data and transcript
  copies go, and to whether Anthropic's human review applies. An omitted member
  stays unchanged; a member cannot be `null`.

  - `human_review: optional BetaAnthropicHumanReviewParam`

    Whether Anthropic's human review applies to the Workspace from now on. `disabled` requires Anthropic's approval. Unchanged when omitted. Cannot be `null`.

    - `type: "disabled" or "enabled"`

      - `"disabled"`

      - `"enabled"`

  - `safeguards_storage: optional BetaStorageMemberParam`

    Destination, once the change takes effect, for the data that Anthropic's safeguards systems retain for the Workspace. `external` sends it to the External Storage that `external_storage_id` names. `internal` means no External Storage: the data goes to Anthropic's storage or, on a cloud provider's platform, to that provider's storage.

    Organizations with zero data retention must use the Console to change to `internal`. For these organizations, `none` turns retention off and detaches this field's External Storage, while changing to `external` turns retention on. If an existing Workspace can't change to `external`, create a new one with that storage.

    Unchanged when omitted. Cannot be `null`.

    - `BetaInternalStorageParam object`

      No External Storage for this purpose.

      - `type: "internal"`

    - `BetaExternalStorageMemberParam object`

      The organization's External Storage that `external_storage_id` names.

      - `type: "external"`

      - `external_storage_id: string`

        The External Storage ID, which starts with `estrg_`. Through Claude Platform on AWS, storage whose `provider_config.type` is `aws` has its bucket ARN as its ID instead: `arn:<partition>:s3:::<bucket_name>`, where `<partition>` is the partition of the bucket's region.

    - `BetaNoStorageParam object`

      The organization's zero data retention applies. For `safeguards_storage` only.

      - `type: "none"`

  - `transcripts_storage: optional BetaStorageMemberParam`

    Where copies of the Workspace's transcripts and its cases (Anthropic's safety findings about those transcripts) go once the change takes effect. `external` sends them to the External Storage that `external_storage_id` names. `internal` means no External Storage, so no more copies are made. Unchanged when omitted. Cannot be `null`.
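
Because a member can't be `null`, an update body should leave out whatever isn't changing. A minimal sketch covering two of the members, assuming the object is sent under an `inference_data_privacy` key that mirrors the response field; `privacy_body` and `estrg_example` are hypothetical.

```bash
# Hypothetical helper: build an update body, omitting members passed as "".
# Usage: privacy_body HUMAN_REVIEW_TYPE TRANSCRIPTS_EXTERNAL_STORAGE_ID
# Assumption: the request key is "inference_data_privacy".
# Values are inserted as-is, so they must not need JSON escaping.
privacy_body() {
  members=""
  if [ -n "$1" ]; then
    members="\"human_review\":{\"type\":\"$1\"}"
  fi
  if [ -n "$2" ]; then
    # Add a comma only when a member is already present.
    members="${members:+$members,}\"transcripts_storage\":{\"type\":\"external\",\"external_storage_id\":\"$2\"}"
  fi
  printf '{"inference_data_privacy":{%s}}\n' "$members"
}

privacy_body enabled ""              # changes only human_review
privacy_body disabled estrg_example  # changes both members; hypothetical ID
```

The second call pairs `disabled` with external transcripts storage, the combination that `transcripts_storage_required` asks for. Disabling human review still needs Anthropic's approval.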

### Beta Internal Storage

- `BetaInternalStorage object`

  No External Storage for this purpose.

  - `type: "internal"`

    default: internal

### Beta Internal Storage Param

- `BetaInternalStorageParam object`

  No External Storage for this purpose.

  - `type: "internal"`

### Beta No Billing Workspace Role

- `BetaNoBillingWorkspaceRole = "workspace_admin" or "workspace_developer" or "workspace_restricted_developer" or "workspace_user"`

  - `"workspace_admin"`

  - `"workspace_developer"`

  - `"workspace_restricted_developer"`

  - `"workspace_user"`

### Beta No Storage

- `BetaNoStorage object`

  The organization's zero data retention applies. For `safeguards_storage` only.

  - `type: "none"`

    default: none

### Beta No Storage Param

- `BetaNoStorageParam object`

  The organization's zero data retention applies. For `safeguards_storage` only.

  - `type: "none"`

### Beta Storage Member

- `BetaStorageMember = BetaInternalStorage or BetaExternalStorageMember or BetaNoStorage`

  - `BetaInternalStorage object`

    No External Storage for this purpose.

    - `type: "internal"`

      default: internal

  - `BetaExternalStorageMember object`

    The organization's External Storage that `external_storage_id` names.

    - `type: "external"`

      default: external

    - `external_storage_id: string`

      The External Storage ID, which starts with `estrg_`. Through Claude Platform on AWS, storage whose `provider_config.type` is `aws` has its bucket ARN as its ID instead: `arn:<partition>:s3:::<bucket_name>`, where `<partition>` is the partition of the bucket's region.

  - `BetaNoStorage object`

    The organization's zero data retention applies. For `safeguards_storage` only.

    - `type: "none"`

      default: none

### Beta Storage Member Param

- `BetaStorageMemberParam = BetaInternalStorageParam or BetaExternalStorageMemberParam or BetaNoStorageParam`

  - `BetaInternalStorageParam object`

    No External Storage for this purpose.

    - `type: "internal"`

  - `BetaExternalStorageMemberParam object`

    The organization's External Storage that `external_storage_id` names.

    - `type: "external"`

    - `external_storage_id: string`

      The External Storage ID, which starts with `estrg_`. Through Claude Platform on AWS, storage whose `provider_config.type` is `aws` has its bucket ARN as its ID instead: `arn:<partition>:s3:::<bucket_name>`, where `<partition>` is the partition of the bucket's region.

  - `BetaNoStorageParam object`

    The organization's zero data retention applies. For `safeguards_storage` only.

    - `type: "none"`
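
This union is tagged by `type`, and two variants carry a constraint: `external` needs an ID, and `none` applies only to `safeguards_storage`. A sketch that builds one member and rejects invalid combinations; `storage_member` and `estrg_example` are hypothetical.

```bash
# Hypothetical helper: print the JSON for one storage member.
# Usage: storage_member FIELD TYPE [EXTERNAL_STORAGE_ID]
# Returns 1 without printing when the combination is invalid.
storage_member() {
  case "$2" in
    internal)
      printf '{"type":"internal"}\n' ;;
    external)
      [ -n "${3:-}" ] || return 1   # external_storage_id is required
      printf '{"type":"external","external_storage_id":"%s"}\n' "$3" ;;
    none)
      [ "$1" = "safeguards_storage" ] || return 1   # safeguards_storage only
      printf '{"type":"none"}\n' ;;
    *)
      return 1 ;;
  esac
}

storage_member safeguards_storage none                     # prints: {"type":"none"}
storage_member transcripts_storage external estrg_example  # hypothetical ID
```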

### Beta Transcripts Storage Required Error Details

- `BetaTranscriptsStorageRequiredErrorDetails object`

  - `error_code: "transcripts_storage_required"`

### Beta Workspace

- `BetaWorkspace object`

  - `type: "workspace"`

    Object type.

    For Workspaces, this is always `"workspace"`.

    default: workspace

  - `id: string`

    ID of the Workspace.

  - `archived_at: string or null`

    RFC 3339 datetime string indicating when the Workspace was archived, or `null` if the Workspace is not archived.

    format: date-time

  - `compartment_id: string`

    Identifier for this Workspace's encryption compartment. When you configure an
    AWS KMS customer-managed encryption key (CMEK) that isn't bound to a user
    profile, reference this value in your KMS key-policy condition to scope the key
    to this compartment. On GCP and Azure, Anthropic enforces the compartment
    binding automatically, so your key configuration doesn't need this value.

    See the CMEK integration guide for the required key configuration. Unless your
    organization is on Claude Platform on AWS, that configuration includes a
    separate value used during key validation. Claude Platform on AWS has no
    separate validation value: your organization's own key is validated against
    this Workspace's `compartment_id` when it is attached. If the key policy uses
    the compartment condition, add this value to the policy before attaching the key.

  - `created_at: string`

    RFC 3339 datetime string indicating when the Workspace was created.

    format: date-time

  - `data_residency: BetaDataResidency`

    Data residency configuration.

    - `allowed_inference_geos: array of BetaAllowedInferenceGeo or "unrestricted"`

      Permitted inference geo values. `"unrestricted"` means all geos are allowed.

      - `Geos = array of BetaAllowedInferenceGeo`

        - `"global"`

        - `"us"`

      - `"unrestricted"`

    - `default_inference_geo: "global" or "us"`

      Default inference geo applied when requests omit the parameter.

      - `"global"`

      - `"us"`

    - `workspace_geo: "us"`

      Geographic region for Workspace data storage. Immutable after creation.

  - `display_color: string`

    Hex color code representing the Workspace in the Anthropic Console.

  - `external_key_id: string or null`

    ID of the customer-managed encryption key (CMEK) configuration to use for this
    Workspace. Setting this field requires CMEK to be enabled for your
    organization. When set, data stored for this Workspace is encrypted with the
    referenced key. Create key configurations with the External Keys API.

    On Claude Platform on AWS, the value for an AWS KMS key is the key's ARN, and
    your organization's own key must be a single-Region key in the same Region as
    the Workspace. If that key is outside the Workspace's AWS account, you can
    attach it only by updating an active Workspace. The key is validated against
    this Workspace when it is attached, so a key-policy problem is reported as an
    error on the request that attaches it.

    This field is write-once: after a key is attached to a Workspace, it cannot be
    detached or replaced. To rotate key material, rotate the underlying key in your
    cloud KMS; the `external_key_id` stays the same.

  - `name: string`

    Name of the Workspace.

  - `tags: map[string]`

    User-defined tags as string key-value pairs. Keys may not begin with `anthropic`.

  - `user_profile_id: string or null`

    ID of the user profile attached to the Workspace, or `null` if it has none. Every inference request through a Workspace that has a user profile must name that profile.

  - `inference_data_privacy: optional BetaInferenceDataPrivacy`

    Where the Workspace's retained inference data and transcript copies go, and whether Anthropic's human review applies. The API returns this object only if you send `efs-2026-10-01` in the `anthropic-beta` header. The object includes `safeguards_storage` even if your organization doesn't have External Storage enabled. Each of the object's other fields appears only if the corresponding feature is enabled.

    - `human_review: optional BetaAnthropicHumanReview`

      The Workspace's human review setting. Human review is off only while `type` is `disabled` and Anthropic's approval remains in effect.

      - `type: "disabled" or "enabled"`

        - `"disabled"`

        - `"enabled"`

    - `safeguards_storage: optional BetaStorageMember`

      Where the data that Anthropic's safeguards systems retain for the Workspace is stored. `external` sends it to the External Storage that `external_storage_id` names. `internal` means no External Storage: the data goes to Anthropic's storage or, on a cloud provider's platform, to that provider's storage. `none` means that the organization's zero data retention applies, even if External Storage is still attached. A recent change may not have taken effect yet.

      - `BetaInternalStorage object`

        No External Storage for this purpose.

        - `type: "internal"`

          default: internal

      - `BetaExternalStorageMember object`

        The organization's External Storage that `external_storage_id` names.

        - `type: "external"`

          default: external

        - `external_storage_id: string`

          The External Storage ID, which starts with `estrg_`. Through Claude Platform on AWS, storage whose `provider_config.type` is `aws` has its bucket ARN as its ID instead: `arn:<partition>:s3:::<bucket_name>`, where `<partition>` is the partition of the bucket's region.

      - `BetaNoStorage object`

        The organization's zero data retention applies. For `safeguards_storage` only.

        - `type: "none"`

          default: none

    - `transcripts_storage: optional BetaStorageMember`

      Where copies of the Workspace's transcripts and its cases (Anthropic's safety findings about those transcripts) go. `external` sends them to the External Storage that `external_storage_id` names. `internal` means no External Storage, so no copies are made. A recent change may not have taken effect yet.
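
Because `inference_data_privacy` and most of its fields are optional, code that reads them has to tolerate their absence. A minimal sketch, assuming `jq` is installed and a Workspace object arrives on standard input; the function name `summarize_privacy` is hypothetical.

```bash
# Hypothetical helper (assumes jq): reads a Workspace object on stdin and prints
# one tab-separated line per inference_data_privacy field that is present:
# field name, its type, and the External Storage ID ("-" when there is none).
summarize_privacy() {
  jq -r '.inference_data_privacy // {}
    | to_entries[]
    | [.key, .value.type, (.value.external_storage_id // "-")]
    | @tsv'
}
```

The function prints nothing when the object is missing, which is the case when the request didn't send `efs-2026-10-01` in the `anthropic-beta` header.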

### Beta Workspace Changed Concurrently Error Details

- `BetaWorkspaceChangedConcurrentlyErrorDetails object`

  - `error_code: "workspace_changed_concurrently"`

  - `field: BetaWorkspaceChangedConcurrentlyField`

    The request field whose change was refused. Values other than the one listed may be returned. The value is only the field's name and carries no data of its own.

### Beta Workspace Changed Concurrently Field

- `BetaWorkspaceChangedConcurrentlyField = "inference_data_privacy.human_review"`

### Beta Workspace Member

- `BetaWorkspaceMember object`

  - `type: "workspace_member"`

    Object type.

    For Workspace Members, this is always `"workspace_member"`.

    default: workspace_member

  - `user_id: string`

    ID of the User.

  - `workspace_id: string`

    ID of the Workspace.

  - `workspace_role: BetaWorkspaceRole`

    Role of the Workspace Member.

    - `"workspace_admin"`

    - `"workspace_billing"`

    - `"workspace_developer"`

    - `"workspace_restricted_developer"`

    - `"workspace_user"`

### Beta Workspace Role

- `BetaWorkspaceRole = "workspace_admin" or "workspace_billing" or "workspace_developer" or 2 more`

  - `"workspace_admin"`

  - `"workspace_billing"`

  - `"workspace_developer"`

  - `"workspace_restricted_developer"`

  - `"workspace_user"`

## Errors

### human_review_on_with_external_storage

HTTP status 400

- `error_code: "human_review_on_with_external_storage"`

  The request would leave the Workspace with `inference_data_privacy.safeguards_storage` set to External Storage and `inference_data_privacy.human_review` enabled. Anthropic doesn't offer human review of data in a customer's own storage. Set `human_review` to `disabled`, or `safeguards_storage` to `internal`.

  - `details: BetaHumanReviewOnWithExternalStorageErrorDetails`

    - `error_code: "human_review_on_with_external_storage"`

### transcripts_storage_required

HTTP status 400

- `error_code: "transcripts_storage_required"`

  The request would leave the Workspace with `inference_data_privacy.human_review` disabled and `inference_data_privacy.transcripts_storage` not set to External Storage. With human review disabled, the organization reviews its own flagged requests, and for this Workspace it can receive them only in that storage.

  - `details: BetaTranscriptsStorageRequiredErrorDetails`

    - `error_code: "transcripts_storage_required"`
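
The two 400 errors above depend on the combination of settings the request would leave in place. A minimal sketch of a client-side check, assuming both rules apply to the Workspace and that you pass the resulting `type` of each setting; the function name `check_privacy` is hypothetical, and the API remains the authority on what it accepts.

```bash
# Hypothetical pre-check. Arguments are the `type` values the Workspace would
# have after the request: human_review, safeguards_storage, transcripts_storage.
# Prints the error_code the combination is expected to trigger, or "ok".
check_privacy() {
  review=$1 safeguards=$2 transcripts=$3
  if [ "$review" = enabled ] && [ "$safeguards" = external ]; then
    echo human_review_on_with_external_storage
  elif [ "$review" = disabled ] && [ "$transcripts" != external ]; then
    # Assumption: the transcripts rule applies to this Workspace.
    echo transcripts_storage_required
  else
    echo ok
  fi
}

check_privacy enabled external internal   # human_review_on_with_external_storage
check_privacy disabled external internal  # transcripts_storage_required
check_privacy disabled external external  # ok
```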

### workspace_changed_concurrently

HTTP status 409

- `error_code: "workspace_changed_concurrently"`

  Another request changed the Workspace, so this request left the setting named in `field` unchanged. The error's `message` says which of this request's other changes were applied. Read the Workspace again, and resend the request if you still want the change.

  - `details: BetaWorkspaceChangedConcurrentlyErrorDetails`

    - `error_code: "workspace_changed_concurrently"`

    - `field: BetaWorkspaceChangedConcurrentlyField`

      The request field whose change was refused. Values other than the one listed may be returned. The value is only the field's name and carries no data of its own.
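
The read-then-resend step can be sketched as a bounded retry loop. This is a minimal sketch: `update_with_retry`, the two commands it takes as arguments, and the cap of three attempts are all assumptions, not part of the API.

```bash
# Hypothetical retry loop. Both arguments are caller-supplied commands:
#   $1 sends the update and prints its error_code, or nothing on success.
#   $2 re-reads the Workspace and succeeds if the change is still wanted.
# Returns 0 on success, 1 on failure, 2 if the change was dropped.
update_with_retry() {
  send=$1 still_wanted=$2 attempt=1
  while :; do
    code=$("$send") || return 1
    if [ -z "$code" ]; then
      return 0
    fi
    # Only the concurrency error is retried, for at most 3 attempts (assumed cap).
    if [ "$code" != workspace_changed_concurrently ] || [ "$attempt" -ge 3 ]; then
      echo "update failed: $code" >&2
      return 1
    fi
    "$still_wanted" || return 2
    attempt=$((attempt + 1))
  done
}
```

Re-reading before each retry avoids overwriting a change that the other request made on purpose.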

## Workspaces › Rate Limits

### List Workspace Rate Limits

**GET** `/v1/organizations/workspaces/{workspace_id}/rate_limits`

List a workspace's rate limits.

By default, returns only the groups and limiter types that have a
workspace-level override. With `include_inherited=true`, returns every
group that the workspace can see and that has organization-level limits.
Each group then lists both the values the workspace inherits from the
organization and the workspace's own overrides. Each value's `source`
says which of the two it is.

When `limit` is omitted, every matching entry is returned in a single
page; when `limit` truncates the result, follow `next_page` to fetch
the remaining entries.
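
A minimal sketch of following `next_page`, assuming `jq` is installed and `WORKSPACE_ID` and `ANTHROPIC_API_KEY` are set. The function name `list_rate_limits` and the page size of 100 are illustrative choices.

```bash
# Hypothetical helper (assumes jq): prints every rate-limit entry, including
# inherited values, as one compact JSON object per line.
list_rate_limits() {
  page=""
  while :; do
    # -G sends the -d values as query parameters; `page` is added only when set.
    body=$(curl -sSf -G "https://api.anthropic.com/v1/organizations/workspaces/$WORKSPACE_ID/rate_limits" \
        -H 'anthropic-version: 2026-10-21' \
        -H "Authorization: Bearer $ANTHROPIC_API_KEY" \
        -d include_inherited=true -d limit=100 \
        ${page:+--data-urlencode "page=$page"}) || return 1
    printf '%s\n' "$body" | jq -c '.data[]'
    # A null next_page becomes an empty string and ends the loop.
    page=$(printf '%s\n' "$body" | jq -r '.next_page // empty')
    [ -n "$page" ] || break
  done
}
```

The cursor is opaque, so the sketch URL-encodes it and passes it back unmodified.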

#### Path parameters

- `workspace_id: string`

  The ID of the workspace.

#### Query parameters

- `group_type: optional "batch" or "files" or "model_group" or 3 more`

  Filter by group type.

  - `"batch"`

  - `"files"`

  - `"model_group"`

  - `"skills"`

  - `"token_count"`

  - `"web_search"`

- `include_inherited: optional boolean`

  Also list the limiter values the workspace inherits from the organization, including groups with no workspace-level override.

  default: false

- `limit: optional number`

  Maximum number of items to return per page. Ranges from `1` to `1000`.

  When omitted, every remaining entry is returned in a single page and `next_page` is `null`.

  minimum: 1, maximum: 1000

- `page: optional string`

  Opaque cursor from a previous response's `next_page`.

#### Headers

- `"anthropic-version": optional string`

  The version of the Claude API you want to use.

  Read more about versioning and our version history [here](https://platform.claude.com/docs/en/api/versioning?sdk=http).

#### Returns

- `data: array of BetaWorkspaceRateLimit`

  Rate-limit entries for the workspace: one per group with at least one override, or, with `include_inherited` set to `true`, one per group the workspace can see that has organization-level limits.

  - `type: "workspace_rate_limit"`

    Object type. Always `workspace_rate_limit` for workspace rate-limit entries.

    default: workspace_rate_limit

  - `group: BetaOrganizationRateLimitModelGroup or BetaOrganizationRateLimitBatchGroup or BetaOrganizationRateLimitTokenCountGroup or 3 more`

    The rate-limit group this entry's limits apply to.

    - `BetaOrganizationRateLimitModelGroup object`

      - `type: "model_group"`

        Always `model_group`: a family of models.

        default: model_group

      - `id: string`

        Opaque identifier of the rate-limit group (for example, `rlg_01VPTCmyiu5ZLsWkcxYG2pY8`). It is the same in every organization and never changes, unlike the entry's own identifier, which differs per organization.

      - `display_name: string`

        Human-readable name of the model group (for example, `Claude Sonnet 4.x`). For display only; it may change.

    - `BetaOrganizationRateLimitBatchGroup object`

      - `type: "batch"`

        Always `batch`: the Message Batches API.

        default: batch

      - `id: string`

        Opaque identifier of the rate-limit group (for example, `rlg_01VPTCmyiu5ZLsWkcxYG2pY8`). It is the same in every organization and never changes, unlike the entry's own identifier, which differs per organization.

    - `BetaOrganizationRateLimitTokenCountGroup object`

      - `type: "token_count"`

        Always `token_count`: the Token Count API.

        default: token_count

      - `id: string`

        Opaque identifier of the rate-limit group (for example, `rlg_01VPTCmyiu5ZLsWkcxYG2pY8`). It is the same in every organization and never changes, unlike the entry's own identifier, which differs per organization.

    - `BetaOrganizationRateLimitFilesGroup object`

      - `type: "files"`

        Always `files`: the Files API.

        default: files

      - `id: string`

        Opaque identifier of the rate-limit group (for example, `rlg_01VPTCmyiu5ZLsWkcxYG2pY8`). It is the same in every organization and never changes, unlike the entry's own identifier, which differs per organization.

    - `BetaOrganizationRateLimitSkillsGroup object`

      - `type: "skills"`

        Always `skills`: the Skills API.

        default: skills

      - `id: string`

        Opaque identifier of the rate-limit group (for example, `rlg_01VPTCmyiu5ZLsWkcxYG2pY8`). It is the same in every organization and never changes, unlike the entry's own identifier, which differs per organization.

    - `BetaOrganizationRateLimitWebSearchGroup object`

      - `type: "web_search"`

        Always `web_search`: the Messages API web search tool.

        default: web_search

      - `id: string`

        Opaque identifier of the rate-limit group (for example, `rlg_01VPTCmyiu5ZLsWkcxYG2pY8`). It is the same in every organization and never changes, unlike the entry's own identifier, which differs per organization.

  - `limits: array of BetaWorkspaceRateLimitValue`

    The workspace's limiter values for this group. By default, only the limiter types with a workspace-level override are listed. With `include_inherited` set to `true`, the limiter types the workspace inherits from the organization are listed too, each marked by `source`.

    - `type: string`

      The limiter type (for example, `requests_per_minute` or `input_tokens_per_minute_cache_aware`).

    - `org_limit: number or null`

      The organization-level value for the same limiter type, for reference. `null` when the organization has no limit configured for this limiter type.

    - `source: BetaWorkspaceRateLimitWorkspaceSource or BetaWorkspaceRateLimitOrganizationSource`

      Where `value` comes from. `organization` values are listed only when `include_inherited` is `true`; for those values, `value` equals `org_limit`.

      - `BetaWorkspaceRateLimitWorkspaceSource object`

        - `type: "workspace"`

          Always `workspace`: a workspace-level override is stored.

          default: workspace

      - `BetaWorkspaceRateLimitOrganizationSource object`

        - `type: "organization"`

          Always `organization`: no workspace-level override is stored, so the organization's value applies.

          default: organization

    - `value: number`

      The workspace's value for this limiter type: the workspace-level override when `source.type` is `workspace`, otherwise the organization's value.

  - `models: array of string or null`

    Model names this entry's limits apply to, including aliases. `null` when `group.type` is not `"model_group"`. The list covers the models this workspace has access to, so it can differ between workspaces.

  - `rate_limit_id: string`

    The `id` of the organization's rate-limit entry that this entry applies to.

  - `workspace_id: string`

    ID of the Workspace this entry applies to.

- `next_page: string or null`

  Opaque cursor for the next page of results, or `null` when no entries remain beyond this response.
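
To see at a glance which values are overrides and which are inherited, the response can be flattened to one row per limiter. A minimal sketch, assuming `jq` is installed; the function name `tabulate_limits` is hypothetical.

```bash
# Hypothetical helper (assumes jq): reads a list response on stdin and prints
# tab-separated rows of group, limiter type, source, value, and org_limit.
tabulate_limits() {
  # Only model groups have display_name, so other groups fall back to their type.
  # A null org_limit is shown as "none".
  jq -r '.data[]
    | (.group.display_name // .group.type) as $group
    | .limits[]
    | [$group, .type, .source.type, .value, (.org_limit // "none")]
    | @tsv'
}
```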

#### Example

```bash
curl https://api.anthropic.com/v1/organizations/workspaces/$WORKSPACE_ID/rate_limits \
    -H 'anthropic-version: 2026-10-21' \
    -H "Authorization: Bearer $ANTHROPIC_API_KEY"
```

##### Response (200)

```json
{
  "data": [
    {
      "group": {
        "id": "id",
        "display_name": "display_name",
        "type": "model_group"
      },
      "limits": [
        {
          "org_limit": 0,
          "source": {
            "type": "workspace"
          },
          "type": "type",
          "value": 0
        }
      ],
      "models": [
        "string"
      ],
      "rate_limit_id": "rate_limit_id",
      "type": "workspace_rate_limit",
      "workspace_id": "workspace_id"
    }
  ],
  "next_page": "next_page"
}
```

#### Example (Claude Platform on AWS)

```bash
curl https://aws-external-anthropic.$AWS_REGION.api.aws/v1/organizations/workspaces/$WORKSPACE_ID/rate_limits \
    -H 'anthropic-version: 2026-10-21' \
    --aws-sigv4 "aws:amz:$AWS_REGION:aws-external-anthropic" \
    --user "$AWS_ACCESS_KEY_ID:$AWS_SECRET_ACCESS_KEY" \
    -H "x-amz-security-token: $AWS_SESSION_TOKEN" \
    -H "anthropic-workspace-id: $ANTHROPIC_AWS_WORKSPACE_ID"
```

#### Example (Google Cloud, Anthropic managed)

```bash
curl https://claude.googleapis.com/v1/projects/$ANTHROPIC_GOOGLE_CLOUD_PROJECT/locations/global/claudeOrganization/invoke/v1/organizations/workspaces/$WORKSPACE_ID/rate_limits \
    -H 'anthropic-version: 2026-10-21' \
    -H "Authorization: Bearer $(gcloud auth application-default print-access-token)"
```

### Set Workspace Rate Limits

**POST** `/v1/organizations/workspaces/{workspace_id}/rate_limits/{rate_limit_id}`

Set or clear rate-limit overrides for one rate-limit group in a workspace.

Only the limiter types named in `limits` change: an integer `value` sets
that type's override and `null` clears it. Types not named keep their
current value. A value above the organization's own limit is stored, but
the organization limit still applies, so the lower of the two is
enforced.
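
The rule for which value is enforced can be sketched as follows. The function name `effective_limit` and the numbers are illustrative.

```bash
# Hypothetical helper: $1 is the workspace override, $2 the organization limit.
# The override may be the literal word "null". Prints the value expected to apply.
effective_limit() {
  override=$1 org=$2
  if [ "$override" = null ]; then
    echo "$org"        # no override: the organization limit applies
  elif [ "$override" -lt "$org" ]; then
    echo "$override"   # lower override
  else
    echo "$org"        # override at or above the organization limit
  fi
}

effective_limit 500 1000   # 500
effective_limit 2000 1000  # 1000
effective_limit null 1000  # 1000
```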

Returns the targeted group's entry with this request applied, in the same
shape as an entry returned by
`GET /v1/organizations/workspaces/{workspace_id}/rate_limits`.
Changes take effect within about an hour.

#### Path parameters

- `workspace_id: string`

  The ID of the workspace.

- `rate_limit_id: string`

  The `id` of the organization's rate-limit entry to set overrides for.

#### Headers

- `"anthropic-version": optional string`

  The version of the Claude API you want to use.

  Read more about versioning and our version history [here](https://platform.claude.com/docs/en/api/versioning?sdk=http).

#### Body parameters

- `limits: array of BetaWorkspaceRateLimitUpdateValue`

  Limits to set or clear. Limiter types not listed here are unchanged.

  minItems: 1, maxItems: 16

  - `type: BetaWorkspaceRateLimitType`

    Rate limiter type. `input_tokens_per_minute` counts every input token, cache reads included. `input_tokens_per_minute_cache_aware` does not count cache reads; on current models, the organization's input-token limit usually has this type. A workspace limit of either type applies alongside the organization's limit, not in place of it. Because cache reads count toward an `input_tokens_per_minute` limit, such a limit can reject requests that read mostly from the cache while the organization's limit still has room.

    - `"fast_itpmca"`

    - `"fast_otpm"`

    - `"input_tokens_per_minute"`

    - `"input_tokens_per_minute_cache_aware"`

    - `"output_tokens_per_minute"`

    - `"requests_per_minute"`

    - `"tokens_per_day"`

    - `"tokens_per_minute"`

    - `"tool_uses_per_second"`

  - `value: number or null`

    New limit value. Set to `null` to clear the workspace override and fall back to the organization limit.

    minimum: 0, maximum: 9007199254740991
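
The difference between the two input-token limiter types comes down to whether cache reads are subtracted. A minimal sketch; the function name `counted_input_tokens` and the token counts are hypothetical.

```bash
# Hypothetical helper: $1 is the limiter type, $2 the total input tokens
# (cache reads included), $3 the cache-read tokens. Prints the tokens counted.
counted_input_tokens() {
  limiter=$1 total=$2 cache_reads=$3
  case "$limiter" in
    input_tokens_per_minute) echo "$total" ;;
    input_tokens_per_minute_cache_aware) echo $((total - cache_reads)) ;;
    *) echo "not an input-token limiter: $limiter" >&2; return 1 ;;
  esac
}

# Illustrative minute of traffic: 100000 input tokens, 90000 of them cache reads.
counted_input_tokens input_tokens_per_minute 100000 90000              # 100000
counted_input_tokens input_tokens_per_minute_cache_aware 100000 90000  # 10000
```

With these numbers, a workspace `input_tokens_per_minute` limit of 50000 would be exceeded while a cache-aware organization limit of the same size would be one-fifth used.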

#### Returns

- `BetaWorkspaceRateLimit object`

  - `type: "workspace_rate_limit"`

    Object type. Always `workspace_rate_limit` for workspace rate-limit entries.

    default: workspace_rate_limit

  - `group: BetaOrganizationRateLimitModelGroup or BetaOrganizationRateLimitBatchGroup or BetaOrganizationRateLimitTokenCountGroup or 3 more`

    The rate-limit group this entry's limits apply to.

    - `BetaOrganizationRateLimitModelGroup object`

      - `type: "model_group"`

        Always `model_group`: a family of models.

        default: model_group

      - `id: string`

        Opaque identifier of the rate-limit group (for example, `rlg_01VPTCmyiu5ZLsWkcxYG2pY8`). It is the same in every organization and never changes, unlike the entry's own identifier, which differs per organization.

      - `display_name: string`

        Human-readable name of the model group (for example, `Claude Sonnet 4.x`). For display only; it may change.

    - `BetaOrganizationRateLimitBatchGroup object`

      - `type: "batch"`

        Always `batch`: the Message Batches API.

        default: batch

      - `id: string`

        Opaque identifier of the rate-limit group (for example, `rlg_01VPTCmyiu5ZLsWkcxYG2pY8`). It is the same in every organization and never changes, unlike the entry's own identifier, which differs per organization.

    - `BetaOrganizationRateLimitTokenCountGroup object`

      - `type: "token_count"`

        Always `token_count`: the Token Count API.

        default: token_count

      - `id: string`

        Opaque identifier of the rate-limit group (for example, `rlg_01VPTCmyiu5ZLsWkcxYG2pY8`). It is the same in every organization and never changes, unlike the entry's own identifier, which differs per organization.

    - `BetaOrganizationRateLimitFilesGroup object`

      - `type: "files"`

        Always `files`: the Files API.

        default: files

      - `id: string`

        Opaque identifier of the rate-limit group (for example, `rlg_01VPTCmyiu5ZLsWkcxYG2pY8`). It is the same in every organization and never changes, unlike the entry's own identifier, which differs per organization.

    - `BetaOrganizationRateLimitSkillsGroup object`

      - `type: "skills"`

        Always `skills`: the Skills API.

        default: skills

      - `id: string`

        Opaque identifier of the rate-limit group (for example, `rlg_01VPTCmyiu5ZLsWkcxYG2pY8`). It is the same in every organization and never changes, unlike the entry's own identifier, which differs per organization.

    - `BetaOrganizationRateLimitWebSearchGroup object`

      - `type: "web_search"`

        Always `web_search`: the Messages API web search tool.

        default: web_search

      - `id: string`

        Opaque identifier of the rate-limit group (for example, `rlg_01VPTCmyiu5ZLsWkcxYG2pY8`). It is the same in every organization and never changes, unlike the entry's own identifier, which differs per organization.

  - `limits: array of BetaWorkspaceRateLimitValue`

    The workspace's limiter values for this group. By default, only the limiter types with a workspace-level override are listed. With `include_inherited` set to `true` on List Workspace Rate Limits, the limiter types the workspace inherits from the organization are listed too, each marked by `source`.

    - `type: string`

      The limiter type (for example, `requests_per_minute` or `input_tokens_per_minute_cache_aware`).

    - `org_limit: number or null`

      The organization-level value for the same limiter type, for reference. `null` when the organization has no limit configured for this limiter type.

    - `source: BetaWorkspaceRateLimitWorkspaceSource or BetaWorkspaceRateLimitOrganizationSource`

      Where `value` comes from. `organization` values are listed only when `include_inherited` is `true`; for those values, `value` equals `org_limit`.

      - `BetaWorkspaceRateLimitWorkspaceSource object`

        - `type: "workspace"`

          Always `workspace`: a workspace-level override is stored.

          default: workspace

      - `BetaWorkspaceRateLimitOrganizationSource object`

        - `type: "organization"`

          Always `organization`: no workspace-level override is stored, so the organization's value applies.

          default: organization

    - `value: number`

      The workspace's value for this limiter type: the workspace-level override when `source.type` is `workspace`, otherwise the organization's value.

  - `models: array of string or null`

    Model names this entry's limits apply to, including aliases. `null` when `group.type` is not `"model_group"`. The list covers the models this workspace has access to, so it can differ between workspaces.

  - `rate_limit_id: string`

    The `id` of the organization's rate-limit entry that this entry applies to.

  - `workspace_id: string`

    ID of the Workspace this entry applies to.

#### Errors

Any method can also return the general [HTTP errors](https://platform.claude.com/docs/en/api/errors?sdk=http).

Each code below is the value of `error.details.error_code` in the response body.

- `sandbox_egress_restricted` (HTTP status 403)

  The request came from a Claude sandbox with restricted network access, and such a sandbox is not allowed to make this request. Send it from outside the sandbox, or from a sandbox with unrestricted network access.

#### Example

```bash
curl https://api.anthropic.com/v1/organizations/workspaces/$WORKSPACE_ID/rate_limits/$RATE_LIMIT_ID \
    -H 'Content-Type: application/json' \
    -H 'anthropic-version: 2026-10-21' \
    -H "Authorization: Bearer $ANTHROPIC_API_KEY" \
    -d '{
          "limits": [
            {
              "type": "fast_itpmca",
              "value": 0
            }
          ]
        }'
```

##### Response (200)

```json
{
  "group": {
    "id": "id",
    "display_name": "display_name",
    "type": "model_group"
  },
  "limits": [
    {
      "org_limit": 0,
      "source": {
        "type": "workspace"
      },
      "type": "type",
      "value": 0
    }
  ],
  "models": [
    "string"
  ],
  "rate_limit_id": "rate_limit_id",
  "type": "workspace_rate_limit",
  "workspace_id": "workspace_id"
}
```
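
One request can set some overrides and clear others. A minimal sketch that builds the body from `type=value` pairs, assuming `WORKSPACE_ID`, `RATE_LIMIT_ID`, and `ANTHROPIC_API_KEY` are set; the function names, the pair syntax, and the value 500 are hypothetical.

```bash
# Hypothetical helper: turns type=value pairs into a request body.
# A value of "null" is written as JSON null, which clears that override.
build_limits_body() {
  if [ "$#" -lt 1 ] || [ "$#" -gt 16 ]; then
    echo "limits takes 1 to 16 items" >&2
    return 1
  fi
  sep=""
  printf '{"limits":['
  for pair in "$@"; do
    printf '%s{"type":"%s","value":%s}' "$sep" "${pair%%=*}" "${pair#*=}"
    sep=","
  done
  printf ']}\n'
}

# Hypothetical helper: sends the built body; curl uses POST because of -d.
set_limits() {
  body=$(build_limits_body "$@") || return 1
  curl -sS "https://api.anthropic.com/v1/organizations/workspaces/$WORKSPACE_ID/rate_limits/$RATE_LIMIT_ID" \
      -H 'Content-Type: application/json' \
      -H 'anthropic-version: 2026-10-21' \
      -H "Authorization: Bearer $ANTHROPIC_API_KEY" \
      -d "$body"
}

build_limits_body requests_per_minute=500 tokens_per_day=null
# {"limits":[{"type":"requests_per_minute","value":500},{"type":"tokens_per_day","value":null}]}
```

Calling `set_limits` with the same pairs would set the `requests_per_minute` override, clear the `tokens_per_day` override, and leave every other type unchanged.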

#### Example (Claude Platform on AWS)

```bash
curl https://aws-external-anthropic.$AWS_REGION.api.aws/v1/organizations/workspaces/$WORKSPACE_ID/rate_limits/$RATE_LIMIT_ID \
    -H 'Content-Type: application/json' \
    -H 'anthropic-version: 2026-10-21' \
    --aws-sigv4 "aws:amz:$AWS_REGION:aws-external-anthropic" \
    --user "$AWS_ACCESS_KEY_ID:$AWS_SECRET_ACCESS_KEY" \
    -H "x-amz-security-token: $AWS_SESSION_TOKEN" \
    -H "anthropic-workspace-id: $ANTHROPIC_AWS_WORKSPACE_ID" \
    -d '{
          "limits": [
            {
              "type": "fast_itpmca",
              "value": 0
            }
          ]
        }'
```

## Workspaces › Members

### List Workspace Members

**GET** `/v1/organizations/workspaces/{workspace_id}/members`

List the members of a Workspace.

#### Path parameters

- `workspace_id: string`

  ID of the Workspace.

#### Query parameters

- `after_id: optional string`

  ID of the object to use as a cursor for pagination. When provided, returns the page of results immediately after this object.

- `before_id: optional string`

  ID of the object to use as a cursor for pagination. When provided, returns the page of results immediately before this object.

- `limit: optional number`

  Number of items to return per page.

  Defaults to `20`. Ranges from `1` to `1000`.

  default: 20, minimum: 1, maximum: 1000

#### Headers

- `"anthropic-version": optional string`

  The version of the Claude API you want to use.

  Read more about versioning and our version history [here](https://platform.claude.com/docs/en/api/versioning?sdk=http).

#### Returns

- `data: array of BetaWorkspaceMember`

  - `type: "workspace_member"`

    Object type.

    For Workspace Members, this is always `"workspace_member"`.

    default: workspace_member

  - `user_id: string`

    ID of the User.

  - `workspace_id: string`

    ID of the Workspace.

  - `workspace_role: BetaWorkspaceRole`

    Role of the Workspace Member.

    - `"workspace_admin"`

    - `"workspace_billing"`

    - `"workspace_developer"`

    - `"workspace_restricted_developer"`

    - `"workspace_user"`

- `first_id: string or null`

  First ID in the `data` list. Can be used as the `before_id` for the previous page.

- `has_more: boolean`

  Whether there are more results in the requested page direction.

- `last_id: string or null`

  Last ID in the `data` list. Can be used as the `after_id` for the next page.
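
To page forward, pass each response's `last_id` as the next request's `after_id` until `has_more` is `false`. A minimal sketch, assuming `jq` is installed and `WORKSPACE_ID` and `ANTHROPIC_API_KEY` are set; the function name `list_members` is hypothetical.

```bash
# Hypothetical helper (assumes jq): prints user_id and workspace_role,
# tab-separated, for every member of the Workspace.
list_members() {
  after=""
  while :; do
    # -G sends the -d values as query parameters; after_id is added only when set.
    body=$(curl -sSf -G "https://api.anthropic.com/v1/organizations/workspaces/$WORKSPACE_ID/members" \
        -H 'anthropic-version: 2026-10-21' \
        -H "Authorization: Bearer $ANTHROPIC_API_KEY" \
        -d limit=1000 \
        ${after:+--data-urlencode "after_id=$after"}) || return 1
    printf '%s\n' "$body" | jq -r '.data[] | [.user_id, .workspace_role] | @tsv'
    # The cursor is empty when has_more is false or last_id is null.
    after=$(printf '%s\n' "$body" | jq -r 'if .has_more then (.last_id // empty) else empty end')
    [ -n "$after" ] || break
  done
}
```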

#### Example

```bash
curl https://api.anthropic.com/v1/organizations/workspaces/$WORKSPACE_ID/members \
    -H 'anthropic-version: 2026-10-21' \
    -H "Authorization: Bearer $ANTHROPIC_API_KEY"
```

##### Response (200)

```json
{
  "data": [
    {
      "type": "workspace_member",
      "user_id": "user_01WxYzAbCdEfGhJkMnPqRsTu",
      "workspace_id": "wrkspc_01AbCdEfGhJkLmNpQrStUvWx",
      "workspace_role": "workspace_admin"
    }
  ],
  "first_id": "first_id",
  "has_more": true,
  "last_id": "last_id"
}
```

### Create Workspace Member

**POST** `/v1/organizations/workspaces/{workspace_id}/members`

Add a User to a Workspace with the given role.

#### Path parameters

- `workspace_id: string`

  ID of the Workspace.

#### Headers

- `"anthropic-version": optional string`

  The version of the Claude API you want to use.

  Read more about versioning and our version history [here](https://platform.claude.com/docs/en/api/versioning?sdk=http).

#### Body parameters

- `user_id: string`

  ID of the User.

- `workspace_role: BetaNoBillingWorkspaceRole`

  Role of the new Workspace Member. Cannot be `workspace_billing`.

  - `"workspace_admin"`

  - `"workspace_developer"`

  - `"workspace_restricted_developer"`

  - `"workspace_user"`
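
Since this endpoint accepts only four of the five roles, a client can reject other values before sending the request. A minimal sketch, assuming `WORKSPACE_ID` and `ANTHROPIC_API_KEY` are set; the function name `add_member` is hypothetical.

```bash
# Hypothetical helper: $1 is the user ID, $2 the role for the new member.
add_member() {
  user_id=$1 role=$2
  case "$role" in
    workspace_admin|workspace_developer|workspace_restricted_developer|workspace_user) ;;
    *)
      # Covers workspace_billing and any unknown value.
      echo "role not accepted when creating a member: $role" >&2
      return 1
      ;;
  esac
  curl -sS "https://api.anthropic.com/v1/organizations/workspaces/$WORKSPACE_ID/members" \
      -H 'Content-Type: application/json' \
      -H 'anthropic-version: 2026-10-21' \
      -H "Authorization: Bearer $ANTHROPIC_API_KEY" \
      -d "{\"user_id\":\"$user_id\",\"workspace_role\":\"$role\"}"
}
```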

#### Returns

- `BetaWorkspaceMember object`

  - `type: "workspace_member"`

    Object type.

    For Workspace Members, this is always `"workspace_member"`.

    default: workspace_member

  - `user_id: string`

    ID of the User.

  - `workspace_id: string`

    ID of the Workspace.

  - `workspace_role: BetaWorkspaceRole`

    Role of the Workspace Member.

    - `"workspace_admin"`

    - `"workspace_billing"`

    - `"workspace_developer"`

    - `"workspace_restricted_developer"`

    - `"workspace_user"`

#### Errors

Any method can also return the general [HTTP errors](https://platform.claude.com/docs/en/api/errors?sdk=http).

Each code below is the value of `error.details.error_code` in the response body.

- `workspace_member_limit_exceeded` (HTTP status 400)

  The workspace has reached the member limit that Anthropic set for it.

- `sandbox_egress_restricted` (HTTP status 403)

  The request came from a Claude sandbox with restricted network access, and such a sandbox is not allowed to make this request. Send it from outside the sandbox, or from a sandbox with unrestricted network access.
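
A client can branch on these codes by reading `error.details.error_code` from the response body. A minimal sketch, assuming `jq` is installed; the function name `explain_error` and its messages are hypothetical.

```bash
# Hypothetical helper (assumes jq): reads an error body on stdin and prints a hint.
explain_error() {
  # A missing code becomes "".
  code=$(jq -r '.error.details.error_code // empty')
  case "$code" in
    workspace_member_limit_exceeded) echo "member limit reached" ;;
    sandbox_egress_restricted) echo "resend from outside the restricted sandbox" ;;
    "") echo "no error_code in the response body" ;;
    *) echo "unhandled error_code: $code" ;;
  esac
}
```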

#### Example

```bash
curl https://api.anthropic.com/v1/organizations/workspaces/$WORKSPACE_ID/members \
    -H 'Content-Type: application/json' \
    -H 'anthropic-version: 2026-10-21' \
    -H "Authorization: Bearer $ANTHROPIC_API_KEY" \
    -d '{
          "user_id": "user_01WxYzAbCdEfGhJkMnPqRsTu",
          "workspace_role": "workspace_admin"
        }'
```

##### Response (200)

```json
{
  "type": "workspace_member",
  "user_id": "user_01WxYzAbCdEfGhJkMnPqRsTu",
  "workspace_id": "wrkspc_01AbCdEfGhJkLmNpQrStUvWx",
  "workspace_role": "workspace_admin"
}
```

### Get Workspace Member

**GET** `/v1/organizations/workspaces/{workspace_id}/members/{user_id}`

Get a User's membership in a Workspace.

#### Path parameters

- `workspace_id: string`

  ID of the Workspace.

- `user_id: string`

  ID of the User.

#### Headers

- `"anthropic-version": optional string`

  The version of the Claude API you want to use.

  Read more about versioning and our version history [here](https://platform.claude.com/docs/en/api/versioning?sdk=http).

#### Returns

- `BetaWorkspaceMember object`

  - `type: "workspace_member"`

    Object type.

    For Workspace Members, this is always `"workspace_member"`.

    default: workspace_member

  - `user_id: string`

    ID of the User.

  - `workspace_id: string`

    ID of the Workspace.

  - `workspace_role: BetaWorkspaceRole`

    Role of the Workspace Member.

    - `"workspace_admin"`

    - `"workspace_billing"`

    - `"workspace_developer"`

    - `"workspace_restricted_developer"`

    - `"workspace_user"`

#### Example

```bash
curl https://api.anthropic.com/v1/organizations/workspaces/$WORKSPACE_ID/members/$USER_ID \
    -H 'anthropic-version: 2026-10-21' \
    -H "Authorization: Bearer $ANTHROPIC_API_KEY"
```

##### Response (200)

```json
{
  "type": "workspace_member",
  "user_id": "user_01WxYzAbCdEfGhJkMnPqRsTu",
  "workspace_id": "wrkspc_01AbCdEfGhJkLmNpQrStUvWx",
  "workspace_role": "workspace_admin"
}
```

### Update Workspace Member

**POST** `/v1/organizations/workspaces/{workspace_id}/members/{user_id}`

Change a Workspace Member's role.

#### Path parameters

- `workspace_id: string`

  ID of the Workspace.

- `user_id: string`

  ID of the User.

#### Headers

- `"anthropic-version": optional string`

  The version of the Claude API you want to use.

  Read more about versioning and our version history [here](https://platform.claude.com/docs/en/api/versioning?sdk=http).

#### Body parameters

- `workspace_role: BetaWorkspaceRole`

  New workspace role for the User.

  - `"workspace_admin"`

  - `"workspace_billing"`

  - `"workspace_developer"`

  - `"workspace_restricted_developer"`

  - `"workspace_user"`

#### Returns

- `BetaWorkspaceMember object`

  - `type: "workspace_member"`

    Object type.

    For Workspace Members, this is always `"workspace_member"`.

    default: workspace_member

  - `user_id: string`

    ID of the User.

  - `workspace_id: string`

    ID of the Workspace.

  - `workspace_role: BetaWorkspaceRole`

    Role of the Workspace Member.

    - `"workspace_admin"`

    - `"workspace_billing"`

    - `"workspace_developer"`

    - `"workspace_restricted_developer"`

    - `"workspace_user"`

#### Errors

Any method can also return the general [HTTP errors](https://platform.claude.com/docs/en/api/errors?sdk=http).

Each code below is the value of `error.details.error_code` in the response body.

- `workspace_member_limit_exceeded` (HTTP status 400)

  The workspace has reached the member limit that Anthropic set for it.

- `sandbox_egress_restricted` (HTTP status 403)

  The request came from a Claude sandbox with restricted network access, and such a sandbox is not allowed to make this request. Send it from outside the sandbox, or from a sandbox with unrestricted network access.

#### Example

```bash
curl https://api.anthropic.com/v1/organizations/workspaces/$WORKSPACE_ID/members/$USER_ID \
    -H 'Content-Type: application/json' \
    -H 'anthropic-version: 2026-10-21' \
    -H "Authorization: Bearer $ANTHROPIC_API_KEY" \
    -d '{
          "workspace_role": "workspace_admin"
        }'
```

##### Response (200)

```json
{
  "type": "workspace_member",
  "user_id": "user_01WxYzAbCdEfGhJkMnPqRsTu",
  "workspace_id": "wrkspc_01AbCdEfGhJkLmNpQrStUvWx",
  "workspace_role": "workspace_admin"
}
```

### Delete Workspace Member

**DELETE** `/v1/organizations/workspaces/{workspace_id}/members/{user_id}`

Remove a User from a Workspace.

#### Path parameters

- `workspace_id: string`

  ID of the Workspace.

- `user_id: string`

  ID of the User.

#### Headers

- `"anthropic-version": optional string`

  The version of the Claude API you want to use.

  Read more about versioning and our version history [here](https://platform.claude.com/docs/en/api/versioning?sdk=http).

#### Returns

- `type: "workspace_member_deleted"`

  Deleted object type.

  For Workspace Members, this is always `"workspace_member_deleted"`.

  default: workspace_member_deleted

- `user_id: string`

  ID of the User.

- `workspace_id: string`

  ID of the Workspace.

#### Errors

Any method can also return the general [HTTP errors](https://platform.claude.com/docs/en/api/errors?sdk=http).

Each code below is the value of `error.details.error_code` in the response body.

- `sandbox_egress_restricted` (HTTP status 403)

  The request came from a Claude sandbox with restricted network access, and such sandboxes are not allowed to make this request. Send it from outside the sandbox, or from a sandbox with unrestricted network access.

#### Example

```bash
curl https://api.anthropic.com/v1/organizations/workspaces/$WORKSPACE_ID/members/$USER_ID \
    -X DELETE \
    -H 'anthropic-version: 2026-10-21' \
    -H "Authorization: Bearer $ANTHROPIC_API_KEY"
```

##### Response (200)

```json
{
  "type": "workspace_member_deleted",
  "user_id": "user_01WxYzAbCdEfGhJkMnPqRsTu",
  "workspace_id": "wrkspc_01AbCdEfGhJkLmNpQrStUvWx"
}
```
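
Each request removes one User from one Workspace, so removing a User from several Workspaces takes one call per Workspace. This is a minimal sketch that treats the `workspace_member_deleted` type as the success signal; the helper name `remove_member_from_workspaces` is hypothetical.

```bash
# Hypothetical helper. Usage: remove_member_from_workspaces USER_ID WORKSPACE_ID...
remove_member_from_workspaces() {
  local user_id=$1 workspace_id body failed=0
  shift
  for workspace_id in "$@"; do
    body=$(curl -sS -X DELETE \
      "https://api.anthropic.com/v1/organizations/workspaces/$workspace_id/members/$user_id" \
      -H 'anthropic-version: 2026-10-21' \
      -H "Authorization: Bearer $ANTHROPIC_API_KEY")
    case "$body" in
      *'"workspace_member_deleted"'*)
        echo "removed from $workspace_id" ;;
      *)
        # Report the failure and continue with the remaining Workspaces.
        echo "failed for $workspace_id: $body" >&2
        failed=1 ;;
    esac
  done
  return "$failed"
}
```

The function returns a nonzero status if any removal failed, so a calling script can detect partial success.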

## Workspaces › Service Accounts

### List Service Account Workspace Members

**GET** `/v1/organizations/workspaces/{workspace_id}/service_accounts`

**Requires an OAuth access token with the `org:admin` scope**, from `ant auth login --scope org:admin` or a workload identity federation rule; Admin API keys are not accepted. See [Manage WIF with the Admin API](https://platform.claude.com/docs/en/manage-claude/wif-admin-api?sdk=http).

List the service accounts that are members of a workspace.

Each entry includes the service account's `workspace_role`. To paginate,
set `limit` and pass each response's `next_page` cursor as the `page`
parameter of the next request. Archived workspaces return 400; use
`GET /service_accounts/{id}/workspaces` to audit memberships of an
archived workspace. The list omits the implicit default-workspace
membership and the memberships of archived service accounts.

#### Path parameters

- `workspace_id: string`

  ID of the workspace.

#### Query parameters

- `limit: optional number`

  Number of results per page.

  default: 20, minimum: 1, maximum: 100

- `page: optional string`

  Opaque cursor from a previous response's `next_page`.

#### Headers

- `"anthropic-version": optional string`

  The version of the Claude API you want to use.

  Read more about versioning and our version history [here](https://platform.claude.com/docs/en/api/versioning?sdk=http).

- `"anthropic-beta": optional array of AnthropicBeta`

  Optional header to specify the beta version(s) you want to use.

  - `string`

  - `"computer-use-2024-10-22"`

  - `"computer-use-2025-01-24"`

  - `"output-128k-2025-02-19"`

  - `"mcp-client-2025-04-04"`

  - `"mcp-client-2025-11-20"`

  - `"dev-full-thinking-2025-05-14"`

  - `"interleaved-thinking-2025-05-14"`

  - `"code-execution-2025-05-22"`

  - `"context-1m-2025-08-07"`

  - `"context-management-2025-06-27"`

  - `"model-context-window-exceeded-2025-08-26"`

  - `"fast-mode-2026-02-01"`

  - `"output-300k-2026-03-24"`

  - `"user-profiles-2026-03-24"`

  - `"user-profiles-2026-08-18"`

  - `"user-profiles-2026-09-04"`

  - `"advisor-tool-2026-03-01"`

  - `"managed-agents-2026-04-01"`

  - `"dreaming-2026-04-21"`

  - `"thinking-token-count-2026-05-13"`

  - `"server-side-fallback-2026-06-01"`

  - `"server-side-fallback-2026-07-01"`

  - `"fallback-credit-2026-06-01"`

  - `"fallback-credit-2026-07-01"`

  - `"agent-memory-2026-07-22"`

  - `"mid-conversation-tool-changes-2026-07-01"`

  - `"compact-2026-01-12"`

  - `"computer-use-2025-11-24"`

  - `"mcp-tunnels-2026-06-22"`

  - `"structured-outputs-2025-11-13"`

  - `"task-budgets-2026-03-13"`

  - `"thinking-display-updates-2026-08-18"`

  - `"mid-conversation-output-config-2026-07-01"`

  - `"thinking-binding-controls-2026-08-01"`

  - `"mid-conversation-system-clear-at-2026-08-21"`

  - `"compact-2026-09-04"`

  - `"inline-tools-2026-09-15"`

  - `"mcp-client-2026-09-15"`

  - `"ce-plugins-2026-09-01"`

  - `"spend-limit-reads-2026-09-26"`

  - `"telemetry-destinations-2026-08-11"`

  - `"webhooks-2026-10-07"`

  - `"admin-user-sign-out-2026-10-08"`

  - `"message-threads-2026-08-12"`

  - `"analytics-usage-cost-2026-08-24"`

  - `"experimental-claude-tag-2026-10-21"`

  - `"admin-ip-allowlist-2026-10-22"`

  - `"ce-claude-code-managed-settings-2026-10-06"`

  - `"ce-connectors-2026-09-16"`

  - `"ce-project-tags-2026-10-09"`

  - `"efs-2026-10-01"`

  - `"google-managed-data-controls-2026-09-01"`

  - `"mcp-client-2026-11-21"`

  - `"platform-efs-attestation-2026-11-05"`

  - `"resumption-2026-10-08"`

  - `"thinking-display-titles-2026-12-01"`

  - `"user-profiles-billing-2026-10-01"`

#### Returns

- `data: array of BetaServiceAccountWorkspaceMember`

  - `type: "service_account_workspace_member"`

    default: service_account_workspace_member

  - `created_by_actor_id: string or null`

    Tagged ID (`user_...`/`svac_...`) of the actor who created this membership.

  - `implicit: boolean or null`

    `true` when this is the implicit default-workspace membership, which every service account holds unless it has an explicit membership there. Implicit memberships have the role `workspace_user` and cannot be removed.

  - `service_account_id: string`

    Tagged service account ID (`svac_...`).

  - `workspace_id: string`

    Tagged workspace ID (`wrkspc_...`).

  - `workspace_role: BetaWorkspaceRole`

    Role of the service account in this workspace. Service accounts cannot hold the `workspace_billing` role.

    - `"workspace_admin"`

    - `"workspace_billing"`

    - `"workspace_developer"`

    - `"workspace_restricted_developer"`

    - `"workspace_user"`

- `next_page: string or null`

  Opaque cursor for the next page, or `null` if there are no more results.

#### Example

```bash
curl https://api.anthropic.com/v1/organizations/workspaces/$WORKSPACE_ID/service_accounts \
    -H 'anthropic-version: 2026-10-21' \
    -H "Authorization: Bearer $ANTHROPIC_API_KEY"
```

##### Response (200)

```json
{
  "data": [
    {
      "created_by_actor_id": "created_by_actor_id",
      "implicit": true,
      "service_account_id": "service_account_id",
      "type": "service_account_workspace_member",
      "workspace_id": "workspace_id",
      "workspace_role": "workspace_admin"
    }
  ],
  "next_page": "next_page"
}
```
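
Listing every member means following `next_page` until it is `null`. The loop below is a minimal sketch, assuming cursors and IDs contain no escaped quotes; the helper name `list_service_account_ids` and the variable `ANTHROPIC_OAUTH_TOKEN` (an `org:admin` OAuth access token) are hypothetical.

```bash
# Hypothetical helper. Usage: list_service_account_ids WORKSPACE_ID
# Assumption: ANTHROPIC_OAUTH_TOKEN holds an org:admin OAuth access token.
list_service_account_ids() {
  local workspace_id=$1 page="" body
  while :; do
    # -G sends the data as query parameters; "page" is omitted on the first request.
    body=$(curl -fsS -G \
      "https://api.anthropic.com/v1/organizations/workspaces/$workspace_id/service_accounts" \
      -H 'anthropic-version: 2026-10-21' \
      -H "Authorization: Bearer $ANTHROPIC_OAUTH_TOKEN" \
      --data-urlencode 'limit=100' \
      ${page:+--data-urlencode "page=$page"}) || return 1

    # Print one service account ID per line.
    printf '%s\n' "$body" | grep -o '"service_account_id" *: *"[^"]*"' | cut -d'"' -f4

    # A null cursor does not match the pattern, which leaves page empty.
    page=$(printf '%s' "$body" | tr -d '\n' |
      sed -n 's/.*"next_page" *: *"\([^"]*\)".*/\1/p')
    [ -n "$page" ] || break
  done
}
```

The cursor is opaque, so the sketch URL-encodes it and passes it back unchanged. Using the maximum `limit` of 100 keeps the number of requests low.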

### Create Service Account Workspace Member

**POST** `/v1/organizations/workspaces/{workspace_id}/service_accounts`

**Requires an OAuth access token with the `org:admin` scope**, from `ant auth login --scope org:admin` or a workload identity federation rule; Admin API keys are not accepted. See [Manage WIF with the Admin API](https://platform.claude.com/docs/en/manage-claude/wif-admin-api?sdk=http).

Add a service account to a workspace with the given `workspace_role`.

The role determines what the service account can do in the workspace and
which workspace-scoped permissions it can be granted when authenticating
through federation. Every service account is already an implicit
`workspace_user` member of the default workspace; adding it explicitly
assigns the role you choose instead. If the service account is already
an explicit member of the workspace, its `workspace_role` is replaced
with the value supplied here. Archived workspaces return 400. Requests
to add an archived service account are rejected.

#### Path parameters

- `workspace_id: string`

  ID of the workspace.

#### Headers

- `"anthropic-version": optional string`

  The version of the Claude API you want to use.

  Read more about versioning and our version history [here](https://platform.claude.com/docs/en/api/versioning?sdk=http).

- `"anthropic-beta": optional array of AnthropicBeta`

  Optional header to specify the beta version(s) you want to use.

  - `string`

  - `"computer-use-2024-10-22"`

  - `"computer-use-2025-01-24"`

  - `"output-128k-2025-02-19"`

  - `"mcp-client-2025-04-04"`

  - `"mcp-client-2025-11-20"`

  - `"dev-full-thinking-2025-05-14"`

  - `"interleaved-thinking-2025-05-14"`

  - `"code-execution-2025-05-22"`

  - `"context-1m-2025-08-07"`

  - `"context-management-2025-06-27"`

  - `"model-context-window-exceeded-2025-08-26"`

  - `"fast-mode-2026-02-01"`

  - `"output-300k-2026-03-24"`

  - `"user-profiles-2026-03-24"`

  - `"user-profiles-2026-08-18"`

  - `"user-profiles-2026-09-04"`

  - `"advisor-tool-2026-03-01"`

  - `"managed-agents-2026-04-01"`

  - `"dreaming-2026-04-21"`

  - `"thinking-token-count-2026-05-13"`

  - `"server-side-fallback-2026-06-01"`

  - `"server-side-fallback-2026-07-01"`

  - `"fallback-credit-2026-06-01"`

  - `"fallback-credit-2026-07-01"`

  - `"agent-memory-2026-07-22"`

  - `"mid-conversation-tool-changes-2026-07-01"`

  - `"compact-2026-01-12"`

  - `"computer-use-2025-11-24"`

  - `"mcp-tunnels-2026-06-22"`

  - `"structured-outputs-2025-11-13"`

  - `"task-budgets-2026-03-13"`

  - `"thinking-display-updates-2026-08-18"`

  - `"mid-conversation-output-config-2026-07-01"`

  - `"thinking-binding-controls-2026-08-01"`

  - `"mid-conversation-system-clear-at-2026-08-21"`

  - `"compact-2026-09-04"`

  - `"inline-tools-2026-09-15"`

  - `"mcp-client-2026-09-15"`

  - `"ce-plugins-2026-09-01"`

  - `"spend-limit-reads-2026-09-26"`

  - `"telemetry-destinations-2026-08-11"`

  - `"webhooks-2026-10-07"`

  - `"admin-user-sign-out-2026-10-08"`

  - `"message-threads-2026-08-12"`

  - `"analytics-usage-cost-2026-08-24"`

  - `"experimental-claude-tag-2026-10-21"`

  - `"admin-ip-allowlist-2026-10-22"`

  - `"ce-claude-code-managed-settings-2026-10-06"`

  - `"ce-connectors-2026-09-16"`

  - `"ce-project-tags-2026-10-09"`

  - `"efs-2026-10-01"`

  - `"google-managed-data-controls-2026-09-01"`

  - `"mcp-client-2026-11-21"`

  - `"platform-efs-attestation-2026-11-05"`

  - `"resumption-2026-10-08"`

  - `"thinking-display-titles-2026-12-01"`

  - `"user-profiles-billing-2026-10-01"`

#### Body parameters

- `service_account_id: string`

  Tagged ID (`svac_...`) of the service account to add.

- `workspace_role: BetaNoBillingWorkspaceRole`

  Role to assign to the service account in this workspace.

  - `"workspace_admin"`

  - `"workspace_developer"`

  - `"workspace_restricted_developer"`

  - `"workspace_user"`

#### Returns

- `BetaServiceAccountWorkspaceMember object`

  - `type: "service_account_workspace_member"`

    default: service_account_workspace_member

  - `created_by_actor_id: string or null`

    Tagged ID (`user_...`/`svac_...`) of the actor who created this membership.

  - `implicit: boolean or null`

    `true` when this is the implicit default-workspace membership, which every service account holds unless it has an explicit membership there. Implicit memberships have the role `workspace_user` and cannot be removed.

  - `service_account_id: string`

    Tagged service account ID (`svac_...`).

  - `workspace_id: string`

    Tagged workspace ID (`wrkspc_...`).

  - `workspace_role: BetaWorkspaceRole`

    Role of the service account in this workspace. Service accounts cannot hold the `workspace_billing` role.

    - `"workspace_admin"`

    - `"workspace_billing"`

    - `"workspace_developer"`

    - `"workspace_restricted_developer"`

    - `"workspace_user"`

#### Errors

Any method can also return the general [HTTP errors](https://platform.claude.com/docs/en/api/errors?sdk=http).

Each code below is the value of `error.details.error_code` in the response body.

- `sandbox_egress_restricted` (HTTP status 403)

  The request came from a Claude sandbox with restricted network access, and such sandboxes are not allowed to make this request. Send it from outside the sandbox, or from a sandbox with unrestricted network access.

#### Example

```bash
curl https://api.anthropic.com/v1/organizations/workspaces/$WORKSPACE_ID/service_accounts \
    -H 'Content-Type: application/json' \
    -H 'anthropic-version: 2026-10-21' \
    -H "Authorization: Bearer $ANTHROPIC_API_KEY" \
    -d '{
          "service_account_id": "svac_01SDCCSbTxrXDpWc1phhtcfK",
          "workspace_role": "workspace_admin"
        }'
```

##### Response (200)

```json
{
  "created_by_actor_id": "created_by_actor_id",
  "implicit": true,
  "service_account_id": "service_account_id",
  "type": "service_account_workspace_member",
  "workspace_id": "workspace_id",
  "workspace_role": "workspace_admin"
}
```
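
Because service accounts cannot hold `workspace_billing`, a script can check the role locally before sending the request. This is a minimal sketch, assuming IDs need no JSON escaping; the helper name `assign_service_account_role` and the variable `ANTHROPIC_OAUTH_TOKEN` (an `org:admin` OAuth access token) are hypothetical.

```bash
# Hypothetical helper. Usage: assign_service_account_role WORKSPACE_ID SERVICE_ACCOUNT_ID ROLE
# Assumption: ANTHROPIC_OAUTH_TOKEN holds an org:admin OAuth access token.
assign_service_account_role() {
  local workspace_id=$1 service_account_id=$2 role=$3
  # Accept only the four BetaNoBillingWorkspaceRole values.
  case "$role" in
    workspace_admin | workspace_developer | workspace_restricted_developer | workspace_user) ;;
    *)
      echo "unsupported role: $role" >&2
      return 2 ;;
  esac
  curl -fsS \
    "https://api.anthropic.com/v1/organizations/workspaces/$workspace_id/service_accounts" \
    -H 'Content-Type: application/json' \
    -H 'anthropic-version: 2026-10-21' \
    -H "Authorization: Bearer $ANTHROPIC_OAUTH_TOKEN" \
    -d "$(printf '{"service_account_id": "%s", "workspace_role": "%s"}' \
      "$service_account_id" "$role")"
}
```

Since the endpoint replaces the role of an existing explicit member, calling the helper again with a different role changes that member's role.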

### Get Service Account Workspace Member

**GET** `/v1/organizations/workspaces/{workspace_id}/service_accounts/{service_account_id}`

**Requires an OAuth access token with the `org:admin` scope**, from `ant auth login --scope org:admin` or a workload identity federation rule; Admin API keys are not accepted. See [Manage WIF with the Admin API](https://platform.claude.com/docs/en/manage-claude/wif-admin-api?sdk=http).

Retrieve a service account's membership in a workspace.

Returns the membership record, including the service account's
`workspace_role` in this workspace. For the default workspace, the
response is the explicit membership with its assigned role if one
exists, and the implicit membership (`implicit: true`) otherwise.
Archived workspaces return 400, and archived service accounts return
404.

#### Path parameters

- `workspace_id: string`

  ID of the workspace.

- `service_account_id: string`

  ID of the service account.

#### Headers

- `"anthropic-version": optional string`

  The version of the Claude API you want to use.

  Read more about versioning and our version history [here](https://platform.claude.com/docs/en/api/versioning?sdk=http).

- `"anthropic-beta": optional array of AnthropicBeta`

  Optional header to specify the beta version(s) you want to use.

  - `string`

  - `"computer-use-2024-10-22"`

  - `"computer-use-2025-01-24"`

  - `"output-128k-2025-02-19"`

  - `"mcp-client-2025-04-04"`

  - `"mcp-client-2025-11-20"`

  - `"dev-full-thinking-2025-05-14"`

  - `"interleaved-thinking-2025-05-14"`

  - `"code-execution-2025-05-22"`

  - `"context-1m-2025-08-07"`

  - `"context-management-2025-06-27"`

  - `"model-context-window-exceeded-2025-08-26"`

  - `"fast-mode-2026-02-01"`

  - `"output-300k-2026-03-24"`

  - `"user-profiles-2026-03-24"`

  - `"user-profiles-2026-08-18"`

  - `"user-profiles-2026-09-04"`

  - `"advisor-tool-2026-03-01"`

  - `"managed-agents-2026-04-01"`

  - `"dreaming-2026-04-21"`

  - `"thinking-token-count-2026-05-13"`

  - `"server-side-fallback-2026-06-01"`

  - `"server-side-fallback-2026-07-01"`

  - `"fallback-credit-2026-06-01"`

  - `"fallback-credit-2026-07-01"`

  - `"agent-memory-2026-07-22"`

  - `"mid-conversation-tool-changes-2026-07-01"`

  - `"compact-2026-01-12"`

  - `"computer-use-2025-11-24"`

  - `"mcp-tunnels-2026-06-22"`

  - `"structured-outputs-2025-11-13"`

  - `"task-budgets-2026-03-13"`

  - `"thinking-display-updates-2026-08-18"`

  - `"mid-conversation-output-config-2026-07-01"`

  - `"thinking-binding-controls-2026-08-01"`

  - `"mid-conversation-system-clear-at-2026-08-21"`

  - `"compact-2026-09-04"`

  - `"inline-tools-2026-09-15"`

  - `"mcp-client-2026-09-15"`

  - `"ce-plugins-2026-09-01"`

  - `"spend-limit-reads-2026-09-26"`

  - `"telemetry-destinations-2026-08-11"`

  - `"webhooks-2026-10-07"`

  - `"admin-user-sign-out-2026-10-08"`

  - `"message-threads-2026-08-12"`

  - `"analytics-usage-cost-2026-08-24"`

  - `"experimental-claude-tag-2026-10-21"`

  - `"admin-ip-allowlist-2026-10-22"`

  - `"ce-claude-code-managed-settings-2026-10-06"`

  - `"ce-connectors-2026-09-16"`

  - `"ce-project-tags-2026-10-09"`

  - `"efs-2026-10-01"`

  - `"google-managed-data-controls-2026-09-01"`

  - `"mcp-client-2026-11-21"`

  - `"platform-efs-attestation-2026-11-05"`

  - `"resumption-2026-10-08"`

  - `"thinking-display-titles-2026-12-01"`

  - `"user-profiles-billing-2026-10-01"`

#### Returns

- `BetaServiceAccountWorkspaceMember object`

  - `type: "service_account_workspace_member"`

    default: service_account_workspace_member

  - `created_by_actor_id: string or null`

    Tagged ID (`user_...`/`svac_...`) of the actor who created this membership.

  - `implicit: boolean or null`

    `true` when this is the implicit default-workspace membership, which every service account holds unless it has an explicit membership there. Implicit memberships have the role `workspace_user` and cannot be removed.

  - `service_account_id: string`

    Tagged service account ID (`svac_...`).

  - `workspace_id: string`

    Tagged workspace ID (`wrkspc_...`).

  - `workspace_role: BetaWorkspaceRole`

    Role of the service account in this workspace. Service accounts cannot hold the `workspace_billing` role.

    - `"workspace_admin"`

    - `"workspace_billing"`

    - `"workspace_developer"`

    - `"workspace_restricted_developer"`

    - `"workspace_user"`

#### Example

```bash
curl https://api.anthropic.com/v1/organizations/workspaces/$WORKSPACE_ID/service_accounts/$SERVICE_ACCOUNT_ID \
    -H 'anthropic-version: 2026-10-21' \
    -H "Authorization: Bearer $ANTHROPIC_API_KEY"
```

##### Response (200)

```json
{
  "created_by_actor_id": "created_by_actor_id",
  "implicit": true,
  "service_account_id": "service_account_id",
  "type": "service_account_workspace_member",
  "workspace_id": "workspace_id",
  "workspace_role": "workspace_admin"
}
```
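
The status code and the `implicit` field together describe the membership. The following is a minimal sketch of that mapping; the helper name `describe_membership` and the variable `ANTHROPIC_OAUTH_TOKEN` (an `org:admin` OAuth access token) are hypothetical. A 400 or 404 may have causes other than archiving, so the messages only name archiving as a possibility.

```bash
# Hypothetical helper. Usage: describe_membership WORKSPACE_ID SERVICE_ACCOUNT_ID
# Assumption: ANTHROPIC_OAUTH_TOKEN holds an org:admin OAuth access token.
describe_membership() {
  local response http_code
  # -w appends the HTTP status code on its own line after the body.
  response=$(curl -sS -w '\n%{http_code}' \
    "https://api.anthropic.com/v1/organizations/workspaces/$1/service_accounts/$2" \
    -H 'anthropic-version: 2026-10-21' \
    -H "Authorization: Bearer $ANTHROPIC_OAUTH_TOKEN") || return 1
  http_code=$(printf '%s\n' "$response" | tail -n 1)

  case "$http_code" in
    200)
      # Treat false and null alike: only true marks the implicit membership.
      if printf '%s\n' "$response" | grep -Eq '"implicit" *: *true'; then
        echo "implicit"
      else
        echo "explicit"
      fi ;;
    400) echo "bad request (the workspace may be archived)" ;;
    404) echo "not found (the service account may be archived)" ;;
    *)
      echo "unexpected status $http_code" >&2
      return 1 ;;
  esac
}
```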

### Update Service Account Workspace Member

**POST** `/v1/organizations/workspaces/{workspace_id}/service_accounts/{service_account_id}`

**Requires an OAuth access token with the `org:admin` scope**, from `ant auth login --scope org:admin` or a workload identity federation rule; Admin API keys are not accepted. See [Manage WIF with the Admin API](https://platform.claude.com/docs/en/manage-claude/wif-admin-api?sdk=http).

Change a service account's role in a workspace.

The new `workspace_role` replaces the current one. Only explicit
memberships can be updated; to set a role on the implicit
default-workspace membership, add the service account explicitly with
`POST /v1/organizations/workspaces/{workspace_id}/service_accounts`.
Archived workspaces return 400. Requests to update an archived service
account are rejected.

#### Path parameters

- `workspace_id: string`

  ID of the workspace.

- `service_account_id: string`

  ID of the service account.

#### Headers

- `"anthropic-version": optional string`

  The version of the Claude API you want to use.

  Read more about versioning and our version history [here](https://platform.claude.com/docs/en/api/versioning?sdk=http).

- `"anthropic-beta": optional array of AnthropicBeta`

  Optional header to specify the beta version(s) you want to use.

  - `string`

  - `"computer-use-2024-10-22"`

  - `"computer-use-2025-01-24"`

  - `"output-128k-2025-02-19"`

  - `"mcp-client-2025-04-04"`

  - `"mcp-client-2025-11-20"`

  - `"dev-full-thinking-2025-05-14"`

  - `"interleaved-thinking-2025-05-14"`

  - `"code-execution-2025-05-22"`

  - `"context-1m-2025-08-07"`

  - `"context-management-2025-06-27"`

  - `"model-context-window-exceeded-2025-08-26"`

  - `"fast-mode-2026-02-01"`

  - `"output-300k-2026-03-24"`

  - `"user-profiles-2026-03-24"`

  - `"user-profiles-2026-08-18"`

  - `"user-profiles-2026-09-04"`

  - `"advisor-tool-2026-03-01"`

  - `"managed-agents-2026-04-01"`

  - `"dreaming-2026-04-21"`

  - `"thinking-token-count-2026-05-13"`

  - `"server-side-fallback-2026-06-01"`

  - `"server-side-fallback-2026-07-01"`

  - `"fallback-credit-2026-06-01"`

  - `"fallback-credit-2026-07-01"`

  - `"agent-memory-2026-07-22"`

  - `"mid-conversation-tool-changes-2026-07-01"`

  - `"compact-2026-01-12"`

  - `"computer-use-2025-11-24"`

  - `"mcp-tunnels-2026-06-22"`

  - `"structured-outputs-2025-11-13"`

  - `"task-budgets-2026-03-13"`

  - `"thinking-display-updates-2026-08-18"`

  - `"mid-conversation-output-config-2026-07-01"`

  - `"thinking-binding-controls-2026-08-01"`

  - `"mid-conversation-system-clear-at-2026-08-21"`

  - `"compact-2026-09-04"`

  - `"inline-tools-2026-09-15"`

  - `"mcp-client-2026-09-15"`

  - `"ce-plugins-2026-09-01"`

  - `"spend-limit-reads-2026-09-26"`

  - `"telemetry-destinations-2026-08-11"`

  - `"webhooks-2026-10-07"`

  - `"admin-user-sign-out-2026-10-08"`

  - `"message-threads-2026-08-12"`

  - `"analytics-usage-cost-2026-08-24"`

  - `"experimental-claude-tag-2026-10-21"`

  - `"admin-ip-allowlist-2026-10-22"`

  - `"ce-claude-code-managed-settings-2026-10-06"`

  - `"ce-connectors-2026-09-16"`

  - `"ce-project-tags-2026-10-09"`

  - `"efs-2026-10-01"`

  - `"google-managed-data-controls-2026-09-01"`

  - `"mcp-client-2026-11-21"`

  - `"platform-efs-attestation-2026-11-05"`

  - `"resumption-2026-10-08"`

  - `"thinking-display-titles-2026-12-01"`

  - `"user-profiles-billing-2026-10-01"`

#### Body parameters

- `workspace_role: BetaNoBillingWorkspaceRole`

  New role for the service account in this workspace.

  - `"workspace_admin"`

  - `"workspace_developer"`

  - `"workspace_restricted_developer"`

  - `"workspace_user"`

#### Returns

- `BetaServiceAccountWorkspaceMember object`

  - `type: "service_account_workspace_member"`

    default: service_account_workspace_member

  - `created_by_actor_id: string or null`

    Tagged ID (`user_...`/`svac_...`) of the actor who created this membership.

  - `implicit: boolean or null`

    `true` when this is the implicit default-workspace membership, which every service account holds unless it has an explicit membership there. Implicit memberships have the role `workspace_user` and cannot be removed.

  - `service_account_id: string`

    Tagged service account ID (`svac_...`).

  - `workspace_id: string`

    Tagged workspace ID (`wrkspc_...`).

  - `workspace_role: BetaWorkspaceRole`

    Role of the service account in this workspace. Service accounts cannot hold the `workspace_billing` role.

    - `"workspace_admin"`

    - `"workspace_billing"`

    - `"workspace_developer"`

    - `"workspace_restricted_developer"`

    - `"workspace_user"`

#### Errors

Any method can also return the general [HTTP errors](https://platform.claude.com/docs/en/api/errors?sdk=http).

Each code below is the value of `error.details.error_code` in the response body.

- `sandbox_egress_restricted` (HTTP status 403)

  The request came from a Claude sandbox with restricted network access, and such sandboxes are not allowed to make this request. Send it from outside the sandbox, or from a sandbox with unrestricted network access.

#### Example

```bash
curl https://api.anthropic.com/v1/organizations/workspaces/$WORKSPACE_ID/service_accounts/$SERVICE_ACCOUNT_ID \
    -H 'Content-Type: application/json' \
    -H 'anthropic-version: 2026-10-21' \
    -H "Authorization: Bearer $ANTHROPIC_API_KEY" \
    -d '{
          "workspace_role": "workspace_admin"
        }'
```

##### Response (200)

```json
{
  "created_by_actor_id": "created_by_actor_id",
  "implicit": true,
  "service_account_id": "service_account_id",
  "type": "service_account_workspace_member",
  "workspace_id": "workspace_id",
  "workspace_role": "workspace_admin"
}
```
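
Only explicit memberships can be updated, so a script that changes roles may need to pick the endpoint first. This is a minimal sketch, assuming the membership already exists and IDs need no JSON escaping; the helper name `set_service_account_role` and the variable `ANTHROPIC_OAUTH_TOKEN` (an `org:admin` OAuth access token) are hypothetical.

```bash
# Hypothetical helper. Usage: set_service_account_role WORKSPACE_ID SERVICE_ACCOUNT_ID ROLE
# Assumption: ANTHROPIC_OAUTH_TOKEN holds an org:admin OAuth access token.
set_service_account_role() {
  local base="https://api.anthropic.com/v1/organizations/workspaces/$1/service_accounts"
  local service_account_id=$2 role=$3 current url payload

  # Read the current membership; stop if the lookup fails.
  current=$(curl -fsS "$base/$service_account_id" \
    -H 'anthropic-version: 2026-10-21' \
    -H "Authorization: Bearer $ANTHROPIC_OAUTH_TOKEN") || return 1

  if printf '%s\n' "$current" | grep -Eq '"implicit" *: *true'; then
    # Implicit membership: add the service account explicitly with the role.
    url=$base
    payload=$(printf '{"service_account_id": "%s", "workspace_role": "%s"}' \
      "$service_account_id" "$role")
  else
    # Explicit membership: update the role in place.
    url=$base/$service_account_id
    payload=$(printf '{"workspace_role": "%s"}' "$role")
  fi

  curl -fsS "$url" \
    -H 'Content-Type: application/json' \
    -H 'anthropic-version: 2026-10-21' \
    -H "Authorization: Bearer $ANTHROPIC_OAUTH_TOKEN" \
    -d "$payload"
}
```

The create endpoint also replaces the role of an explicit member, so it could cover both branches on its own. The lookup is useful when the script should not add a service account to a workspace it does not already belong to.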

### Delete Service Account Workspace Member

**DELETE** `/v1/organizations/workspaces/{workspace_id}/service_accounts/{service_account_id}`

**Requires an OAuth access token with the `org:admin` scope**, from `ant auth login --scope org:admin` or a workload identity federation rule; Admin API keys are not accepted. See [Manage WIF with the Admin API](https://platform.claude.com/docs/en/manage-claude/wif-admin-api?sdk=http).

Remove a service account from a workspace.

Removal is idempotent: the request returns 200 even if the membership was
already removed. Deleting the implicit default-workspace membership
returns 200 but has no effect, and the membership persists. Deleting an
explicit default-workspace membership reverts the service account to the
implicit `workspace_user` membership. Archived workspaces return 400.

#### Path parameters

- `workspace_id: string`

  ID of the workspace.

- `service_account_id: string`

  ID of the service account.

#### Headers

- `"anthropic-version": optional string`

  The version of the Claude API you want to use.

  Read more about versioning and our version history [here](https://platform.claude.com/docs/en/api/versioning?sdk=http).

- `"anthropic-beta": optional array of AnthropicBeta`

  Optional header to specify the beta version(s) you want to use.

  - `string`

  - `"computer-use-2024-10-22"`

  - `"computer-use-2025-01-24"`

  - `"output-128k-2025-02-19"`

  - `"mcp-client-2025-04-04"`

  - `"mcp-client-2025-11-20"`

  - `"dev-full-thinking-2025-05-14"`

  - `"interleaved-thinking-2025-05-14"`

  - `"code-execution-2025-05-22"`

  - `"context-1m-2025-08-07"`

  - `"context-management-2025-06-27"`

  - `"model-context-window-exceeded-2025-08-26"`

  - `"fast-mode-2026-02-01"`

  - `"output-300k-2026-03-24"`

  - `"user-profiles-2026-03-24"`

  - `"user-profiles-2026-08-18"`

  - `"user-profiles-2026-09-04"`

  - `"advisor-tool-2026-03-01"`

  - `"managed-agents-2026-04-01"`

  - `"dreaming-2026-04-21"`

  - `"thinking-token-count-2026-05-13"`

  - `"server-side-fallback-2026-06-01"`

  - `"server-side-fallback-2026-07-01"`

  - `"fallback-credit-2026-06-01"`

  - `"fallback-credit-2026-07-01"`

  - `"agent-memory-2026-07-22"`

  - `"mid-conversation-tool-changes-2026-07-01"`

  - `"compact-2026-01-12"`

  - `"computer-use-2025-11-24"`

  - `"mcp-tunnels-2026-06-22"`

  - `"structured-outputs-2025-11-13"`

  - `"task-budgets-2026-03-13"`

  - `"thinking-display-updates-2026-08-18"`

  - `"mid-conversation-output-config-2026-07-01"`

  - `"thinking-binding-controls-2026-08-01"`

  - `"mid-conversation-system-clear-at-2026-08-21"`

  - `"compact-2026-09-04"`

  - `"inline-tools-2026-09-15"`

  - `"mcp-client-2026-09-15"`

  - `"ce-plugins-2026-09-01"`

  - `"spend-limit-reads-2026-09-26"`

  - `"telemetry-destinations-2026-08-11"`

  - `"webhooks-2026-10-07"`

  - `"admin-user-sign-out-2026-10-08"`

  - `"message-threads-2026-08-12"`

  - `"analytics-usage-cost-2026-08-24"`

  - `"experimental-claude-tag-2026-10-21"`

  - `"admin-ip-allowlist-2026-10-22"`

  - `"ce-claude-code-managed-settings-2026-10-06"`

  - `"ce-connectors-2026-09-16"`

  - `"ce-project-tags-2026-10-09"`

  - `"efs-2026-10-01"`

  - `"google-managed-data-controls-2026-09-01"`

  - `"mcp-client-2026-11-21"`

  - `"platform-efs-attestation-2026-11-05"`

  - `"resumption-2026-10-08"`

  - `"thinking-display-titles-2026-12-01"`

  - `"user-profiles-billing-2026-10-01"`

#### Returns

- `type: "service_account_workspace_member_deleted"`

  default: service_account_workspace_member_deleted

- `service_account_id: string`

  Tagged service account ID (`svac_...`) named in the delete request. Removal is idempotent; see the endpoint description for the implicit-membership no-op.

- `workspace_id: string`

  Tagged workspace ID (`wrkspc_...`) named in the delete request.

#### Errors

Any method can also return the general [HTTP errors](https://platform.claude.com/docs/en/api/errors?sdk=http).

Each code below is the value of `error.details.error_code` in the response body.

- `sandbox_egress_restricted` (HTTP status 403)

  The request came from a Claude sandbox with restricted network access, and such sandboxes are not allowed to make this request. Send it from outside the sandbox, or from a sandbox with unrestricted network access.

#### Example

```bash
curl https://api.anthropic.com/v1/organizations/workspaces/$WORKSPACE_ID/service_accounts/$SERVICE_ACCOUNT_ID \
    -X DELETE \
    -H 'anthropic-version: 2026-10-21' \
    -H "Authorization: Bearer $ANTHROPIC_API_KEY"
```

##### Response (200)

```json
{
  "service_account_id": "service_account_id",
  "type": "service_account_workspace_member_deleted",
  "workspace_id": "workspace_id"
}
```
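
A 200 response does not prove that the service account lost access, because the implicit default-workspace membership survives deletion. This minimal sketch reads the membership back after the delete to check for that case; the helper name `remove_service_account` and the variable `ANTHROPIC_OAUTH_TOKEN` (an `org:admin` OAuth access token) are hypothetical.

```bash
# Hypothetical helper. Usage: remove_service_account WORKSPACE_ID SERVICE_ACCOUNT_ID
# Assumption: ANTHROPIC_OAUTH_TOKEN holds an org:admin OAuth access token.
remove_service_account() {
  local url="https://api.anthropic.com/v1/organizations/workspaces/$1/service_accounts/$2"
  local after

  # The delete is idempotent, so it is safe to retry; discard the response body.
  curl -fsS -o /dev/null -X DELETE "$url" \
    -H 'anthropic-version: 2026-10-21' \
    -H "Authorization: Bearer $ANTHROPIC_OAUTH_TOKEN" || return 1

  # Read the membership back without -f so an HTTP error body is still captured.
  after=$(curl -sS "$url" \
    -H 'anthropic-version: 2026-10-21' \
    -H "Authorization: Bearer $ANTHROPIC_OAUTH_TOKEN") || return 1

  if printf '%s\n' "$after" | grep -Eq '"implicit" *: *true'; then
    echo "implicit workspace_user membership remains"
  else
    echo "no implicit membership reported"
  fi
}
```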