---
title: Workspaces
url: https://platform.claude.com/docs/en/api/beta/organization/telemetry_destinations/workspaces
---

# Workspaces

## List Telemetry Destination Workspaces

**GET** `/v1/organizations/telemetry_destinations/{destination_id}/workspaces`

List the workspaces on a destination's workspace list, newest entry first.

A destination whose `workspaces.type` is `all` doesn't have a list, so its page is empty. The list includes archived workspaces.

See the [OpenTelemetry export guide](https://platform.claude.com/docs/en/manage-claude/opentelemetry/api?sdk=http#choose-workspaces-for-a-destination) to learn more about choosing workspaces for a destination.

### Path parameters

- `destination_id: string`

  ID of the destination (`tdst_...`).

### Query parameters

- `limit: optional number`

  Number of entries to return per page, between 1 and 1,000. Defaults to 20.

  format: int32

- `page: optional string`

  Opaque cursor from a previous response's `next_page`. Leave it out to get the first page.
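
The `limit` and `page` parameters combine with the response's `next_page` field into a pagination loop. A minimal sketch follows. The helper names `json_strings` and `list_workspace_ids` are hypothetical, and the `grep`-based parsing assumes that IDs and cursors contain no escaped quotes.

```bash
# Hypothetical helper: print every string value of the JSON key $1 found on stdin.
# Assumption: the values contain no escaped quotes. A null value prints nothing.
json_strings() {
  grep -o "\"$1\": *\"[^\"]*\"" | cut -d'"' -f4 || true
}

# Hypothetical helper: print every workspace ID on the list of destination $1.
list_workspace_ids() {
  local url page body
  url="https://api.anthropic.com/v1/organizations/telemetry_destinations/$1/workspaces"
  page=""
  while :; do
    # --get sends the --data-urlencode values as the query string.
    # The page parameter is left out on the first request.
    body=$(curl --silent --show-error --fail --get "$url" \
        --data-urlencode "limit=100" \
        ${page:+--data-urlencode "page=$page"} \
        -H 'anthropic-version: 2026-10-21' \
        -H "Authorization: Bearer $ANTHROPIC_API_KEY") || return 1
    printf '%s\n' "$body" | json_strings workspace_id
    # next_page is null on the last page, which leaves $page empty.
    page=$(printf '%s\n' "$body" | json_strings next_page)
    [ -n "$page" ] || break
  done
}
```

Call it as `list_workspace_ids "$DESTINATION_ID"`. The cursor is URL-encoded because it is opaque and may contain reserved characters. A real JSON parser such as `jq` is sturdier than `grep` for production scripts.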

### Headers

- `"anthropic-version": optional string`

  The version of the Claude API you want to use.

  Read more in the [versioning guide and version history](https://platform.claude.com/docs/en/api/versioning?sdk=http).

- `"anthropic-beta": optional array of AnthropicBeta`

  The beta version or versions you want to use.

  - `string`

  - `"computer-use-2024-10-22"`

  - `"computer-use-2025-01-24"`

  - `"output-128k-2025-02-19"`

  - `"mcp-client-2025-04-04"`

  - `"mcp-client-2025-11-20"`

  - `"dev-full-thinking-2025-05-14"`

  - `"interleaved-thinking-2025-05-14"`

  - `"code-execution-2025-05-22"`

  - `"context-1m-2025-08-07"`

  - `"context-management-2025-06-27"`

  - `"model-context-window-exceeded-2025-08-26"`

  - `"fast-mode-2026-02-01"`

  - `"output-300k-2026-03-24"`

  - `"user-profiles-2026-03-24"`

  - `"user-profiles-2026-08-18"`

  - `"user-profiles-2026-09-04"`

  - `"advisor-tool-2026-03-01"`

  - `"managed-agents-2026-04-01"`

  - `"dreaming-2026-04-21"`

  - `"thinking-token-count-2026-05-13"`

  - `"server-side-fallback-2026-06-01"`

  - `"server-side-fallback-2026-07-01"`

  - `"fallback-credit-2026-06-01"`

  - `"fallback-credit-2026-07-01"`

  - `"agent-memory-2026-07-22"`

  - `"mid-conversation-tool-changes-2026-07-01"`

  - `"compact-2026-01-12"`

  - `"computer-use-2025-11-24"`

  - `"mcp-tunnels-2026-06-22"`

  - `"structured-outputs-2025-11-13"`

  - `"task-budgets-2026-03-13"`

  - `"thinking-display-updates-2026-08-18"`

  - `"mid-conversation-output-config-2026-07-01"`

  - `"thinking-binding-controls-2026-08-01"`

  - `"mid-conversation-system-clear-at-2026-08-21"`

  - `"compact-2026-09-04"`

  - `"inline-tools-2026-09-15"`

  - `"mcp-client-2026-09-15"`

  - `"ce-plugins-2026-09-01"`

  - `"spend-limit-reads-2026-09-26"`

  - `"telemetry-destinations-2026-08-11"`

  - `"webhooks-2026-10-07"`

  - `"admin-user-sign-out-2026-10-08"`

  - `"message-threads-2026-08-12"`

  - `"analytics-usage-cost-2026-08-24"`

  - `"experimental-claude-tag-2026-10-21"`

  - `"admin-ip-allowlist-2026-10-22"`

  - `"ce-claude-code-managed-settings-2026-10-06"`

  - `"ce-connectors-2026-09-16"`

  - `"ce-project-tags-2026-10-09"`

  - `"efs-2026-10-01"`

  - `"google-managed-data-controls-2026-09-01"`

  - `"mcp-client-2026-11-21"`

  - `"platform-efs-attestation-2026-11-05"`

  - `"resumption-2026-10-08"`

  - `"thinking-display-titles-2026-12-01"`

  - `"user-profiles-billing-2026-10-01"`
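
The `anthropic-beta` header is typed as an array, so one request can carry several values. The sketch below assumes they can be joined with commas into a single header, and the helper name `list_with_betas` is hypothetical. This page marks the header as optional and doesn't say which values, if any, these endpoints use.

```bash
# Hypothetical helper: list workspaces for destination $1, sending the
# remaining arguments as beta values.
# Assumption: several betas are sent as one comma-separated header value.
list_with_betas() {
  local destination_id betas
  destination_id=$1
  shift
  # Setting IFS inside the subshell joins the arguments with commas.
  betas=$(IFS=,; printf '%s' "$*")
  curl --silent --show-error \
      "https://api.anthropic.com/v1/organizations/telemetry_destinations/$destination_id/workspaces" \
      -H 'anthropic-version: 2026-10-21' \
      -H "anthropic-beta: $betas" \
      -H "Authorization: Bearer $ANTHROPIC_API_KEY"
}
```

For example, `list_with_betas "$DESTINATION_ID" telemetry-destinations-2026-08-11` sends a single beta value.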

### Returns

- `data: array of BetaTelemetryDestinationWorkspace`

  Entries on this page, newest first.

  - `type: "telemetry_destination_workspace"`

  - `created_at: string`

    Time the workspace was added to the list.

    format: date-time

  - `telemetry_destination_id: string`

    ID of the telemetry destination (`tdst_...`).

  - `workspace_id: string`

    ID of the workspace (`wrkspc_...`).

- `next_page: string or null`

  Cursor to pass as `page` to get the next page. `null` on the last page.

### Example

```bash
curl https://api.anthropic.com/v1/organizations/telemetry_destinations/$DESTINATION_ID/workspaces \
    -H 'anthropic-version: 2026-10-21' \
    -H "Authorization: Bearer $ANTHROPIC_API_KEY"
```

#### Response (200)

```json
{
  "data": [
    {
      "created_at": "2019-12-27T18:11:19.117Z",
      "telemetry_destination_id": "telemetry_destination_id",
      "type": "telemetry_destination_workspace",
      "workspace_id": "workspace_id"
    }
  ],
  "next_page": "next_page"
}
```

### Example (Claude Platform on AWS)

```bash
curl https://aws-external-anthropic.$AWS_REGION.api.aws/v1/organizations/telemetry_destinations/$DESTINATION_ID/workspaces \
    -H 'anthropic-version: 2026-10-21' \
    --aws-sigv4 "aws:amz:$AWS_REGION:aws-external-anthropic" \
    --user "$AWS_ACCESS_KEY_ID:$AWS_SECRET_ACCESS_KEY" \
    -H "x-amz-security-token: $AWS_SESSION_TOKEN" \
    -H "anthropic-workspace-id: $ANTHROPIC_AWS_WORKSPACE_ID"
```

### Example (Google Cloud, Anthropic managed)

```bash
curl https://claude.googleapis.com/v1/projects/$ANTHROPIC_GOOGLE_CLOUD_PROJECT/locations/global/claudeOrganization/invoke/v1/organizations/telemetry_destinations/$DESTINATION_ID/workspaces \
    -H 'anthropic-version: 2026-10-21' \
    -H "Authorization: Bearer $(gcloud auth application-default print-access-token)"
```

## Add a Telemetry Destination Workspace

**POST** `/v1/organizations/telemetry_destinations/{destination_id}/workspaces/{workspace_id}`

Add one workspace to a destination's workspace list.

Under `include`, the workspace's spans start going to the destination. Under `exclude`, they stop going to it. A list holds at most 1,000 workspaces.

Adding a workspace that is already on the list changes nothing and returns the existing entry. An archived workspace that isn't on the list yet can't be added. A destination whose `workspaces.type` is `all` doesn't have a list, so the API returns 400. To change which workspaces such a destination covers, update the destination's `workspaces` field instead.
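
Because a repeated add changes nothing, a script can send the request without first checking the list. A minimal sketch follows, using the hypothetical helper name `add_workspace`. It assumes that a repeated add also returns 200, and it treats any status this page doesn't document as a failure.

```bash
# Hypothetical helper: add workspace $2 to the list of destination $1.
add_workspace() {
  local code
  # Discard the body and capture only the HTTP status code.
  code=$(curl --silent --show-error --output /dev/null --write-out '%{http_code}' \
      "https://api.anthropic.com/v1/organizations/telemetry_destinations/$1/workspaces/$2" \
      -X POST \
      -H 'Content-Length: 0' \
      -H 'anthropic-version: 2026-10-21' \
      -H "Authorization: Bearer $ANTHROPIC_API_KEY") || return 1
  case "$code" in
    # Assumption: 200 covers both a new entry and an existing one.
    200) echo "on list: $2" ;;
    400) echo "rejected: $1 may have workspaces.type set to all" >&2; return 1 ;;
    *) echo "unexpected status $code" >&2; return 1 ;;
  esac
}
```

Running `add_workspace "$DESTINATION_ID" "$WORKSPACE_ID"` twice should leave a single entry on the list.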

See the [OpenTelemetry export guide](https://platform.claude.com/docs/en/manage-claude/opentelemetry/api?sdk=http#choose-workspaces-for-a-destination) to learn more about choosing workspaces for a destination.

### Path parameters

- `destination_id: string`

  ID of the destination (`tdst_...`).

- `workspace_id: string`

  ID of the workspace to add (`wrkspc_...`).

### Headers

- `"anthropic-version": optional string`

  The version of the Claude API you want to use.

  Read more in the [versioning guide and version history](https://platform.claude.com/docs/en/api/versioning?sdk=http).

- `"anthropic-beta": optional array of AnthropicBeta`

  The beta version or versions you want to use.

  - `string`

  - `"computer-use-2024-10-22"`

  - `"computer-use-2025-01-24"`

  - `"output-128k-2025-02-19"`

  - `"mcp-client-2025-04-04"`

  - `"mcp-client-2025-11-20"`

  - `"dev-full-thinking-2025-05-14"`

  - `"interleaved-thinking-2025-05-14"`

  - `"code-execution-2025-05-22"`

  - `"context-1m-2025-08-07"`

  - `"context-management-2025-06-27"`

  - `"model-context-window-exceeded-2025-08-26"`

  - `"fast-mode-2026-02-01"`

  - `"output-300k-2026-03-24"`

  - `"user-profiles-2026-03-24"`

  - `"user-profiles-2026-08-18"`

  - `"user-profiles-2026-09-04"`

  - `"advisor-tool-2026-03-01"`

  - `"managed-agents-2026-04-01"`

  - `"dreaming-2026-04-21"`

  - `"thinking-token-count-2026-05-13"`

  - `"server-side-fallback-2026-06-01"`

  - `"server-side-fallback-2026-07-01"`

  - `"fallback-credit-2026-06-01"`

  - `"fallback-credit-2026-07-01"`

  - `"agent-memory-2026-07-22"`

  - `"mid-conversation-tool-changes-2026-07-01"`

  - `"compact-2026-01-12"`

  - `"computer-use-2025-11-24"`

  - `"mcp-tunnels-2026-06-22"`

  - `"structured-outputs-2025-11-13"`

  - `"task-budgets-2026-03-13"`

  - `"thinking-display-updates-2026-08-18"`

  - `"mid-conversation-output-config-2026-07-01"`

  - `"thinking-binding-controls-2026-08-01"`

  - `"mid-conversation-system-clear-at-2026-08-21"`

  - `"compact-2026-09-04"`

  - `"inline-tools-2026-09-15"`

  - `"mcp-client-2026-09-15"`

  - `"ce-plugins-2026-09-01"`

  - `"spend-limit-reads-2026-09-26"`

  - `"telemetry-destinations-2026-08-11"`

  - `"webhooks-2026-10-07"`

  - `"admin-user-sign-out-2026-10-08"`

  - `"message-threads-2026-08-12"`

  - `"analytics-usage-cost-2026-08-24"`

  - `"experimental-claude-tag-2026-10-21"`

  - `"admin-ip-allowlist-2026-10-22"`

  - `"ce-claude-code-managed-settings-2026-10-06"`

  - `"ce-connectors-2026-09-16"`

  - `"ce-project-tags-2026-10-09"`

  - `"efs-2026-10-01"`

  - `"google-managed-data-controls-2026-09-01"`

  - `"mcp-client-2026-11-21"`

  - `"platform-efs-attestation-2026-11-05"`

  - `"resumption-2026-10-08"`

  - `"thinking-display-titles-2026-12-01"`

  - `"user-profiles-billing-2026-10-01"`

### Returns

- `BetaTelemetryDestinationWorkspace object`

  A workspace on a telemetry destination's workspace list.

  Under `include`, the destination covers the workspace. Under `exclude`, the destination skips it and covers only the workspaces that aren't on the list. The entry doesn't have an `id`; its `telemetry_destination_id` and `workspace_id` together identify it.

  - `type: "telemetry_destination_workspace"`

  - `created_at: string`

    Time the workspace was added to the list.

    format: date-time

  - `telemetry_destination_id: string`

    ID of the telemetry destination (`tdst_...`).

  - `workspace_id: string`

    ID of the workspace (`wrkspc_...`).

### Example

```bash
curl https://api.anthropic.com/v1/organizations/telemetry_destinations/$DESTINATION_ID/workspaces/$WORKSPACE_ID \
    -X POST \
    -H 'Content-Length: 0' \
    -H 'anthropic-version: 2026-10-21' \
    -H "Authorization: Bearer $ANTHROPIC_API_KEY"
```

#### Response (200)

```json
{
  "created_at": "2019-12-27T18:11:19.117Z",
  "telemetry_destination_id": "telemetry_destination_id",
  "type": "telemetry_destination_workspace",
  "workspace_id": "workspace_id"
}
```

### Example (Claude Platform on AWS)

```bash
curl https://aws-external-anthropic.$AWS_REGION.api.aws/v1/organizations/telemetry_destinations/$DESTINATION_ID/workspaces/$WORKSPACE_ID \
    -X POST \
    -H 'anthropic-version: 2026-10-21' \
    --aws-sigv4 "aws:amz:$AWS_REGION:aws-external-anthropic" \
    --user "$AWS_ACCESS_KEY_ID:$AWS_SECRET_ACCESS_KEY" \
    -H "x-amz-security-token: $AWS_SESSION_TOKEN" \
    -H "anthropic-workspace-id: $ANTHROPIC_AWS_WORKSPACE_ID"
```

### Example (Google Cloud, Anthropic managed)

```bash
curl https://claude.googleapis.com/v1/projects/$ANTHROPIC_GOOGLE_CLOUD_PROJECT/locations/global/claudeOrganization/invoke/v1/organizations/telemetry_destinations/$DESTINATION_ID/workspaces/$WORKSPACE_ID \
    -X POST \
    -H 'Content-Length: 0' \
    -H 'anthropic-version: 2026-10-21' \
    -H "Authorization: Bearer $(gcloud auth application-default print-access-token)"
```

## Remove a Telemetry Destination Workspace

**DELETE** `/v1/organizations/telemetry_destinations/{destination_id}/workspaces/{workspace_id}`

Remove one workspace from a destination's workspace list.

Under `include`, the workspace's spans stop going to the destination. Under `exclude`, they start going to it. An archived workspace can also be removed.

The API returns 404 when the workspace isn't on the list. A destination whose `workspaces.type` is `all` doesn't have a list, so the API returns 400.
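
Unlike a repeated add, a repeated remove returns an error, so a script that only needs the workspace off the list may want to accept 404. A minimal sketch follows, using the hypothetical helper name `ensure_removed`. The API returns 404 when the workspace isn't on the list.

```bash
# Hypothetical helper: make sure workspace $2 is not on the list of destination $1.
ensure_removed() {
  local code
  # Discard the body and capture only the HTTP status code.
  code=$(curl --silent --show-error --output /dev/null --write-out '%{http_code}' \
      "https://api.anthropic.com/v1/organizations/telemetry_destinations/$1/workspaces/$2" \
      -X DELETE \
      -H 'anthropic-version: 2026-10-21' \
      -H "Authorization: Bearer $ANTHROPIC_API_KEY") || return 1
  case "$code" in
    200) echo "removed: $2" ;;
    # The API returns 404 when the workspace isn't on the list.
    404) echo "not on list: $2" ;;
    400) echo "rejected: $1 may have workspaces.type set to all" >&2; return 1 ;;
    *) echo "unexpected status $code" >&2; return 1 ;;
  esac
}
```

Accepting 404 makes the call safe to retry after a timeout, when the first attempt may already have succeeded.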

See the [OpenTelemetry export guide](https://platform.claude.com/docs/en/manage-claude/opentelemetry/api?sdk=http#choose-workspaces-for-a-destination) to learn more about choosing workspaces for a destination.

### Path parameters

- `destination_id: string`

  ID of the destination (`tdst_...`).

- `workspace_id: string`

  ID of the workspace to remove (`wrkspc_...`).

### Headers

- `"anthropic-version": optional string`

  The version of the Claude API you want to use.

  Read more in the [versioning guide and version history](https://platform.claude.com/docs/en/api/versioning?sdk=http).

- `"anthropic-beta": optional array of AnthropicBeta`

  The beta version or versions you want to use.

  - `string`

  - `"computer-use-2024-10-22"`

  - `"computer-use-2025-01-24"`

  - `"output-128k-2025-02-19"`

  - `"mcp-client-2025-04-04"`

  - `"mcp-client-2025-11-20"`

  - `"dev-full-thinking-2025-05-14"`

  - `"interleaved-thinking-2025-05-14"`

  - `"code-execution-2025-05-22"`

  - `"context-1m-2025-08-07"`

  - `"context-management-2025-06-27"`

  - `"model-context-window-exceeded-2025-08-26"`

  - `"fast-mode-2026-02-01"`

  - `"output-300k-2026-03-24"`

  - `"user-profiles-2026-03-24"`

  - `"user-profiles-2026-08-18"`

  - `"user-profiles-2026-09-04"`

  - `"advisor-tool-2026-03-01"`

  - `"managed-agents-2026-04-01"`

  - `"dreaming-2026-04-21"`

  - `"thinking-token-count-2026-05-13"`

  - `"server-side-fallback-2026-06-01"`

  - `"server-side-fallback-2026-07-01"`

  - `"fallback-credit-2026-06-01"`

  - `"fallback-credit-2026-07-01"`

  - `"agent-memory-2026-07-22"`

  - `"mid-conversation-tool-changes-2026-07-01"`

  - `"compact-2026-01-12"`

  - `"computer-use-2025-11-24"`

  - `"mcp-tunnels-2026-06-22"`

  - `"structured-outputs-2025-11-13"`

  - `"task-budgets-2026-03-13"`

  - `"thinking-display-updates-2026-08-18"`

  - `"mid-conversation-output-config-2026-07-01"`

  - `"thinking-binding-controls-2026-08-01"`

  - `"mid-conversation-system-clear-at-2026-08-21"`

  - `"compact-2026-09-04"`

  - `"inline-tools-2026-09-15"`

  - `"mcp-client-2026-09-15"`

  - `"ce-plugins-2026-09-01"`

  - `"spend-limit-reads-2026-09-26"`

  - `"telemetry-destinations-2026-08-11"`

  - `"webhooks-2026-10-07"`

  - `"admin-user-sign-out-2026-10-08"`

  - `"message-threads-2026-08-12"`

  - `"analytics-usage-cost-2026-08-24"`

  - `"experimental-claude-tag-2026-10-21"`

  - `"admin-ip-allowlist-2026-10-22"`

  - `"ce-claude-code-managed-settings-2026-10-06"`

  - `"ce-connectors-2026-09-16"`

  - `"ce-project-tags-2026-10-09"`

  - `"efs-2026-10-01"`

  - `"google-managed-data-controls-2026-09-01"`

  - `"mcp-client-2026-11-21"`

  - `"platform-efs-attestation-2026-11-05"`

  - `"resumption-2026-10-08"`

  - `"thinking-display-titles-2026-12-01"`

  - `"user-profiles-billing-2026-10-01"`

### Returns

- `BetaDeletedTelemetryDestinationWorkspace object`

  Confirmation that a workspace was removed from a destination's list.

  - `type: "telemetry_destination_workspace_deleted"`

  - `telemetry_destination_id: string`

    ID of the telemetry destination (`tdst_...`).

  - `workspace_id: string`

    ID of the workspace that was removed (`wrkspc_...`).

### Example

```bash
curl https://api.anthropic.com/v1/organizations/telemetry_destinations/$DESTINATION_ID/workspaces/$WORKSPACE_ID \
    -X DELETE \
    -H 'anthropic-version: 2026-10-21' \
    -H "Authorization: Bearer $ANTHROPIC_API_KEY"
```

#### Response (200)

```json
{
  "telemetry_destination_id": "telemetry_destination_id",
  "type": "telemetry_destination_workspace_deleted",
  "workspace_id": "workspace_id"
}
```

### Example (Claude Platform on AWS)

```bash
curl https://aws-external-anthropic.$AWS_REGION.api.aws/v1/organizations/telemetry_destinations/$DESTINATION_ID/workspaces/$WORKSPACE_ID \
    -X DELETE \
    -H 'anthropic-version: 2026-10-21' \
    --aws-sigv4 "aws:amz:$AWS_REGION:aws-external-anthropic" \
    --user "$AWS_ACCESS_KEY_ID:$AWS_SECRET_ACCESS_KEY" \
    -H "x-amz-security-token: $AWS_SESSION_TOKEN" \
    -H "anthropic-workspace-id: $ANTHROPIC_AWS_WORKSPACE_ID"
```

### Example (Google Cloud, Anthropic managed)

```bash
curl https://claude.googleapis.com/v1/projects/$ANTHROPIC_GOOGLE_CLOUD_PROJECT/locations/global/claudeOrganization/invoke/v1/organizations/telemetry_destinations/$DESTINATION_ID/workspaces/$WORKSPACE_ID \
    -X DELETE \
    -H 'anthropic-version: 2026-10-21' \
    -H "Authorization: Bearer $(gcloud auth application-default print-access-token)"
```

## Domain types

### Beta Deleted Telemetry Destination Workspace

- `BetaDeletedTelemetryDestinationWorkspace object`

  Confirmation that a workspace was removed from a destination's list.

  - `type: "telemetry_destination_workspace_deleted"`

  - `telemetry_destination_id: string`

    ID of the telemetry destination (`tdst_...`).

  - `workspace_id: string`

    ID of the workspace that was removed (`wrkspc_...`).

### Beta Telemetry Destination Workspace

- `BetaTelemetryDestinationWorkspace object`

  A workspace on a telemetry destination's workspace list.

  Under `include`, the destination covers the workspace. Under `exclude`, the destination skips it and covers only the workspaces that aren't on the list. The entry doesn't have an `id`; its `telemetry_destination_id` and `workspace_id` together identify it.

  - `type: "telemetry_destination_workspace"`

  - `created_at: string`

    Time the workspace was added to the list.

    format: date-time

  - `telemetry_destination_id: string`

    ID of the telemetry destination (`tdst_...`).

  - `workspace_id: string`

    ID of the workspace (`wrkspc_...`).
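
The same list entry means opposite things under `include` and `exclude`. The sketch below models that rule locally. The helper name `covers` and the workspace IDs are hypothetical, and it assumes that `include`, `exclude`, and `all` are the values of `workspaces.type` and that `all` covers every workspace.

```bash
# Hypothetical helper: print yes or no for whether a destination covers a workspace.
# Usage: covers TYPE WORKSPACE_ID [LISTED_WORKSPACE_ID...]
covers() {
  local mode workspace listed id
  mode=$1
  workspace=$2
  shift 2
  listed=no
  for id in "$@"; do
    if [ "$id" = "$workspace" ]; then listed=yes; fi
  done
  case "$mode" in
    all) echo yes ;;          # Assumption: no list, so every workspace is covered.
    include) echo "$listed" ;; # Covered only when on the list.
    exclude)                  # Covered only when not on the list.
      if [ "$listed" = yes ]; then echo no; else echo yes; fi ;;
    *) echo "unknown type: $mode" >&2; return 1 ;;
  esac
}

covers include wrkspc_a wrkspc_a wrkspc_b  # prints yes
covers exclude wrkspc_a wrkspc_a wrkspc_b  # prints no
covers exclude wrkspc_c wrkspc_a wrkspc_b  # prints yes
```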
